10x Genomics Cloud

Interact with the 10x Genomics Cloud platform

This extension lets Claude interact with the 10x Genomics Cloud platform, so users can launch, monitor, and manage single-cell analysis pipelines directly through conversation. Users can upload data, run Cell Ranger analyses, track pipeline progress, retrieve results, and perform quality control checks.

Google Drive

Search, read, and upload files instantly

By Google

Gmail

Draft replies, summarize threads, and search your inbox

By Google

Google Calendar

Manage your schedule and coordinate meetings effortlessly

By Google

Microsoft 365

Access SharePoint, OneDrive, Outlook, and Teams directly in Claude

By Anthropic

Canva

Auto-connect

Search, create, autofill, and export Canva designs

By Canva

Slack

Auto-connect

Send messages, create canvases, and fetch Slack data

By Slack
