1Password Developer Tools

Keep secrets, API keys, and tokens out of committed .env files by importing and mounting them as 1Password Developer Environments.
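
A natural first step is to find out which .env files a repository already tracks. Here is a minimal sketch, assuming a Git repository with the git command on the PATH. It is not part of the plugin: the function names and the list of template suffixes are hypothetical choices made for illustration.

```python
import subprocess
from pathlib import PurePosixPath

# Assumption: files with these suffixes are placeholder templates with no real secrets.
TEMPLATE_SUFFIXES = (".example", ".sample", ".template")


def tracked_files(repo="."):
    """Hypothetical helper: return every path Git tracks in `repo`."""
    result = subprocess.run(
        ["git", "-C", repo, "ls-files", "-z"],  # -z separates paths with NUL bytes
        check=True,
        capture_output=True,
        text=True,
    )
    return [path for path in result.stdout.split("\0") if path]


def find_env_files(paths):
    """Hypothetical helper: keep paths named .env or .env.*, skipping templates."""
    found = []
    for path in paths:
        name = PurePosixPath(path).name  # Git reports paths with forward slashes
        is_env = name == ".env" or name.startswith(".env.")
        if is_env and not name.endswith(TEMPLATE_SUFFIXES):
            found.append(path)
    return found
```

Calling find_env_files(tracked_files()) from inside a repository lists the candidates to import. Untracking a file does not erase it from Git history, so any secret that was already committed is best rotated as well.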

What’s included

  • 1password: Runs on your computer

  • 1password-environments: Manages secrets in 1Password Developer Environments. Use when the user asks to import or mount a .env file, list or create an Environment, view or add Environment secrets, or store an API key, token,…
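
To illustrate what mounting a .env file means for application code, here is a minimal sketch. It assumes the mounted file can be opened and read at an ordinary path and holds simple KEY=VALUE lines. The parser and function names are hypothetical, not 1Password APIs, and the sketch skips features such as multi-line values and variable expansion.

```python
import os


def parse_env(text):
    """Hypothetical parser for simple KEY=VALUE lines."""
    values = {}
    for raw in text.splitlines():
        line = raw.strip()
        if not line or line.startswith("#"):
            continue  # skip blank lines and comments
        key, sep, value = line.partition("=")  # split on the first "=" only
        if not sep:
            continue  # ignore lines that have no "="
        value = value.strip()
        # Remove one pair of matching surrounding quotes, if present.
        if len(value) >= 2 and value[0] == value[-1] and value[0] in "'\"":
            value = value[1:-1]
        values[key.strip()] = value
    return values


def load_env(path=".env"):
    """Hypothetical loader. Assumption: the mounted file is readable at `path`."""
    with open(path, encoding="utf-8") as handle:
        values = parse_env(handle.read())  # one read, no copy written to disk
    for key, value in values.items():
        os.environ.setdefault(key, value)  # variables already set take precedence
    return sorted(values)  # return names only, so secret values stay out of logs
```

Under these assumptions the loader does not depend on where the file's contents come from, so the same code would work with a regular .env file or a mounted one.
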

Other plugins

Supabase

Auto-connect

Manage databases, authentication, and storage

Cloudflare

Build websites and applications, and manage your Cloudflare account

Superpowers

Core skills library for Claude Code: TDD, debugging, collaboration patterns, and proven techniques

Vercel

Auto-connect

Analyze, debug, and manage projects and deployments

Playwright

Browser automation and end-to-end testing MCP server by Microsoft. Enables Claude to interact with web pages, take screenshots, fill forms, click elements, and perform automated browser testing workflows.

Netlify

Create, deploy, manage, and secure websites on Netlify.
