1Password

Sign in to sites with your saved logins

Connect 1Password to Claude Duet to hand off tasks that need a login, without sharing your passwords.

• Get past the sign-in page: When a task reaches a site that needs a login, Claude Duet can request one from 1Password and keep going.

• Approve each request: In 1Password, see which site Claude Duet wants to sign in to, then choose the login it can use or deny the request.

• Keep your passwords private: 1Password fills your login directly into the page, so Claude Duet can't see your password.

• Use logins you've already saved: Add or update a password once in 1Password, with no additional copy to maintain in Claude Duet.

Now in early access with the Claude Duet research preview, and available only in Claude Duet for now. Works with logins in your Personal or Private vault on US 1Password Individual and Family accounts (1Password.com). Some sites aren't supported.

Join the Claude Duet waitlist to get access: https://claude.com/product/claude-duet

Wispr Flow

Auto-connect

Your meetings, notes, and tasks from Wispr Flow, now available as native context for Claude.

Notion

Auto-connect

Connect your Notion workspace to search it, update it, and power workflows across tools.

Atlassian

Auto-connect

Search, read, and update Jira, Confluence, Bitbucket, Loom, and other Atlassian apps with your existing Atlassian permissions.

HubSpot

Auto-connect

CRM context for every answer, insight, and action.

Linear

Auto-connect

Manage issues, projects, and team workflows in Linear.

Granola

Auto-connect

The AI notepad for meetings, now in Claude. Ask about your notes, transcripts, and meeting context.
