카페24 매출·전환율 개선 스킬 - Automations.app
Anthropic verified카페24 쇼핑몰의 매출과 전환율을 개선하는 한국어 스킬 10개. 상품 옵션·재고, 주문서·배송, 네이버페이, 쿠폰, 팝업·신청 폼, 이메일, 해외몰과 전환 측정을 점검합니다. 팝틴은 필요한 경우에만 선택 사항으로 안내합니다.
- Made by Automations.app
Other plugins
Frontend Design
Anthropic verified
Frontend design skill for UI/UX implementation
Superpowers
Anthropic verified
Core skills library for Claude Code: TDD, debugging, collaboration patterns, and proven techniques
Code Review
Anthropic verified
Automated code review for pull requests using multiple specialized agents with confidence-based scoring
Context7
Anthropic verified
Upstash Context7 MCP server for up-to-date documentation lookup. Connects to Context7's hosted remote MCP server (https://mcp.context7.com/mcp) to pull version-specific documentation and code examples directly from source repositories into your LLM context. No local Node.js or npx is required. Authenticate with Context7 when prompted.
Code Simplifier
Anthropic verified
Agent that simplifies and refines code for clarity, consistency, and maintainability while preserving functionality
Playwright
Anthropic verified
Browser automation and end-to-end testing MCP server by Microsoft. Enables Claude to interact with web pages, take screenshots, fill forms, click elements, and perform automated browser testing workflows.
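
The Context7 entry needs no local Node.js or npx because the client points at a hosted URL instead of launching a local process. A minimal sketch of such a client entry follows. Only the URL comes from the listing; the "mcpServers", "type", and "url" keys, the server name "context7", and the helper remote_mcp_config are assumptions for illustration, not the plugin's actual configuration.

```python
import json


def remote_mcp_config(name: str, url: str) -> str:
    """Hypothetical helper: build JSON text describing one remote MCP server."""
    # Assumed schema: an "mcpServers" map whose entries hold "type" and "url".
    # There is no command to run, since the server is hosted remotely.
    entry = {"type": "http", "url": url}
    return json.dumps({"mcpServers": {name: entry}}, indent=2)


# The URL is from the Context7 listing; the name "context7" is an assumption.
config_text = remote_mcp_config("context7", "https://mcp.context7.com/mcp")
print(config_text)
```

The sketch stores no credentials, since the listing says to authenticate with Context7 when prompted.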