3D CAD Converter

Use 3D CAD Converter on your Windows PC from your AI agent to convert STEP, IGES, STL, OBJ, FBX, glTF, 3MF, and other 3D/CAD files. It runs locally on your files.

What’s included

  • Cad Converter: Runs on your computer

  • contenta-cad: Convert 3D CAD and mesh files with the 3D CAD Converter CLI (cadconvert). Use when the user asks to convert STEP, IGES or BREP to STL, OBJ, 3MF, glTF/GLB, FBX, PLY or other formats, convert between me…

Adobe

Design, combine, and edit with Adobe pro tools

Small Business

Pre-built small business workflows to help you run and grow your business. Supports most of the tools you already use. You approve every step that touches money or customers. Install it, then ask Claude to help you get onboarded.

Miro

Access and create new content on Miro boards

Google Drive

Search, read, and upload files instantly

Microsoft 365

Access SharePoint, OneDrive, Outlook, and Teams directly in Claude

Canva

Search, create, autofill, and export Canva designs
