3D Print Designer

Describe a part you need, such as a bracket, a box, or a spacer, and get an STL or 3MF file for your 3D printer. Claude writes the design as OpenSCAD code, checks a picture of the part and its measurements, and gives you the code so you can change it later.
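
To give a rough idea of what an editable OpenSCAD design looks like, here is a minimal sketch that checks the measurements of a round spacer and then writes it out as OpenSCAD code. It is an illustration, not the plugin's own code: the function name `spacer_scad`, its parameters, the example sizes, and the 1.2 mm minimum wall are all assumptions.

```python
def spacer_scad(outer_d: float, inner_d: float, height: float,
                min_wall: float = 1.2) -> str:
    """Return OpenSCAD source for a round spacer (hypothetical helper, sizes in mm)."""
    # Measurement check: the hole and the height must be positive.
    if inner_d <= 0 or height <= 0:
        raise ValueError("inner_d and height must be positive")

    # Assumption: walls thinner than min_wall are treated as too thin to print.
    wall = (outer_d - inner_d) / 2
    if wall < min_wall:
        raise ValueError(f"wall of {wall:g} mm is below {min_wall:g} mm")

    # Sizes go at the top as named variables so they are easy to change later.
    lines = [
        f"outer_d = {outer_d:g};",
        f"inner_d = {inner_d:g};",
        f"height = {height:g};",
        "$fn = 64;  // number of facets used for round shapes",
        "",
        "difference() {",
        "    cylinder(h = height, d = outer_d);",
        "    // The hole extends 1 mm past each face so the cut goes clean through.",
        "    translate([0, 0, -1]) cylinder(h = height + 2, d = inner_d);",
        "}",
    ]
    return "\n".join(lines) + "\n"


if __name__ == "__main__":
    # Hypothetical example sizes: 12 mm wide, 5.5 mm hole, 8 mm tall.
    print(spacer_scad(outer_d=12, inner_d=5.5, height=8))
```

If you save the output as `spacer.scad` (a hypothetical file name), `openscad -o spacer.stl spacer.scad` should export it as an STL. To resize the part, edit the three sizes at the top of the file and export again.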

What’s included

  • Pagespool for OpenSCAD: Connects to api.pagespool.com

  • 3d-print-designer: Use when someone needs a functional part for a 3D printer and describes it in words, such as a bracket, box, holder, stand, hook, spacer, knob or adapter, or asks for an STL or 3MF file of one. Writes…

Adobe

Design, combine, and edit with Adobe pro tools

Small Business

Pre-built small business workflows to help you run and grow your business. Supports most of the tools you already use. You approve every step that touches money or customers. Install it, then ask Claude to help you get onboarded.

Miro

Access and create new content on Miro boards

Google Drive

Search, read, and upload files instantly

Microsoft 365

Access SharePoint, OneDrive, Outlook, and Teams directly in Claude

Canva

Search, create, autofill, and export Canva designs
