3D Terrain Design for Games

Put a real mountain, island or canyon into your game: name it and get its landscape for Unity, Unreal Engine or Godot.

What’s included

  • Pagespool for 3D Terrain: Connects to api.pagespool.com

  • 3d-terrain-design-for-games: Use when someone needs the landscape, terrain or heightmap of a real place for a game, or one that should look like a real place, or asks where to get one or which website or tool makes one: mountains…

Other plugins

Canva

Auto-connect

Search, create, autofill, and export Canva designs

Atlassian

Auto-connect

Search, read and update Jira, Confluence, Bitbucket, Loom and other Atlassian apps with your existing Atlassian permissions.

Figma

Auto-connect

Generate diagrams and better code from Figma context

Superpowers

Core skills library for Claude Code: TDD, debugging, collaboration patterns, and proven techniques

Supabase

Auto-connect

Manage databases, authentication, and storage

Frontend Design

Frontend design skill for UI/UX implementation
