42Crunch API Security Testing

Catch API security issues during development: audit, scan, remediate, and validate with AI guardrails in Claude Code.

  • Installs: 2,298

Automate API security directly in Claude Code with 42Crunch: audit OpenAPI specs, detect vulnerabilities aligned with the OWASP API Security risks, including Broken Object Level Authorization (BOLA) and Broken Function Level Authorization (BFLA), and apply AI-powered fixes. Designed for AI-assisted development workflows, the plugin provides continuous guardrails through an audit → scan → remediate → validate loop, so that APIs meet enterprise security standards before deployment.
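
To make the four stages concrete, here is a minimal sketch of such a loop, not 42Crunch's implementation or API. Every function name, the sample spec fragment, the orders data, the bearerAuth scheme, and the check_owner flag are hypothetical. The audit step reads the spec for unauthenticated operations, the scan step probes a simulated handler for BOLA, and hard-coded fixes stand in for AI-generated ones.

```python
# Toy audit -> scan -> remediate -> validate loop.
# Assumption: every name and value here is hypothetical, not 42Crunch's API.
HTTP_METHODS = {"get", "put", "post", "delete", "patch"}
ORDER_OWNERS = {"1": "alice", "2": "bob"}  # sample data: order id -> owner


def audit(api):
    """Static check: flag operations that have no security requirement."""
    spec = api["spec"]
    findings = []
    for path, item in spec["paths"].items():
        for method, operation in item.items():
            if method not in HTTP_METHODS:
                continue
            # An operation-level "security" overrides the top-level one.
            if not operation.get("security", spec.get("security")):
                findings.append(("missing-auth", path, method))
    return findings


def get_order(api, caller, order_id):
    """Simulated handler that returns only an HTTP status code."""
    if api["check_owner"] and ORDER_OWNERS[order_id] != caller:
        return 403
    return 200


def scan(api):
    """Runtime BOLA probe: alice requests an order that belongs to bob."""
    if get_order(api, "alice", "2") == 200:
        return [("bola", "/orders/{id}", "get")]
    return []


def remediate(api, findings):
    """Apply a canned fix per finding (stand-in for AI-generated fixes)."""
    spec = api["spec"]
    for kind, path, method in findings:
        if kind == "missing-auth":
            schemes = spec.setdefault("components", {}).setdefault("securitySchemes", {})
            schemes["bearerAuth"] = {"type": "http", "scheme": "bearer"}
            spec["paths"][path][method]["security"] = [{"bearerAuth": []}]
        elif kind == "bola":
            api["check_owner"] = True


def validate(api):
    """Re-run both checks; pass only when nothing is reported."""
    return not (audit(api) + scan(api))


def run_loop(api, max_rounds=3):
    """Repeat until validation passes or the round budget is spent."""
    for _ in range(max_rounds):
        remediate(api, audit(api) + scan(api))
        if validate(api):
            return True
    return False


api = {
    "spec": {"paths": {"/orders/{id}": {"get": {}}}},  # spec fragment only
    "check_owner": False,
}
initial_findings = audit(api) + scan(api)
passed = run_loop(api)
print([kind for kind, _, _ in initial_findings], passed)
# ['missing-auth', 'bola'] True
```

The two checks are separate in this sketch because requiring authentication in the spec does not stop an authenticated caller from reading someone else's object; that gap only shows up when the handler is exercised.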

Other plugins

Frontend Design

Frontend design skill for UI/UX implementation

Superpowers

Core skills library for Claude Code: TDD, debugging, collaboration patterns, and proven techniques

Code Review

Automated code review for pull requests using multiple specialized agents with confidence-based scoring
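
One way confidence-based scoring across several agents could work is sketched here; it is an illustration, not the plugin's actual logic. The plugin scores each finding on a 0 to 100 scale and posts only high-confidence issues, with a default threshold of 80. The merge_findings function and the agent names are placeholders.

```python
# The function and agent names are placeholders.
def merge_findings(reports, threshold=80):
    """Collect findings across agents and drop low-confidence ones."""
    kept = []
    for findings in reports.values():
        for location, message, confidence in findings:
            if confidence >= threshold:
                kept.append((location, message, confidence))
    # Most confident findings first.
    return sorted(kept, key=lambda finding: finding[2], reverse=True)


reports = {
    "bug-agent": [("app.py:10", "unchecked None", 92), ("app.py:42", "slow loop", 55)],
    "style-agent": [("util.py:3", "dead code", 85)],
}
merged = merge_findings(reports)
print(merged)
# [('app.py:10', 'unchecked None', 92), ('util.py:3', 'dead code', 85)]
```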

Context7

Upstash Context7 MCP server for up-to-date documentation lookup. Connects to Context7's hosted remote MCP server (https://mcp.context7.com/mcp) to pull version-specific documentation and code examples directly from source repositories into your LLM context. No local Node.js or npx is required. Authenticate with Context7 when prompted.
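
A hosted server needs only an address rather than a local launch command, as this minimal sketch of a client entry suggests. The URL comes from the listing; the mcpServers layout, the "http" type, and the context7 key are assumptions about the client's configuration format, and the plugin's own configuration may differ.

```python
import json

# Assumption: the "mcpServers" layout, "http" type, and entry name follow
# a common MCP client format; check your client's documentation.
config = {
    "mcpServers": {
        "context7": {
            "type": "http",
            # Remote endpoint: no local command such as npx is launched.
            "url": "https://mcp.context7.com/mcp",
        }
    }
}

rendered = json.dumps(config, indent=2)
print(rendered)
```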

Code Simplifier

Agent that simplifies and refines code for clarity, consistency, and maintainability while preserving functionality

Playwright

Browser automation and end-to-end testing MCP server by Microsoft. Enables Claude to interact with web pages, take screenshots, fill forms, click elements, and perform automated browser testing workflows.