8am MyCase

Connect your MyCase practice data to Claude to look up and update matters, contacts, tasks, time, and billing without leaving your AI workspace.

Connect MyCase, 8am's legal practice management software, to Claude. Attorneys and staff can ask in plain language to look up a matter, summarize a case, check tasks and deadlines, view the calendar, find and read case documents, read client portal messages, and review leads, time entries, invoices, and trust balances.

On the Advanced MyCase plan, Claude can also add and update records for you. For example, it can create tasks, events, notes, time entries, and expenses, or send a message to a client through the MyCase client portal.

You sign in with your own MyCase account, and every request runs as you, under your existing MyCase permissions. Claude can see and change only what your MyCase user can.

Limitations: you can't delete records, record payments, or move payments through Claude; do those in MyCase. Whether document text extraction and document content search are available depends on your firm's MyCase plan.
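
To see how the plan, your permissions, and these limitations combine, here is a minimal sketch that treats them as three checks. It models the rules described above and is not the connector's actual code. The User class, can_run, and the action labels are all hypothetical, and plan-dependent document features are left out.

```python
from dataclasses import dataclass

# Hypothetical action labels, not MyCase or connector identifiers.
NEVER_ALLOWED = {"delete_record", "record_payment", "move_payment"}
WRITE_ACTIONS = {"add_task", "log_time", "send_portal_message"}


@dataclass(frozen=True)
class User:
    """Hypothetical stand-in for the signed-in MyCase user."""
    plan: str
    permissions: frozenset


def can_run(user: User, action: str) -> bool:
    """Return True if the action could be carried out through Claude."""
    # Deleting records and handling payments must be done in MyCase itself.
    if action in NEVER_ALLOWED:
        return False
    # Adding or updating records requires the Advanced plan.
    if action in WRITE_ACTIONS and user.plan != "Advanced":
        return False
    # Every request runs as the user, so their own permissions decide the rest.
    return action in user.permissions


perms = frozenset({"read_case", "log_time", "delete_record"})
advanced_user = User("Advanced", perms)
other_user = User("Other", perms)  # placeholder for any plan other than Advanced

print(can_run(advanced_user, "log_time"))       # True
print(can_run(other_user, "log_time"))          # False
print(can_run(advanced_user, "delete_record"))  # False
```

In this model Claude can only narrow what your MyCase user may do, never widen it: a user who can delete records in MyCase still can't delete them through Claude.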

Try asking:

- What's on my calendar this week, and which of my cases have deadlines coming up?

- Catch me up on the Johnson case: status, recent notes, open tasks, and what's been billed so far.

- Find the signed engagement letter for the Smith matter and pull out the fee terms.

Or, on the Advanced plan:

- Log 1.5 hours on the Johnson case today for drafting the motion to compel.

- Move the Smith case to Discovery, add the March 3 hearing at 9am to the calendar, and create a task for Sarah to prepare exhibits by Friday.

Tools

  • add_clients_to_case
  • add_clients_to_company
  • add_companies_to_case
  • add_staff_to_case
  • add_staff_to_event
  • add_staff_to_task
  • convert_lead
  • create_call
  • create_case
  • create_case_document
  • create_case_note
  • create_case_stage
  • create_case_status_update
  • create_case_subfolder
  • create_client
  • create_client_note
  • create_company
  • create_company_note
  • create_custom_field
  • create_custom_field_options
  • create_document
  • create_document_version
  • create_event
  • create_expense
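
The tool names above appear to follow a pattern: add_X_to_Y names two kinds of record, while the other names pair a verb with a single object. This small sketch splits a name along those lines, which can help when reviewing what a tool touches. The pattern is inferred from the listed names only, and describe_tool is a hypothetical helper, not part of the connector.

```python
from typing import Optional, Tuple


def describe_tool(name: str) -> Tuple[str, str, Optional[str]]:
    """Hypothetical helper: split a tool name into (verb, object, target)."""
    verb, _, rest = name.partition("_")
    if verb == "add":
        # Assumed shape: add_<object>_to_<target>
        obj, _, target = rest.partition("_to_")
        return verb, obj, target
    # Names such as create_* and convert_* have no separate target part.
    return verb, rest, None


print(describe_tool("add_staff_to_task"))  # ('add', 'staff', 'task')
print(describe_tool("create_case_note"))   # ('create', 'case_note', None)
print(describe_tool("convert_lead"))       # ('convert', 'lead', None)
```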

Only use plugins from developers you trust. Anthropic does not control which tools developers make available and cannot verify that they will work as intended or that they won’t change.
