A1 Lane

Draft, schedule and publish social posts and videos, with a delivery receipt for every destination. Bundles the hosted A1 Lane MCP server with workflow skills and slash commands.

Currently works with YouTube, X, Pinterest, Threads, Bluesky, Mastodon, Discord and Telegram, plus Instagram professional accounts, Facebook Pages you manage and LinkedIn personal profiles (limited). TikTok support is in review. Also connects to DEV (unofficial), Slack (limited), Tumblr and Pixelfed (limited) for posting from AI.

Other plugins

Frontend Design

Frontend design skill for UI/UX implementation

Superpowers

Core skills library for Claude Code: TDD, debugging, collaboration patterns, and proven techniques

Code Review

Automated code review for pull requests using multiple specialized agents with confidence-based scoring
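
One way to picture confidence-based scoring across several agents is the minimal sketch below. It is an illustration, not the plugin's implementation: the Finding type, the filter_findings function and the sample findings are hypothetical. The 0 to 100 scale and the default threshold of 80 are the ones the Code Review plugin uses.

```python
from dataclasses import dataclass


# Hypothetical record: one issue reported by one review agent.
@dataclass(frozen=True)
class Finding:
    agent: str
    location: str
    message: str
    confidence: int  # scale: 0 to 100


def filter_findings(findings, threshold=80):
    """Drop low-confidence reports.

    The default threshold of 80 matches the plugin's default.
    """
    kept = [f for f in findings if f.confidence >= threshold]
    # List the most confident findings first.
    return sorted(kept, key=lambda f: f.confidence, reverse=True)


# Hypothetical output from three agents.
sample = [
    Finding("bugs", "app.py:10", "possible None access", 85),
    Finding("history", "app.py:24", "reverts an earlier fix", 92),
    Finding("style", "app.py:3", "unclear name", 40),
]
report = filter_findings(sample)
```

A threshold like this trades some recall for fewer false positives in the final review.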

Context7

Upstash Context7 MCP server for up-to-date documentation lookup. Connects to Context7's hosted remote MCP server (https://mcp.context7.com/mcp), so no local Node.js or npx is required, and pulls version-specific documentation and code examples directly from source repositories into your LLM context. Authenticate with Context7 when prompted.
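
To show what a remote connection involves, here is a minimal sketch that builds a client config entry for the hosted server. Only the URL comes from the description; the mcpServers, type and url keys, the "http" value, the server name context7 and the remote_mcp_config helper are assumptions, so check your MCP client's documentation for its exact schema.

```python
import json


# Hypothetical helper; the key names are an assumed config schema.
def remote_mcp_config(name, url):
    """Return a config entry for an MCP server reached over HTTP."""
    # A remote entry holds a URL rather than a local command to launch.
    return {"mcpServers": {name: {"type": "http", "url": url}}}


config = remote_mcp_config("context7", "https://mcp.context7.com/mcp")
print(json.dumps(config, indent=2))
```

Because the entry points at a URL instead of starting a local process, nothing has to run on your machine through Node.js or npx.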

Code Simplifier

Agent that simplifies and refines code for clarity, consistency, and maintainability while preserving functionality

Playwright

Browser automation and end-to-end testing MCP server by Microsoft. Lets Claude interact with web pages, take screenshots, fill forms, click elements, and run automated browser tests.