Ask Claude about your business and get answers straight from your Abacum data. Abacum, the AI-native business planning platform, gives Claude governed access to your actuals, budgets, forecasts and scenarios, plus the model logic behind every number. Track performance against budget, see which variances explain what moved, and compare scenarios, all on the same numbers your team plans with. Claude can reach only the data your Abacum user can see. Built for FP&A and finance teams and the business leaders they plan with.

Tools
- abacum_describe_data
- abacum_execute_sql
- abacum_get_models
- abacum_get_scenarios
- abacum_get_space_table
- abacum_get_variables
- abacum_get_variance_analysis
- abacum_list_space_tables
- abacum_list_spaces
- abacum_list_tables
- abacum_search
- abacum_describe_dataset
- abacum_get_datasets
- abacum_get_model_logic
- abacum_unload_tables
- abacum_list_skills
- abacum_load_skill
- abacum_find_input_tables
- abacum_describe_input_table
- abacum_read_input_table_rows
- abacum_preview_input_table_edits
- abacum_apply_input_table_edits
- abacum_edit_input_table_values
- abacum_preview_version_edits

Only use plugins from developers you trust. Anthropic does not control which tools developers make available and cannot verify that they will work as intended or that they won’t change.

