Abency

Manage all of your agency's brands from Claude

Abency connects Claude to your marketing agency. With a single connection, you manage all of your brands in natural language: create and schedule social media posts (Facebook, Instagram, LinkedIn, TikTok and YouTube), do keyword research and SEO tracking, query Google Search Console, and analyze Google Ads and Meta Ads, all without opening a dashboard. Each token is scoped to your organization, with strict isolation between brands. Built for agencies and community managers who want to work faster from Claude.
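
To show what organization-scoped tokens and brand isolation can mean in practice, here is a minimal sketch. It assumes an in-memory data model, and every name in it (Token, Post, BRAND_OWNER, POSTS, list_posts and the sample IDs) is hypothetical. It is not Abency's API or implementation.

```python
from dataclasses import dataclass

# Assumption: all names and data here are hypothetical, not Abency's real API.


@dataclass(frozen=True)
class Token:
    org_id: str  # the single organization this token is scoped to


@dataclass(frozen=True)
class Post:
    brand_id: str
    text: str


# Which organization owns each brand.
BRAND_OWNER = {"brand-a": "org-1", "brand-b": "org-1", "brand-c": "org-2"}

POSTS = [
    Post("brand-a", "Spring launch"),
    Post("brand-b", "Weekend offer"),
    Post("brand-c", "New store"),
]


def list_posts(token: Token, brand_id: str) -> list[Post]:
    """Return one brand's posts, provided the token's organization owns it."""
    # Organization scope: unknown brands and other organizations' brands are rejected alike.
    if BRAND_OWNER.get(brand_id) != token.org_id:
        raise PermissionError(f"token cannot access brand {brand_id!r}")
    # Brand isolation: only the requested brand's records are returned.
    return [post for post in POSTS if post.brand_id == brand_id]


print([post.text for post in list_posts(Token("org-1"), "brand-a")])  # ['Spring launch']
```

In this sketch the two checks are separate: the first keeps one organization out of another's data, and the second keeps brands of the same organization from mixing in a single result.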

Tools

  • ads_ad_groups
  • ads_ads
  • ads_campaigns
  • ads_compare
  • ads_overview
  • ads_search_terms
  • ads_timeseries
  • canva_export_design
  • canva_list_designs
  • create_post
  • delete_post
  • get_brand
  • get_connections
  • get_post_status
  • get_work_order
  • gsc_keyword_positions
  • gsc_list_sites
  • gsc_search_analytics
  • gsc_top_queries
  • hours_summary
  • keywords_analyze_competitor
  • keywords_difficulty
  • keywords_for_site
  • keywords_generate_clusters

Only use plugins from developers you trust. Anthropic does not control which tools developers make available and cannot verify that they will work as intended or that they won’t change.

Other plugins

Metricool Social Media Management

Schedule posts, analyze, and manage social media with AI

By Metricool

Windsor.ai

Report on Instagram, Meta Ads, Google Ads, Google Analytics, Google Search Console, Google Business Profile, YouTube, TikTok, LinkedIn & 350+ sources, and manage ads and posts.

By Windsor.ai

Windsor.ai for Social Media

Analyze and post organic social content across Instagram, Facebook, TikTok, YouTube, LinkedIn, Threads and Google Business Profile. Reply to comments and reviews, update videos and listings.

By Windsor.ai

Supermetrics Marketing Analytics

Analyze & manage ad campaigns & social media, with PPC, SEO, ecommerce & social media analytics. Covers Google Ads, Meta Ads, Facebook Ads, TikTok Ads, LinkedIn Ads, Instagram, Google Analytics, Search Console & more.

By Supermetrics

Buffer

Plan, schedule and analyze your social media posts

By Buffer

Klaviyo

Report, strategize & create with real-time Klaviyo data

By Klaviyo
