Ableton Knowledge

Ask Claude about Ableton products

  • Developer tier: Verified (verified plugins come from developers whose identity Anthropic has verified)
  • Made by Ableton

Ask Claude questions about Ableton Live, Push, Move, Note, Cloud, Link, and Max for Live. Claude searches product manuals, official release notes, knowledge base articles, and video tutorial transcripts to find relevant answers.

**Experimental:** This is a prototype and not an official Ableton product. Results may be incomplete, outdated, or incorrect. Always verify important information against official documentation.

**Privacy:** All searches run locally on your machine. This tool makes no network requests or API calls beyond those Claude itself makes.

**We want your feedback!** Share your thoughts: https://forms.gle/HtjJy7jGyuBGCtmk8

**What's new in v0.8.1**

• Search official release notes for any product.

• More accurate knowledge base results with clearer article titles.

• Better answers.

• Better video tutorial search.

**Tools**

  • search_live_manual
  • search_push_manual
  • search_move_manual
  • search_note_manual
  • search_release_notes
  • search_knowledge_base
  • search_videos
  • search_transcripts
  • get_ableton_knowledge_info
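
Live, Push, Move, and Note each have a dedicated manual tool in this list, while Cloud, Link, and Max for Live do not. Here is a minimal sketch of which search tools could be relevant to a question about a given product. The tool names come from the list. The grouping, the ordering, and the `candidate_tools` helper are hypothetical, and the code does not show how Claude or the plugin actually picks a tool.

```python
# Products that have a dedicated manual tool (names taken from the tool list).
MANUAL_TOOLS = {
    "live": "search_live_manual",
    "push": "search_push_manual",
    "move": "search_move_manual",
    "note": "search_note_manual",
}

# The other search tools in the list, whose names mention no product; the order is arbitrary.
SHARED_TOOLS = [
    "search_knowledge_base",
    "search_release_notes",
    "search_videos",
    "search_transcripts",
]


def candidate_tools(product: str) -> list[str]:
    """Hypothetical helper: list search tools that may cover a product."""
    manual = MANUAL_TOOLS.get(product.strip().lower())
    # Put the product's manual tool first when one exists.
    return ([manual] if manual else []) + SHARED_TOOLS


print(candidate_tools("Push")[0])  # search_push_manual
print(candidate_tools("Link")[0])  # search_knowledge_base
```

The sketch leaves out `get_ableton_knowledge_info`, the only tool in the list whose name does not start with `search_`.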

Only use plugins from developers you trust. Anthropic does not control which tools developers make available and cannot verify that they will work as intended or that they won’t change.
