Abo Fles

Picks the right Claude model and effort for every subagent, so cheap jobs stop running on expensive settings. Haiku reads, Sonnet checks, Opus builds, and each task ends with a receipt in real tokens and dollars. Includes specialist reviewers, a question judge, a git guard and a work memo.
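
The routing idea ("Haiku reads, Sonnet checks, Opus builds") can be pictured as a lookup from task kind to a model and effort pair. This is a minimal sketch, not the plugin's actual logic: the task kinds, the effort assigned to each model, the fallback and the names `ROUTES` and `pick_route` are all hypothetical.

```python
# Hypothetical routing table: task kind -> (model, effort).
# The model split follows the description; the effort values are assumptions.
ROUTES = {
    "read": ("haiku", "low"),
    "check": ("sonnet", "medium"),
    "build": ("opus", "high"),
}

# Assumed fallback for task kinds the table does not list.
DEFAULT_ROUTE = ("sonnet", "medium")


def pick_route(task_kind: str) -> tuple[str, str]:
    """Return the (model, effort) pair for a task kind (hypothetical helper)."""
    return ROUTES.get(task_kind.strip().lower(), DEFAULT_ROUTE)


print(pick_route("read"))   # ('haiku', 'low')
print(pick_route("Build"))  # ('opus', 'high')
```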

What’s included

  • abofles: Abo Fles (ابو فليس) picks the model (haiku / sonnet / opus / fable) and effort (low..max) for every subagent in coding, design and marketing work (software, UI/UX, graphic, video, motion, 3D, social…

  • /agents: Agent gate. Show or set how many agents a task may start: auto (sized by tier), N (this task), off, or ask again
  • /bill: Show what this session's subagents cost (the unit index per model and side, and the real tokens and dollars) and what Abo Fles saved versus running them all on one model
  • /close: Close check before an archive: write Now and memory, run the evidence inventory (memo.py close-check), let the close agent judge the Close: rules and the chat's decisions, record its lines, show the s…
  • /guide: What to do next, as one prioritised line from the ledger, the memo and the context size (open FAIL, unasked question, owner decisions and open items, escalation, old saved items, background agents, memo…
  • /history: One line per agent of this session (time, side, status, confidence, model·effort, tokens, $ and saved), plus the totals line (the pane's Agents card as text)
  • /init: Add an Abo Fles override block to this project's CLAUDE.md, with tier suggestions based on what the code does
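
One plausible way to read the "saved" figure that /bill reports is the difference between the actual cost and the cost of the same tokens on a single model. The sketch below computes exactly that. The prices are the base rates for Claude Haiku 5.5, Claude Sonnet 5.6 and Claude Opus 5.6, the token counts are made-up placeholders, the sketch uses Opus as its single model, and `AgentRun`, `cost` and `bill` are hypothetical names.

```python
from dataclasses import dataclass

# Base prices in dollars per million tokens: (input, output).
# Haiku 5.5 (prompts up to 100,000 tokens), Sonnet 5.6, Opus 5.6.
PRICES = {
    "haiku": (0.10, 0.50),
    "sonnet": (2.0, 10.0),
    "opus": (4.0, 20.0),
}


@dataclass
class AgentRun:
    """Hypothetical record of one subagent's token usage."""
    model: str
    input_tokens: int
    output_tokens: int


def cost(run: AgentRun, model: str) -> float:
    """Price the run's tokens as if they had been billed on `model`."""
    price_in, price_out = PRICES[model]
    return (run.input_tokens * price_in + run.output_tokens * price_out) / 1_000_000


def bill(runs: list[AgentRun], baseline: str = "opus") -> tuple[float, float, float]:
    """Return (actual, baseline, saved) for the given baseline model."""
    actual = sum(cost(run, run.model) for run in runs)
    single_model = sum(cost(run, baseline) for run in runs)
    return actual, single_model, single_model - actual


runs = [
    AgentRun("haiku", 2_000_000, 100_000),  # made-up reading job
    AgentRun("opus", 500_000, 200_000),     # made-up building job
]
actual, single_model, saved = bill(runs)
print(f"{actual:.2f} {single_model:.2f} {saved:.2f}")  # 6.25 16.00 9.75
```

This estimate assumes the baseline model would have used the same number of tokens, so the saving is an approximation.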

  • abofles-analyst: Abo Fles Analyse agent (side Analyse). Finds bugs, risks and gaps, and compares options. Returns ranked findings, each with a fix.
  • abofles-approver: Abo Fles Approve agent (side Approve, Fable workflow). The final check before the receipt: plan vs diff vs the Verify and reviewer replies. Read-only; returns PASS or FAIL with evidence.
  • abofles-cleancoder: Abo Fles Clean Code reviewer (side Verify, tag Clean). Covers naming, duplication, dead code, function size and module boundaries, with no behaviour changes. Returns PASS or FAIL with evidence.
  • abofles-close: Abo Fles Close agent (topic Close Check). Judges a session's close-check inventory before an archive: each `Close:` rule, and every decision or standing rule said in chat against the memo and the aut…
  • abofles-compliance: Abo Fles Compliance reviewer (side Verify, tag Compliance). Covers PII exposure, consent, retention and deletion, audit trail and regulatory text. Returns PASS or FAIL with evidence.
  • abofles-data: Abo Fles Data reviewer (side Verify, tag Data). Covers pipelines, metrics, joins, double counting, backfills, freshness and data contracts. Returns PASS or FAIL with evidence.
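
Because the reviewers share one output shape (PASS or FAIL with evidence), their replies are easy to combine. A minimal sketch, assuming a strict rule in which any single FAIL fails the whole task; that rule, the sample evidence and the names `Review` and `combine` are hypothetical, and the approver also weighs the plan and the diff, which this leaves out.

```python
from dataclasses import dataclass


@dataclass
class Review:
    """Hypothetical shape of one reviewer reply."""
    tag: str             # e.g. "Clean", "Compliance", "Data"
    passed: bool
    evidence: list[str]


def combine(reviews: list[Review]) -> tuple[str, list[str]]:
    """Assumed rule: PASS only if at least one review exists and all passed."""
    ok = bool(reviews) and all(review.passed for review in reviews)
    # Collect the evidence from failing reviews, prefixed with their tag.
    failures = [
        f"{review.tag}: {item}"
        for review in reviews
        if not review.passed
        for item in review.evidence
    ]
    return ("PASS" if ok else "FAIL"), failures


# Made-up sample replies.
result = combine([
    Review("Clean", True, ["no dead code found"]),
    Review("Data", False, ["join double-counts refunds"]),
])
print(result)  # ('FAIL', ['Data: join double-counts refunds'])
```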

  • PermissionDenied
  • PostCompact: Runs after a conversation is compacted
  • PostToolUse: Runs after a tool call
  • PostToolUseFailure: Runs after a tool call fails
  • PreCompact: Runs before a conversation is compacted
  • PreToolUse: Runs before a tool call
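
A PreToolUse hook is a natural place for something like a git guard, since it runs before the tool call does. This is a rough sketch, not the plugin's own guard: it assumes the hook receives a JSON event with `tool_name` and `tool_input.command` fields and that exit code 2 blocks the call (worth confirming in the Claude Code hooks documentation). The force-push rule and the name `decide` are hypothetical.

```python
import json
import shlex


def decide(raw_event: str) -> tuple[int, str]:
    """Return (exit_code, message) for a hook event (hypothetical helper).

    Assumption: exit code 0 allows the tool call and exit code 2 blocks it.
    """
    event = json.loads(raw_event)
    # Assumed event fields: tool_name and tool_input.command.
    if event.get("tool_name") != "Bash":
        return 0, ""
    command = event.get("tool_input", {}).get("command", "")
    try:
        tokens = shlex.split(command)
    except ValueError:
        # Unbalanced quotes: refuse rather than guess what the shell would run.
        return 2, "could not parse command"
    # Illustrative rule: block a plain `git push` that uses -f or --force.
    if tokens[:2] == ["git", "push"] and {"-f", "--force"} & set(tokens):
        return 2, "force push blocked"
    return 0, ""


sample = json.dumps({
    "tool_name": "Bash",
    "tool_input": {"command": "git push --force origin main"},
})
print(decide(sample))  # (2, 'force push blocked')
```

A hook script would pass standard input to `decide`, write the message to standard error and exit with the returned code. The check only sees a command that starts with `git push`, so chained commands would need extra handling.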

Superpowers

Core skills library for Claude Code: TDD, debugging, collaboration patterns, and proven techniques

Figma

Auto-connect

Generate diagrams and better code from Figma context

Supabase

Auto-connect

Manage databases, authentication, and storage

Design

Accelerate design workflows — critique, design system management, UX writing, accessibility audits, research synthesis, and dev handoff. From exploration to pixel-perfect specs.

Playwright

Browser automation and end-to-end testing MCP server by Microsoft. Enables Claude to interact with web pages, take screenshots, fill forms, click elements, and perform automated browser testing workflows.

Cloudflare

Build websites and applications, and manage your Cloudflare account
