Abo Fles Pane

A pane beside your chat for Abo Fles that shows what to do next, what is running, where you left off, what each agent cost, and your share of the weekly limit, plus an editor for every setting. It is a companion to the Abo Fles plugin and requires it.

What’s included

register.tsx (Hook)

Other plugins

Superpowers

Core skills library for Claude Code: TDD, debugging, collaboration patterns, and proven techniques.

ElevenLabs

Manage your ElevenAgents voice agents from your chat.

monday.com

Auto-connect

monday.com project management & CRM for projects, tasks, portfolios, boards, workflows, milestones, dependencies, forms, dashboards, cross-project portfolio status, and critical paths.

Ando

Team messaging for people and AI agents: read shared conversations, find decisions with source links, and send team updates with context.

Emem

Satellites for AI: signed, shared memory of the physical world that agents cite and check.

ModelMancer

Picks the right Claude model and effort for every task and helper agent: best quality at the lowest cost, learning from your outcomes.
