Accessfy Accessibility Checker – WCAG 2.2

Site: accessfy.ai

Use Accessfy to check web pages, HTML, and Word/PDF documents for WCAG 2.2 accessibility problems, see the score by POUR principle (Perceivable, Operable, Understandable, Robust) and by standard, fix findings in your code, simulate a screen reader, and get reports.
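
To show what a breakdown by POUR principle involves, here is a minimal sketch. It relies on WCAG's numbering, where the first digit of a success criterion identifies its principle. The function name and the sample findings are hypothetical, and the sketch only counts findings; it is not Accessfy's scoring formula, which this listing does not describe.

```python
# The first digit of a WCAG success criterion number identifies its principle.
POUR = {
    "1": "Perceivable",
    "2": "Operable",
    "3": "Understandable",
    "4": "Robust",
}


def count_by_principle(criteria):
    """Hypothetical helper: count failed success criteria per POUR principle."""
    counts = {name: 0 for name in POUR.values()}
    for criterion in criteria:
        # "1.4.3" -> "1" -> "Perceivable"
        counts[POUR[criterion.split(".")[0]]] += 1
    return counts


# Assumed sample input: one success criterion number per finding.
findings = ["1.1.1", "1.4.3", "2.4.7", "4.1.2"]
print(count_by_principle(findings))
# {'Perceivable': 2, 'Operable': 1, 'Understandable': 0, 'Robust': 1}
```

Starting every principle at zero keeps principles with no findings visible in the summary.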

What’s included

  • Accessfy: Runs on your computer

  • accessfy-audit: Check web pages, HTML, Word/PDF documents and PDF forms for WCAG 2.2 accessibility problems with the Accessfy tools, get proof for a finding, simulate a screen reader, save reports, and fix the proble…

  • /audit: Check a web page or an HTML file for WCAG 2.2 problems with Accessfy (scanned at AAA; score, gate level, POUR principles, standards, findings)
  • /doc: Check a Word (.docx) or PDF document for accessibility problems with Accessfy and repair Word files
  • /fix: Fix an Accessfy finding in the file open in your editor, using the element evidence from the page
  • /report: Save an Accessfy accessibility report for a page or HTML file as HTML, PDF, Excel, SARIF, Markdown or JSON
  • /sr: Show how a screen reader moves through a page with Accessfy (announcements, Tab order, keyboard traps, unnamed fields)

  • accessfy-auditor: Runs a full accessibility check-and-fix loop with Accessfy on a page and its source code - check the page, read the evidence, fix the code, check again. Use when the user wants the accessibility probl…

  • PostToolUse: Runs after a tool call
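
Because /report can save SARIF, a script can summarize the output. Here is a minimal sketch, assuming the report follows the standard SARIF 2.1.0 layout (runs, each holding results with a level). The function name, tool name, rule IDs, and messages are hypothetical and do not come from an actual Accessfy report.

```python
import json
from collections import Counter


def count_by_level(sarif_text):
    """Hypothetical helper: count SARIF results per severity level."""
    log = json.loads(sarif_text)
    counts = Counter()
    for run in log["runs"]:
        # "results" may be missing from a run, so fall back to an empty list.
        for result in run.get("results") or []:
            # Simplification: treat a missing level as "warning" without
            # looking up the rule's default configuration.
            counts[result.get("level", "warning")] += 1
    return dict(counts)


# Assumed sample report with made-up tool, rules, and messages.
sample = json.dumps({
    "version": "2.1.0",
    "runs": [{
        "tool": {"driver": {"name": "example-checker"}},
        "results": [
            {"ruleId": "img-alt", "level": "error",
             "message": {"text": "Image has no text alternative"}},
            {"ruleId": "contrast",
             "message": {"text": "Text contrast may be too low"}},
        ],
    }],
})

print(count_by_level(sample))  # {'error': 1, 'warning': 1}
```

A build script could use a count like this to fail when any "error" results remain.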
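
The check-and-fix loop described for accessfy-auditor (check the page, read the evidence, fix the code, check again) can be sketched as follows. Every name here is hypothetical, the round limit is an assumption, and a toy regular-expression check for missing alt text stands in for the real Accessfy tools.

```python
import re


def check_and_fix(check, get_evidence, apply_fix, max_rounds=3):
    """Hypothetical loop: check, read evidence, fix, then check again.

    Returns the findings still open. max_rounds is an assumed safety limit.
    """
    findings = check()
    for _ in range(max_rounds):
        if not findings:
            break
        for finding in findings:
            apply_fix(get_evidence(finding))
        # Re-check so the result reflects the edited source.
        findings = check()
    return findings


# Toy stand-ins for the real tools, working on an in-memory page.
page = {"html": '<img src="logo.png">'}


def check():
    # Report each <img> tag that has no alt attribute.
    tags = re.findall(r"<img(?![^>]*\balt=)[^>]*>", page["html"])
    return [{"rule": "img-alt", "element": tag} for tag in tags]


def get_evidence(finding):
    # The evidence here is simply the offending element's markup.
    return finding["element"]


def apply_fix(element):
    # Insert an alt attribute before the closing ">"; the text is a placeholder.
    fixed = element[:-1] + ' alt="Company logo">'
    page["html"] = page["html"].replace(element, fixed)


remaining = check_and_fix(check, get_evidence, apply_fix)
print(remaining)     # []
print(page["html"])  # <img src="logo.png" alt="Company logo">
```

Capping the number of rounds stops the loop from running forever when a fix does not clear its finding.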
