AccuWeather®

Hyper-local forecasts & alerts

AccuWeather® provides hyper-local weather forecasts with real-time alerts and detailed updates. Access Minute-by-Minute® precipitation forecasts, hourly and daily forecasts, and severe weather notifications.

Use features such as MinuteCast®, RealFeel®, RealFeel Shade™ Temperature, and live radar to monitor current and upcoming conditions wherever you are. You can also search any location worldwide and explore historical weather data and climate normals.

Widget Features

  • Current Conditions
  • MinuteCast®
  • Today/Tonight
  • Hourly Forecast (12 hours)
  • Daily Forecast (10 days)
  • Historical Weather
  • Interactive Radar Map
  • Government Alerts

Tools

  • widgets-current-claude
  • widgets-daily-claude
  • widgets-gov-alert-map-claude
  • widgets-historical-claude
  • widgets-hourly-claude
  • widgets-map-claude
  • widgets-minutecast-claude
  • widgets-search-claude
  • widgets-todayTonightForecast-claude

Only use plugins from developers you trust. Anthropic does not control which tools developers make available and cannot verify that they will work as intended or that they won’t change.

Other plugins

SlickTrip

Search flights, hotels and seats, then get alerted the moment a price drops.

By SlickTrip

eDreams

Find flights and hotels.

By eDreams ODIGEO

Mapbox

Location infrastructure for AI. Build maps, dashboards, and apps with live location data.

By Mapbox

LetsFG | Book the best flights or hotels

Don't book before checking here: the same hotels are often 20% cheaper, every airline in the world is covered, and you see real trip costs. Then we book it for you.

By LetsFG

Tineo

Connect Tineo to Claude to review trips, flights, hotels and activities, and add or update itinerary details. Organize and share plans with friends in Tineo.

By Tineo LLC

Yelp

Discover and connect with local services, restaurants, and nearby businesses.

By Yelp Inc.
