ActiveCampaign

Marketing automation, CRM, and email marketing powered by ActiveCampaign. Manage contacts, campaigns, automations, and deals, and get AI-powered marketing insights, all from Claude.

What’s included

  • automation-builder: Design, troubleshoot, and optimize marketing automations. Use when the user wants to build workflows, set up triggers, create drip sequences, or debug why an automation isn't working.
  • campaign-strategist: Plan, generate, edit, and troubleshoot email campaigns. Use when the user wants to create or draft a campaign, rewrite an existing one, copy a past send, plan email content, choose audiences, or impro…
  • contact-operations: Manage contacts, lists, tags, segments, and custom fields. Use when the user wants to organize contacts, perform bulk operations, clean up data, or understand segmentation strategy.
  • deals-crm: Manage the sales CRM in ActiveCampaign, including deals, pipelines, stages, deal notes, owner assignment, and custom objects. Use when the user wants to create or update deals, build or reorganize a pipeline,…
  • deliverability-advisor: Diagnose and fix email deliverability issues. Use when the user mentions emails going to spam, high bounce rates, domain authentication (SPF/DKIM/DMARC), or sender reputation problems.
  • reporting-analyst: Analyze campaign performance, automation results, email metrics, and engagement trends. Use when the user asks how campaigns performed, wants reports, or has questions about marketing analytics.

  • /audience-health: Analyze contact list health, engagement levels, and data quality, with cleanup recommendations.
  • /automation-audit: Review active automations and surface ones worth attention: entered/completed counts, likely drop-off, stale workflows, and recommendations.
  • /campaign-report: Generate a performance report for recent email campaigns with metrics, trends, and recommendations.
  • /deal-pipeline-review: Review deal pipeline structure and surface deals by stage, top deals by value, and likely stuck deals.
  • /weekly-digest: Generate a weekly marketing digest summarizing activity across campaigns, automations, contacts, and deals.
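
To illustrate the kind of check /automation-audit describes, here is a minimal sketch that flags likely drop-off from entered/completed counts and marks stale workflows. It is not the plugin's own logic or ActiveCampaign's API: the Automation record, the audit function, the 50% and 90-day thresholds, and the sample data are all hypothetical.

```python
from dataclasses import dataclass
from datetime import date


# Hypothetical record; not an ActiveCampaign API object.
@dataclass
class Automation:
    name: str
    entered: int
    completed: int
    last_entry: date  # most recent day a contact entered


# Hypothetical helper; both default thresholds are assumptions.
def audit(automations, today, max_drop_off=0.5, stale_days=90):
    findings = []
    for a in automations:
        reasons = []
        # Skip the ratio when nobody has entered, to avoid dividing by zero.
        if a.entered > 0:
            drop_off = 1 - a.completed / a.entered
            if drop_off > max_drop_off:
                reasons.append(f"likely drop-off {drop_off:.0%}")
        # Treat a workflow as stale if no contact has entered recently.
        if (today - a.last_entry).days > stale_days:
            reasons.append("stale")
        if reasons:
            findings.append((a.name, reasons))
    return findings


# Made-up sample data for illustration only.
sample = [
    Automation("welcome", 1000, 800, date(2024, 5, 30)),
    Automation("winback", 200, 40, date(2024, 5, 20)),
    Automation("legacy", 50, 45, date(2024, 1, 10)),
]
findings = audit(sample, today=date(2024, 6, 1))
print(findings)
# [('winback', ['likely drop-off 80%']), ('legacy', ['stale'])]
```

In this sketch the ratio is only a likely drop-off, because contacts still moving through a long sequence also count as not completed.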

  • data-operations: Performs bulk contact operations (mass tagging, list migration, field cleanup, data import). Always previews changes and warns about automation triggers before executing.
  • marketing-planner: Creates multi-step marketing plans (30/60/90-day, quarterly calendars, launch plans) grounded in real ActiveCampaign account data. Read-only: produces plans, doesn't execute.
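
The preview-before-executing behavior described for data-operations can be sketched as two separate steps, shown here for mass tagging. This is a minimal in-memory sketch, not the plugin's implementation: the function names, the contact and trigger dictionaries, and the sample values are hypothetical.

```python
# Hypothetical helper: reports what would change without modifying anything.
def preview_tagging(contacts, tag, triggers):
    # Only contacts that lack the tag would be changed.
    changes = [email for email, tags in contacts.items() if tag not in tags]
    # Warn about automations only if at least one contact would be tagged.
    warnings = list(triggers.get(tag, [])) if changes else []
    return changes, warnings


# Hypothetical helper: writes the previewed changes only after approval.
def apply_tagging(contacts, tag, changes, approved):
    if not approved:
        return 0
    for email in changes:
        contacts[email].add(tag)
    return len(changes)


# Made-up sample data: email -> tags, and tag -> automations it would start.
contacts = {
    "ana@example.com": {"lead"},
    "ben@example.com": {"lead", "vip"},
    "cam@example.com": set(),
}
triggers = {"vip": ["VIP welcome sequence"]}

changes, warnings = preview_tagging(contacts, "vip", triggers)
print(changes)   # ['ana@example.com', 'cam@example.com']
print(warnings)  # ['VIP welcome sequence']

updated = apply_tagging(contacts, "vip", changes, approved=True)
print(updated)   # 2
```

Keeping the preview free of side effects lets you review the affected contacts and any automations that would fire before anything is written.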

Other plugins

Small Business

Pre-built small business workflows to help you run and grow your business. Supports most of the tools you already use. You approve every step that touches money or customers. Install it, then ask Claude to help you get onboarded.

Gmail

Draft replies, summarize threads, and search your inbox

Microsoft 365

Access SharePoint, OneDrive, Outlook, and Teams directly in Claude

Slack

Auto-connect

Send messages, create canvases, and fetch Slack data

Supabase

Auto-connect

Manage databases, authentication, and storage

Shopify

Build, manage, and analyze your Shopify store
