ActiveCampaign

Create and send campaigns, build automations, automate reporting, and analyze performance

Create, edit, and send email campaigns, build automations, and manage your sales pipeline. Connect ActiveCampaign, the AI marketing platform for growing businesses, to organize contacts, add tags, and put your customer data to work. Review past campaigns and customer activity to plan your next move, then build and revise campaigns and automations directly in your account.

With 390+ tools covering campaigns, automations, contacts, deals, and reporting, you can run campaign reports, audit automations, check audience health, and review your pipeline, all grounded in your account data.

Tools (partial list)

  • get_profile
  • is_phone_only_contacts_enabled
  • list_contacts
  • get_contact
  • create_or_update_contact
  • update_contact
  • bulk_import_contacts
  • get_top_contacts
  • get_contact_score_values
  • list_contact_activities
  • bulk_import_status_list
  • list_tags
  • get_tag
  • get_contact_tags
  • create_contact_tag
  • add_tag_to_contact
  • list_lists
  • get_list
  • get_contact_list_memberships
  • create_list
  • update_list
  • add_contact_to_list
  • list_contact_custom_fields
  • get_contact_custom_field

Only use plugins from developers you trust. Anthropic does not control which tools developers make available and cannot verify that they will work as intended or that they won’t change.

Other plugins

Shopify

Build, manage, and analyze your Shopify store

By Shopify

HubSpot

Auto-connect

CRM context for every answer, insight, and action

By HubSpot

Metricool Social Media Management

Schedule posts, analyze results, and manage social media with AI

By Metricool

monday.com

Auto-connect

Project management and CRM covering projects, tasks, portfolios, boards, workflows, milestones, dependencies, forms, dashboards, cross-project portfolio status, and critical paths.

By monday.com

Windsor.ai

Report on Instagram, Meta Ads, Google Ads, Google Analytics, Google Search Console, Google Business Profile, YouTube, TikTok, LinkedIn, and 350+ sources, and manage ads and posts.

By Windsor.ai

Small Business

Pre-built workflows to help you run and grow your small business. Supports most of the tools you already use. You approve every step that touches money or customers. Install it, then ask Claude to help you get onboarded.

Skills · anthropics/knowledge-work-plugins
