Actively

1:1 account agents for go-to-market (GTM) teams

Win more deals with Actively inside Claude through direct access to your always-on, per-account agents, which help you drive the next best action. Actively AI's per-account agents synthesize all of your internal context (e.g., CRM data, call transcripts, emails) and external signals into actionable intelligence. Actively is designed for SDRs, AEs, AMs, and revenue leaders who need deep, contextual account knowledge for everything from meeting prep and deal strategy to territory prioritization.

Tools

  • generate_smart_fields
  • get_agent_decisions
  • get_agent_decisions_sections
  • get_agent_memory
  • get_agent_memory_sections
  • get_bulk_agent_decisions
  • get_bulk_agent_memory
  • get_recent_account_activity
  • get_smart_field_schemas
  • get_workflow_instructions
  • list_workflows
  • lookup_accounts
  • search_agent_memory

Only use plugins from developers you trust. Anthropic does not control which tools developers make available and cannot verify that they will work as intended or that they won’t change.

Other plugins

HubSpot

Auto-connect

CRM context for every answer, insight, and action

By HubSpot

Apollo.io

Auto-connect

Find leads by hiring and funding signals, enrich contacts, and manage outreach sequences

By Apollo.io

Shopify

Build, manage, and analyze your Shopify store

By Shopify

monday.com

Auto-connect

Project management and CRM covering projects, tasks, portfolios, boards, workflows, milestones, dependencies, forms, dashboards, cross-project portfolio status, and critical paths.

By monday.com

[Retiring] Intuit QuickBooks

Retiring January 2027. Send QuickBooks invoices, estimates, and payment links; get reports, bills, customers, leads, payroll, benchmarks, and loans. Move to Intuit QuickBooks to keep working in Claude.

By Intuit QuickBooks

Salesforce - Beta

Sell, serve, and operate at scale with Salesforce.

By Salesforce
