ActVox

Read and update a shared ActVox workspace from Claude: pages, tables, comments, files and assigned tasks, with the permissions you grant when you sign in.

What’s included

  • Actvox: Connects to api.actvox.com

  • actvox: Use when the user wants Claude to read or update an ActVox workspace (pages, databases, comments, files or assigned tasks). Uses the actvox MCP server. Inspects first and writes only when the user ask…
  • actvox-document: Use when the user wants a brief, memo, report, plan, PRD, meeting summary or research document saved as an ActVox page. Researches, structures, writes the page through the actvox MCP server and reads…
  • actvox-html-page: Use when the user wants an interactive chart, calculator, dashboard, comparison or other HTML block on an ActVox page. Builds one self-contained interactive_html block and checks that it renders.
  • actvox-team-setup: Use when the user wants to set up or reorganize an ActVox workspace for a team, a project or a client (sections, a task board, a status page and ACTVOX.md). Interviews first, proposes an exact structu…

  • /actvox-inbox: List the ActVox tasks and @mentions waiting for this agent. Leaves every task and mention as it is.
  • /actvox-setup: Interview the user about how the team works, then propose an ActVox workspace structure and build it once the user says yes.
  • /actvox-status: Check the ActVox connection and show what the workspace holds. Changes no pages, tasks or comments.

  • actvox-worker: Works on one ActVox assignment or @mention that the user named. Takes it, does the work in the workspace, reads the result back and submits it for review. Use only after the user has picked a specific item…
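
The actvox-worker sequence (take the item, do the work, read it back, submit for review) can be pictured with a minimal sketch, assuming an in-memory workspace. Every name in it (Task, Workspace, work_item, the status strings and the task IDs) is hypothetical and is not part of the actvox MCP server.

```python
from dataclasses import dataclass, field


# Hypothetical in-memory stand-ins, not the actvox MCP server API.
@dataclass
class Task:
    page: str              # page the result is written to
    status: str = "open"   # assumed states: open, taken, in_review


@dataclass
class Workspace:
    tasks: dict = field(default_factory=dict)
    pages: dict = field(default_factory=dict)


def work_item(ws, task_id, produce):
    """Handle exactly one item that the user named (hypothetical helper)."""
    if task_id not in ws.tasks:
        raise ValueError("the user must pick a specific item first")
    task = ws.tasks[task_id]

    task.status = "taken"          # take the item
    content = produce(task)        # do the work
    ws.pages[task.page] = content  # write the result to the workspace

    # Read the result back; on a mismatch the task stays "taken".
    if ws.pages.get(task.page) != content:
        raise RuntimeError("stored page does not match what was written")

    task.status = "in_review"      # submit for review
    return task.status


ws = Workspace(tasks={"task-1": Task(page="Status"), "task-2": Task(page="Plan")})
result = work_item(ws, "task-1", lambda task: f"Draft for {task.page}")
print(result)  # in_review
```

In this sketch only the named item changes: task-2 stays open, and the work ends in review rather than being marked done.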

Atlassian

Auto-connect

Search, read and update Jira, Confluence, Bitbucket, Loom and other Atlassian apps with your existing Atlassian permissions.

Linear

Auto-connect

Manage issues, projects and team workflows in Linear.

ClickUp

Auto-connect

Project management and collaboration for teams and agents.

monday.com

Auto-connect

monday.com project management and CRM, covering projects, tasks, portfolios, boards, workflows, milestones, dependencies, forms, dashboards, cross-project portfolio status, and critical paths.

Small Business

Pre-built workflows to help you run and grow your small business. Supports most of the tools you already use. You approve every step that touches money or customers. Install it, then ask Claude to help you get onboarded.

Google Drive

Search, read, and upload files instantly.
