Ad Library by Markifact

Search the Meta Ad Library and other ad libraries in Claude. Markifact's Ad Library MCP finds competitors' ads on Facebook, Instagram, Google, TikTok and LinkedIn, pulls their copy, creatives and dates, and compares their messaging and offers. No ad account connection needed.

  • Developer tier: Verified (verified plugins come from developers whose identity Anthropic has verified)
  • Made by: Markifact
  • Categories: Marketing, Websites

What’s included

  • Markifact: Connects to api.markifact.com

  • ad-library: Search public ad libraries through Markifact. Use for competitor ad research in the Meta Ad Library (Facebook and Instagram), Google Ads Transparency Center, TikTok Ad Library and LinkedIn Ad Library,…
  • getting-started: Learn how to use the Markifact plugin to discover and run marketing operations, select connections and accounts, and work with files. Use for onboarding or guidance on the plugin's workflow.

Other plugins

Shopify

Build, manage, and analyze your Shopify store

HubSpot (Auto-connect)

CRM context for every answer, insight, and action

Firecrawl

Search and extract web data

Metricool Social Media Management

Schedule posts, analyze, and manage social media with AI

Windsor.ai

Report on Instagram, Meta Ads, Google Ads, Google Analytics, Google Search Console, Google Business Profile, YouTube, TikTok, LinkedIn & 350+ sources, and manage ads and posts.

Playwright

Browser automation and end-to-end testing MCP server by Microsoft. Enables Claude to interact with web pages, take screenshots, fill forms, click elements, and perform automated browser testing workflows.
