Adaption

Manage datasets and fine-tuning on Adaption: import, adapt, augment, translate, and generate data, then launch and monitor training runs.

Adaption connects Claude to your Adaption account so you can prepare training data and fine-tune models from a conversation.

Datasets

- Import datasets from Hugging Face, Kaggle, or Google Sheets

- Adapt them with Adaption's processing pipeline and review quality evaluations

- Augment datasets with synthetic rows, either domain-specific or general

- Translate and localize rows for other languages and countries

- Combine compatible datasets and get export links

Fine-tuning

- Browse available base models

- Get recommended hyperparameters for a dataset

- Launch AutoScientist training runs and monitor their progress

Invent

- Generate synthetic datasets from a natural language description, with no seed data

Every tool that spends credits (adaptation, augmentation, translation, localization, generation, training) supports an estimate mode, so Claude can show the cost before anything launches. You sign in with your Adaption account through OAuth and choose which organization Claude can access; no API key is needed.

Example prompts:

- "List my Adaption datasets"

- "Import this Hugging Face dataset and adapt it for fine-tuning"

- "Start fine-tuning on my adapted dataset and pick a suitable base model"

- "Generate 1,000 customer service examples with Invent"

Tools

- augment_dataset
- combine_datasets
- create_autoscientist_run
- generate_dataset
- get_autoscientist_run
- get_dataset
- get_dataset_evaluation
- get_dataset_export_links
- get_dataset_status
- import_dataset
- list_autoscientist_runs
- list_datasets
- list_invent_domains
- list_training_models
- localize_dataset
- recommend_autoscientist_hyperparameters
- run_dataset_adaptation
- translate_dataset

Only use plugins from developers you trust. Anthropic does not control which tools developers make available and cannot verify that they will work as intended or that they won’t change.
