Addepar MCP

Bring Addepar portfolio intelligence into Claude

Addepar’s MCP connector brings portfolio data and intelligence into Claude, so investment professionals can ask questions in plain language and get answers grounded in their firm’s Addepar data.

Analyze a household’s holdings, market value, asset allocation, and performance. Understand exposure to alternative investments across capital calls, distributions, net asset values (NAVs), and unfunded commitments. Review transactions, identify trends across clients, or gather the data needed to prepare for a quarterly review.
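
To show how those private-fund figures relate, here is a minimal sketch using one common convention: unfunded commitment is the commitment minus capital called, and total exposure is NAV plus unfunded commitment. The FundPosition type, the summarize function, and the amounts are hypothetical, distributions are assumed to be non-recallable, and Addepar’s own calculations may differ.

```python
from dataclasses import dataclass
from decimal import Decimal


@dataclass(frozen=True)
class FundPosition:
    """Hypothetical record for one private fund; not an Addepar schema."""
    commitment: Decimal
    capital_calls: tuple[Decimal, ...]
    distributions: tuple[Decimal, ...]
    nav: Decimal


def summarize(position: FundPosition) -> dict[str, Decimal]:
    """Hypothetical helper that derives exposure figures from cash flows."""
    called = sum(position.capital_calls, Decimal(0))
    distributed = sum(position.distributions, Decimal(0))
    # Assumption: distributions are not recallable, so they do not
    # add back to the unfunded commitment.
    unfunded = position.commitment - called
    return {
        "called": called,
        "distributed": distributed,
        "unfunded": unfunded,
        # Assumption: exposure = current value plus capital still owed.
        "total_exposure": position.nav + unfunded,
    }


# Illustrative amounts only.
fund = FundPosition(
    commitment=Decimal("1000000"),
    capital_calls=(Decimal("250000"), Decimal("150000")),
    distributions=(Decimal("80000"),),
    nav=Decimal("390000"),
)
summary = summarize(fund)
print(summary["unfunded"], summary["total_exposure"])  # 600000 990000
```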

Unlike tools that analyze accounts in isolation, Addepar understands the ownership structures and relationships that connect a client’s complete portfolio. This lets Claude provide a consolidated household view across accounts and entities, covering both public and private investments. Permission-aware access helps limit the information retrieved to what each user is authorized to see.
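
One way to picture a consolidated view is a look-through roll-up: walk the ownership graph, multiply ownership fractions along each path, and skip anything the user cannot see. The sketch below assumes an acyclic graph and a simple allow-list for permissions. The entity names, values, and the look_through function are hypothetical and do not describe how Addepar implements this.

```python
from collections import defaultdict
from fractions import Fraction

# Hypothetical ownership graph: owner -> [(owned entity, fraction owned)].
OWNERSHIP = {
    "household": [("trust", Fraction(1)), ("family_llc", Fraction(1, 2))],
    "trust": [("brokerage", Fraction(1)), ("family_llc", Fraction(1, 4))],
    "family_llc": [("pe_fund", Fraction(1))],
}

# Hypothetical market values for the entities that hold assets directly.
MARKET_VALUE = {"brokerage": 2_000_000, "pe_fund": 1_000_000}


def look_through(root: str, visible: set[str]) -> dict[str, Fraction]:
    """Hypothetical helper: value attributable to root, per holding."""
    totals: defaultdict[str, Fraction] = defaultdict(Fraction)

    def walk(node: str, share: Fraction) -> None:
        # Assumption: a hidden entity also blocks every path through it.
        if node not in visible:
            return
        if node in MARKET_VALUE:
            totals[node] += share * MARKET_VALUE[node]
        # Assumption: the graph has no cycles, so recursion terminates.
        for child, fraction in OWNERSHIP.get(node, []):
            walk(child, share * fraction)

    walk(root, Fraction(1))
    return dict(totals)


everything = set(OWNERSHIP) | set(MARKET_VALUE)
full_view = look_through("household", everything)
limited_view = look_through("household", everything - {"trust"})
print(sum(full_view.values()))     # 2750000
print(sum(limited_view.values()))  # 500000
```

In this example the household reaches the fund through two paths (one half directly through the LLC, one quarter through the trust), so its share is 75 percent. Looking at each account separately would miss that overlap.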

To get started, authenticate with your Addepar account. No API keys or manual configuration are required.

Tools

  • get_all_entities
  • get_current_user
  • get_exposure
  • get_ownership_graph
  • get_performance_attribution
  • get_portfolio_attribute_metadata
  • get_portfolio_data
  • get_private_fund_cash_movements
  • get_transaction_attribute_metadata
  • get_transactions
  • get_upcoming_private_fund_capital_activity
  • search_addepar_product_docs
  • search_entities
  • search_portfolio_query_attributes
  • search_transaction_query_attributes

Only use plugins from developers you trust. Anthropic does not control which tools developers make available and cannot verify that they will work as intended or that they won’t change.

Other plugins

Stripe

Payment processing and financial infrastructure tools

By Stripe

[Retiring] Intuit QuickBooks

Retiring January 2027. Send QuickBooks invoices, estimates, and payment links; get reports, bills, customers, leads, payroll, benchmarks, and loans. Move to Intuit QuickBooks to keep working in Claude.

By Intuit QuickBooks

Bigdata.com

Financial news, SEC filings, earnings call transcripts, fundamentals, sentiment, market data and stock research for AI, with every answer cited. The sources that move markets.

By RavenPack

PitchBook Premium

PitchBook data, embedded in the way you work.

By PitchBook

Financial Datasets

Access stock market data

By Financial Datasets, Inc.

Quartr

Financial data and AI infrastructure for company research.

By Quartr
