Addgene

Search Addgene's catalog of plasmids and viral preps

Connect your Addgene account to search the repository's catalog for plasmids and viral preps.

Addgene is a nonprofit repository for plasmids, viral vectors, and other materials developed by the global research community.

Tools

  • get_genbank_url
  • get_plasmid
  • get_viral_prep
  • list_plasmids
  • list_viral_preps

Only use plugins from developers you trust. Anthropic does not control which tools developers make available and cannot verify that they will work as intended or that they won’t change.

Other plugins

PubMed

Search biomedical literature from PubMed.

By Anthropic

athletedata

Connect Garmin, WHOOP, Oura, Apple Health and 40+ apps so Claude can analyse your training, sleep and heart rate variability (HRV), and send workouts straight to your watch.

By HealthspanOS AG

OpenAlex

Search 250M+ research papers, citations and authors.

By OurResearch

Hevy

Hevy is a mobile app for tracking gym workouts. Analyse your workouts, build programs and save them to Hevy.

By Hevy Studios S.L.

Arca FDA, Trials & PubMed

Free biomedical research and regulatory intelligence: FDA guidance, warning letters, drug labels, device approvals and scientific literature, with citations to the original sources. No account needed.

By Arca

IHME GBD

Explore IHME Global Burden of Disease data: causes of death, disease burden, and risk factors worldwide.

By Institute for Health Metrics and Evaluation
