AdisInsight

The AdisInsight MCP server by Springer Nature, which can be added to Claude, provides intelligence on drug development pipelines, clinical trials, and deals.

What’s included

Vercel (Auto-connect)

Analyze, debug, and manage projects and deployments

Superpowers

Core skills library for Claude Code: TDD, debugging, collaboration patterns, and proven techniques

Supabase (Auto-connect)

Manage databases, authentication, and storage

ElevenLabs

Manage your ElevenAgents voice agents from chat

PubMed

Search biomedical literature from PubMed

Context7

Up-to-date docs for LLMs and AI code editors
