AdisInsight

Pharmaceutical drug & clinical trial intelligence

AdisInsight, powered by Springer Nature, gives Claude real-time access to the world's most comprehensive pharmaceutical drug and clinical trial intelligence database. Use it to:

  • Search and explore drug pipelines using 40+ parameters, including developer, therapeutic area, development phase, and mechanism of action.
  • Find clinical trials by compound, sponsor, indication, phase, and status.
  • Analyze competitive landscapes by company portfolio.
  • Generate interactive charts that visualize pipeline distributions and trial landscapes.
  • Access detailed drug profiles, including development history, adverse events, and regulatory milestones.

Tools

  • search_drugs
  • get_drug
  • search_trials
  • get_trial
  • search_drug_companies
  • search_trial_companies
  • generate_chart

Only use plugins from developers you trust. Anthropic does not control which tools developers make available and cannot verify that they will work as intended or that they won’t change.

Other plugins

Vercel

Auto-connect

Analyze, debug, and manage projects and deployments

PubMed

Search biomedical literature from PubMed

Context7

Up-to-date docs for LLMs and AI code editors

Stripe

Payment processing and financial infrastructure tools

Clinical Trials

Access ClinicalTrials.gov data

ChEMBL

Access the ChEMBL Database
