ADITUS Evo

ADITUS Evo turns the complexity of modern events into clear insights and makes data-driven decisions easier.

ADITUS Evo is a Model Context Protocol (MCP) connector that turns complex event data into actionable insights. It connects AI assistants to the ADITUS Evo platform and provides natural-language access to event operations, attendee analytics, ticketing, access control, and real-time business intelligence. Designed for speed, precision, and scalability, the connector lets users explore data, automate workflows, and make informed decisions through conversation.
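
To make the connection concrete: under MCP, an assistant acts on a conversational request by sending a JSON-RPC 2.0 "tools/call" message that names a tool and its arguments. The following is a minimal sketch of building such messages for two of the connector's listed tools. The helper build_tool_call is hypothetical, and the argument names and values are placeholders, since this page does not publish the tools' input schemas.

```python
import json


def build_tool_call(request_id, tool_name, arguments=None):
    """Hypothetical helper: serialize an MCP tools/call request as JSON-RPC 2.0."""
    return json.dumps({
        "jsonrpc": "2.0",
        "id": request_id,  # lets the client match the response to this request
        "method": "tools/call",
        "params": {"name": tool_name, "arguments": arguments or {}},
    })


# Placeholder arguments: replace them with what the tool's input schema defines.
list_request = build_tool_call(1, "get_article_groups", {"<argument_name>": "<value>"})

# Placeholder arguments: replace them with what the tool's input schema defines.
detail_request = build_tool_call(2, "get_article_groups_by_id", {"<argument_name>": "<value>"})

print(list_request)
print(detail_request)
```

In practice, a client would read the real argument names from the input schemas returned by the MCP "tools/list" method rather than hard-coding them.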

Tools

  • delete_access_classifications_by_id
  • delete_access_timeslots_by_id
  • delete_article_access_classifications_by_id
  • delete_article_groups_bulk
  • delete_article_groups_by_id
  • delete_articles_bulk
  • delete_articles_by_id
  • delete_articles_by_id_2
  • delete_booths_by_id
  • delete_booths_by_id_users
  • delete_events_bulk
  • delete_events_by_id
  • delete_exhibitor_recommendation_matching_configurations_by_id
  • delete_exhibitor_recommendations_by_id
  • delete_exhibitors_bulk
  • delete_exhibitors_by_id
  • delete_selections_bulk
  • delete_selections_by_id
  • delete_ticket_badge_layouts_bulk
  • get_access_classifications_by_id_article_assignments
  • get_access_classifications_by_id_timeslots
  • get_article_groups
  • get_article_groups_by_id
  • get_article_groups_by_id_article_layout
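
Most of the tools listed start with delete_, so a client may want explicit approval before running them. The following is a minimal sketch of such a check, which lets names starting with get_ run without asking and requires approval for every other name. The functions needs_confirmation and dispatch, and the call and confirm callbacks, are hypothetical and are not part of the connector.

```python
def needs_confirmation(tool_name):
    """Hypothetical check: every tool outside the get_* prefix needs approval."""
    return not tool_name.startswith("get_")


def dispatch(tool_name, call, confirm):
    """Hypothetical wrapper: run call(tool_name) unless approval is needed and denied."""
    if needs_confirmation(tool_name) and not confirm(tool_name):
        return None  # the user declined, so nothing is sent
    return call(tool_name)


executed = []


def record_call(tool_name):
    """Stand-in for the real tool call: records the name and echoes it back."""
    executed.append(tool_name)
    return tool_name


def decline(tool_name):
    """Stand-in for a user prompt that always answers no."""
    return False


dispatch("get_article_groups", record_call, decline)  # runs without asking
dispatch("delete_events_bulk", record_call, decline)  # skipped after the refusal
print(executed)  # ['get_article_groups']
```

Allowing only the get_ prefix, instead of blocking the delete_ prefix, means that a tool with an unfamiliar name also requires approval by default.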

Only use plugins from developers you trust. Anthropic does not control which tools developers make available and cannot verify that they will work as intended or that they won’t change.

Other plugins

Google Calendar

Manage your schedule and coordinate meetings effortlessly

By Google

Microsoft 365

Access SharePoint, OneDrive, Outlook, and Teams directly in Claude

By Anthropic

Wispr Flow

Auto-connect

Your meetings, notes, and tasks from Wispr Flow, now available as native context for Claude.

By Wispr Flow

Ticket Tailor

Event platform for managing tickets, orders & more

By Ticket Tailor

Calendly

Manage scheduling and access meeting recaps

By Calendly

Superhuman Mail

Auto-connect

The best email & calendar assistant for Gmail & Outlook

By Superhuman Mail
