ADLC

Agentforce Agent Development Life Cycle: author, discover, scaffold, deploy, test, and optimize .agent files

  • Installs: 554

Google Drive

Search, read, and upload files instantly

Gmail

Draft replies, summarize threads, and search your inbox

Google Calendar

Manage your schedule and coordinate meetings effortlessly

Microsoft 365

Access SharePoint, OneDrive, Outlook, and Teams directly in Claude

Canva

Auto-connect

Search, create, autofill, and export Canva designs

Slack

Auto-connect

Send messages, create canvases, and fetch Slack data
