Adobe Customer Journey Analytics

Run reports using your metrics, dimensions, and segments

Access your Adobe Customer Journey Analytics data directly in Claude. Query metrics, dimensions, and segments programmatically to bring cross-channel journey data into your AI agents, workflows, and applications, and build analysis pipelines that match your own methodology. Pull metric data, create and manage segments and calculated metrics, and get instant answers in the conversation.

Tools

  • describe_Cja
  • describe_Dimension
  • describe_Metric
  • describe_Project
  • describe_Audience
  • describe_Segment
  • describe_Calculated_Metric
  • find_DataViews
  • find_Dimensions
  • find_Metrics
  • find_Segments
  • find_CalculatedMetrics
  • find_Audiences
  • find_DateRanges
  • find_Projects
  • run_Report
  • search_Dimension_Items
  • list_Component_Usage
  • list_FrequentlyUsedWith
  • list_SimilarTo
  • upsert_Segment
  • upsert_CalculatedMetric
  • upsert_Audience
  • upsert_Project

Only use plugins from developers you trust. Anthropic does not control which tools developers make available and cannot verify that they will work as intended or that they won’t change.

Other plugins

Metricool Social Media Management

Schedule posts, and analyze and manage social media with AI

By Metricool

Windsor.ai

Report on Instagram, Meta Ads, Google Ads, Google Analytics, Google Search Console, Google Business Profile, YouTube, TikTok, LinkedIn & 350+ sources, and manage ads and posts.

By Windsor.ai

Windsor.ai for Social Media

Analyze and post organic social content across Instagram, Facebook, TikTok, YouTube, LinkedIn, Threads and Google Business Profile. Reply to comments and reviews, and update videos and listings.

By Windsor.ai

Supermetrics Marketing Analytics

Analyze & manage ad campaigns & social media, with PPC, SEO, ecommerce & social media analytics across Google Ads, Meta Ads, Facebook Ads, TikTok Ads, LinkedIn Ads, Instagram, Google Analytics, Search Console & more.

By Supermetrics

Buffer

Plan, schedule and analyze your social media posts

By Buffer

Klaviyo

Report, strategize & create with real-time Klaviyo data

By Klaviyo
