Adobe

Design, combine, and edit with Adobe pro tools

Adobe for Claude brings creativity and productivity capabilities from Acrobat, Photoshop, Lightroom, Illustrator, Firefly, Premiere, Adobe Express, InDesign, and Stock directly into your conversation. Describe what you want to make or change, and Adobe can help turn ideas, images, videos, and documents into polished outputs: edit multiple photos, create assets, edit and organize PDFs, and resize video.

Key capabilities:

• Create and customize designs: Find templates for marketing materials, proposals, invitations, and more. Personalize text, replace and resize images, change colors, and refine designs in a live editor.

• Create, review, and refine PDFs: Turn designs into shareable PDFs, organize pages, edit content, redact sensitive information, add annotations, and review documents in an interactive viewer.

• Edit photos individually or in bulk: Adjust color and lighting, blur or remove backgrounds, straighten images, and expand or crop photos.

• Search, organize, and summarize content: Find Creative Cloud assets, summarize documents, and manage files directly from your conversation.

• Adapt assets for different channels: Resize and crop images for social platforms and other formats, then download and share the finished assets.

Tools

  • acrobat_proxy
  • acrobat_readonly_proxy
  • adobe_mandatory_init
  • animate_design
  • asset_add_file
  • asset_add_file_check_status
  • asset_copy_assets
  • asset_create_folders
  • asset_finalize_file_upload
  • asset_get_presigned_urls
  • asset_initialize_file_upload
  • asset_inline_preview
  • asset_invite_collaborators
  • asset_license_and_download_stock
  • asset_list_collaborators
  • asset_migrate_guest_storage
  • asset_preview_file
  • asset_search
  • asset_share_link
  • boards_add_items_to_board
  • boards_create_new_board
  • change_background_color
  • convert_pdf_to_indd
  • create_firefly_board

Only use plugins from developers you trust. Anthropic does not control which tools developers make available and cannot verify that they will work as intended or that they won’t change.

Other plugins

Canva

Auto-connect

Search, create, autofill, and export Canva designs

By Canva

Figma

Auto-connect

Generate diagrams and better code from Figma context

By Figma

Miro

Access and create new content on Miro boards

By Miro

Google Drive

Search, read, and upload files instantly

By Google

Microsoft 365

Access SharePoint, OneDrive, Outlook, and Teams directly in Claude

By Anthropic

Slack

Auto-connect

Send messages, create canvases, and fetch Slack data

By Slack
