Adobe Experience Manager

Manage your Adobe Experience Manager content

Create, edit, search, and publish pages and content fragments, and search for assets and generate renditions of assets in Adobe Experience Manager — simply by describing what you need instead of navigating the user interface, or write plain language code to update a page or campaign, schedule content for search, resize or convert an image, find and apply Smart Crop, create a channel-specific rendition for social and marketing channels, or find assets for the experience you are authoring. All changes respect your AEM permissions. Work faster, reduce repetitive tasks, and stay focused on what matters — your content.

Tools

  • list-aem-environments
  • lookup-api-spec
  • read-api
  • write-api
  • delete-api

Only use plugins from developers you trust. Anthropic does not control which tools developers make available and cannot verify that they will work as intended or that they won’t change.

Canva

Auto-connect

Search, create, autofill, and export Canva designs

By Canva

Figma

Auto-connect

Generate diagrams and better code from Figma context

By Figma

Shopify

Build, manage, and analyze your Shopify store

By Shopify

vidIQ

Research and create for YouTube, Instagram & TikTok

By vidIQ

HubSpot

Auto-connect

CRM context for every answer, insight, and action

By HubSpot

Firecrawl

Search and extract web data

By Firecrawl
