Adobe for creativity

Brings together Adobe Creative Cloud tools for images, vectors, design, and video. Edit multiple assets at once, adapt for different platforms, and complete multi-step creative workflows for polished results.

You can use Adobe for creativity to:

  • Polish headshots. Try asking: "Use portrait refinement to edit these headshots."
  • Create on-brand content. Try asking: "Make an Instagram story for my boutique sale from the design library."
  • Resize videos. Try asking: "Resize this video for YouTube Shorts."
  • Create social variations. Try asking: "Create social variations of this post for Instagram, LinkedIn, and TikTok."
  • Batch edit your photos. Try asking: "Batch edit these photos: make them warm, consistent, and cinematic."
  • Edit your videos with Quick Cut. Try asking: "Create a 30-second highlight reel from this video."

Other plugins

Frontend Design

Crafts production-grade frontends with distinctive design. Generates polished code that avoids generic AI aesthetics.

Superpowers

Teaches Claude brainstorming, subagent development with code review, debugging, test-driven development (TDD), and skill authoring.

Code Review

AI code review for pull requests, with specialized agents and confidence-based filtering.

Context7

Upstash Context7 MCP server for live docs lookup. Pulls version-specific docs and code examples from source repos into LLM context.

Code Simplifier

Code clarity agent: simplifies and refines recently modified code while preserving functionality and consistency.

Playwright

Browser automation and end-to-end testing MCP server by Microsoft. Enables Claude to interact with web pages, take screenshots, fill forms, and automate testing workflows.

Adobe for creativity | Claude by Anthropic