Adobe Journey Optimizer

Understand and troubleshoot your journeys and campaigns

Inspect, summarize, and troubleshoot Adobe Journey Optimizer (AJO) journeys, campaigns, offers, and channel configurations directly from Claude. Turn responses from AJO's retrieve APIs into plain-language answers so you can check journey and campaign statuses, surface stopped or orphaned drafts, spot channel configuration issues, and review your orchestration portfolio without parsing JSON or jumping between product screens.

The AJO MCP server is in beta.

Tools

  • ajo_list_sandboxes
  • ajo_list_campaigns
  • ajo_get_campaign
  • ajo_list_journeys
  • ajo_get_journey
  • ajo_list_channel_configurations
  • ajo_get_loyalty_challenges
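
An MCP client invokes tools like these with a JSON-RPC 2.0 `tools/call` request. The sketch below only builds that message and does not send it; transport and authentication are left out. The tool names come from the list, while the helper `tool_call` is hypothetical. The arguments are left empty, since this page does not document each tool's input schema.

```python
import itertools
import json

# Tool names as listed on this page.
AJO_TOOLS = {
    "ajo_list_sandboxes",
    "ajo_list_campaigns",
    "ajo_get_campaign",
    "ajo_list_journeys",
    "ajo_get_journey",
    "ajo_list_channel_configurations",
    "ajo_get_loyalty_challenges",
}

# Each JSON-RPC request gets its own id so responses can be matched to it.
_request_ids = itertools.count(1)


def tool_call(name, arguments=None):
    """Hypothetical helper: build an MCP tools/call request as a dict."""
    if name not in AJO_TOOLS:
        raise ValueError(f"unknown tool: {name}")
    return {
        "jsonrpc": "2.0",
        "id": next(_request_ids),
        "method": "tools/call",
        "params": {"name": name, "arguments": arguments or {}},
    }


request = tool_call("ajo_list_sandboxes")
print(json.dumps(request, indent=2))
```

In practice, a client can read the real argument names from each tool's input schema, which an MCP server returns in response to `tools/list`.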

Only use plugins from developers you trust. Anthropic does not control which tools developers make available and cannot verify that they will work as intended or that they won’t change.

Metricool Social Media Management

Schedule posts and analyze and manage social media with AI.

Windsor.ai

Report on 350+ sources, including Instagram, Meta Ads, Google Ads, Google Analytics, Google Search Console, Google Business Profile, YouTube, TikTok, and LinkedIn, and manage ads and posts.

Windsor.ai for Social Media

Analyze and post organic social content across Instagram, Facebook, TikTok, YouTube, LinkedIn, Threads, and Google Business Profile. Reply to comments and reviews, and update videos and listings.

Marketing

Create content, plan campaigns, and analyze performance across marketing channels. Maintain brand voice consistency, track competitors, and report on what's working.

Supermetrics Marketing Analytics

Analyze and manage ad campaigns and social media. Get PPC, SEO, ecommerce, and social media analytics across Google Ads, Meta Ads, Facebook Ads, TikTok Ads, LinkedIn Ads, Instagram, Google Analytics, Search Console, and more.

Buffer

Plan, schedule, and analyze your social media posts.
