Adobe CX Enterprise Coworker

Drive CX Workflows

With Adobe CX Enterprise Coworker, marketers and business practitioners can use natural language to access insights, analyze customer experiences, and complete marketing tasks across Adobe CX Enterprise. Coworker helps marketers speed up and automate workflows, make decisions faster, and turn ideas into action without deep product expertise. Built with enterprise governance and context, it delivers trusted assistance at scale.

Language Support: AI Assistant is currently supported in English only. Non-English inputs may produce inconsistent or erroneous results.

Personal Data: If you include personal data in your prompts, only add what's necessary and only if you have the right to use it.

Tools

  • ask_aep_agent
  • core_set_sandbox
  • core_set_dataview
  • core_set_sub_org
  • core_switch_org
  • core_list_sandboxes
  • core_list_dataviews
  • core_list_orgs
  • core_list_sub_orgs

Only use plugins from developers you trust. Anthropic does not control which tools developers make available and cannot verify that they will work as intended or that they won’t change.

Other plugins

Metricool Social Media Management

Schedule posts, and analyze and manage social media with AI.

Windsor.ai

Report on Instagram, Meta Ads, Google Ads, Google Analytics, Google Search Console, Google Business Profile, YouTube, TikTok, LinkedIn, and 350+ sources. Manage ads and posts.

Windsor.ai for Social Media

Analyze and post organic social content across Instagram, Facebook, TikTok, YouTube, LinkedIn, Threads, and Google Business Profile. Reply to comments and reviews, and update videos and listings.

Marketing

Create content, plan campaigns, and analyze performance across marketing channels. Maintain brand voice consistency, track competitors, and report on what's working.

Supermetrics Marketing Analytics

Analyze and manage ad campaigns and social media, with PPC, SEO, ecommerce, and social media analytics. Covers Google Ads, Meta Ads, Facebook Ads, TikTok Ads, LinkedIn Ads, Instagram, Google Analytics, Search Console, and more.

Buffer

Plan, schedule, and analyze your social media posts.
