Adobe Workfront

Manage planning, projects, tasks, and approvals

Search, summarize, create, and update projects, tasks, workspaces, planning records, and approvals directly from Claude. The plugin makes Adobe Workfront a native part of your AI workflow, acting as an AI-powered work management agent that helps you stay on top of deadlines, surface risks, and move work forward faster.

Tools

  • approvals_find_document_version_by_name
  • approvals_get_document_by_version_id
  • approvals_get_documents_by_project
  • approvals_resolve_document_scope
  • approvals_get_approval_info
  • approvals_create_or_update_approval_workflow
  • approvals_create_approval_from_template
  • approvals_delete_approval_stage
  • approvals_send_reminder_to_participants
  • approvals_send_reminder_to_undecided
  • approvals_list_templates
  • approvals_search_template_by_name
  • approvals_create_template
  • approvals_update_template
  • approvals_get_current_user
  • approvals_find_user_by_name
  • approvals_find_team_by_name
  • approvals_find_project_by_name
  • approvals_get_projects_by_owner
  • approvals_get_adobe_region
  • planning_get_workspace
  • planning_get_workspace_list
  • planning_create_workspace
  • planning_create_workspace_from_template

Only use plugins from developers you trust. Anthropic does not control which tools developers make available and cannot verify that they will work as intended or that they won’t change.

Other plugins

Atlassian

Auto-connect

Search, read, and update Jira, Confluence, Bitbucket, Loom, and other Atlassian apps with your existing Atlassian permissions.

By Atlassian

Linear

Auto-connect

Manage issues, projects, and team workflows in Linear

By Linear (Linear Orbit, Inc.)

ClickUp

Auto-connect

Project management and collaboration for teams and agents

By ClickUp

monday.com

Auto-connect

Project management and CRM in monday.com, covering projects, tasks, portfolios, boards, workflows, milestones, dependencies, forms, dashboards, cross-project portfolio status, and critical paths.

By monday.com

Google Drive

Search, read, and upload files instantly

By Google

Microsoft 365

Access SharePoint, OneDrive, Outlook, and Teams directly in Claude

By Anthropic
