Ads by Markifact

Work with Google Ads, Meta Ads, TikTok Ads, LinkedIn Ads, Microsoft Ads and 50+ platforms in Claude. One ads MCP replaces separate Google Ads, Meta Ads and TikTok Ads MCPs: Markifact builds campaigns and ads; manages budgets, bids, keywords and audiences; and runs PPC and paid social reports and audits across all of them. Every change waits for your approval.

  • Developer tier: Verified (verified plugins come from developers whose identity Anthropic has verified)
  • Made by: Markifact
  • Categories: Marketing, APIs

What’s included

  • Markifact: Connects to api.markifact.com

  • ads: Run paid ads across platforms through Markifact. Use for reports and audits that cover one or several ad platforms, such as Google Ads, Meta Ads, TikTok Ads, LinkedIn Ads and Microsoft Ads, and for cr…
  • getting-started: Learn how to use the Markifact plugin to discover and run marketing operations, select connections and accounts, and work with files. Use for onboarding or guidance on the plugin's workflow.

Other plugins

Metricool Social Media Management

Schedule posts, analyze, and manage social media with AI.

Windsor.ai

Covers Instagram, Meta Ads, Google Ads, Google Analytics, Google Search Console, Google Business Profile, YouTube, TikTok, LinkedIn and 350+ sources. Report on these sources and manage ads and posts.

Small Business

Pre-built workflows to help you run and grow your small business. Supports most of the tools you already use. You approve every step that touches money or customers. Install it, then ask Claude to help you get onboarded.

Windsor.ai for Social Media

Analyze and post organic social content across Instagram, Facebook, TikTok, YouTube, LinkedIn, Threads and Google Business Profile. Reply to comments and reviews, and update videos and listings.

Windsor.ai Ads and Marketing Data

Analyze Instagram, Meta Ads (Facebook Ads), Google Ads, Google Analytics 4, YouTube, Search Console, TikTok, Google Business Profile and Facebook Pages in Claude, Cowork and Claude Code through Windsor.ai. Coverage also includes LinkedIn, Shopify, Google Merchant Center, Amazon, Threads, Microsoft Ads, GoHighLevel, HubSpot, Salesforce, Stripe and the rest of Windsor.ai's 350+ sources, and you can make changes on many of them. Report on campaigns, keywords, search terms, quality score, impression share, ROAS and

Adspirer

Cross-platform ad management for Google Ads, Meta Ads, TikTok Ads, and LinkedIn Ads. Includes 91 tools for keyword research, campaign creation, performance analysis, and budget optimization.
