Ads Creation & Copy - Automations.app

Use 12 ad creation skills to create paid ads and write ad copy from a website URL, offer, or brand kit. Draft Meta Ads for Facebook and Instagram, Google Ads responsive search ads, TikTok Ads, LinkedIn Ads, and YouTube Ads. Write headlines, hooks, and calls to action (CTAs); design static and carousel ad concepts; and script user-generated content (UGC) video ads. Draft retargeting copy, plan creative A/B tests, and audit landing-page message match and conversion tracking. Poptin lead capture is optional, and no ad account is required.
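
Drafted copy still has to fit each platform's format. As an illustration, here is a minimal sketch of a check you could run on a responsive search ad draft. It is not the plugin's own logic: the function check_rsa and the sample copy are hypothetical, and the limits (3 to 15 headlines of up to 30 characters, 2 to 4 descriptions of up to 90 characters) are assumed from Google Ads' published format, so confirm them against the current documentation.

```python
# Assumed Google Ads responsive search ad limits; verify before relying on them.
HEADLINE_COUNT = (3, 15)
DESCRIPTION_COUNT = (2, 4)
HEADLINE_MAX_CHARS = 30
DESCRIPTION_MAX_CHARS = 90


def check_rsa(headlines, descriptions):
    """Hypothetical helper: return a list of format problems (empty if none)."""
    problems = []
    groups = [
        ("headline", headlines, HEADLINE_COUNT, HEADLINE_MAX_CHARS),
        ("description", descriptions, DESCRIPTION_COUNT, DESCRIPTION_MAX_CHARS),
    ]
    for kind, items, (low, high), max_chars in groups:
        # Check how many assets of this kind were supplied.
        if not low <= len(items) <= high:
            problems.append(f"need {low}-{high} {kind}s, got {len(items)}")
        # Check each asset's length; len() counts every character as one.
        for text in items:
            if len(text) > max_chars:
                problems.append(f"{kind} over {max_chars} chars: {text!r}")
    return problems


if __name__ == "__main__":
    # Hypothetical draft copy; the third headline is too long.
    for problem in check_rsa(
        ["Handmade Oak Desks", "Free Shipping Over $50",
         "Order Your Custom Standing Desk Today"],
        ["Solid oak desks built to order.", "Pick your size and finish online."],
    ):
        print(problem)
```

Returning every problem at once, rather than stopping at the first, lets you revise a whole draft in one pass.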

Other plugins

Frontend Design

Frontend design skill for UI/UX implementation.

Superpowers

Core skills library for Claude Code: test-driven development (TDD), debugging, collaboration patterns, and proven techniques.

Code Review

Automated code review for pull requests, using multiple specialized agents with confidence-based scoring.

Context7

Upstash Context7 MCP server for up-to-date documentation lookup. Connects to Context7's hosted remote MCP server (https://mcp.context7.com/mcp) to pull version-specific documentation and code examples directly from source repositories into your LLM context. No local Node.js or npx is required. Authenticate with Context7 when prompted.

Code Simplifier

Agent that simplifies and refines code for clarity, consistency, and maintainability while preserving functionality.

Playwright

Browser automation and end-to-end testing MCP server by Microsoft. Enables Claude to interact with web pages, take screenshots, fill forms, click elements, and perform automated browser testing workflows.
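
Context7 and Playwright are both MCP servers, and a minimal sketch shows how a hosted server entry differs from a locally launched one. Only the Context7 URL comes from the listing. The mcpServers layout, the field names, and the @playwright/mcp package launched through npx are assumptions about a typical MCP client configuration, build_mcp_config is a hypothetical helper, and the plugins themselves may be configured differently.

```python
import json


def build_mcp_config():
    """Hypothetical helper: build an MCP client config as a dict."""
    return {
        # Assumed top-level key and field names; check your client's docs.
        "mcpServers": {
            # Remote server: the client only needs a URL, so nothing runs locally.
            "context7": {
                "type": "http",
                "url": "https://mcp.context7.com/mcp",
            },
            # Local server (assumed package name): the client starts this process.
            "playwright": {
                "command": "npx",
                "args": ["@playwright/mcp@latest"],
            },
        }
    }


if __name__ == "__main__":
    # Print the config as JSON so it can be pasted into a config file.
    print(json.dumps(build_mcp_config(), indent=2))
```

The Context7 entry has no command to run, which is why it needs no local Node.js or npx.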