Ads Reporting & Optimization - Automations.app

18 read-only skills for cross-channel ads reporting, KPI normalization, pacing, creative and conversion diagnosis, attribution, and optimization recommendations.

  • Developer tier: Verified (verified plugins come from developers whose identity Anthropic has verified)
  • Made by: Automations.app
  • Categories: Marketing, Finances

What’s included

  • ads-attribution: Record the attribution window and model per platform, and keep clicks, views, modeled results, conversions by interaction date, and conversions by conversion date separate. Use when attribution and reconciliatio…
  • ads-budget-allocation: Use mature, comparable economics and business conversion value. Use when budget allocation recommendations are the primary task.
  • ads-change-approval: Draft only. Use when action approval and monitoring are the primary task.
  • ads-conversion-event-qa: Map the business milestone to the exact platform and first-party event; distinguish initiation, successful completion, test traffic, and unique conversion. Use when conversion event QA is the primary t…
  • ads-creative-review: Compare variants with comparable audiences, objectives, bidding, placements, dates, and traffic. Use when creative performance is the primary task.
  • ads-cross-channel-scorecard: Use deduplicated, comparable spend plus source-labeled outcomes. Use when building a cross-channel scorecard is the primary task.
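
As a rough illustration of the ideas behind ads-attribution and ads-cross-channel-scorecard, here is a minimal sketch that deduplicates spend and keeps each outcome labeled by source, result type, window, model, and date basis. It is not the plugin's code: the names SpendRow, OutcomeRow, and build_scorecard, the deduplication key (platform, campaign, date), the single-currency assumption, and all sample values are hypothetical.

```python
from collections import defaultdict
from dataclasses import dataclass


@dataclass(frozen=True)
class SpendRow:  # hypothetical schema; assumes one currency throughout
    platform: str
    campaign_id: str
    date: str
    spend: float


@dataclass(frozen=True)
class OutcomeRow:  # hypothetical schema
    platform: str
    source: str       # who reported it, e.g. "platform" or "first_party"
    kind: str         # e.g. "click", "view", or "modeled"
    window_days: int  # attribution window
    model: str        # attribution model
    date_basis: str   # "interaction" or "conversion"
    conversions: float


def build_scorecard(spend_rows, outcome_rows):
    """Return one row per outcome label, with spend and cost per conversion."""
    # Assumed dedup rule: one value per (platform, campaign, date), last one wins.
    unique = {(r.platform, r.campaign_id, r.date): r.spend for r in spend_rows}
    spend = defaultdict(float)
    for (platform, _, _), amount in unique.items():
        spend[platform] += amount

    # Sum conversions only when every label matches.
    outcomes = defaultdict(float)
    for r in outcome_rows:
        label = (r.platform, r.source, r.kind, r.window_days, r.model, r.date_basis)
        outcomes[label] += r.conversions

    rows = []
    for label, conversions in sorted(outcomes.items()):
        total = spend.get(label[0], 0.0)
        cpa = total / conversions if conversions else None
        rows.append({"label": label, "spend": total,
                     "conversions": conversions, "cpa": cpa})
    return rows


# Made-up sample data; the first spend row is repeated on purpose.
spend_rows = [
    SpendRow("platform_a", "c1", "day1", 100.0),
    SpendRow("platform_a", "c1", "day1", 100.0),
    SpendRow("platform_a", "c1", "day2", 50.0),
    SpendRow("platform_b", "c9", "day1", 80.0),
]
outcome_rows = [
    OutcomeRow("platform_a", "platform", "click", 7, "last_click", "interaction", 10),
    OutcomeRow("platform_a", "first_party", "click", 7, "last_click", "conversion", 6),
    OutcomeRow("platform_b", "platform", "click", 30, "last_click", "interaction", 4),
]
scorecard = build_scorecard(spend_rows, outcome_rows)
for row in scorecard:
    print(row)
```

In this sketch the two platform_a outcomes stay on separate rows, because adding a platform-reported count to a first-party count could count the same conversion twice.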

Other plugins

Metricool Social Media Management

Schedule posts, and analyze and manage social media with AI.

Windsor.ai

Report on 350+ sources, including Instagram, Meta Ads, Google Ads, Google Analytics, Google Search Console, Google Business Profile, YouTube, TikTok, and LinkedIn, and manage ads and posts.

Small Business

Pre-built workflows to help you run and grow your small business. Supports most of the tools you already use. You approve every step that touches money or customers. Install it, then ask Claude to help you get onboarded.

Windsor.ai for Social Media

Analyze and post organic social content across Instagram, Facebook, TikTok, YouTube, LinkedIn, Threads, and Google Business Profile. Reply to comments and reviews, and update videos and listings.

Stripe

Payment processing and financial infrastructure tools

Windsor.ai Ads and Marketing Data

Analyze Instagram, Meta Ads (Facebook Ads), Google Ads, Google Analytics 4, YouTube, Search Console, TikTok, Google Business Profile, and Facebook Pages in Claude, Cowork, and Claude Code through Windsor.ai. It also covers LinkedIn, Shopify, Google Merchant Center, Amazon, Threads, Microsoft Ads, GoHighLevel, HubSpot, Salesforce, Stripe, and the rest of Windsor.ai's 350+ sources, and lets you make changes on many of them. Report on campaigns, keywords, search terms, quality score, impression share, ROAS and