Adspirer

Cross-platform ad management for Google Ads, Meta Ads, TikTok Ads, and LinkedIn Ads. 91 tools for keyword research, campaign creation, performance analysis, and budget optimization.

  • Installs: 2,950

Manage advertising campaigns across Google Ads, Meta Ads, TikTok Ads, and LinkedIn Ads through natural language. Adspirer Ads Agent provides 91 tools for keyword research, campaign creation, performance analysis, and budget optimization, all accessible conversationally. Coverage by platform:

  • Google Ads: search campaigns, Performance Max, asset management, and ad extensions
  • LinkedIn Ads: sponsored content, lead generation forms, and audience targeting
  • Meta Ads: image and carousel campaigns, plus audience management
  • TikTok Ads: in-feed campaigns and asset validation

The plugin connects to your advertising accounts through your Adspirer account, using OAuth 2.1. A built-in best-practices skill guides campaign creation with platform-specific workflows, budget minimums, and safety confirmations, so you always confirm before spending real money.
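To show what an OAuth 2.1 sign-in typically involves, here is a minimal sketch of its first step: building an authorization request protected by PKCE (Proof Key for Code Exchange, RFC 7636) with the S256 method. It illustrates the general protocol, not Adspirer's own code. The endpoint, client ID, redirect URI, and function names are hypothetical placeholders.

```python
import base64
import hashlib
import secrets
from urllib.parse import urlencode

# Assumption: placeholder values, not real Adspirer endpoints or credentials.
AUTHORIZE_URL = "https://auth.example.com/authorize"
CLIENT_ID = "example-client"
REDIRECT_URI = "http://127.0.0.1:8080/callback"


def s256_challenge(verifier: str) -> str:
    """Return BASE64URL(SHA256(verifier)) without padding, as in RFC 7636."""
    digest = hashlib.sha256(verifier.encode("ascii")).digest()
    return base64.urlsafe_b64encode(digest).rstrip(b"=").decode("ascii")


def build_authorization_request():
    """Hypothetical helper: return (url, verifier, state) for one sign-in."""
    verifier = secrets.token_urlsafe(32)  # 32 random bytes give 43 characters
    state = secrets.token_urlsafe(16)  # compared again on the redirect back
    query = urlencode({
        "response_type": "code",
        "client_id": CLIENT_ID,
        "redirect_uri": REDIRECT_URI,
        "state": state,
        "code_challenge": s256_challenge(verifier),
        "code_challenge_method": "S256",
    })
    return f"{AUTHORIZE_URL}?{query}", verifier, state


url, verifier, state = build_authorization_request()
print(url)  # the user would open this URL in a browser to grant access
```

Only the hash of the verifier appears in the URL. The client keeps the verifier and sends it later with the token request, so an intercepted authorization code cannot be redeemed on its own.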

How to use:

  • Review performance: run "/campaign-performance google_ads last 30 days" to pull performance metrics with strategic recommendations. The command works with any connected platform.
  • Research keywords: run "/keyword-research emergency plumbing business in Chicago" to get keyword suggestions with search volume, cost-per-click (CPC) ranges, and budget guidance.
  • Create campaigns: ask conversationally, for example "Create a Google Performance Max campaign for luxury watches targeting New York with a $50/day budget" or "Set up a LinkedIn sponsored content campaign targeting CFOs in the finance industry."
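As a rough picture of how a request like the $50/day Performance Max campaign could pass through a budget minimum and a safety confirmation, here is a minimal sketch of a confirm-before-spend gate. It is not the plugin's implementation: the class, the function names, and the $10 minimum are hypothetical, and real minimums depend on the platform.

```python
from dataclasses import dataclass
from typing import Callable

# Assumption: placeholder minimum in USD per day, not a real platform limit.
MIN_DAILY_BUDGET_USD = {"google_ads": 10.0}


@dataclass(frozen=True)
class CampaignDraft:
    """Hypothetical structured form of a conversational request."""
    platform: str
    name: str
    daily_budget_usd: float


def confirmation_prompt(draft: CampaignDraft) -> str:
    """Show the daily budget and its nominal 30-day total before asking."""
    total = draft.daily_budget_usd * 30
    return (
        f"Create '{draft.name}' on {draft.platform} at "
        f"${draft.daily_budget_usd:,.2f}/day (about ${total:,.2f} over 30 days)?"
    )


def launch(
    draft: CampaignDraft,
    confirm: Callable[[str], bool],
    create: Callable[[CampaignDraft], None],
) -> str:
    """Call create() only if the budget is valid and the user approves."""
    minimum = MIN_DAILY_BUDGET_USD[draft.platform]
    if draft.daily_budget_usd < minimum:
        raise ValueError(f"daily budget must be at least ${minimum:.2f}")
    if not confirm(confirmation_prompt(draft)):
        return "cancelled"
    create(draft)  # the only step that could spend real money
    return "created"


created = []  # stands in for the ad platform in this sketch
draft = CampaignDraft("google_ads", "Luxury watches, New York", 50.0)
print(launch(draft, confirm=lambda prompt: False, create=created.append))  # cancelled
```

Checking the budget first means the user is never asked to approve a campaign that would be rejected, and declining the prompt leaves the account untouched.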

Other plugins

Frontend Design

Frontend design skill for UI/UX implementation

Superpowers

Core skills library for Claude Code: TDD, debugging, collaboration patterns, and proven techniques

Code Review

Automated code review for pull requests using multiple specialized agents with confidence-based scoring

Context7

Upstash Context7 MCP server for up-to-date documentation lookup. Connects to Context7's hosted remote MCP server (https://mcp.context7.com/mcp) to pull version-specific documentation and code examples directly from source repositories into your LLM context. No local Node.js or npx is required. Authenticate with Context7 when prompted.

Code Simplifier

Agent that simplifies and refines code for clarity, consistency, and maintainability while preserving functionality

Playwright

Browser automation and end-to-end testing MCP server by Microsoft. Enables Claude to interact with web pages, take screenshots, fill forms, click elements, and perform automated browser testing workflows.