Adspirer Ads & Performance Marketing Agent

PPC, paid social and retail media agent: ad management, optimization and reporting across Google Ads, Meta, TikTok Ads, LinkedIn, Amazon, Bing, Walmart and ChatGPT Ads, plus GA4 and Search Console.

Adspirer is your performance marketing and paid media agent. It plans, launches, manages and optimizes campaigns across every major ad platform, and reports on all of them in one place.

Ad management and campaign optimization. Create campaigns through conversation, not dashboards. Turn an objective like “more demos under a $50 cost-per-lead” into well-structured campaigns. Adspirer handles keyword research and match types, harvests converting search terms, prunes the negative keywords, ASINs and placements draining budget, manages bids and budget pacing, shifts money toward what converts, builds lookalike and custom audiences, refreshes ad copy and creative, and catches creative fatigue early.
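
To make harvesting and negating concrete, here is a minimal sketch of how search terms could be sorted against a $50 cost-per-lead target. It is an illustration, not Adspirer's own logic: the SearchTerm fields, the triage_terms helper, the rule of negating after spending twice the target with no leads, and the sample numbers are all assumptions.

```python
from dataclasses import dataclass


@dataclass
class SearchTerm:
    """Hypothetical search-term report row (not an Adspirer type)."""
    text: str
    cost: float  # spend in dollars
    leads: int


def triage_terms(terms, target_cpl=50.0):
    """Hypothetical helper: return (terms to harvest, terms to negate)."""
    harvest, negate = [], []
    for term in terms:
        if term.leads > 0 and term.cost / term.leads <= target_cpl:
            # Converts at or under the target, so it is a keyword candidate.
            harvest.append(term.text)
        elif term.leads == 0 and term.cost >= 2 * target_cpl:
            # Assumed rule: twice the target spent with no leads.
            negate.append(term.text)
    return harvest, negate


# Made-up sample data, for illustration only.
terms = [
    SearchTerm("book crm demo", cost=120.0, leads=4),  # $30 per lead
    SearchTerm("free crm", cost=140.0, leads=0),
    SearchTerm("crm pricing", cost=90.0, leads=1),  # $90 per lead
]
harvest, negate = triage_terms(terms)
print(harvest)  # ['book crm demo']
print(negate)   # ['free crm']
```

Terms that convert above the target, like “crm pricing” here, land in neither list, since a bid change may suit them better than a negative keyword.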

PPC, paid search, paid social and retail media in one agent. Search and shopping on Google Ads and Bing Ads; paid social on Facebook Ads Manager, Instagram and TikTok; B2B lead gen on LinkedIn; Amazon PPC and Walmart Connect retail media; plus ChatGPT Ads.

Reporting, analytics and attribution. Compare blended ROAS, CPA, CPC, CTR, conversion rate, impression share, ACoS and TACoS side by side across channels. Read Google Analytics (GA4), Search Console and Tag Manager data alongside your ad platforms. Diagnose conversion funnels and audit conversion tracking across GA4, Tag Manager and the Meta Pixel.
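
As a rough sketch of what “blended” usually means, the example below sums raw totals across channels first and only then takes ratios, using the common definitions of each metric. The field names, the blended_metrics helper and the sample figures are assumptions rather than Adspirer's reporting schema, and impression share is left out because it needs eligible-impression data from each platform.

```python
def blended_metrics(channels, total_revenue):
    """Hypothetical helper: compute ratios from totals summed across channels.

    total_revenue is ad-attributed plus organic revenue, used only for TACoS.
    """
    fields = ("spend", "ad_revenue", "impressions", "clicks", "conversions")
    totals = {f: sum(channel[f] for channel in channels) for f in fields}
    return {
        "roas": totals["ad_revenue"] / totals["spend"],
        "cpa": totals["spend"] / totals["conversions"],
        "cpc": totals["spend"] / totals["clicks"],
        "ctr": totals["clicks"] / totals["impressions"],
        "cvr": totals["conversions"] / totals["clicks"],
        "acos": totals["spend"] / totals["ad_revenue"],
        "tacos": totals["spend"] / total_revenue,
    }


# Made-up sample data with assumed field names, for illustration only.
channels = [
    {"spend": 1000, "ad_revenue": 4000, "impressions": 50000,
     "clicks": 1000, "conversions": 40},  # ROAS 4.0 on its own
    {"spend": 500, "ad_revenue": 500, "impressions": 25000,
     "clicks": 500, "conversions": 20},   # ROAS 1.0 on its own
]
metrics = blended_metrics(channels, total_revenue=10000)
print(metrics["roas"])   # 3.0
print(metrics["cpa"])    # 25.0
print(metrics["tacos"])  # 0.15
```

Averaging the two per-channel ROAS values would give 2.5 instead of 3.0, because a plain average ignores how much each channel spent. Summing platform-reported revenue also assumes no sale is credited by more than one platform.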

Wasted-spend audits. Surface keywords, ad sets, ASINs and placements spending without converting, and flag sudden cost or conversion-rate shifts.
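
One simple way to flag a sudden shift is to compare the latest value with a trailing average. The sketch below assumes that technique; the flag_shift helper, the seven-day window, the 30% threshold and the sample values are illustrative assumptions, not Adspirer's detection method.

```python
from statistics import mean


def flag_shift(history, latest, threshold=0.30):
    """Hypothetical helper: return the relative change if it is large, else None.

    threshold is an assumed cutoff, applied to moves in either direction.
    """
    baseline = mean(history)
    if baseline == 0:
        # A relative change is undefined against a zero baseline.
        return None
    change = (latest - baseline) / baseline
    return change if abs(change) >= threshold else None


# Made-up daily CPC values for the previous seven days (average $2.00).
cpc_history = [1.8, 2.0, 2.2, 2.0, 1.9, 2.1, 2.0]

spike = flag_shift(cpc_history, latest=3.0)
print(f"{spike:+.0%}")                      # +50%
print(flag_shift(cpc_history, latest=2.1))  # None
```

The same check could run on conversion rate, though low-volume ad sets would likely need a minimum click count to avoid flagging noise.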

Competitor ads research. Pull any brand’s live ads from the public ad libraries and see which ad creative and angles are running.

Built for agencies and in-house teams. Multi-account and multi-marketplace management, client reporting across your whole book, and switching between brands in conversation.

You set the strategy and approve the moves. New campaigns start paused, so nothing goes live without you.

Tools

  • amazon_ads
  • audit_conversion_tracking
  • chatgpt_ads
  • get_campaign_performance
  • get_connections_status
  • get_meta_campaign_performance
  • get_tool_schema
  • get_usage_status
  • google_ads
  • google_analytics
  • klaviyo
  • linkedin_ads
  • meta_ads
  • monitoring_and_reporting
  • search_tools
  • start_here
  • switch_primary_account
  • tiktok_ads

Only use plugins from developers you trust. Anthropic does not control which tools developers make available and cannot verify that they will work as intended or that they won’t change.

Other plugins

Metricool Social Media Management

Schedule posts, analyze, and manage social media with AI.

Windsor.ai

Instagram, Meta Ads, Google Ads, Google Analytics, Google Search Console, Google Business Profile, YouTube, TikTok, LinkedIn & 350+ sources. Report on them and manage ads and posts.

Windsor.ai for Social Media

Analyze and post organic social content across Instagram, Facebook, TikTok, YouTube, LinkedIn, Threads and Google Business Profile. Reply to comments and reviews, update videos and listings.

Marketing

Create content, plan campaigns, and analyze performance across marketing channels. Maintain brand voice consistency, track competitors, and report on what's working.

Supermetrics Marketing Analytics

Analyze & manage ad campaigns & social. PPC, SEO, ecommerce & social media analytics. Google Ads, Meta Ads, Facebook Ads, TikTok Ads, LinkedIn Ads, Instagram, Google Analytics, Search Console & more.

Buffer

Plan, schedule and analyze your social media posts.