Adspirer Advertising Agent

Run Google Ads, Meta (Facebook and Instagram) Ads, TikTok Ads, LinkedIn Ads, Microsoft Advertising (Bing), Amazon Ads, Walmart Connect and ChatGPT Ads from Claude through Adspirer's hosted MCP server. Research keywords with live CPC and search volume, launch and optimize PPC, paid social and retail media campaigns, track ROAS, ACoS, CPA, CTR and cost per lead, find wasted spend, audit conversion tracking, and write on-brand ad copy. The agent can also read Google Analytics 4, Search Console and Tag Manager.
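
The metrics named here (ROAS, ACoS, CPA, CTR, cost per lead) are all simple ratios. A minimal sketch of their common definitions follows, assuming a hypothetical `CampaignStats` record and made-up numbers; the names `CampaignStats`, `ratio` and `kpis` are illustrative and are not part of Adspirer's API, and each ad platform may attribute revenue and conversions differently.

```python
from dataclasses import dataclass
from typing import Optional


@dataclass
class CampaignStats:
    """Hypothetical per-campaign totals, not an Adspirer type."""
    spend: float
    revenue: float      # revenue attributed to the ads
    impressions: int
    clicks: int
    conversions: int
    leads: int


def ratio(numerator: float, denominator: float) -> Optional[float]:
    # Return None instead of raising when the denominator is zero.
    return numerator / denominator if denominator else None


def kpis(s: CampaignStats) -> dict:
    return {
        "roas": ratio(s.revenue, s.spend),      # return on ad spend
        "acos": ratio(s.spend, s.revenue),      # advertising cost of sales
        "cpa": ratio(s.spend, s.conversions),   # cost per acquisition
        "ctr": ratio(s.clicks, s.impressions),  # click-through rate
        "cpl": ratio(s.spend, s.leads),         # cost per lead
    }


# Made-up figures for illustration only.
example = CampaignStats(spend=500.0, revenue=2000.0, impressions=40000,
                        clicks=800, conversions=25, leads=50)
print(kpis(example))
```

Under these definitions ACoS is the reciprocal of ROAS: a ROAS of 4.0 corresponds to an ACoS of 0.25, or 25%.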

Other plugins

Frontend Design

Frontend design skill for UI/UX implementation

Superpowers

Core skills library for Claude Code: TDD, debugging, collaboration patterns, and proven techniques

Code Review

Automated pull request review by multiple specialized agents, with confidence-based scoring
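
One way confidence-based scoring can work is to pool the findings from several agents and report only those above a cutoff. The sketch below uses the plugin's 0 to 100 scale and its default cutoff of 80; the names `Finding` and `select_findings` are hypothetical.

```python
from dataclasses import dataclass


@dataclass(frozen=True)
class Finding:
    """Hypothetical review comment produced by one agent."""
    path: str
    line: int
    issue: str
    confidence: int  # scale: 0 to 100


def select_findings(findings, threshold=80):  # default threshold: 80
    kept = [f for f in findings if f.confidence >= threshold]
    # Most confident findings first.
    return sorted(kept, key=lambda f: f.confidence, reverse=True)


# Made-up findings for illustration only.
reports = [
    Finding("app.py", 10, "unchecked None", 70),
    Finding("app.py", 10, "unchecked None", 90),
    Finding("app.py", 42, "naming nit", 40),
]
print(select_findings(reports))
```

A higher cutoff trades recall for fewer false positives in the review.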

Context7

Upstash Context7 MCP server for up-to-date documentation lookup. Connects to Context7's hosted remote MCP server (https://mcp.context7.com/mcp) to pull version-specific documentation and code examples directly from source repositories into your LLM context. No local Node.js or npx is required. Authenticate with Context7 when prompted.
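
Because the server is remote, a client only needs its URL rather than a local command to launch. A minimal sketch of such an entry follows, assuming the `mcpServers` / `type` / `url` layout used by Claude Code's `.mcp.json`; the helper `remote_mcp_entry` and the server name `context7` are illustrative, and other MCP clients may expect different keys.

```python
import json


def remote_mcp_entry(name: str, url: str) -> dict:
    """Hypothetical helper: build a config entry for a remote MCP server."""
    # Assumed layout: no "command" or "args" keys, since nothing runs locally.
    return {"mcpServers": {name: {"type": "http", "url": url}}}


config = remote_mcp_entry("context7", "https://mcp.context7.com/mcp")
print(json.dumps(config, indent=2))
```

The entry holds no credentials, on the assumption that authentication happens at the prompt.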

Code Simplifier

Agent that simplifies and refines code for clarity, consistency, and maintainability while preserving functionality

Playwright

Microsoft's MCP server for browser automation and end-to-end testing. Lets Claude interact with web pages, take screenshots, fill forms, click elements, and run automated browser tests.