Adspirer Marketing Analytics

Read-only marketing and advertising analytics in Claude, through Adspirer's hosted Analytics MCP server. Report spend, clicks, conversions, cost per acquisition (CPA) and return on ad spend (ROAS) across Google, Meta, TikTok, LinkedIn, Amazon, Microsoft, ChatGPT and Walmart Ads in a blended cross-channel view, alongside Google Analytics 4, Search Console and Tag Manager. Diagnose funnels and attribution, audit conversion tracking, find wasted spend, and research competitor ads. The plugin never changes your accounts.
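
To show what a blended cross-channel view means in arithmetic terms, here is a minimal sketch, assuming the common definitions CPA = spend / conversions and ROAS = revenue / spend, with every channel reporting in the same currency. The ChannelRow and blended names and the sample figures are hypothetical; this is not Adspirer's implementation or API.

```python
from dataclasses import dataclass
from typing import Optional


@dataclass
class ChannelRow:
    """Hypothetical per-channel totals for one reporting period."""
    channel: str
    spend: float       # assumption: same currency for every channel
    conversions: int
    revenue: float


def ratio(numerator: float, denominator: float) -> Optional[float]:
    # Return None instead of dividing by zero (e.g. no conversions yet).
    return numerator / denominator if denominator else None


def blended(rows: list[ChannelRow]) -> dict:
    # Sum the raw totals first, then divide once.
    spend = sum(r.spend for r in rows)
    conversions = sum(r.conversions for r in rows)
    revenue = sum(r.revenue for r in rows)
    return {
        "spend": spend,
        "conversions": conversions,
        "cpa": ratio(spend, conversions),
        "roas": ratio(revenue, spend),
    }


# Made-up figures, for illustration only.
rows = [
    ChannelRow("Google", 1000.0, 50, 4000.0),  # CPA 20, ROAS 4
    ChannelRow("Meta", 500.0, 10, 500.0),      # CPA 50, ROAS 1
]
total = blended(rows)
print(total["cpa"], total["roas"])  # prints 25.0 3.0
```

Summing before dividing weights each channel by its volume: a plain average of the two channel CPAs would give 35 rather than 25. Summed platform figures can also overcount when two platforms claim credit for the same conversion.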

  • Developer tier: Verified (Verified plugins come from developers whose identity Anthropic has verified.)
  • Made by: Adspirer
  • Categories: Marketing, APIs, Websites

What’s included

  • Adspirer Analytics: Connects to mcp.adspirer.com

  • adspirer-analytics-attribution: Diagnose attribution and the conversion funnel across channels, including where conversions are credited, where the funnel drops and why ads may not convert. Use when the user asks why ads are not converting,…
  • adspirer-analytics-competitor-research: Find wasted ad spend and research the ads competitors are running from public ad libraries. Use when the user asks where budget is wasted, which keywords, placements or audiences spend without convert…
  • adspirer-analytics-conversion-tracking: Audit and grade conversion tracking across Google, Meta, LinkedIn and other channels plus GA4, Tag Manager and the Meta Pixel. Use when the user asks whether tracking is set up correctly, why conversi…
  • adspirer-analytics-cross-channel: Build blended cross-platform ad reports (spend, clicks, conversions, CPA, ROAS and trends by channel) across Google, Meta, TikTok, LinkedIn, Amazon, Microsoft, ChatGPT and Walmart Ads. Use when the us…
  • adspirer-analytics-platform-reports: Report one ad platform in depth (Google, Meta, TikTok, LinkedIn, Amazon, Microsoft (Bing), ChatGPT or Walmart Ads) at campaign, ad group, ad, keyword, search-term, audience or product level. Use whe…
  • adspirer-analytics-product-help: Answer questions about Adspirer Marketing Analytics itself (supported platforms, pricing, plans, usage quota, connections and troubleshooting) from current documentation. Use when the user asks abou…
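
One simple way to see where a funnel drops, as the attribution skill describes, is to compare each stage's count with the stage before it. This is a minimal sketch of that step-to-step comparison; the stage names, counts and the step_rates helper are hypothetical, and the skill itself may use a different method.

```python
def step_rates(funnel: list[tuple[str, int]]) -> list[tuple[str, str, float]]:
    """Hypothetical helper: share of each stage that reaches the next one."""
    rates = []
    for (prev_name, prev_count), (name, count) in zip(funnel, funnel[1:]):
        # Skip steps whose starting stage is empty; the rate is undefined.
        if prev_count > 0:
            rates.append((prev_name, name, count / prev_count))
    return rates


# Made-up stages and counts, ordered from the top of the funnel down.
funnel = [
    ("clicks", 2000),
    ("landing views", 1600),
    ("add to cart", 160),
    ("purchases", 80),
]
rates = step_rates(funnel)
# The step with the lowest pass-through rate is the steepest drop.
steepest = min(rates, key=lambda step: step[2])
print(steepest)  # prints ('landing views', 'add to cart', 0.1)
```

The steepest drop is a starting point rather than a diagnosis: some steps are naturally narrow, and a missing tracking tag can look the same as lost visitors.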

  • /performance-review: Read-only cross-channel scorecard for your connected ad platforms with spend, conversions, CPA and ROAS, a blended total, and the change against the previous period.
  • /setup: Connect your ad platforms, Google Analytics 4, Search Console and Tag Manager to Adspirer Marketing Analytics, choose what to report on, and get a first read-only look.
  • /status: Show which ad accounts, GA4 properties, Search Console sites and Tag Manager containers are connected to Adspirer Marketing Analytics, and how much of your plan's usage is left.
  • /tracking-audit: Read-only audit that grades conversion tracking across your ad platforms, GA4, Tag Manager and the Meta Pixel, and lists the gaps to fix.
  • /wasted-spend: Read-only review of ad spend that is not converting, such as search terms, keywords, placements and audiences, across your connected ad platforms, with a fix proposed for each.
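
/performance-review reports the change against the previous period, and /wasted-spend looks for spend that is not converting. A minimal sketch of those two ideas, using relative change and a "spent at least a threshold with zero conversions" rule; the rule, the function names, the min_spend threshold and the sample rows are this example's own.

```python
from typing import Optional


def period_change(current: float, previous: float) -> Optional[float]:
    """Hypothetical helper: relative change, e.g. 0.2 means up 20%."""
    # No baseline in the previous period means no meaningful change.
    return (current - previous) / previous if previous else None


def non_converting(items: list[dict], min_spend: float) -> list[dict]:
    """Hypothetical rule: spend >= min_spend and zero conversions."""
    flagged = [i for i in items if i["spend"] >= min_spend and i["conversions"] == 0]
    # Largest spend first, so the costliest items lead the review.
    return sorted(flagged, key=lambda i: i["spend"], reverse=True)


# Made-up search terms; the same shape fits keywords, placements or audiences.
search_terms = [
    {"name": "free running shoes", "spend": 120.0, "conversions": 0},
    {"name": "buy running shoes", "spend": 300.0, "conversions": 12},
    {"name": "shoe repair", "spend": 180.0, "conversions": 0},
    {"name": "trail shoes", "spend": 8.0, "conversions": 0},
]
wasted = non_converting(search_terms, min_spend=50.0)  # sample threshold
print([i["name"] for i in wasted])    # prints ['shoe repair', 'free running shoes']
print(period_change(1200.0, 1000.0))  # prints 0.2
```

The threshold keeps low-spend items such as "trail shoes" off the list, since they may not have had enough traffic to convert yet.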

  • adspirer-analytics-agent: Coordinate read-only marketing-analytics reporting, attribution and funnel diagnosis across ad platforms and web analytics with the Analytics skills. Use for multi-step read-only analysis, such as a c…