Adspirer Marketing Analytics & Attribution

Read-only marketing analytics across Google, Meta, TikTok, LinkedIn, Amazon, Microsoft, ChatGPT and Walmart Ads, plus GA4 and Search Console: blended ROAS, attribution and conversion-tracking audits.

Adspirer Marketing Analytics & Attribution is your read-only marketing analytics agent. It unifies reporting and attribution across the channels you advertise on and answers your questions in conversation, so you don't have to assemble the numbers from separate dashboards.

Ask what happened and why. Get blended return on ad spend (ROAS) across channels, cost per acquisition by campaign, spend pacing against budget, week-over-week and month-over-month trends, and which channel actually drove the conversion. Adspirer reads Google Ads, Microsoft Advertising (Bing Ads), Meta Ads (Facebook and Instagram), TikTok Ads, LinkedIn Ads, Amazon Ads, ChatGPT Ads and Walmart Connect, alongside Google Analytics (GA4), Google Search Console and Google Tag Manager.
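
Here is a minimal sketch of how blended ROAS, cost per acquisition and pacing are commonly calculated. The SpendRow type, the function names and the sample figures are hypothetical and are not Adspirer's data model; pacing assumes the budget is meant to be spent evenly across the period.

```python
from dataclasses import dataclass


@dataclass
class SpendRow:
    """Hypothetical totals for one channel or campaign (not the connector's schema)."""
    name: str
    spend: float
    revenue: float
    conversions: int


def blended_roas(rows):
    """Total revenue divided by total spend, or None if nothing was spent."""
    total_spend = sum(r.spend for r in rows)
    if total_spend == 0:
        return None
    return sum(r.revenue for r in rows) / total_spend


def cost_per_acquisition(row):
    """Spend per conversion, or None if the row has no conversions."""
    return row.spend / row.conversions if row.conversions else None


def pacing(spend_to_date, budget, days_elapsed, days_in_period):
    """Actual spend over expected spend; 1.0 is on pace (assumes even daily spend)."""
    expected = budget * days_elapsed / days_in_period
    return spend_to_date / expected


# Made-up sample figures, for illustration only.
rows = [
    SpendRow("google", spend=1000, revenue=4000, conversions=50),
    SpendRow("meta", spend=3000, revenue=6000, conversions=100),
]

print(blended_roas(rows))             # 2.5
print(cost_per_acquisition(rows[0]))  # 20.0
print(pacing(4000, 10000, 15, 30))    # 0.8
```

Summing before dividing matters: averaging the two per-channel ROAS values (4.0 and 2.0) would give 3.0 and overstate the result, because most of the spend went to the weaker channel. If two platforms each claim the same sale, summed revenue is also inflated.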

Attribution and funnel analysis. See where budget is being over- and under-credited with multi-touch attribution context across your paid channels, conversion-funnel diagnosis that runs tracking → traffic → conversion → spend (it stops at the first broken step instead of guessing), and competitor ad research alongside your own creatives.
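
Both ideas can be sketched in a few lines. The funnel order comes from the description; the pass/fail checks, metric names and sample paths are hypothetical. The listing does not say which attribution model Adspirer uses, so this sketch compares last-click against linear (equal-share) attribution as one simple way to expose over- and under-crediting.

```python
from collections import defaultdict

# Hypothetical checks for each step; real criteria would be richer.
FUNNEL_STEPS = [
    ("tracking", lambda m: m["tags_firing"]),
    ("traffic", lambda m: m["sessions"] > 0),
    ("conversion", lambda m: m["conversions"] > 0),
    ("spend", lambda m: m["cpa"] <= m["target_cpa"]),
]


def first_broken_step(metrics):
    """Return the first failing step, or None; later steps are not evaluated."""
    for name, passes in FUNNEL_STEPS:
        if not passes(metrics):
            return name
    return None


def credit_gap(paths):
    """Last-click credit minus linear credit per channel (assumed comparison).

    Each path lists the channels touched before one conversion, in order.
    Positive means last-click gives the channel more credit than linear does.
    """
    last_click = defaultdict(float)
    linear = defaultdict(float)
    for path in paths:
        last_click[path[-1]] += 1.0
        for channel in path:
            linear[channel] += 1.0 / len(path)
    return {ch: last_click[ch] - linear[ch] for ch in linear}


# Made-up sample data, for illustration only.
metrics = {"tags_firing": True, "sessions": 1200, "conversions": 0,
           "cpa": 0.0, "target_cpa": 40.0}
paths = [["meta", "google"], ["tiktok", "google"], ["google"]]

print(first_broken_step(metrics))  # conversion
print(credit_gap(paths))           # {'meta': -0.5, 'google': 1.0, 'tiktok': -0.5}
```

Stopping early makes sense because each step depends on the one before it: if tags are not firing, the traffic, conversion and spend numbers downstream cannot be trusted.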

Conversion-tracking audits. Verify that GA4, Google Tag Manager, the Meta Pixel and Conversions API, and each platform's conversion actions are configured correctly and firing before you base budget decisions on their numbers.
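
One simple check an audit like this might include is reconciling the raw events each tracker received against a trusted count, such as orders in your own backend. This is a sketch under that assumption, not a description of how the audit_conversion_tracking tool works; the function name, the 20% tolerance and the counts are hypothetical.

```python
def reconcile_events(reference, received, tolerance=0.2):
    """Label each tracker by comparing its raw event count to a trusted count.

    reference: trusted number of conversions (assumed to come from your backend).
    received:  tracker name -> raw events received over the same date range.
    tolerance: hypothetical allowed drift, as a fraction of reference.
    """
    findings = {}
    for tracker, count in received.items():
        if count == 0 and reference > 0:
            findings[tracker] = "not firing"
        elif count > reference * (1 + tolerance):
            findings[tracker] = "over-counting"
        elif count < reference * (1 - tolerance):
            findings[tracker] = "under-counting"
        else:
            findings[tracker] = "ok"
    return findings


# Made-up counts, for illustration only.
report = reconcile_events(100, {"ga4": 96, "meta": 190, "google_ads": 0})
print(report)  # {'ga4': 'ok', 'meta': 'over-counting', 'google_ads': 'not firing'}
```

A count near double the reference is worth checking for duplicates, for example the Meta Pixel and the Conversions API both sending the same purchase without a shared event ID. Use raw event counts here rather than attributed conversions, which cover only the sales a platform credits to its own ads.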

Wasted-spend and anomaly analysis. Surface keywords, ad sets, Amazon products (ASINs) and placements that spend without converting, flag sudden shifts in cost per click or conversion rate, and compare performance against prior periods, all without changing your accounts.
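
A minimal sketch of both checks, assuming wasted spend means zero conversions above a minimum spend and a sudden shift means a large z-score against recent history. The listing does not name a detection method, so the z-score test, the thresholds, the field names and the sample values are all hypothetical.

```python
from statistics import mean, stdev


def wasted_spend(rows, min_spend=50.0):
    """Rows with no conversions and spend at or above a hypothetical floor, largest first."""
    hits = [r for r in rows if r["conversions"] == 0 and r["spend"] >= min_spend]
    return sorted(hits, key=lambda r: r["spend"], reverse=True)


def is_sudden_shift(history, current, z_limit=3.0):
    """True if current is more than z_limit standard deviations from the historical mean.

    history needs at least two values; z_limit is an assumed threshold.
    """
    mu, sigma = mean(history), stdev(history)
    if sigma == 0:
        # Flat history: treat any change as a shift.
        return current != mu
    return abs(current - mu) / sigma > z_limit


# Made-up sample data, for illustration only.
keywords = [
    {"name": "free crm", "spend": 220.0, "conversions": 0},
    {"name": "crm pricing", "spend": 400.0, "conversions": 12},
    {"name": "crm jobs", "spend": 15.0, "conversions": 0},
]
daily_cpc = [1.0, 1.1, 0.9, 1.0, 1.05, 0.95, 1.0]

print([r["name"] for r in wasted_spend(keywords)])  # ['free crm']
print(is_sudden_shift(daily_cpc, 1.6))              # True
print(is_sudden_shift(daily_cpc, 1.1))              # False
```

The spend floor keeps low-volume items, which may simply not have had enough clicks to convert yet, out of the report.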

Built for agencies and in-house teams: multi-account and multi-marketplace reporting, client reporting across your whole book of business, and switching between brands and accounts mid-conversation.

Read-only by design. This connector can read and analyze your advertising and analytics data but cannot create, modify, pause or spend anything. For campaign execution, use Adspirer Search Ads, Social Ads or Retail Media Ads.

Tools

  • amazon_ads_analytics
  • audit_conversion_tracking
  • bing_ads_analytics
  • chatgpt_ads_analytics
  • competitor_ads_research
  • diagnose_funnel
  • get_campaign_performance
  • get_connections_status
  • get_meta_campaign_performance
  • get_tool_schema
  • get_usage_status
  • google_ads_analytics
  • google_analytics
  • google_search_console
  • google_tag_manager
  • linkedin_ads_analytics
  • meta_ads_analytics
  • tiktok_ads_analytics
  • walmart_ads_analytics

Only use plugins from developers you trust. Anthropic does not control which tools developers make available and cannot verify that they will work as intended or that they won’t change.
