Adspirer Retail Ads

Run Amazon Ads and Walmart Connect retail media from Claude through Adspirer's hosted Retail Ads MCP server. Report on ACoS (advertising cost of sales), ROAS (return on ad spend), spend, and attributed sales; find products and search terms that waste spend; research shopper keywords; and create and optimize Sponsored Products campaigns, keywords, bids, and budgets. New campaigns are created paused, and every spend change needs your approval.
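
ACoS is ad spend divided by attributed sales, and ROAS is its reciprocal. Here is a minimal sketch of how these metrics could flag search terms that waste spend. It is not Adspirer's logic or API: the SearchTermRow fields, the function names, the 35% ACoS target, the 10.00 minimum spend, and the sample rows are all hypothetical.

```python
from dataclasses import dataclass


@dataclass
class SearchTermRow:
    # Hypothetical report row; these fields are assumptions, not Adspirer's schema.
    term: str
    spend: float
    attributed_sales: float


def acos(spend: float, sales: float) -> float:
    """Return spend / attributed sales, or infinity when there are no sales."""
    return spend / sales if sales > 0 else float("inf")


def roas(spend: float, sales: float) -> float:
    """Return attributed sales / spend, or 0.0 when nothing was spent."""
    return sales / spend if spend > 0 else 0.0


def wasted_terms(rows, target_acos=0.35, min_spend=10.0):
    """Return rows above the ACoS target, highest spend first.

    Both default thresholds are hypothetical.
    """
    flagged = [
        row for row in rows
        if row.spend >= min_spend
        and acos(row.spend, row.attributed_sales) > target_acos
    ]
    return sorted(flagged, key=lambda row: row.spend, reverse=True)


# Made-up sample data, for illustration only.
rows = [
    SearchTermRow("steel water bottle", 50.0, 250.0),  # ACoS 20%, ROAS 5.0
    SearchTermRow("cheap bottle", 40.0, 80.0),         # ACoS 50%, ROAS 2.0
    SearchTermRow("bottle brush", 25.0, 0.0),          # spend with no sales
    SearchTermRow("kids bottle", 4.0, 0.0),            # below the minimum spend
]

print([row.term for row in wasted_terms(rows)])
# prints ['cheap bottle', 'bottle brush']
```

The minimum-spend filter keeps a term with very little spend from being flagged before it has had a fair chance to convert.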

Other plugins

Frontend Design

Frontend design skill for UI/UX implementation.

Superpowers

Core skills library for Claude Code: TDD, debugging, collaboration patterns, and proven techniques.

Code Review

Automated code review for pull requests, performed by multiple specialized agents with confidence-based scoring.

Context7

Upstash Context7 MCP server for up-to-date documentation lookup. Connects to Context7's hosted remote MCP server (https://mcp.context7.com/mcp) to pull version-specific documentation and code examples directly from source repositories into your LLM context. No local Node.js or npx is required. Authenticate with Context7 when prompted.

Code Simplifier

Agent that simplifies and refines code for clarity, consistency, and maintainability while preserving functionality.

Playwright

Browser automation and end-to-end testing MCP server by Microsoft. Lets Claude interact with web pages, take screenshots, fill forms, click elements, and run automated browser tests.