Adspirer Retail Media Ads

Retail media agent for Amazon Ads and Walmart Connect, covering Sponsored Products, Sponsored Brands and Sponsored Display. Plans, launches, and optimizes your retail advertising campaigns with your approval.

Adspirer Retail Media Ads is your retail media agent for Amazon Advertising and Walmart Connect: an AI performance marketer for retail advertising that works like a member of your team. It has full read and write access to your campaigns, and it plans, launches, and optimizes them on Amazon Ads and Walmart Connect with your approval on every spend-affecting change.

Create campaigns through conversation, not dashboards. Turn an objective like "grow units sold while holding ACoS under 20%" into well-structured Sponsored Products, Sponsored Brands and Sponsored Display campaigns — then keep optimizing with your sign-off. Adspirer handles keyword research and match types, harvests converting search terms from the search term report, prunes the negative keywords and ASINs draining budget, builds product and category targeting, manages bids, placement multipliers and dayparting, paces spend across the day, shifts budget toward what's converting, writes and refreshes ad copy and headlines, and flags anything that needs a human call.
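
To make harvesting and negatives concrete, here is a minimal sketch of a simple threshold rule against a 20% ACoS target. It is not Adspirer's logic: the SearchTermRow fields, the triage function, the order and click thresholds, and the sample rows are all hypothetical.

```python
from dataclasses import dataclass


@dataclass
class SearchTermRow:
    """Hypothetical shape of one search term report row."""
    term: str
    clicks: int
    orders: int
    spend: float
    sales: float


def triage(row, target_acos=0.20, min_orders=2, min_clicks=15):
    """Suggest an action for one term. min_orders and min_clicks are assumed values."""
    # Harvest: enough orders, and ACoS (spend / sales) at or under target.
    if row.orders >= min_orders and row.sales > 0 and row.spend / row.sales <= target_acos:
        return "harvest"
    # Negate: plenty of paid clicks and no orders at all.
    if row.orders == 0 and row.clicks >= min_clicks:
        return "negate"
    # Anything else needs more data or a human call.
    return "watch"


# Made-up rows for illustration only.
rows = [
    SearchTermRow("steel water bottle", 40, 5, 18.0, 125.0),
    SearchTermRow("free bottle", 22, 0, 11.0, 0.0),
    SearchTermRow("kids bottle", 30, 2, 20.0, 50.0),
]
suggestions = {row.term: triage(row) for row in rows}
print(suggestions)
```

The click threshold keeps a term from being negated before it has had a fair chance to convert. The function only returns suggestions, which leaves room for sign-off before anything changes.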

Walmart Connect campaigns run the same way: Sponsored Products across Walmart Marketplace, with item-level targeting, keyword and bid management, and the same budget pacing and wasted-spend controls.

Analytics cover ACoS, TACoS, ROAS, CPC, CTR, conversion rate, impression share and spend. Wasted-spend audits and search-term reporting show where every dollar went, and placement-level reporting shows where you're winning and losing impression share.
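
For reference, a small sketch of how most of these metrics are commonly defined. The function name, its parameters, and the sample figures are hypothetical, and the marketplaces' attribution windows determine what counts as ad sales. Impression share is left out because it depends on the total available impressions, which only the marketplace can report.

```python
def ad_metrics(spend, ad_sales, total_sales, impressions, clicks, orders):
    """Hypothetical helper using the common definitions of each ratio."""

    def ratio(numerator, denominator):
        # Return None rather than dividing by zero (e.g. no clicks yet).
        return numerator / denominator if denominator else None

    return {
        "acos": ratio(spend, ad_sales),      # ad spend per dollar of ad-attributed sales
        "tacos": ratio(spend, total_sales),  # ad spend per dollar of all sales, organic included
        "roas": ratio(ad_sales, spend),      # the inverse of ACoS
        "cpc": ratio(spend, clicks),         # cost per click
        "ctr": ratio(clicks, impressions),   # click-through rate
        "cvr": ratio(orders, clicks),        # conversion rate
    }


# Made-up figures for illustration only.
metrics = ad_metrics(spend=200, ad_sales=1000, total_sales=2500,
                     impressions=50000, clicks=250, orders=25)
print(metrics)
```

With these figures ACoS is 20% and ROAS is 5, which are two views of the same ratio. TACoS is lower, at 8%, because it also counts organic sales.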

Built for agencies and brands alike: multi-account and multi-marketplace management, client reporting across your whole book, and switching between brands and accounts in conversation.

You set the strategy and approve the moves. New campaigns start paused, so nothing goes live without you.
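
One way to picture the paused-by-default, approval-first pattern is the sketch that follows. The Campaign fields, the state names, and apply_change are hypothetical and do not reflect the plugin's tools or the marketplaces' APIs.

```python
from dataclasses import dataclass, replace


@dataclass(frozen=True)
class Campaign:
    """Hypothetical campaign record."""
    name: str
    daily_budget: float
    state: str = "paused"  # new campaigns start paused


def apply_change(campaign, change, approved):
    """Hypothetical gate: return an updated copy only when the change is approved."""
    if not approved:
        return campaign  # unapproved changes leave the campaign as it was
    return replace(campaign, **change)


draft = Campaign(name="example-campaign", daily_budget=50.0)
pending = apply_change(draft, {"state": "enabled"}, approved=False)
live = apply_change(draft, {"state": "enabled"}, approved=True)
print(pending.state, live.state)  # prints: paused enabled
```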

Tools

  • activate_ad_accounts
  • amazon_ads_read
  • amazon_ads_write
  • get_connections_status
  • get_tool_schema
  • get_usage_status
  • walmart_ads_read
  • walmart_ads_write

Only use plugins from developers you trust. Anthropic does not control which tools developers make available and cannot verify that they will work as intended or that they won’t change.
