Adspirer Search Ads

Run Google Ads and Microsoft Advertising (Bing Ads) search campaigns from Claude through Adspirer's hosted Search Ads MCP server. Research Google keywords with live CPC and search volume, review search terms and add negative keywords, find wasted spend, check impression share and Quality Score, and manage bids, budgets and responsive search ad copy across Search, Shopping and Performance Max. It can also read Google Analytics 4, Search Console and Tag Manager when you connect them, and audit…

  • Developer tier: Verified (verified plugins come from developers whose identity Anthropic has verified)
  • Made by: Adspirer
  • Categories: Marketing, APIs, Websites

What’s included

  • adspirer-search-agent: Coordinate Google and Microsoft paid-search tasks, preserve brand context, and route work to focused Adspirer skills, with approval before any change.
  • adspirer-search-campaigns: Plan Google Ads or Microsoft Advertising campaigns from research and, once you approve, create them in a paused state.
  • adspirer-search-competitors: Research public competitor ads and messaging for user-supplied domains through Adspirer Search Ads.
  • adspirer-search-creative: Write and refresh Google and Microsoft search-ad copy using brand evidence, supported formats, and approval-controlled updates.
  • adspirer-search-docs: Answer questions about Adspirer itself, including pricing, plans, quota and tool-call limits, what Adspirer can do, connecting an ad account, supported platforms and AI clients, security, and troubleshooting.
  • adspirer-search-google-ads: Create and manage Google Ads campaigns through Adspirer (Search, Performance Max, Demand Gen, YouTube, and Display). Use for Google Ads keywords, search terms, Quality Score, bid strategies, sitelinks…

  • /performance-review: Read-only scorecard for your Google Ads and Microsoft Advertising campaigns, compared with the previous period, with the top problems and next actions.
  • /setup: Connect Google Ads and Microsoft Advertising to Adspirer, choose the accounts to work on, and get a first look at what is running.
  • /status: Show which Google Ads and Microsoft Advertising accounts are connected and active on Adspirer Search Ads, and how much of your plan's usage is left.
  • /wasted-spend: Find Google Ads and Microsoft Advertising spend that is not converting, such as search terms, keywords and campaigns, and propose fixes that are applied only after you approve.

  • adspirer-search-advertising-agent: Research paid-search opportunities and competitor ads, plan Google and Microsoft campaigns, and analyze connected search advertising with explicit approval for changes. Use for multi-step search adver…
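
The idea behind /wasted-spend (find spend that is not converting, propose a fix, apply it only after approval) can be illustrated with a minimal sketch for search terms. It is not Adspirer's code or API: the SearchTerm record, both function names, the 50.0 cost threshold, the "zero conversions" rule and the sample rows are all hypothetical.

```python
from dataclasses import dataclass
from typing import Callable


@dataclass(frozen=True)
class SearchTerm:
    """Hypothetical row from a search terms report."""
    text: str
    cost: float
    conversions: int


def find_wasted_spend(terms: list[SearchTerm], min_cost: float = 50.0) -> list[SearchTerm]:
    """Return terms with no conversions and cost >= min_cost, most expensive first."""
    # Assumption: "wasted" means zero conversions at or above an arbitrary cost threshold.
    wasted = [t for t in terms if t.conversions == 0 and t.cost >= min_cost]
    return sorted(wasted, key=lambda t: t.cost, reverse=True)


def approved_negatives(
    candidates: list[SearchTerm], approve: Callable[[SearchTerm], bool]
) -> list[str]:
    """Keep only the proposed negative keywords that the user approves."""
    return [t.text for t in candidates if approve(t)]


# Made-up sample rows, for illustration only.
report = [
    SearchTerm("running shoes", 420.0, 12),     # converts, so it is not flagged
    SearchTerm("shoe repair", 60.0, 0),         # flagged
    SearchTerm("free running shoes", 95.0, 0),  # flagged
    SearchTerm("shoe laces", 8.0, 0),           # below the cost threshold
]

candidates = find_wasted_spend(report)
# Stand-in for the user's decision: reject "shoe repair", accept the rest.
negatives = approved_negatives(candidates, approve=lambda t: t.text != "shoe repair")
print(negatives)  # ['free running shoes']
```

Keeping detection separate from approval means the first step is read-only, and a proposal the user rejects never reaches the list of changes.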