Adspirer Search Ads

PPC and paid search agent for Google Ads and Microsoft Advertising (Bing Ads). Researches competitor ads, then plans, launches, and autonomously runs your search advertising campaigns.

Adspirer Search Ads is your pay-per-click (PPC) and paid search agent: an AI performance marketer for search engine marketing (SEM) that works like a member of your team. It researches competitor ads, then plans, launches, and autonomously runs search advertising campaigns across Google Ads and Microsoft Advertising (Bing Ads).

Create campaigns through conversation, not dashboards. Turn an objective like "more demos under a $50 cost-per-lead" into well-structured search campaigns — then keep working after launch. Adspirer handles keyword research and match types, harvests high-intent search terms, prunes the negative keywords draining budget, manages bids and bid strategies, paces spend so budgets land where you want them, shifts money toward what's converting, writes and refreshes responsive search ad copy, audits conversion tracking, and flags anything that needs a human call.
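
To make term harvesting, negative keywords, and pacing concrete, here is a minimal sketch built around the $50 cost-per-lead target. It is not Adspirer's logic or API. The `SearchTerm` record, the function names, the "twice the target with no leads" rule, the even pacing rule, and the sample numbers are all hypothetical assumptions for illustration.

```python
from dataclasses import dataclass


@dataclass(frozen=True)
class SearchTerm:
    """Hypothetical row from a search terms report."""
    query: str
    cost: float  # spend on this query, in dollars
    leads: int   # leads attributed to this query


def harvest_candidates(terms, target_cpl):
    """Return queries whose cost per lead is under the target (assumed rule)."""
    return [t.query for t in terms if t.leads > 0 and t.cost / t.leads < target_cpl]


def negative_candidates(terms, target_cpl, multiple=2.0):
    """Return queries with no leads that spent at least multiple * target_cpl.

    The multiple of 2.0 is an assumption; costliest queries come first.
    """
    threshold = multiple * target_cpl
    flagged = [t for t in terms if t.leads == 0 and t.cost >= threshold]
    return [t.query for t in sorted(flagged, key=lambda t: t.cost, reverse=True)]


def daily_budget(period_budget, spent, days_left):
    """Spread the unspent budget evenly over the remaining days (assumed rule)."""
    if days_left <= 0:
        raise ValueError("days_left must be positive")
    return max(period_budget - spent, 0.0) / days_left


# Made-up sample data, for illustration only.
terms = [
    SearchTerm("book crm demo", 180.0, 4),      # $45 per lead: under target
    SearchTerm("free crm template", 120.0, 0),  # over $100 with no leads
    SearchTerm("crm jobs", 30.0, 0),            # too little spend to judge yet
]

print(harvest_candidates(terms, 50.0))   # ['book crm demo']
print(negative_candidates(terms, 50.0))  # ['free crm template']
print(daily_budget(3000.0, 1800.0, 10))  # 120.0
```

The spend threshold keeps a query from being blocked after only a few clicks, before it has had a fair chance to convert.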

Covers Search, Shopping, and Performance Max campaigns on Google Ads, plus search and shopping campaigns on Microsoft Advertising. Includes wasted-spend audits; return on ad spend (ROAS), cost per acquisition (CPA), and cost per click (CPC) reporting; and Quality Score diagnostics. Manages multiple brands and client accounts, and is built for in-house teams and PPC agencies.
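
For reference, ROAS, CPA, and CPC are simple ratios under their usual definitions: conversion value over cost, cost over conversions, and cost over clicks. A minimal sketch follows, including a roll-up across accounts. The `Stats` record, the function names, and the sample figures are hypothetical and do not describe Adspirer's report format.

```python
from dataclasses import dataclass


@dataclass(frozen=True)
class Stats:
    """Hypothetical totals for one account over a reporting period."""
    cost: float
    clicks: int
    conversions: float
    conversion_value: float


def ratio(numerator, denominator):
    """Divide, returning None when the metric is undefined (zero denominator)."""
    return numerator / denominator if denominator else None


def metrics(s):
    """Compute ROAS, CPA, and CPC from raw totals."""
    return {
        "roas": ratio(s.conversion_value, s.cost),
        "cpa": ratio(s.cost, s.conversions),
        "cpc": ratio(s.cost, s.clicks),
    }


def roll_up(accounts):
    """Sum raw totals across accounts (assumes they share one currency)."""
    return Stats(
        cost=sum(a.cost for a in accounts),
        clicks=sum(a.clicks for a in accounts),
        conversions=sum(a.conversions for a in accounts),
        conversion_value=sum(a.conversion_value for a in accounts),
    )


# Made-up sample data, for illustration only.
brand_a = Stats(cost=500.0, clicks=250, conversions=10, conversion_value=2000.0)
brand_b = Stats(cost=100.0, clicks=50, conversions=0, conversion_value=0.0)

print(metrics(brand_a))  # {'roas': 4.0, 'cpa': 50.0, 'cpc': 2.0}
print(metrics(brand_b))  # {'roas': 0.0, 'cpa': None, 'cpc': 2.0}
print(metrics(roll_up([brand_a, brand_b]))["cpa"])  # 60.0
```

The roll-up sums raw totals before dividing. Averaging the per-account ratios instead would weight a small account the same as a large one, and it breaks down when an account has no conversions.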

You set the strategy and approve the moves. New campaigns start paused, so none goes live without your approval.
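
The paused-by-default pattern can be sketched as a small approval gate. This is one possible way to model it, not Adspirer's implementation: the `Campaign` class, the status values, and the `enable` helper are hypothetical.

```python
from dataclasses import dataclass
from enum import Enum
from typing import Optional


class Status(Enum):
    """Hypothetical campaign states."""
    PAUSED = "paused"
    ENABLED = "enabled"


@dataclass
class Campaign:
    """Hypothetical campaign record; new campaigns default to paused."""
    name: str
    status: Status = Status.PAUSED
    approved_by: Optional[str] = None


def enable(campaign, approver):
    """Hypothetical gate: enable a campaign only when an approver is named."""
    if not approver:
        raise PermissionError("an approver is required to enable a campaign")
    campaign.approved_by = approver  # record who signed off
    campaign.status = Status.ENABLED


draft = Campaign("demo-requests")  # hypothetical campaign name
print(draft.status.value)  # paused
enable(draft, approver="account-owner")
print(draft.status.value)  # enabled
```

Making paused the default means a skipped step leaves a campaign idle rather than spending money.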

Tools

  • activate_ad_accounts
  • audit_conversion_tracking
  • bing_ads_read
  • bing_ads_write
  • competitor_ads_research
  • get_campaign_performance
  • get_connections_status
  • get_tool_schema
  • get_usage_status
  • google_ads_read
  • google_ads_write
  • google_analytics
  • google_search_console
  • google_tag_manager
  • start_here

Only use plugins from developers you trust. Anthropic does not control which tools developers make available and cannot verify that they will work as intended or that they won’t change.
