Adspirer Social Ads

Run Meta Ads (Facebook and Instagram) and TikTok Ads from Claude through Adspirer's hosted Social Ads MCP server. Report on spend, ROAS, CPA and CTR, catch creative fatigue, analyze audiences and placements, find wasted spend, research competitor ads, read lead-form submissions, and build image, video, carousel and Advantage+ catalog campaigns on Meta and video campaigns on TikTok. New campaigns are created paused, and every spend change needs your approval.

  • Developer tier: Verified (verified plugins come from developers whose identity Anthropic has verified)
  • Made by: Adspirer
  • Categories: Marketing, APIs, Finances

What’s included

  • adspirer-paid-social: Plan and coordinate Meta and TikTok advertising through Adspirer. Use for paid-social strategy, campaign planning, or tasks spanning reporting, creative, and optimization.
  • adspirer-social-ad-creative: Write and refresh Meta and TikTok ad creative through Adspirer. Use for ad copy, creative concepts, fatigue analysis, and proposed tests based on brand and performance evidence.
  • adspirer-social-ads-optimization: Find wasted Meta and TikTok spend and improve budget pacing through Adspirer. Use for paid-social optimization recommendations and user-approved changes.
  • adspirer-social-ads-performance: Analyze Meta and TikTok campaign performance through Adspirer. Use for read-only spend, CPA, ROAS, CTR, pacing, and period comparisons with attribution and tracking checks.
  • adspirer-social-ads-tools: Discover and call Meta and TikTok advertising tools through the Adspirer Social Ads connection. Use before tool calls to check schemas, choose read or write operations, and handle errors.
  • adspirer-social-campaign-launch: Plan and create Meta and TikTok campaigns through Adspirer. Use for new paid-social campaign builds with approved budgets, targeting, creative, paused creation, and readback.
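
The launch pattern named in the last skill (approval, paused creation, then readback) can be sketched as below. This is a minimal illustration, not Adspirer's implementation or API: `Campaign`, `FakeAdAccount`, `launch`, the `approve` callback, the status strings, and the sample values are all hypothetical.

```python
from dataclasses import dataclass, replace
from typing import Callable, Optional


@dataclass(frozen=True)
class Campaign:
    # Hypothetical fields, not Adspirer's schema.
    name: str
    daily_budget: float
    status: str = "PAUSED"


class FakeAdAccount:
    """Hypothetical in-memory stand-in for a connected ad account."""

    def __init__(self) -> None:
        self._campaigns: dict[int, Campaign] = {}

    def create(self, campaign: Campaign) -> int:
        campaign_id = len(self._campaigns) + 1
        self._campaigns[campaign_id] = campaign
        return campaign_id

    def read(self, campaign_id: int) -> Campaign:
        return self._campaigns[campaign_id]


def launch(
    account: FakeAdAccount,
    plan: Campaign,
    approve: Callable[[Campaign], bool],
) -> Optional[int]:
    """Create a paused campaign only if approved, then verify it."""
    # Force the paused state regardless of what the plan asked for.
    intended = replace(plan, status="PAUSED")
    if not approve(intended):
        return None  # Nothing is written without approval.
    campaign_id = account.create(intended)
    # Readback: confirm the stored campaign matches what was approved.
    if account.read(campaign_id) != intended:
        raise RuntimeError("readback does not match the approved plan")
    return campaign_id


account = FakeAdAccount()
plan = Campaign("Spring video test", daily_budget=50.0, status="ACTIVE")
# The lambda stands in for a human approving the budget (an assumption).
new_id = launch(account, plan, approve=lambda c: c.daily_budget <= 100)
print(account.read(new_id).status)  # PAUSED
```

Approving the exact object that gets written, then reading it back, means a mismatch is caught while the campaign is still paused and not spending.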

  • /performance-review: Read-only scorecard for your Meta (Facebook and Instagram) and TikTok campaigns, compared with the previous period, with the top problems and next actions.
  • /setup: Connect Meta Ads (Facebook and Instagram) and TikTok Ads to Adspirer, choose the accounts to work on, and get a first look at what is running.
  • /status: Show which Meta and TikTok ad accounts are connected and active on Adspirer Social Ads, and how much of your plan's usage is left.
  • /wasted-spend: Find Meta and TikTok ad spend that is not converting, such as campaigns, ad sets, placements and tired creatives, and propose fixes that are applied only after you approve.
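
As a rough picture of the arithmetic behind a period-over-period scorecard and a wasted-spend check, here is a minimal sketch using the common definitions of ROAS, CPA and CTR. It is not how Adspirer computes these reports: `Totals`, the helper functions, the "spend above a threshold with zero conversions" rule, and all sample numbers are assumptions made up for illustration.

```python
from dataclasses import dataclass
from typing import Optional


@dataclass(frozen=True)
class Totals:
    # Hypothetical per-period totals for one campaign, ad set or placement.
    spend: float
    revenue: float
    conversions: int
    clicks: int
    impressions: int


def ratio(numerator: float, denominator: float) -> Optional[float]:
    """Divide, returning None when the denominator is zero."""
    return numerator / denominator if denominator else None


def scorecard(t: Totals) -> dict[str, Optional[float]]:
    return {
        "ROAS": ratio(t.revenue, t.spend),      # revenue per unit of spend
        "CPA": ratio(t.spend, t.conversions),   # spend per conversion
        "CTR": ratio(t.clicks, t.impressions),  # clicks per impression
    }


def compare(current: Totals, previous: Totals) -> dict[str, Optional[float]]:
    """Relative change of each metric versus the previous period."""
    now, before = scorecard(current), scorecard(previous)
    return {
        name: None
        if now[name] is None or before[name] is None
        else ratio(now[name] - before[name], before[name])
        for name in now
    }


def wasted(rows: dict[str, Totals], min_spend: float) -> list[str]:
    """Assumed rule: flag rows that spent min_spend or more with no conversions."""
    flagged = [n for n, t in rows.items() if t.spend >= min_spend and t.conversions == 0]
    # Largest spend first, so the biggest leak is reviewed first.
    return sorted(flagged, key=lambda n: rows[n].spend, reverse=True)


# Made-up sample numbers.
previous = Totals(spend=1000, revenue=2000, conversions=40, clicks=500, impressions=50000)
current = Totals(spend=1000, revenue=2500, conversions=50, clicks=600, impressions=50000)
for metric, change in compare(current, previous).items():
    print(metric, "n/a" if change is None else f"{change:+.0%}")
# ROAS +25%
# CPA -20%
# CTR +20%
```

A falling CPA is an improvement, while ROAS and CTR improve as they rise, so the sign of each change has to be read per metric.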

  • adspirer-social-advertising-agent: Coordinate Meta and TikTok campaign analysis, creative research, planning, and approved paused builds using the Adspirer Social Ads skills. Use for multi-step paid-social work, such as a full account…

Small Business

Pre-built small business workflows to help you run and grow your business. Supports most of the tools you already use. You approve every step that touches money or customers. Install it, then ask Claude to help you get onboarded.

Metricool Social Media Management

Schedule posts, and analyze and manage social media, with AI.

Windsor.ai

Report on Instagram, Meta Ads, Google Ads, Google Analytics, Google Search Console, Google Business Profile, YouTube, TikTok, LinkedIn & 350+ sources, and manage ads and posts.

Windsor.ai for Social Media

Analyze and post organic social content across Instagram, Facebook, TikTok, YouTube, LinkedIn, Threads and Google Business Profile. Reply to comments and reviews, update videos and listings.

Stripe

Payment processing and financial infrastructure tools

Windsor.ai Ads and Marketing Data

Analyze Instagram, Meta Ads (Facebook Ads), Google Ads, Google Analytics 4, YouTube, Search Console, TikTok, Google Business Profile and Facebook Pages in Claude, Cowork and Claude Code through Windsor.ai, along with LinkedIn, Shopify, Google Merchant Center, Amazon, Threads, Microsoft Ads, GoHighLevel, HubSpot, Salesforce, Stripe and the rest of Windsor.ai's 350+ sources, and make changes on many of them. Report on campaigns, keywords, search terms, quality score, impression share, ROAS and