Adspirer Social Ads

Paid social agent for Meta Ads (Facebook & Instagram) and TikTok Ads that researches competitor ads, then plans, launches (paused) and autonomously runs your social advertising campaigns.

Adspirer Social Ads is your paid social advertising agent: an AI performance marketer for Meta Ads (Facebook and Instagram) and TikTok Ads that works like a member of your team. It plans campaigns, launches them in a paused state and runs them autonomously, with full read and write access to your campaigns.

Create campaigns through conversation, not dashboards. Adspirer turns an objective like "more purchases under a $30 CPA" (cost per acquisition) into well-structured campaigns, ad sets and ads, then keeps working after launch. It builds and refines audience targeting with lookalike audiences, custom audiences and retargeting. It tests ad creative, catches creative fatigue before it costs you, and writes and refreshes ad copy and primary text. It also manages bids and bid strategies, paces spend so budgets land where you want them, shifts money toward what's converting, and flags anything that needs a human call.
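
To make pacing and budget shifting concrete, here is a minimal sketch of one way the idea could work against a $30 CPA target. It is not Adspirer's actual logic: the even-pacing rule, the purchases-per-dollar weighting, the names (AdSet, daily_budget, allocate) and all figures other than the $30 target are hypothetical.

```python
from dataclasses import dataclass


@dataclass
class AdSet:
    # Hypothetical record of one ad set's results so far.
    name: str
    spend: float
    purchases: int


def daily_budget(total: float, spent: float, days_left: int) -> float:
    # Assumed even pacing: spread the remaining budget over the remaining days.
    return max(total - spent, 0.0) / days_left


def allocate(budget: float, ad_sets: list, target_cpa: float):
    # Ad sets with at least one purchase and a CPA at or under target get budget.
    winners = [a for a in ad_sets
               if a.purchases > 0 and a.spend / a.purchases <= target_cpa]
    # Everything else is flagged for a human decision instead of funded.
    flagged = [a.name for a in ad_sets if a not in winners]
    # Assumed weighting: purchases per dollar, so cheaper conversions get more.
    weights = {a.name: a.purchases / a.spend for a in winners}
    total_weight = sum(weights.values())
    plan = {name: round(budget * w / total_weight, 2)
            for name, w in weights.items()}
    return plan, flagged


# Illustrative figures only.
ad_sets = [
    AdSet("lookalike", 600.0, 30),    # CPA $20
    AdSet("retargeting", 500.0, 20),  # CPA $25
    AdSet("broad", 700.0, 14),        # CPA $50
]
today = daily_budget(total=3000.0, spent=1800.0, days_left=12)
plan, flagged = allocate(today, ad_sets, target_cpa=30.0)
print(today)    # 100.0
print(plan)     # {'lookalike': 55.56, 'retargeting': 44.44}
print(flagged)  # ['broad']
```

In this sketch the ad set running above the target is surfaced for review, and the day's budget is split between the two that meet it.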

Competitor ad research is built in. Pull any brand's live Meta and TikTok ads from the public ad libraries, see which creatives and angles are running, and brief new concepts against them.

Deep analytics and funnel diagnostics. Get cross-platform reporting on ROAS, CPA, CPM, CPC, CTR, frequency and spend; conversion-funnel analysis from impression to purchase; and conversion-tracking audits across the Meta Pixel, Conversions API and TikTok Pixel, so you know the numbers are real before you act on them.
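
As a rough guide to how these metrics relate, the sketch below computes them from raw totals using their common definitions and then derives step-by-step funnel rates. The function names, the funnel stages and all figures are hypothetical, and each ad platform may count clicks or attribute conversions differently.

```python
def ratio(numerator, denominator):
    # Return None rather than dividing by zero when a stage has no events.
    return numerator / denominator if denominator else None


def ad_metrics(spend, impressions, reach, clicks, purchases, revenue):
    # Hypothetical helper using the common definition of each metric.
    return {
        "ROAS": ratio(revenue, spend),            # return on ad spend
        "CPA": ratio(spend, purchases),           # cost per acquisition
        "CPM": ratio(spend * 1000, impressions),  # cost per 1,000 impressions
        "CPC": ratio(spend, clicks),              # cost per click
        "CTR": ratio(clicks, impressions),        # click-through rate
        "frequency": ratio(impressions, reach),   # impressions per person reached
    }


def funnel_rates(stages):
    # Ratio of each stage's count to the count of the stage before it.
    return {f"{a}->{b}": ratio(n_b, n_a)
            for (a, n_a), (b, n_b) in zip(stages, stages[1:])}


# Illustrative figures only; the stage names are assumptions.
metrics = ad_metrics(spend=500, impressions=100_000, reach=40_000,
                     clicks=1_000, purchases=20, revenue=1_500)
rates = funnel_rates([("impression", 100_000), ("click", 1_000),
                      ("add_to_cart", 100), ("purchase", 20)])
print(metrics["ROAS"], metrics["CPA"], metrics["CPM"])  # 3.0 25.0 5.0
print(rates["add_to_cart->purchase"])                   # 0.2
```

ROAS and CPA depend directly on tracked revenue and purchases, so a pixel that misses or double-counts purchases skews both even when spend is accurate.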

Built for agencies as well as in-house teams. Manage multiple brands and client ad accounts from one place, switch between accounts in conversation, and run PPC and paid media reporting across your whole book of clients.

You set the strategy and approve the moves. New campaigns start paused, so nothing goes live without you.

Tools

  • activate_ad_accounts
  • competitor_ads_research
  • get_connections_status
  • get_meta_campaign_performance
  • get_tool_schema
  • get_usage_status
  • meta_ads_read
  • meta_ads_write
  • tiktok_ads_read
  • tiktok_ads_write

Only use plugins from developers you trust. Anthropic does not control which tools developers make available and cannot verify that they will work as intended or that they won’t change.
