AdvisorWorld Reference Data

Compare sourced U.S. state tax reference data

Look up and compare sourced U.S. state income, estate, and inheritance tax reference data, with field-level citations and verification receipts. Estimate state income tax when the required inputs are substantiated, compare jurisdictions, and inspect dataset versions and coverage. Missing, uncited, unverified, pending-final, and not-applicable values remain distinct from one another and are never silently treated as zero. All seven tools are read-only and require no account or API key. They provide reference information, not tax or legal advice.
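
One way to picture the "never silently treated as zero" rule is to attach a status and a citation to every field, and to compute an estimate only when each input is substantiated. This is a minimal sketch, not the plugin's actual schema or code. Only the five status labels come from the description above. The VERIFIED status, the names Field, Unsubstantiated, require, and estimate_flat_tax, the single flat-rate formula, and all numbers and citations are hypothetical.

```python
from dataclasses import dataclass
from decimal import Decimal
from enum import Enum
from typing import Optional


class Status(Enum):
    VERIFIED = "verified"  # assumption: the only state usable in a calculation
    MISSING = "missing"
    UNCITED = "uncited"
    UNVERIFIED = "unverified"
    PENDING_FINAL = "pending-final"
    NOT_APPLICABLE = "not-applicable"


@dataclass(frozen=True)
class Field:
    """Hypothetical field: a value stored together with its status and citation."""
    status: Status
    value: Optional[Decimal] = None
    citation: Optional[str] = None


class Unsubstantiated(Exception):
    """Hypothetical error raised instead of defaulting an input to zero."""


def require(name: str, field: Field) -> Decimal:
    """Return the value only if it is verified, present, and cited."""
    if field.status is not Status.VERIFIED:
        raise Unsubstantiated(f"{name}: {field.status.value}")
    if field.value is None or not field.citation:
        raise Unsubstantiated(f"{name}: verified but lacks a value or citation")
    return field.value


def estimate_flat_tax(income: Decimal, deduction: Field, rate: Field) -> Decimal:
    """Assumption: one deduction and one flat rate, for illustration only."""
    taxable = max(income - require("deduction", deduction), Decimal("0"))
    return taxable * require("rate", rate)


# Made-up inputs; these do not describe any real state.
deduction = Field(Status.VERIFIED, Decimal("10000"), "example citation A")
rate = Field(Status.VERIFIED, Decimal("0.05"), "example citation B")
print(estimate_flat_tax(Decimal("50000"), deduction, rate))  # 2000.00

try:
    estimate_flat_tax(Decimal("50000"), deduction, Field(Status.PENDING_FINAL))
except Unsubstantiated as err:
    print(err)  # rate: pending-final
```

Under this design, a verified and cited rate of zero still produces an estimate of zero, while a missing or pending-final rate produces no estimate and reports why.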

Tools

  • compare_estate_tax
  • compare_states
  • compute_state_tax
  • dataset_info
  • estate_dataset_info
  • get_estate_tax_profile
  • get_state_tax_profile

Only use plugins from developers you trust. Anthropic does not control which tools developers make available and cannot verify that they will work as intended or that they won’t change.
