AdWhispr Ads

Research any brand's live Facebook and TikTok ads, find your real competitors, and launch campaigns on Google, TikTok, and Meta from chat.

AdWhispr gives Claude competitor ad intelligence and campaign execution.

Research: ingest any brand's entire public ad library from Meta and TikTok. Find verified competitors actually running ads in your niche right now, search ads semantically by concept ("social proof", "founder story"), pull a brand's TikTok ads with the proven winners first, and get real Google Keyword Planner data for any topic.

Briefs: generate a full competitive brief on any brand, covering its longevity curve, top hooks, longest-running winners, format mix, and a positioning verdict, with a downloadable PDF.

Execution: connect your own Meta, Google, or TikTok ad account once via OAuth, then launch complete campaigns from chat: Google Search, Performance Max, TikTok video, and Meta single-image or carousel ads from your own creative library. Every campaign is created paused, with a preview-and-confirm step, so nothing spends until you explicitly resume it. Read performance, adjust budgets, and pause or resume campaigns conversationally.
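
The launch safeguard amounts to two separate gates: every campaign is created paused with a preview-and-confirm step, and only an explicit resume lets it spend. Here is a minimal sketch of that flow. All names (Status, Campaign, launch, confirm, planned_daily_spend) are hypothetical and are not AdWhispr's actual tools or API.

```python
from dataclasses import dataclass
from enum import Enum
from typing import Callable, Optional


# All names in this sketch are hypothetical, not AdWhispr's API.
class Status(Enum):
    PAUSED = "paused"
    ACTIVE = "active"


@dataclass
class Campaign:
    name: str
    daily_budget: float
    status: Status = Status.PAUSED  # every campaign starts paused

    def resume(self) -> None:
        """Gate 2: the only call that allows spending."""
        self.status = Status.ACTIVE

    def pause(self) -> None:
        self.status = Status.PAUSED

    def planned_daily_spend(self) -> float:
        """Zero while paused, the daily budget while active."""
        return self.daily_budget if self.status is Status.ACTIVE else 0.0


def launch(
    name: str, daily_budget: float, confirm: Callable[[str], bool]
) -> Optional[Campaign]:
    """Gate 1: the preview-and-confirm step; the campaign is created paused."""
    preview = f"Create '{name}' at ${daily_budget:.2f}/day (paused)"
    if not confirm(preview):
        return None  # preview rejected
    return Campaign(name, daily_budget)


# Approve the preview automatically for this example.
campaign = launch("Store search", 20.0, confirm=lambda preview: True)
print(campaign.planned_daily_spend())  # 0.0 (created, but still paused)
campaign.resume()
print(campaign.planned_daily_spend())  # 20.0
```

Keeping the two gates separate means that approving a preview by mistake still leaves you with a paused campaign and no spend.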

Free tier included, no API keys to manage. Try: "Who has the best ads in my niche?" or "Launch a Google Search campaign for my store at $20/day."

Tools

  • add_brand
  • add_product
  • clear_my_brand
  • clone_tiktok_ad
  • compare_brands
  • connect_ad_account
  • find_competitors
  • generate_brief
  • get_account_performance
  • get_brand_ads
  • get_brand_stats
  • get_my_brand
  • launch_campaign
  • launch_cloned_ad
  • launch_meta_ad
  • launch_pmax_campaign
  • launch_search_campaign
  • launch_tiktok_campaign
  • list_ad_accounts
  • list_campaigns
  • list_my_creatives
  • list_my_products
  • pause_campaign
  • remove_product

Only use plugins from developers you trust. Anthropic does not control which tools developers make available and cannot verify that they will work as intended or that they won’t change.
