AdWhispr Ads & Marketing Agent

Launch, manage and optimize your own ad accounts from chat, and research any brand's ads. Use when the user wants to see how their campaigns are doing, find wasted spend, pause or resume a campaign, change a budget or targeting, or launch a new campaign, or when they ask who their competitors are and what ads are working. Connects the user's own Meta (Facebook and Instagram), Google, TikTok, X, ChatGPT Ads and LinkedIn accounts to show real spend, clicks and conversions, plus keyword-level diagnostics on Google Search.

What’s included

  • ads-manager: Manage and optimize the user's own ad accounts from chat: read what is spending and converting, find the leak, and make the one change that matters, with a preview before anything applies. Use when th…
  • agency-multi-account: Run several clients' ad accounts from one chat: see every connected account, review each client's performance in turn, and apply approved changes account by account without mixing them up. Use when th…
  • brand-vs-brand: Put two brands' ad strategies side by side: ad volume, longevity, format mix, and the angles each leans on. Use when the user names two competitors, asks how two brands compare, or wants to size thems…
  • budget-reallocation: Move ad budget from losers to winners with evidence and explicit approval. Use when the user asks where to shift budget, wants to scale what works, cut what does not, or change a campaign's daily budg…
  • campaign-review: Review, manage and optimize the user's own ad campaigns: real performance numbers, then the budget, pause, resume and targeting changes that follow. Use when the user asks how their campaigns are doin…
  • chatgpt-ads: Launch and manage ChatGPT ads (OpenAI Ads) from chat: chat-card ads with context-hint targeting inside ChatGPT. Use when the user wants to advertise on ChatGPT, run OpenAI ads, or asks whether ads ins…

Small Business

Pre-built small business workflows to help you run and grow your business. Supports most of the tools you already use. You approve every step that touches money or customers. Install it, then ask Claude to help you get onboarded.

Metricool Social Media Management

Schedule posts, and analyze and manage social media with AI.

Windsor.ai

Report on 350+ sources, including Instagram, Meta Ads, Google Ads, Google Analytics, Google Search Console, Google Business Profile, YouTube, TikTok and LinkedIn, and manage ads and posts.

Windsor.ai for Social Media

Analyze and post organic social content across Instagram, Facebook, TikTok, YouTube, LinkedIn, Threads and Google Business Profile. Reply to comments and reviews, and update videos and listings.

Stripe

Payment processing and financial infrastructure tools.

Windsor.ai Ads and Marketing Data

Analyze Instagram, Meta Ads (Facebook Ads), Google Ads, Google Analytics 4, YouTube, Search Console, TikTok, Google Business Profile and Facebook Pages in Claude, Cowork and Claude Code through Windsor.ai. It also covers LinkedIn, Shopify, Google Merchant Center, Amazon, Threads, Microsoft Ads, GoHighLevel, HubSpot, Salesforce, Stripe and the rest of Windsor.ai's 350+ sources, and lets you make changes on many of them. Report on campaigns, keywords, search terms, quality score, impression share, ROAS and…