AEO & AI Overview Optimizer - Automations.app

16 evidence-based Agent Skills for answer engine optimization (AEO) and Google AI Overviews, covering visibility diagnosis, answer-first content, original proof, attribution, inclusion and preview controls, Search Console AI reporting, query groups, analytics and editorial experiments. The skills are written guidance only; they include no built-in network client or telemetry.

What’s included

  • aio-aggregation-reconciliation: Reconcile mismatched Search Console generative AI chart, page, country, device and date totals with explicit canonical, aggregation, row-limit and date scope.
  • aio-answer-first-rewrite: Rewrite a limited supplied page section so readers can understand the direct answer, evidence, exceptions and next steps without sacrificing nuance or making AI-only ranking promises.
  • aio-attribution-verification: Audit whether a captured AI Overview or AI Mode statement is actually supported by linked evidence, preserving distinctions between citation, mention, omission and inaccurate attribution.
  • aio-diagnosis-triage: Prioritize a specific AEO or Google AI Overview visibility problem as an eligibility, relevance, accuracy, measurement, or business-outcome investigation instead of guessing ranking fixes.
  • aio-inclusion-control-review: Map a site's intended participation in Google Search generative AI features to property-level inclusion evidence, inheritance, risks and a reversible owner-reviewed decision.
  • aio-insights-query-opportunity: Prioritize editorial opportunities using supplied Search Console Insights generative AI query groups, impression-share buckets and business relevance without inventing exact search volumes or internal…
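
The skills are written guidance rather than code, but the kind of check that aio-aggregation-reconciliation describes can be sketched briefly. The example compares a chart total with the summed rows of one exported table and lists which scope differences (date, aggregation, canonical handling, row limit) could account for the gap. It is a minimal sketch, not the skill's own method: the names Scope, Export and reconcile, their fields, and all sample numbers are hypothetical.

```python
from dataclasses import dataclass
from typing import List, Optional, Tuple


@dataclass(frozen=True)
class Scope:
    """Hypothetical record of the scope a total was computed under."""
    start: str            # first date included, e.g. "2025-01-01"
    end: str              # last date included
    aggregation: str      # assumed labels: "property" or "page"
    canonical_urls: bool  # True if rows are keyed by canonical URL


@dataclass(frozen=True)
class Export:
    """Hypothetical table export (by page, country, device or date)."""
    scope: Scope
    rows: Tuple[int, ...]            # one count per exported row
    row_limit: Optional[int] = None  # None means no known cap


def reconcile(chart_total: int, chart: Scope, export: Export) -> Tuple[int, List[str]]:
    """Return (chart total minus row sum, candidate causes of the gap)."""
    gap = chart_total - sum(export.rows)
    if gap == 0:
        return gap, []

    causes = []
    if (chart.start, chart.end) != (export.scope.start, export.scope.end):
        causes.append("date scope differs")
    if chart.aggregation != export.scope.aggregation:
        causes.append("aggregation differs")
    if chart.canonical_urls != export.scope.canonical_urls:
        causes.append("canonical handling differs")
    # Reaching the cap suggests that some rows may have been cut off.
    if export.row_limit is not None and len(export.rows) >= export.row_limit:
        causes.append("row limit reached")
    # No scope difference found: say so instead of guessing a reason.
    return gap, causes or ["unexplained"]


# Made-up sample values, for illustration only.
chart_scope = Scope("2025-01-01", "2025-01-28", "property", True)
page_export = Export(Scope("2025-01-01", "2025-01-28", "page", True), (60, 50, 10), row_limit=3)
print(reconcile(100, chart_scope, page_export))
# (-20, ['aggregation differs', 'row limit reached'])
```

The function reports candidate causes rather than a single verdict, because several scope differences can apply at once and partly offset each other.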