AEO Skills: AI Visibility Audit and Reports

An answer engine optimization (AEO) audit for your own website. See whether ChatGPT, Claude, Perplexity, Gemini and Google AI Overviews can reach and read your pages, whether they cite your site or name your brand, and what to improve for your readers. Includes a page audit, a robots.txt check for AI crawlers, a citation tracker, and daily and weekly AI visibility reports. Built for AEO, generative engine optimization (GEO) and AI SEO. It reports and advises; it does not write or publish content. No API
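
Citing your site and naming your brand are two different signals. Here is a minimal sketch of how they could be told apart, assuming you already have an AI answer as text plus the list of URLs it cites. The function classify_answer, the brand "Acme" and the example domains are hypothetical, and this is not the plugin's own code.

```python
import re
from urllib.parse import urlparse


def classify_answer(answer_text, cited_urls, domain, brand):
    """Hypothetical helper: report citation, brand mention and other cited hosts."""
    domain = domain.lower()
    # urlparse lowercases hostnames; URLs without a host are skipped.
    hosts = {urlparse(url).hostname for url in cited_urls} - {None}
    # Assumption: subdomains such as www. or docs. count as your own site.
    own = {h for h in hosts if h == domain or h.endswith("." + domain)}
    # Whole-word, case-insensitive match, so "Acme" does not match "Acmeville".
    pattern = rf"(?<!\w){re.escape(brand)}(?!\w)"
    return {
        "cited": bool(own),
        "mentioned": re.search(pattern, answer_text, re.IGNORECASE) is not None,
        "cited_instead": sorted(hosts - own),
    }


# Hypothetical answer: the brand is named, but the link goes to another site.
result = classify_answer(
    "Acme is one option for small teams.",
    ["https://reviews.example.org/best-tools"],
    domain="example.com",
    brand="Acme",
)
print(result)
```

Keeping the two flags separate matters because an answer can name a brand while sending the reader to someone else's page.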

  • Developer tier: Verified (verified plugins come from developers whose identity Anthropic has verified)
  • Made by: Atlan
  • Categories: Marketing, APIs, Websites

What’s included

  • aeo-audit: Audits one page of your own site: can AI search reach and read it, does it answer its question, and what to improve. Use when the user asks for an AEO, GEO or AI SEO audit, "how do I show up in AI ans…
  • ai-citation-tracker: Tracks whether ChatGPT, Claude, Perplexity, Gemini and AI Overviews cite your site or name your brand, and who they cite instead. Use when the user asks "are my pages cited in AI search" or "does Chat…
  • ai-crawler-check: Checks which AI crawlers, such as GPTBot, ClaudeBot and PerplexityBot, your robots.txt allows, and gives the lines to change. Use when the user asks if AI can see or crawl their pages, how to allow or…
  • ai-visibility-setup: Sets up AI visibility tracking: a watchlist of pages and questions, optional Search Console or GA4 data, reminders and a schedule. Use when the user wants to monitor AI search, add search data, schedu…
  • daily-ai-visibility-report: Rechecks your watched pages for blocked AI crawlers, noindex tags and weak answers, says what changed and names one thing to improve. Use when the user asks for a daily AEO or AI visibility report, to…
  • weekly-ai-visibility-report: Weekly report on AI citations and brand mentions, competitors cited instead, and whether past fixes worked. Use when the user asks for a weekly AEO report, AI share of voice, to share a report, or "di…
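
The blocked-crawler and noindex checks named above could look roughly like this sketch, assuming robots.txt and the page HTML have already been downloaded. It uses Python's standard robots.txt and HTML parsers as stand-ins for whatever the plugin uses. The names check_page and NoindexFinder, the sample rules and the example.com URL are hypothetical.

```python
from html.parser import HTMLParser
from urllib.robotparser import RobotFileParser

# Only the crawlers named in the ai-crawler-check description; others exist.
AI_CRAWLERS = ("GPTBot", "ClaudeBot", "PerplexityBot")


class NoindexFinder(HTMLParser):
    """Hypothetical helper: flags a robots meta tag that forbids indexing."""

    def __init__(self):
        super().__init__()
        self.noindex = False

    def handle_starttag(self, tag, attrs):
        attrs = dict(attrs)
        if tag == "meta" and (attrs.get("name") or "").lower() == "robots":
            content = (attrs.get("content") or "").lower()
            directives = {part.strip() for part in content.split(",")}
            # "none" is shorthand for "noindex, nofollow".
            if directives & {"noindex", "none"}:
                self.noindex = True


def check_page(robots_txt, url, html):
    """Hypothetical helper: list blocked AI crawlers and detect noindex."""
    rules = RobotFileParser()
    rules.parse(robots_txt.splitlines())
    blocked = [bot for bot in AI_CRAWLERS if not rules.can_fetch(bot, url)]

    finder = NoindexFinder()
    finder.feed(html)
    finder.close()
    return {"blocked": blocked, "noindex": finder.noindex}


# Hypothetical rules: GPTBot is blocked everywhere, other bots only in /private/.
ROBOTS = """\
User-agent: GPTBot
Disallow: /

User-agent: *
Disallow: /private/
"""
PAGE = '<html><head><meta name="robots" content="noindex, follow"></head></html>'

print(check_page(ROBOTS, "https://example.com/pricing", PAGE))
# {'blocked': ['GPTBot'], 'noindex': True}
```

Treat the result as a first pass: the standard parser may handle wildcards and rule precedence differently from a real crawler, and a page can also be marked noindex through the X-Robots-Tag HTTP header, which this sketch does not read.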

  • PostToolUse: Runs after a tool call
  • SessionEnd: Runs when a session ends
  • SessionStart: Runs when a session starts
  • UserPromptExpansion
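
These four names appear to be hook events, and the listing does not say what the plugin does at each one. As a rough sketch, a handler could branch on the event name, assuming the event arrives as JSON with a hook_event_name field (and tool_name for tool calls). The function describe_event and its messages are hypothetical.

```python
import io
import json


def describe_event(stream):
    """Hypothetical handler: read one JSON event and return a log line."""
    event = json.load(stream)
    # Assumption: the payload names its event in "hook_event_name".
    name = event.get("hook_event_name", "unknown")
    if name == "SessionStart":
        return "session started"
    if name == "SessionEnd":
        return "session ended"
    if name == "PostToolUse":
        # Assumption: tool events carry a "tool_name" field.
        return f"tool finished: {event.get('tool_name', 'unknown')}"
    # Any other event, including UserPromptExpansion, is only recorded by name.
    return f"event: {name}"


# A real hook script might pass sys.stdin; a string stands in for it here.
sample = io.StringIO('{"hook_event_name": "SessionStart"}')
print(describe_event(sample))  # session started
```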

Other plugins

Shopify

Build, manage, and analyze your Shopify store

HubSpot

CRM context for every answer, insight, and action

Metricool Social Media Management

Schedule posts, analyze, and manage social media with AI

Firecrawl

Search and extract web data

Playwright

Browser automation and end-to-end testing MCP server by Microsoft. Enables Claude to interact with web pages, take screenshots, fill forms, click elements, and perform automated browser testing workflows.

Windsor.ai

Instagram, Meta Ads, Google Ads, Google Analytics, Google Search Console, Google Business Profile, YouTube, TikTok, LinkedIn & 350+ sources. Report on them and manage ads and posts.
