Affinity

Search, update, and prep deals without switching tabs.

Bring your Affinity data into Claude to search contacts, companies, and deals; prep for meetings using your own notes and interaction history; and update records as deals progress. Every email your firm has captured, every meeting it has logged, and every relationship it has scored is now available directly in the conversation.

Tools

  • create_list_entry
  • create_note
  • create_reminder
  • get_company_info
  • get_company_list_entries
  • get_current_user
  • get_entities_attached_to_note
  • get_entity_field_values
  • get_entity_fields
  • get_list_entries
  • get_list_field_dropdown_options
  • get_list_fields
  • get_list_info
  • get_lists
  • get_meetings
  • get_meetings_for_entity
  • get_notes
  • get_notes_for_entity
  • get_person_info
  • get_person_list_entries
  • get_relationship_strengths
  • get_reminders
  • get_single_list_entry
  • get_transcript_fragments

Only use plugins from developers you trust. Anthropic does not control which tools developers make available and cannot verify that they will work as intended or that they won’t change.

Other plugins

Wispr Flow

Auto-connect

Your meetings, notes, and tasks from Wispr Flow, now native context for Claude.

By Wispr Flow

Google Calendar

Manage your schedule and coordinate meetings effortlessly.

By Google

Microsoft 365

Access SharePoint, OneDrive, Outlook, and Teams directly in Claude.

By Anthropic

Notion

Auto-connect

Connect your Notion workspace to search it, update it, and power workflows across tools.

By Notion

Shopify

Build, manage, and analyze your Shopify store.

By Shopify

HubSpot

Auto-connect

CRM context for every answer, insight, and action.

By HubSpot
