Affinity

Spend more time on your craft by automating repetitive tasks with Claude and Affinity

The Affinity MCP server saves you time by automating repetitive tasks and by creating entirely new Affinity tools and workflows that you can save and reuse whenever you need them.

Key capabilities:

- Automate repetitive tasks like naming layers or batch-editing images

- Build new tools and workflows with custom dialogs directly in Affinity

- Save your favourite workflows as reusable scripts in Affinity's Scripting panel
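
To give a feel for the layer-naming task above, here is a minimal sketch of the renaming logic on its own. It does not use the Affinity SDK and is not a script you can run in Affinity. The layer records (`name`, `kind`), the default-name pattern, and the `plan_renames` helper are all hypothetical stand-ins for whatever your document and the SDK actually expose.

```python
import re
from collections import Counter

# Assumption: unnamed layers are blank or look like "Layer 12".
DEFAULT_NAME = re.compile(r"(Layer\s*\d*)?")


def plan_renames(layers):
    """Hypothetical helper: return (index, new_name) pairs for unnamed layers."""
    counts = Counter()
    plan = []
    for index, layer in enumerate(layers):
        # Leave names that someone chose on purpose untouched.
        if not DEFAULT_NAME.fullmatch(layer["name"].strip()):
            continue
        kind = layer["kind"]
        counts[kind] += 1
        # Number each kind separately: image-01, image-02, text-01, and so on.
        plan.append((index, f"{kind}-{counts[kind]:02d}"))
    return plan


# Hypothetical layer records, not Affinity's real data model.
layers = [
    {"name": "Layer 1", "kind": "image"},
    {"name": "Logo", "kind": "vector"},
    {"name": "Layer 2", "kind": "text"},
    {"name": "", "kind": "image"},
]

plan = plan_renames(layers)
print(plan)  # [(0, 'image-01'), (2, 'text-01'), (3, 'image-02')]
```

Returning a plan instead of renaming in place lets you review the changes before anything in the document is touched.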

Setup:

The Affinity MCP server runs locally on your device and is active only while both the Claude desktop app and Affinity are running. Keep the Affinity desktop app updated to the latest version.

To enable the Affinity MCP server:

- Open Affinity by Canva

- Go to Settings, where you will find the MCP Server configuration options

The Affinity MCP server authenticates through the Affinity by Canva desktop app. Canva manages authentication while you’re logged in to the app.

Tools

  • execute_script
  • render_spread
  • render_selection
  • list_sdk_documentation
  • read_sdk_documentation_topic
  • search_sdk_hints
  • list_library_scripts
  • read_library_script
  • save_script_to_library
  • add_sdk_hint
  • report_sdk_issue

Only use plugins from developers you trust. Anthropic does not control which tools developers make available and cannot verify that they will work as intended or that they won’t change.
