AfterShip Channels for TikTok Shop

List, sync & grow your TikTok Shop business

Bring your multi-channel commerce and affiliate operations into Claude. AfterShip Channels lets you publish direct-to-consumer (DTC) or Amazon products to your TikTok Shop; keep inventory, orders, and fulfillment in sync; and track how each TikTok Shop is performing. You can also discover relevant creators and influencers for affiliate promotion, find the right partners for your products and video content, and prepare creator outreach, all as a native part of your AI workflow. Get more done across your selling channels with less manual work and fewer tool switches.

Tools

  • check-billing-plan
  • check-onboarding-status
  • get-ecommerce-categories
  • get-ecommerce-stores
  • get-orders
  • get-product-listings
  • get-products
  • get-sales-channel-stores
  • get-smart-list-result
  • get-tiktok-shop-performance
  • smart-list-products
  • enable-affiliate-store
  • get-affiliate-skill
  • check-affiliate-plan
  • search-creators
  • resolve-creators
  • get-creator
  • get-creator-lists
  • get-creator-list
  • get-samples
  • get-sample
  • get-outreaches
  • get-outreach
  • get-affiliate-listings

Only use plugins from developers you trust. Anthropic does not control which tools developers make available and cannot verify that they will work as intended or that they won’t change.

Other plugins

Shopify

Build, manage, and analyze your Shopify store

Zillow

Search homes, rentals, neighborhoods, and affordability

Squarespace

Find a domain name for your next idea, and run your Squarespace store's orders, products and customers, all from Claude.

SlickTrip

Search flights, hotels and seats, then get alerted the moment a price drops.

Kajabi

Build and grow your Kajabi business with Claude
