AfterShip Post-Purchase

Track shipments and returns with AfterShip context

AfterShip Post-Purchase for Claude makes shipment and returns operations as easy as having a conversation. Connect your AfterShip data and chat to search shipments, review delivery status and tracking timelines, spot exceptions, look up specific orders, or review return and RMA details, including refund progress, shipping status, returned items, and outcomes.

Then act on what you find: with your confirmation, Claude can correct shipment records, retrack stalled parcels, mark a final delivery status, and move returns through approval, receiving, and resolution. Every action is scoped to your organization and your own AfterShip role.

Tools

  • add_return_allowlist
  • add_return_blocklist
  • add_return_comment
  • approve_return
  • get_field_options
  • get_return
  • get_return_workflow
  • get_shipment
  • list_return_allowlist
  • list_return_blocklist
  • list_return_workflow
  • list_returns
  • list_shipments
  • list_tracking_filter_options
  • mark_shipment_status
  • receive_return_items
  • reject_return
  • remove_return_allowlist
  • remove_return_blocklist
  • resolve_return
  • retrack_shipment
  • update_shipment

Only use plugins from developers you trust. Anthropic does not control which tools developers make available and cannot verify that they will work as intended or that they won’t change.

Other plugins

Shopify

Build, manage, and analyze your Shopify store

By Shopify

Shippo

Multi-carrier shipping, from a single package to high volume: compare live rates across USPS, UPS, FedEx, DHL, and 40+ carriers, then buy labels, validate addresses, and track packages.

By Shippo

ShipBob

Your orders, inventory, and shipments from any prompt

By ShipBob

Zillow

Search homes, rentals, neighborhoods, and affordability

By Zillow Inc.

Merch Maker

Turn an idea into merch

By Merch Maker

Squarespace

Find a domain name for your next idea, and run your Squarespace store's orders, products and customers, all from Claude.

By Squarespace
