Agent SDK Dev

Claude Agent SDK Development Plugin

  • Installs: 66,631

A development kit for building Claude Agent SDK applications in TypeScript and Python. The plugin covers the Agent SDK development lifecycle, from initial project scaffolding to verification against best practices.

The plugin has two main features. The first is an interactive project creation command that guides you through setup, installs the latest SDK version, configures environment files, and generates working examples tailored to your use case. The second is a set of verification agents that check your application for correct SDK usage patterns, type safety, security practices, and documentation completeness.
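
To make the scaffolding step concrete, here is a minimal sketch of the kind of files such a command might write for a Python project. It is not the plugin's own code: the function scaffold_python_project is hypothetical, and the file names, the package name claude-agent-sdk, and the variable ANTHROPIC_API_KEY are assumptions. The sketch only writes files and does not install anything.

```python
import tempfile
from pathlib import Path


def scaffold_python_project(parent: Path, name: str) -> Path:
    """Hypothetical scaffolder: create a project folder with starter files."""
    root = parent / name
    # mkdir raises FileExistsError, so an existing project is never overwritten.
    root.mkdir(parents=True)

    # Assumption: this file set is illustrative, not the plugin's actual output.
    files = {
        # Assumed package name, left unpinned so a fresh install gets the latest release.
        "requirements.txt": "claude-agent-sdk\n",
        # Assumed variable name; the template holds no secret and is safe to commit.
        ".env.example": "ANTHROPIC_API_KEY=\n",
        # Keep the real .env file and local build artifacts out of version control.
        ".gitignore": ".env\n.venv/\n__pycache__/\n",
        # Placeholder entry point standing in for a tailored working example.
        "main.py": 'print("Replace this with your agent code")\n',
    }
    for filename, content in files.items():
        (root / filename).write_text(content, encoding="utf-8")
    return root


if __name__ == "__main__":
    # Scaffold into a throwaway directory and list what was created.
    with tempfile.TemporaryDirectory() as tmp:
        project = scaffold_python_project(Path(tmp), "my-agent")
        print(sorted(path.name for path in project.iterdir()))
```

Pairing a committed .env.example with an ignored .env is one common way to document required settings without leaking credentials.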

How to use: Run /new-sdk-app to create a new Agent SDK project. The command prompts you for the language (TypeScript or Python), project name, agent type, and starting point. After development, ask Claude to "Verify my Agent SDK application" to run the checks and receive a detailed report with recommendations.
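
The five questions asked by /new-sdk-app amount to a small record of choices. The sketch below models that record and a simple prompt flow, showing the plugin's options for language, agent type, starting point, and tooling. ProjectChoices, collect_choices, the prompt wording, and the sample answers are hypothetical and do not come from the plugin.

```python
from dataclasses import dataclass
from typing import Callable

# The two languages the plugin supports, normalized to lowercase.
LANGUAGES = {"typescript", "python"}


@dataclass(frozen=True)
class ProjectChoices:
    """Hypothetical record of the answers gathered during setup."""
    language: str
    name: str
    agent_type: str
    starting_point: str
    tooling: str


def collect_choices(ask: Callable[[str], str] = input) -> ProjectChoices:
    """Ask the five setup questions; the prompt wording is this sketch's own."""
    language = ""
    # Repeat the question until the answer is a supported language.
    while language not in LANGUAGES:
        language = ask("Language (TypeScript/Python): ").strip().lower()

    # This sketch does not validate the remaining answers.
    name = ask("Project name: ").strip()
    agent_type = ask("Agent type (coding/business/custom): ").strip()
    starting_point = ask("Starting point (minimal/basic/specific example): ").strip()
    tooling = ask("Tooling (npm/yarn/pnpm or pip/poetry): ").strip()
    return ProjectChoices(language, name, agent_type, starting_point, tooling)


if __name__ == "__main__":
    # Scripted, hypothetical answers replace keyboard input for this demo.
    answers = iter(["Python", "my-agent", "coding", "minimal", "pip"])
    print(collect_choices(lambda _prompt: next(answers)))
```

Passing the prompt function as a parameter lets the same flow run interactively with input or non-interactively with scripted answers.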

The verification agents check SDK installation, environment setup, usage patterns, type safety (TypeScript), import structure, error handling, and documentation. They report an overall status of PASS, PASS WITH WARNINGS, or FAIL, along with specific recommendations that reference the official SDK documentation.

Other plugins

Frontend Design

Frontend design skill for UI/UX implementation

Superpowers

Core skills library for Claude Code: TDD, debugging, collaboration patterns, and proven techniques

Code Review

Automated code review for pull requests using multiple specialized agents with confidence-based scoring

Context7

Upstash Context7 MCP server for up-to-date documentation lookup. Connects to Context7's hosted remote MCP server (https://mcp.context7.com/mcp) to pull version-specific documentation and code examples directly from source repositories into your LLM context. No local Node.js or npx is required. Authenticate with Context7 when prompted.

Code Simplifier

Agent that simplifies and refines code for clarity, consistency, and maintainability while preserving functionality

Playwright

Browser automation and end-to-end testing MCP server by Microsoft. Enables Claude to interact with web pages, take screenshots, fill forms, click elements, and perform automated browser testing workflows.