Agentforce ADLC

Agentforce Agent Development Life Cycle: author, discover, scaffold, deploy, test, secure, and optimize .agent files

What’s included

  • agentforce-architecture-analyze: Declared architecture snapshot for one Agentforce agent, covering planner, topics, actions, flows, Apex, prompt templates, and NGA plugins. Renders a human-readable architecture document and Mermaid invocation…
  • agentforce-bot-upgrade: Use this skill to upgrade Einstein Bots into Agentforce agents end-to-end in a single pass, orchestrating per-bot Agent Spec generation, planner reconciliation across bots, agentforce-generate authori…
  • agentforce-d360-analyze: Data Cloud 360° view of a single Agentforce session. TRIGGER when: user asks to trace, inspect, summarize, or describe a specific Agentforce session by session ID (Agent Session UUID `019d…` or Messagi…
  • agentforce-generate: Build, modify, audit, repair, optimize, debug, and deploy agents with Agentforce Agent Script. TRIGGER when: user creates, reviews, or changes .agent files or aiAuthoringBundle metadata; asks to fix A…
  • agentforce-observe: Analyze production Agentforce agent behavior using session traces and Data Cloud, and manage Agent Health Monitoring (AHM) alerts. TRIGGER when: user queries STDM session data or Data Cloud trace reco…
  • agentforce-persona-generate: Use to design an AI agent persona (identity, voice, tone, behavioral style, guardrails) and encode it into Agent Script (.agent files) or Agentforce Builder field values. Runs four sequenced phases…
  • agentforce-test: Write, run, and analyze structured test suites, both functional AND security, for Agentforce agents. TRIGGER when: user writes or modifies test spec YAML (AiEvaluationDefinition); runs sf agent test create…
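
To give a feel for the kind of output agentforce-architecture-analyze describes, here is a minimal sketch that turns a declared planner, its topics, and their actions into a Mermaid flowchart. The snapshot layout, the helper functions, and every agent, topic, and action name are hypothetical; this is not the skill's own code or data format.

```python
import re

# Hypothetical snapshot: the layout and all names are assumptions.
SNAPSHOT = {
    "planner": "SupportPlanner",
    "topics": {
        "Orders": [("GetOrderStatus", "Flow")],
        "Refunds": [("IssueRefund", "Apex")],
    },
}


def node_id(kind: str, name: str) -> str:
    """Hypothetical helper: prefix by kind and replace non-word characters."""
    safe = re.sub(r"\W", "_", name)
    return f"{kind}_{safe}"


def to_mermaid(snapshot: dict) -> str:
    """Hypothetical helper: render planner -> topic -> action edges."""
    planner = snapshot["planner"]
    planner_id = node_id("planner", planner)
    lines = ["flowchart TD", f'    {planner_id}["{planner}"]']
    for topic, actions in snapshot["topics"].items():
        topic_id = node_id("topic", topic)
        lines.append(f'    {planner_id} --> {topic_id}["{topic}"]')
        for action, target in actions:
            # Label each action with what backs it (Flow, Apex, ...).
            action_id = node_id("action", action)
            lines.append(f'    {topic_id} --> {action_id}["{action} ({target})"]')
    return "\n".join(lines)


print(to_mermaid(SNAPSHOT))
```

Prefixing each node ID with its kind keeps a topic and an action that share a name from collapsing into one node in the diagram.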

  • adlc-author: Writes Agentforce Agent Script (.agent) files from requirements
  • adlc-engineer: Platform engineer that scaffolds Flow/Apex metadata and deploys agent bundles
  • adlc-orchestrator: Plan-mode orchestrator for the Agent Development Life Cycle
  • adlc-qa: Tests Agentforce agents and optimizes based on session trace analysis

  • PostToolUse: Runs after a tool call
  • PreToolUse: Runs before a tool call
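
The practical difference between the two is timing: PreToolUse can stop a tool call before it happens, while PostToolUse can only react to one that has already run. The minimal sketch below illustrates that split for .agent files. It assumes the Claude Code hook convention of a JSON event with `hook_event_name`, `tool_name`, and `tool_input` fields, where exit code 2 sends a message back to Claude. The `decide` function, its rules, and the file path are hypothetical; the listing does not say what this plugin's hooks actually check.

```python
def decide(event: dict) -> tuple:
    """Hypothetical hook logic: return (exit_code, message)."""
    # Assumed event fields: hook_event_name, tool_name, tool_input.
    tool_input = event.get("tool_input", {})
    path = tool_input.get("file_path", "")
    if not path.endswith(".agent"):
        return 0, ""  # Ignore everything that is not an .agent file.

    if event.get("hook_event_name") == "PreToolUse":
        # Hypothetical rule: refuse to write an empty .agent file.
        is_write = event.get("tool_name") == "Write"
        if is_write and not tool_input.get("content", "").strip():
            return 2, f"Refusing to write empty file {path}"
        return 0, ""

    if event.get("hook_event_name") == "PostToolUse":
        # The call has already run, so this can only give feedback.
        return 2, f"{path} was touched; consider re-running its tests"

    return 0, ""


# Hypothetical event for an attempted empty write.
sample = {
    "hook_event_name": "PreToolUse",
    "tool_name": "Write",
    "tool_input": {"file_path": "Support.agent", "content": ""},
}
print(decide(sample))  # (2, 'Refusing to write empty file Support.agent')
```

Under the same assumption, a real hook script would read the event with `json.load(sys.stdin)`, print the message to stderr, and pass the code to `sys.exit`.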

Superpowers

Core skills library for Claude Code: TDD, debugging, collaboration patterns, and proven techniques

Supabase

Auto-connect

Manage databases, authentication, and storage

Vercel

Auto-connect

Analyze, debug, and manage projects and deployments

Playwright

Browser automation and end-to-end testing MCP server by Microsoft. Enables Claude to interact with web pages, take screenshots, fill forms, click elements, and perform automated browser testing workflows.

Cloudflare

Build websites and applications, and manage your Cloudflare account

Datadog

Auto-connect

Debug and resolve issues using Datadog telemetry
