AgentMail

Give your agent its own email address, separate from your mailbox. Create inboxes, send and receive email, automate email workflows, and create accounts with AgentID.

What’s included

  • agent-email-patterns: Architecture patterns for AI agents that communicate over email, covering why agents need dedicated inboxes rather than human email accounts, infrastructure/provider tradeoffs, one-inbox-per-agent, two-way c…
  • agentid: Create accounts for an agent at third-party services with AgentID, using an AgentMail inbox as the agent's identity, and see where each inbox already has an account. Use for ANY request like "create a…
  • agentmail: Build with the AgentMail TypeScript or Python SDK for inbox, message, thread, draft, attachment, domain, allow/block list, pod, webhook, and WebSocket workflows, including programmatic agent sign-up,…
  • agentmail-cli: Operate AgentMail from a shell with the official CLI. Use when the user wants commands for listing or creating inboxes, reading or searching mail, sending or replying, managing drafts, or scripting JS…
  • agentmail-mcp: Configure or troubleshoot the hosted AgentMail MCP server for Codex, Claude Code, Cursor, Claude.ai, ChatGPT, or another Streamable HTTP MCP client. Use for installation, OAuth, API-key headers, conne…
  • agentmail-toolkit: Add AgentMail tools to agent frameworks with the TypeScript or Python AgentMail Toolkit. Use for Vercel AI SDK, LangChain, OpenAI Agents SDK, LiveKit Agents, or MCP adapters; do not use for direct mai…
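
The one-inbox-per-agent pattern named in this list can be sketched in a few lines. This is a minimal in-memory illustration, not the AgentMail SDK: Message, Inbox, MailDirectory, inbox_for, deliver, the example.com addresses, and the exact-match block-list rule are all hypothetical and chosen only to show the idea.

```python
from __future__ import annotations

from dataclasses import dataclass, field


@dataclass
class Message:
    """Hypothetical email message (not an AgentMail type)."""
    sender: str
    recipient: str
    subject: str


@dataclass
class Inbox:
    """Hypothetical inbox owned by exactly one agent."""
    address: str
    blocked: set[str] = field(default_factory=set)
    messages: list[Message] = field(default_factory=list)


class MailDirectory:
    """Hypothetical in-memory stand-in for an email provider."""

    def __init__(self, domain: str) -> None:
        self._domain = domain
        self._inboxes: dict[str, Inbox] = {}  # keyed by address

    def inbox_for(self, agent_id: str) -> Inbox:
        """Return the agent's inbox, creating it on first use."""
        # Assumption: the address is derived directly from the agent ID.
        address = f"{agent_id}@{self._domain}"
        if address not in self._inboxes:
            self._inboxes[address] = Inbox(address)
        return self._inboxes[address]

    def deliver(self, message: Message) -> bool:
        """Store the message in the recipient's inbox; return False if rejected."""
        inbox = self._inboxes.get(message.recipient)
        # Assumption: unknown recipients and exact-match blocked senders are rejected.
        if inbox is None or message.sender in inbox.blocked:
            return False
        inbox.messages.append(message)
        return True


# Two agents, each with its own address and its own block list.
directory = MailDirectory("agents.example.com")
support = directory.inbox_for("support")
billing = directory.inbox_for("billing")
support.blocked.add("spam@example.com")

directory.deliver(Message("alice@example.com", support.address, "Login issue"))
directory.deliver(Message("spam@example.com", support.address, "Offer"))
```

Because each agent has its own address, its mail and block list stay separate from other agents and from any human mailbox. In this sketch, only Alice's message reaches the support inbox, and the billing inbox stays empty.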

Gmail

Draft replies, summarize threads, and search your inbox

Microsoft 365

Access SharePoint, OneDrive, Outlook, and Teams directly in Claude

Slack

Auto-connect

Send messages, create canvases, and fetch Slack data

Superpowers

Core skills library for Claude Code: TDD, debugging, collaboration patterns, and proven techniques

ElevenLabs

Manage your ElevenAgents voice agents in your chat

ClickUp

Auto-connect

Project management and collaboration for teams and agents
