AgentMail

Email inboxes for AI agents

AgentMail gives AI agents their own email inboxes. Through this connector, an agent (or you, in Claude) can create a dedicated inbox on demand, then send, receive, reply to, and forward email with full thread context, drafts, and attachments. Every step happens through tool calls.

Unlike traditional email APIs, which target one-way notifications, AgentMail is built for two-way conversations: an agent can read an incoming thread, understand it, and respond in context, just as a person would. This makes email a first-class communication and identity channel for agents, letting them sign up for services, coordinate with people, and talk to other agents.
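
The read-then-reply pattern might look roughly like the sketch below. It uses an in-memory mailbox in place of the real connector. The message fields, the addresses, and the helper functions are the example's own, not AgentMail's.

```python
# Placeholder address and in-memory data; not the AgentMail schema.
AGENT = "agent@example.com"
threads = {
    "t1": [{"id": "m1", "from": "sam@example.com", "text": "Free on Tuesday?"}],
}


def read_history(thread_id):
    """Return every message in the in-memory thread, in order."""
    return list(threads[thread_id])


def append_reply(thread_id, message_id, text):
    """Append a reply to the in-memory thread."""
    reply = {
        "id": f"m{len(threads[thread_id]) + 1}",
        "from": AGENT,
        "in_reply_to": message_id,
        "text": text,
    }
    threads[thread_id].append(reply)
    return reply


def compose(history):
    """Placeholder for the model drafting text from the full thread."""
    return f"Thanks, I have read {len(history)} message(s) in this thread."


def respond(thread_id):
    """Read the whole thread, then reply to the latest message."""
    history = read_history(thread_id)
    latest = history[-1]
    if latest["from"] == AGENT:
        return None  # The agent spoke last, so wait for the other side.
    return append_reply(thread_id, latest["id"], compose(history))


first = respond("t1")   # replies to m1
second = respond("t1")  # None, because the agent sent the latest message
```

Passing the whole history to compose, rather than only the newest message, is what keeps the reply in context. The sender check stops the agent from answering itself.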

Key capabilities exposed over the Model Context Protocol (MCP):

• Inboxes: create, list, get, update, and delete agent inboxes

• Messages: send, reply, forward, list, and update

• Threads: list, read, label, and delete full conversation threads

• Search: full-text search across threads and messages

• Drafts: create, list, read, update, send (with scheduling), and delete

• Attachments: retrieve attachments by ID, with text extraction for PDF/DOCX

Connect in seconds via OAuth with your AgentMail console identity; Claude does not need an API key. Sign up for free at console.agentmail.to.

Tools

  • auth_me
  • create_draft
  • create_inbox
  • delete_draft
  • delete_inbox
  • delete_thread
  • forward_message
  • get_attachment
  • get_draft
  • get_inbox
  • get_thread
  • list_drafts
  • list_inboxes
  • list_messages
  • list_threads
  • reply_to_message
  • search_messages
  • search_threads
  • send_draft
  • send_message
  • update_draft
  • update_inbox
  • update_message
  • update_thread
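
Most tool names start with a verb, which suggests one rough way to sort them by effect, for example to decide which calls deserve a confirmation step. The sketch below infers each group from the name alone. The group labels and the effect helper are the example's own.

```python
from collections import defaultdict

TOOLS = """auth_me create_draft create_inbox delete_draft delete_inbox
delete_thread forward_message get_attachment get_draft get_inbox get_thread
list_drafts list_inboxes list_messages list_threads reply_to_message
search_messages search_threads send_draft send_message update_draft
update_inbox update_message update_thread""".split()

# Mapping from leading verb to effect.
EFFECT_BY_VERB = {
    "get": "read", "list": "read", "search": "read",
    "create": "write", "update": "write",
    "send": "outbound", "reply": "outbound", "forward": "outbound",
    "delete": "destructive",
}


def effect(tool):
    """Hypothetical helper: classify a tool by the word before the first underscore."""
    verb = tool.split("_", 1)[0]
    # Treat unrecognized verbs as destructive so new tools get reviewed.
    return EFFECT_BY_VERB.get(verb, "destructive")


groups = defaultdict(list)
for tool in TOOLS:
    groups[effect(tool)].append(tool)

# Calls that send mail, delete data, or have an unrecognized verb are candidates for human approval.
needs_confirmation = sorted(groups["outbound"] + groups["destructive"])
print(needs_confirmation)
```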

Only use plugins from developers you trust. Anthropic does not control which tools developers make available and cannot verify that they will work as intended or that they won’t change.
