AgentPhone

Phone numbers for AI agents

AgentPhone gives AI agents their own phone line. Through this connector, an agent (or you, in Claude) can buy a dedicated US or Canadian number on demand, then use it to send, receive, and reply to messages and to place voice calls, all through tool calls with full conversation context.

Unlike traditional telephony APIs built for one-way alerts and one-time passcodes (OTPs), AgentPhone is built for two-way conversation: an agent can read an incoming text thread or handle a live call, understand it, and respond in context, as a person would. This makes voice and messaging first-class communication and identity channels for agents, letting them reach customers, coordinate with people, and run calls end to end.
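
What separates two-way conversation from a one-way alert is that each reply is built from the whole thread, not just the latest message. Here is a minimal sketch of that idea, assuming an in-memory thread store. The event fields (conversation_id, body), the message roles, and both functions are hypothetical and are not AgentPhone's payload format or API.

```python
from collections import defaultdict
from typing import Callable

Message = dict[str, str]

# Assumption: an in-memory store keyed by a hypothetical conversation ID.
threads: defaultdict[str, list[Message]] = defaultdict(list)


def handle_incoming(event: dict[str, str],
                    generate_reply: Callable[[list[Message]], str]) -> str:
    """Append the inbound text to its thread, then reply using the full history."""
    # Hypothetical event fields: "conversation_id" and "body".
    history = threads[event["conversation_id"]]
    history.append({"role": "contact", "text": event["body"]})
    reply = generate_reply(history)
    history.append({"role": "agent", "text": reply})
    return reply


def demo_reply(history: list[Message]) -> str:
    """Hypothetical stand-in for a model: combines the first and latest inbound texts."""
    inbound = [m["text"] for m in history if m["role"] == "contact"]
    if len(inbound) == 1:
        return "Which day works for you?"
    return f"Booking '{inbound[0]}' for {inbound[-1]}."


first = handle_incoming({"conversation_id": "c1", "body": "haircut"}, demo_reply)
second = handle_incoming({"conversation_id": "c1", "body": "Friday"}, demo_reply)
print(first)   # Which day works for you?
print(second)  # Booking 'haircut' for Friday.
```

The text "Friday" means little on its own; it becomes actionable only because the earlier message is still in the thread.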

Key capabilities exposed over MCP:

• Phone numbers: buy, list, attach, and manage US and Canadian numbers

• Messaging: send and receive messages, with support for threads, replies, media, and group chats

• Calls: place calls that a built-in AI conducts for you, or drive them from your own webhook, and retrieve full transcripts

• Agents: create agents with their own number, voice, greeting, and behavior

• Contacts and usage: manage an address book and track message, call, and number usage

Connect in seconds via OAuth using your AgentPhone account; no API key is required in Claude. Sign up for free at agentphone.ai.

Tools

  • account_overview
  • attach_number
  • buy_number
  • create_agent
  • delete_agent
  • delete_webhook
  • detach_number
  • get_agent
  • get_call
  • get_conversation
  • get_messages
  • get_usage
  • get_webhook
  • list_agents
  • list_calls
  • list_contacts
  • list_conversations
  • list_numbers
  • list_voices
  • list_webhook_deliveries
  • make_call
  • make_conversation_call
  • manage_contact
  • send_message

Only use plugins from developers you trust. Anthropic does not control which tools developers make available and cannot verify that they will work as intended or that they won’t change.
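
Because tools can change after you first connect, one option is to record a fingerprint of each tool definition and compare it on later sessions. This sketch assumes definitions shaped like MCP tools/list entries (name, description, inputSchema); the sample descriptions, the new_tool entry, and the helper functions are made up for illustration.

```python
import hashlib
import json


def fingerprint(tools: list[dict]) -> dict[str, str]:
    """Map each tool name to a hash of its JSON definition, with keys sorted."""
    return {
        t["name"]: hashlib.sha256(json.dumps(t, sort_keys=True).encode()).hexdigest()
        for t in tools
    }


def diff_tools(pinned: dict[str, str], current: dict[str, str]) -> dict[str, list[str]]:
    """Report tools that were added, removed, or redefined since pinning."""
    return {
        "added": sorted(current.keys() - pinned.keys()),
        "removed": sorted(pinned.keys() - current.keys()),
        "changed": sorted(n for n in pinned.keys() & current.keys()
                          if pinned[n] != current[n]),
    }


# Hypothetical definitions: not the connector's real descriptions or schemas.
schema = {"type": "object"}
before = [{"name": "get_usage", "description": "v1", "inputSchema": schema},
          {"name": "make_call", "description": "v1", "inputSchema": schema}]
after = [{"name": "make_call", "description": "v2", "inputSchema": schema},
         {"name": "new_tool", "description": "v1", "inputSchema": schema}]

report = diff_tools(fingerprint(before), fingerprint(after))
print(report)
# {'added': ['new_tool'], 'removed': ['get_usage'], 'changed': ['make_call']}
```

This detects changes to advertised definitions only; it cannot show whether a tool's server-side behavior has changed.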
