AgentsVerify

Verify email lists before outreach to reduce bounces and keep more valid contacts, including contacts on catch-all domains (domains that accept mail sent to any address).

What’s included

Agentsverify (Connector): connects to api.agentsverify.dev

Other plugins

HubSpot (Auto-connect)

CRM context for every answer, insight, and action

Small Business

Pre-built workflows to help you run and grow your small business. Supports most of the tools you already use. You approve every step that touches money or customers. Install it, then ask Claude to help you get onboarded.

Gmail

Draft replies, summarize threads, and search your inbox

Microsoft 365

Access SharePoint, OneDrive, Outlook, and Teams directly in Claude

Slack (Auto-connect)

Send messages, create canvases, and fetch Slack data

Shopify

Build, manage, and analyze your Shopify store
