Agility CMS

Find, write, publish and model content in Agility CMS, build pages, and wire up front ends, using the official Agility CMS MCP server and your own Agility account permissions.

What’s included

  • brand-voice: Write or review copy so it matches an organization's brand voice and guidelines - website copy, articles, headlines, calls to action, meta descriptions, emails and social posts. Use when the user asks…
  • build-frontend: Build or fix a website front end that reads content from Agility CMS - fetching content and pages, rendering components, linked lists, images and rich text, caching and revalidation on publish, previe…
  • build-pages: Explore and change the page structure of an Agility CMS site. Use when the user wants to see the page tree or sitemap, read a page, create a page or folder, add components (modules) to a page, change…
  • content-modeling: Explain, design or change the structure of an Agility CMS instance - content models, component models, page models, fields and containers. Use when a developer or architect asks how content is structu…
  • edit-content: Find, create, update or translate content items in Agility CMS (blog posts, articles, products, authors, any list content). Use when the user wants to draft new content, change existing content, fill…
  • get-started: Use when the user is new to Agility CMS in this chat, asks to get started or set up, or right after the Agility CMS plugin is connected. Confirms the connected account, helps the user pick an instance…
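
The build-frontend item mentions caching and revalidation on publish. One common way to do this is tag-based invalidation, shown here as a minimal sketch. It assumes the front end is notified when content is published. The class, method names, paths and tags are hypothetical, and an in-memory dictionary stands in for the CMS; none of it is the Agility CMS API or the plugin's own implementation.

```python
from typing import Any, Callable, Dict, Iterable, Set


class ContentCache:
    """Hypothetical cache that evicts entries by tag when content is published."""

    def __init__(self, fetch: Callable[[str], Any]) -> None:
        self._fetch = fetch  # assumption: loads content for a key from the CMS
        self._entries: Dict[str, Any] = {}
        self._keys_by_tag: Dict[str, Set[str]] = {}

    def get(self, key: str, tags: Iterable[str]) -> Any:
        # On a miss, fetch once and record which tags the entry depends on.
        if key not in self._entries:
            self._entries[key] = self._fetch(key)
            for tag in tags:
                self._keys_by_tag.setdefault(tag, set()).add(key)
        return self._entries[key]

    def on_publish(self, tag: str) -> None:
        # Assumption: called when a publish notification names this tag.
        # Evicted entries are fetched again on their next get().
        for key in self._keys_by_tag.pop(tag, set()):
            self._entries.pop(key, None)


# Stand-in for the CMS (hypothetical path and values).
cms = {"/blog": "v1"}
cache = ContentCache(lambda key: cms[key])

first = cache.get("/blog", ["posts"])  # "v1", fetched
cms["/blog"] = "v2"                    # an editor changes the content
stale = cache.get("/blog", ["posts"])  # "v1", still served from cache
cache.on_publish("posts")              # publish notification arrives
fresh = cache.get("/blog", ["posts"])  # "v2", fetched again
```

Tagging entries by the content they depend on lets one publish event refresh every page that shows that content while leaving unrelated pages cached.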

Playwright

Browser automation and end-to-end testing MCP server by Microsoft. Lets Claude interact with web pages, take screenshots, fill forms, click elements, and run automated browser tests.

Atlassian

Auto-connect

Search, read and update Jira, Confluence, Bitbucket, Loom and other Atlassian apps with your existing Atlassian permissions.

Superpowers

Core skills library for Claude Code: test-driven development (TDD), debugging, collaboration patterns, and proven techniques.

Supabase

Auto-connect

Manage databases, authentication, and storage.

Linear

Auto-connect

Manage issues, projects, and team workflows in Linear.

Cloudflare

Build websites and applications, and manage your Cloudflare account.
