Agility CMS

AI pipelines for developers and marketers. Model content, author pages, publish updates, and manage media across multiple Agility CMS instances through natural language.

Agility CMS is a headless content management system built for teams that want marketers in control and developers unblocked. This MCP server gives AI assistants authenticated access to your Agility instances so you can model content, author pages, publish updates, and manage media through natural language instead of clicking through admin screens.

27 tools cover the full authoring and publishing workflow. Discover instances, locales, containers, and sitemaps. Inspect or change content models, component models, and page templates. Retrieve, create, update, publish, or delete content items across multiple locales. Compose pages from zones and modules. Upload, browse, and remove media. Move items and pages through approval.
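
To show what a discover-then-read workflow might look like on the wire, here is a minimal sketch that builds MCP `tools/call` requests (JSON-RPC 2.0) for three of the server's tools. The tool names are the server's own. The `toolCall` helper is the example's own, and the arguments are left empty; the real input schemas come from the server's `tools/list` response.

```typescript
// JSON-RPC 2.0 envelope for the MCP "tools/call" method.
interface ToolCallRequest {
  jsonrpc: "2.0";
  id: number;
  method: "tools/call";
  params: { name: string; arguments: Record<string, unknown> };
}

let nextId = 1;

// Hypothetical helper: wraps a tool name and its arguments in a request
// and gives each request a unique, increasing id.
function toolCall(tool: string, args: Record<string, unknown> = {}): ToolCallRequest {
  return {
    jsonrpc: "2.0",
    id: nextId++,
    method: "tools/call",
    params: { name: tool, arguments: args },
  };
}

// Arguments are left empty; fill them in from each tool's input schema in the tools/list response.
const plan: ToolCallRequest[] = [
  toolCall("get_available_instances"),
  toolCall("get_locales"),
  toolCall("get_content_items"),
];

console.log(plan.map((request) => request.params.name).join(" -> "));
// prints "get_available_instances -> get_locales -> get_content_items"
```

In a real session the assistant would typically send these one at a time, filling each call's arguments from the previous result.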

The server works across multiple Agility instances under one account, so agencies and enterprises with several brands can switch contexts in a single conversation. It authenticates with OAuth 2.0 against your existing Agility account and inherits the permissions you already have. Read-only users stay read-only, and the server can't escalate access beyond what your account grants.

Destructive actions are gated. Publish and unpublish ask for explicit confirmation. Deletes require typing DELETE. On clients that support MCP elicitation, those prompts render in your own UI so the AI assistant can't satisfy them on its own.
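
One way such a gate could be built is sketched here. It follows the general shape of MCP elicitation: the server sends a `message` and a `requestedSchema`, and the client replies with an `action` of `accept`, `decline`, or `cancel`. The `confirmation` field, the prompt wording, and both functions are assumptions, not the server's actual implementation.

```typescript
type GatedAction = "publish" | "unpublish" | "delete";

// The client's reply to an elicitation request.
interface ElicitResult {
  action: "accept" | "decline" | "cancel";
  content?: Record<string, unknown>;
}

// Hypothetical: builds the prompt shown in the user's UI.
// Deletes ask for typed text; publish and unpublish ask for a yes/no answer.
function buildPrompt(action: GatedAction, target: string) {
  const isDelete = action === "delete";
  return {
    message: isDelete ? `Type DELETE to remove ${target}` : `Confirm ${action} of ${target}`,
    requestedSchema: {
      type: "object",
      // Assumption: the field name "confirmation" is a placeholder.
      properties: { confirmation: { type: isDelete ? "string" : "boolean" } },
      required: ["confirmation"],
    },
  };
}

// Hypothetical: proceeds only on an accepted reply carrying the exact expected value.
function mayProceed(action: GatedAction, result: ElicitResult): boolean {
  if (result.action !== "accept") return false;
  const answer = result.content?.["confirmation"];
  return action === "delete" ? answer === "DELETE" : answer === true;
}

console.log(buildPrompt("delete", "the pricing page").message);
// prints "Type DELETE to remove the pricing page"
console.log(mayProceed("delete", { action: "accept", content: { confirmation: "delete" } })); // false
```

Because the answer arrives in the client's reply rather than in the tool call's arguments, the assistant has no field it can fill in to pass the check.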

Use it to scaffold content models from a spec, compose landing pages from a brief, audit cross-locale content, generate TypeScript types from your schema, migrate spreadsheets into product catalogs, or build a Next.js site with its content models in a single conversation.

Tools (24 of the 27)

  • delete_content_item
  • delete_media
  • delete_page
  • get_available_instances
  • get_component_model_details
  • get_component_models
  • get_containers
  • get_content_item
  • get_content_items
  • get_content_model_details
  • get_content_models
  • get_current_user
  • get_locales
  • get_page
  • get_page_models
  • get_sitemap
  • get_sitemaps
  • initialize_media_upload
  • list_media
  • manage_content_workflow
  • manage_page_workflow
  • reorder_page_modules
  • save_component_model
  • save_container

Only use plugins from developers you trust. Anthropic does not control which tools developers make available and cannot verify that they will work as intended or that they won’t change.
