agri-mcp.tcit.cl

Manage farm operations in AGRI: labor tasks, harvest, irrigation, inventory, purchasing and cost reports.

AGRI is a cloud farm-management platform that agricultural operations across Latin America use to centralize costs, labor tasks (faenas), harvest, irrigation, warehousing and payroll.

This connector lets Claude work directly inside your AGRI environment. Ask it to review and create labor and machinery tasks, confirm daily crew work, register harvest tags and irrigation records, check stock and adjust inventory, issue goods receipts and consumption slips, raise and authorize purchase orders and invoices, and maintain catalogs (employees, products, providers, paddocks, warehouses, cost centers, task types).

It also runs AGRI's operational reports (salary, product consumption, phytosanitary, cash flow, paddock performance and cost per kilo), so you can ask questions like "What did this paddock cost per kilo this season?" and get an answer from live data instead of an export.
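
To make the cost-per-kilo question concrete, here is a minimal sketch that assumes the simplest definition: a paddock's total costs divided by its total harvested kilos. AGRI's own report may allocate costs differently. The function name, record fields, paddock IDs and amounts below are all hypothetical.

```python
from decimal import Decimal, ROUND_HALF_UP

# Assumption: made-up records with hypothetical field names, not AGRI's schema.
costs = [
    {"paddock": "P1", "category": "labor", "amount": Decimal("1200.00")},
    {"paddock": "P1", "category": "products", "amount": Decimal("450.00")},
    {"paddock": "P2", "category": "labor", "amount": Decimal("800.00")},
]
harvest = [
    {"paddock": "P1", "kilos": Decimal("2000")},
    {"paddock": "P1", "kilos": Decimal("1000")},
    {"paddock": "P2", "kilos": Decimal("1600")},
]


def cost_per_kilo(paddock, costs, harvest):
    """Hypothetical helper: total cost / total kilos, rounded to 2 decimals."""
    total_cost = sum(
        (c["amount"] for c in costs if c["paddock"] == paddock), Decimal("0")
    )
    total_kilos = sum(
        (h["kilos"] for h in harvest if h["paddock"] == paddock), Decimal("0")
    )
    if total_kilos == 0:
        return None  # Nothing harvested, so the ratio is undefined.
    return (total_cost / total_kilos).quantize(
        Decimal("0.01"), rounding=ROUND_HALF_UP
    )


print(cost_per_kilo("P1", costs, harvest))  # 1650 / 3000 = 0.55
```

Decimal avoids binary floating-point rounding on currency amounts, and returning None keeps an unharvested paddock from being reported as free.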

Requires an AGRI account. Actions run with the connected user's permissions and are scoped to that user's tenant. Read tools are marked read-only and delete tools are marked destructive, so Claude asks before making irreversible changes.
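
A minimal sketch of how a client could act on those markings, assuming they are exposed as the Model Context Protocol (MCP) tool annotations readOnlyHint and destructiveHint. The tool example_read_tool and the helper needs_confirmation are hypothetical; this is not Claude's actual approval logic.

```python
# Assumption: the markings arrive as MCP tool annotations.
tools = [
    {"name": "example_read_tool",  # hypothetical read tool
     "annotations": {"readOnlyHint": True}},
    {"name": "agri_delete_harvest_tags",
     "annotations": {"readOnlyHint": False, "destructiveHint": True}},
]


def needs_confirmation(tool):
    """Hypothetical helper: True if the user should be asked before the call."""
    annotations = tool.get("annotations", {})
    if annotations.get("readOnlyHint", False):
        return False  # Read-only tools do not modify data.
    # A missing destructiveHint is treated as True, the cautious default.
    return annotations.get("destructiveHint", True)


to_confirm = [t["name"] for t in tools if needs_confirmation(t)]
print(to_confirm)  # ['agri_delete_harvest_tags']
```

Annotations are hints for the client; the connected user's AGRI permissions are what actually limit each action.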

Tools

  • agri_adjust_inventory
  • agri_authorize_purchase_order
  • agri_confirm_tasks
  • agri_create_application_orders
  • agri_create_budgets
  • agri_create_cost_centers
  • agri_create_employees
  • agri_create_goods_issues
  • agri_create_goods_receipts
  • agri_create_harvest_tags
  • agri_create_invoices
  • agri_create_machine_tasks
  • agri_create_paddocks
  • agri_create_products
  • agri_create_providers
  • agri_create_purchase_orders
  • agri_create_task_types
  • agri_create_tasks
  • agri_create_warehouses
  • agri_create_watering_control
  • agri_delete_application_orders
  • agri_delete_goods_issues
  • agri_delete_goods_receipts
  • agri_delete_harvest_tags
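
As a rough illustration of how one of these tools is invoked, the sketch below builds an MCP tools/call request (JSON-RPC 2.0), assuming the connector follows the standard MCP message format. The helper build_tool_call is hypothetical; the real argument names come from each tool's inputSchema, which the server returns from tools/list.

```python
import json


def build_tool_call(request_id, name, arguments):
    """Hypothetical helper: serialize an MCP tools/call request as JSON."""
    request = {
        "jsonrpc": "2.0",
        "id": request_id,  # Echoed in the response to match it to this request.
        "method": "tools/call",
        "params": {"name": name, "arguments": arguments},
    }
    return json.dumps(request)


# Replace the placeholders with the arguments from the tool's inputSchema.
message = build_tool_call(
    1, "agri_authorize_purchase_order", {"<argument_name>": "<value>"}
)
print(message)
```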

Only use plugins from developers you trust. Anthropic does not control which tools developers make available and cannot verify that they will work as intended or that they won’t change.
