Ahrefs

SEO & AI search analytics

Research keywords, analyze backlinks, track rankings, and monitor brand visibility across traditional search engines and AI platforms. Discover keyword opportunities, compare competitor performance, audit link profiles, and measure share of voice in LLM responses. Claude can combine multiple Ahrefs analyses in a single conversation: it asks clarifying questions, cross-references data points, and turns complex SEO metrics into actionable insights.

Tools

  • batch-analysis
  • brand-radar-ai-responses
  • brand-radar-cited-domains
  • brand-radar-cited-pages
  • brand-radar-impressions-history
  • brand-radar-impressions-overview
  • brand-radar-mentions-history
  • brand-radar-mentions-overview
  • brand-radar-sov-history
  • brand-radar-sov-overview
  • doc
  • keywords-explorer-matching-terms
  • keywords-explorer-overview
  • keywords-explorer-related-terms
  • keywords-explorer-search-suggestions
  • keywords-explorer-volume-by-country
  • keywords-explorer-volume-history
  • management-keyword-list-keywords
  • management-locations
  • management-project-competitors
  • management-project-keywords
  • management-projects
  • public-crawler-ip-ranges
  • public-crawler-ips

Only use plugins from developers you trust. Anthropic does not control which tools developers make available and cannot verify that they will work as intended or that they won’t change.

Shopify

Build, manage, and analyze your Shopify store

By Shopify

HubSpot

Auto-connect

CRM context for every answer, insight, and action

By HubSpot

Firecrawl

Search and extract web data

By Firecrawl

Metricool Social Media Management

Schedule posts, and analyze and manage social media with AI

By Metricool

Windsor.ai

Report on Instagram, Meta Ads, Google Ads, Google Analytics, Google Search Console, Google Business Profile, YouTube, TikTok, LinkedIn & 350+ sources, and manage ads and posts.

By Windsor.ai

Netlify

Create, deploy, manage, and secure websites on Netlify.

By Netlify
