Ahrefs Skills - Automations.app

Twelve read-only Agent Skills for Ahrefs SEO research, Site Explorer, Keywords Explorer, Site Audit, Rank Tracker, backlink analysis, content gaps, and reporting.

What’s included

  • ahrefs-api-readiness: Plan read-only Ahrefs API use with permissions, endpoint entitlements, usage units, and licensing.
  • ahrefs-backlink-audit: Audit Ahrefs backlinks and referring domains for relevance, recent changes, and source quality.
  • ahrefs-broken-link-reclamation: Use Ahrefs broken backlink data to propose a small list of URL restorations or equivalent redirects.
  • ahrefs-content-gap: Prioritize Ahrefs Content Gap opportunities by competitor relevance, SERP evidence, and business fit.
  • ahrefs-internal-links: Review Ahrefs Site Audit Link Opportunities using relevance and canonical destination checks.
  • ahrefs-keyword-research: Find Ahrefs keyword clusters by intent, country, volume, Traffic Potential, and SERP fit.