AI Adoption

AI Adoption provides two skills for working with your Claude history. token-doctor diagnoses where your Claude Code and Cowork spend goes (length distribution, marathon share, subagent fan-out, model mix, cache rebuilds, per-project health), writes a doctor-style terminal report, and can optionally fan out parallel Haiku subagents over your top sessions to produce habit-level recommendations. task-profile mines those same sessions into a structured task profile: what you do with AI, how often, and how successfully.
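
To make these metrics concrete, here is a minimal sketch of how marathon share, model mix, and a per-task profile might be computed from session history. It is not the plugin's implementation: the Session fields, the function names, the 100-turn marathon threshold, the choice to weight shares by cost, and the sample sessions are all hypothetical.

```python
from collections import Counter, defaultdict
from dataclasses import dataclass


@dataclass(frozen=True)
class Session:
    """Hypothetical session record, not the plugin's actual schema."""
    model: str
    turns: int
    cost: float
    task: str
    succeeded: bool


MARATHON_TURNS = 100  # Assumed cutoff for a "marathon" session.


def marathon_share(sessions, threshold=MARATHON_TURNS):
    """Fraction of total cost spent in sessions of at least `threshold` turns."""
    total = sum(s.cost for s in sessions)
    if total == 0:
        return 0.0
    return sum(s.cost for s in sessions if s.turns >= threshold) / total


def model_mix(sessions):
    """Fraction of total cost attributed to each model."""
    spend = defaultdict(float)
    for s in sessions:
        spend[s.model] += s.cost
    total = sum(spend.values())
    if total == 0:
        return {}
    return {model: cost / total for model, cost in spend.items()}


def task_profile(sessions):
    """Map each task to (session count, success rate)."""
    counts = Counter(s.task for s in sessions)
    wins = Counter(s.task for s in sessions if s.succeeded)
    return {task: (n, wins[task] / n) for task, n in counts.items()}


# Made-up sessions, for illustration only.
history = [
    Session("model-a", 150, 6.0, "refactor", True),
    Session("model-a", 20, 1.0, "debug", False),
    Session("model-b", 10, 1.0, "debug", True),
]

print(marathon_share(history))  # 0.75
print(model_mix(history))       # {'model-a': 0.875, 'model-b': 0.125}
print(task_profile(history))    # {'refactor': (1, 1.0), 'debug': (2, 0.5)}
```

Weighting by cost rather than by session count matters here: in the sample, one long session out of three accounts for three quarters of the spend.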

Other plugins

Frontend Design

Frontend design skill for UI/UX implementation

Superpowers

Core skills library for Claude Code: TDD, debugging, collaboration patterns, and proven techniques

Code Review

Automated code review for pull requests using multiple specialized agents with confidence-based scoring

Context7

Upstash Context7 MCP server for up-to-date documentation lookup. Connects to Context7's hosted remote MCP server (https://mcp.context7.com/mcp) to pull version-specific documentation and code examples directly from source repositories into your LLM context. No local Node.js or npx is required. Authenticate with Context7 when prompted.

Code Simplifier

Agent that simplifies and refines code for clarity, consistency, and maintainability while preserving functionality

Playwright

Browser automation and end-to-end testing MCP server by Microsoft. Enables Claude to interact with web pages, take screenshots, fill forms, click elements, and perform automated browser testing workflows.
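
The Context7 entry needs no local Node.js or npx because the client only has to know the remote server's URL. The sketch below builds a client configuration entry for such a server. Only the URL comes from the listing; the mcpServers/type/url layout, the server name "context7", and the helper remote_mcp_config are assumptions, and the plugin's own configuration may differ.

```python
import json


def remote_mcp_config(name, url):
    """Hypothetical helper: describe a remote MCP server reached over HTTP.

    The key layout is an assumption; check your client's documentation.
    """
    # No command or arguments are listed, since nothing is launched locally.
    return {"mcpServers": {name: {"type": "http", "url": url}}}


config = remote_mcp_config("context7", "https://mcp.context7.com/mcp")
print(json.dumps(config, indent=2))
```

No credentials appear in the entry, on the assumption that authentication happens interactively when Context7 prompts for it.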