AI Agents for GoHighLevel

See what your GoHighLevel chat, phone and studio AI agents do, write clear instructions for them, set their hours, follow-ups and actions, check their real answers, and switch one on only after you approve it. You get all MakeBox tools for GoHighLevel, not only those for AI agents: more than 700 actions for contacts, conversations, calendars, deals, workflows, invoices, emails, social posts and more. One MakeBox plan covers all the tools and all MakeBox plugins for GoHighLevel.

What’s included

  • Makebox Ghl: Connects to mcp.makebox.ai

  • create-ai-agent: Create a new AI agent in GoHighLevel (a Conversation AI bot for SMS, web chat, WhatsApp, Instagram, Facebook or email, a Voice AI phone agent, or an Agent Studio agent), always switched off or in suggesti…
  • more-gohighlevel-tools: Read or change any part of GoHighLevel other than AI agents, and show everything MakeBox can do there. Use when no other installed skill fits, always before the first tool call, also for a short compl…
  • review-agent-answers: Check how a GoHighLevel AI agent really answers customers, find wrong, invented or unhelpful answers and their cause, or test an agent with sample questions before launch. Use when someone asks is the…
  • set-agent-actions: Give a GoHighLevel AI agent an action, such as booking appointments, handing over to a person, transferring a call, starting a workflow, or sending a text or automatic follow-ups, or change an action it already has. U…
  • set-agent-hours: Set when a GoHighLevel AI agent may answer or follow up, including working hours, days off, the message sent outside hours, pauses after a person writes, and the time zone. Use when someone says the bot shou…
  • show-ai-agents: List the GoHighLevel AI agents (Conversation AI chat and SMS bots, Voice AI phone agents, Agent Studio agents) and explain in plain words what each one does and whether it is answering customers now. Use w…
  • switch-agent-mode: Switch a GoHighLevel AI agent on, off, or to suggestion mode, after checking that it is ready to talk to customers. Use when someone says turn on, activate, launch, go live, publish, pause, stop or t…
  • write-agent-instructions: Write, improve or change the instructions (prompt) of an AI chat bot, SMS bot, phone agent or AI receptionist for a business. Use when someone asks to write a prompt or instructions for a bot, make a…

HubSpot

Auto-connect

CRM context for every answer, insight, and action

monday.com

Auto-connect

monday.com project management & CRM for projects, tasks, portfolios, boards, workflows, milestones, dependencies, forms, dashboards, cross-project portfolio status, and critical paths.

Small Business

Pre-built small business workflows to help you run and grow your business. Supports most of the tools you already use. You approve every step that touches money or customers. Install it, then ask Claude to help you get onboarded.

ClickUp

Auto-connect

Project management & collaboration for teams & agents

Gmail

Draft replies, summarize threads, & search your inbox

Microsoft 365

Access SharePoint, OneDrive, Outlook, and Teams directly in Claude
