AI CRM by MakeBox

Work with an authorized CRM location through MakeBox MCP.

What’s included

  • MakeBox CRM: Connects to mcp.makebox.ai.

  • ai-crm-overview: Work with the authorized AI CRM by MakeBox location; identify the current account, find CRM tools, and follow the user's permissions.
  • ai-crm-setup: Guide a user through connecting an existing compatible CRM location to MakeBox MCP or finding a separately sold MakeBox CRM plan.
  • ai-crm-team: Explain how an owner adds a colleague, allocates a paid seat, and assigns module permissions in the MakeBox MCP workspace.
  • makebox-crm-ai-agents: Explain the availability of AI agents and knowledge-base operations in the AI CRM by MakeBox Claude directory profile.
  • makebox-crm-api: Choose a tool available in the current MakeBox CRM connection and explain unsupported operations.
  • makebox-crm-calendar-sales: Review MakeBox CRM calendars, appointments, sales opportunities, and pipelines in an authorized location.

  • ai-crm-operator: Assist with contacts, conversations, scheduling, opportunities, and supported workflows in an authorized MakeBox CRM location.
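
The ai-crm-overview and makebox-crm-api entries describe a simple decision: find a tool the connection offers, follow the user's permissions, and explain unsupported operations. A minimal sketch of that decision. The Tool record, the choose_tool helper, and every tool, operation, and module name here are hypothetical and are not part of MakeBox MCP.

```python
from dataclasses import dataclass
from typing import Iterable, Optional, Set, Tuple


@dataclass(frozen=True)
class Tool:
    """Hypothetical record for one tool offered by the current connection."""
    name: str
    operation: str  # what the tool does in this sketch
    module: str     # permission module this sketch checks for it


def choose_tool(
    tools: Iterable[Tool], granted_modules: Set[str], operation: str
) -> Tuple[Optional[Tool], str]:
    """Hypothetical helper: return a usable tool, or None plus a reason."""
    matches = [t for t in tools if t.operation == operation]
    if not matches:
        # No tool in the connection covers this operation.
        return None, f"'{operation}' is not supported by this connection."

    for tool in matches:
        if tool.module in granted_modules:
            return tool, f"Using {tool.name}."

    # A tool exists, but the user lacks every module that would allow it.
    needed = ", ".join(sorted({t.module for t in matches}))
    return None, f"'{operation}' needs permission for: {needed}."


# Hypothetical tool list and permissions, for illustration only.
TOOLS = [
    Tool("contacts_search", "find_contact", "contacts"),
    Tool("calendar_list", "list_appointments", "calendars"),
]
GRANTED = {"contacts"}

if __name__ == "__main__":
    for op in ("find_contact", "list_appointments", "delete_pipeline"):
        print(choose_tool(TOOLS, GRANTED, op)[1])
```

Keeping "unsupported" and "not permitted" as separate outcomes is useful because only the second can be resolved by an owner assigning a module permission.
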

Other plugins

HubSpot

Auto-connect

CRM context for every answer, insight, and action

Small Business

Pre-built small business workflows to help you run and grow your business. Supports most of the tools you already use. You approve every step that touches money or customers. Install it, then ask Claude to help you get onboarded.

Microsoft 365

Access SharePoint, OneDrive, Outlook, and Teams directly in Claude

ClickUp

Auto-connect

Project management & collaboration for teams & agents

monday.com

Auto-connect

monday.com project management & CRM for projects, tasks, portfolios, boards, workflows, milestones, dependencies, forms, dashboards, cross-project portfolio status, and critical paths.

Wispr Flow

Auto-connect

Your meetings, notes, and tasks from Wispr Flow, now native context for Claude.
