AI-Firstify

Audits projects and re-engineers them to be AI-first, based on the 9 design principles and 7 design patterns from the TechWolf AI-First Bootcamp

  • Installs: 1,604

Other plugins

Frontend Design

Frontend design skill for UI/UX implementation

Superpowers

Core skills library for Claude Code: test-driven development (TDD), debugging, collaboration patterns, and proven techniques

Code Review

Automated code review for pull requests using multiple specialized agents with confidence-based scoring
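
One way confidence-based scoring across several agents could work is sketched here: each agent scores its findings, low scores are dropped, and duplicates are merged. The 0 to 100 scale and the default threshold of 80 match the plugin's own. The Finding type, the merge_findings function, the agent names, and the merging of duplicates are all hypothetical. This is a minimal sketch of the idea, not the plugin's actual logic.

```python
from dataclasses import dataclass


# Hypothetical record: one issue reported by one review agent.
@dataclass(frozen=True)
class Finding:
    agent: str
    location: str
    message: str
    confidence: int  # confidence scale: 0 to 100


def merge_findings(findings: list[Finding], threshold: int = 80) -> list[Finding]:
    """Hypothetical helper: keep confident findings, one per distinct issue."""
    best: dict[tuple[str, str], Finding] = {}
    for finding in findings:
        # Drop anything scored below the threshold.
        if finding.confidence < threshold:
            continue
        # Treat the same location and message as the same issue,
        # and keep the copy with the highest confidence.
        key = (finding.location, finding.message)
        if key not in best or finding.confidence > best[key].confidence:
            best[key] = finding
    # Most confident findings first.
    return sorted(best.values(), key=lambda f: f.confidence, reverse=True)


# Illustrative input; agent names and locations are made up.
reports = [
    Finding("bugs", "app.py:10", "unchecked None", 85),
    Finding("style", "app.py:22", "long line", 40),
    Finding("security", "app.py:10", "unchecked None", 95),
    Finding("security", "db.py:7", "string-built query", 90),
]

kept = merge_findings(reports)
for item in kept:
    print(item.confidence, item.location, item.message)
```

In this sketch, raising the threshold gives fewer but more certain comments, while lowering it surfaces more issues along with more noise.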

Context7

Upstash Context7 MCP server for up-to-date documentation lookup. Connects to Context7's hosted remote MCP server (https://mcp.context7.com/mcp) to pull version-specific documentation and code examples directly from source repositories into your LLM context. No local Node.js or npx is required. Authenticate with Context7 when prompted.
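
To show why a hosted server needs no local Node.js or npx, this minimal sketch builds a client configuration entry that holds only a URL and no launch command. The URL comes from the listing. The JSON keys (mcpServers, type, url), the "http" transport value, the server name "context7", and the remote_server_config helper are assumptions, so check your MCP client's documentation for the format it expects.

```python
import json

# Hosted endpoint given in the plugin description.
CONTEXT7_URL = "https://mcp.context7.com/mcp"


def remote_server_config(name: str, url: str) -> dict:
    """Hypothetical helper: describe a remote MCP server by URL only."""
    # Assumed schema: the key names and the "http" value may differ by client.
    # There is no command to launch, so no local runtime is involved.
    return {"mcpServers": {name: {"type": "http", "url": url}}}


# "context7" is an assumed label for this server entry.
config = remote_server_config("context7", CONTEXT7_URL)
config_text = json.dumps(config, indent=2)
print(config_text)
```

The sketch stores no credentials, on the assumption that authentication happens when Context7 prompts for it.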

Code Simplifier

Agent that simplifies and refines code for clarity, consistency, and maintainability while preserving functionality

Playwright

Browser automation and end-to-end testing MCP server by Microsoft. Lets Claude interact with web pages, take screenshots, fill forms, click elements, and run automated browser tests.