AI Governance Legal

Triages proposed AI use cases against your registry, runs impact assessments across the regimes in scope, reviews vendor AI terms for training-on-data and liability gaps, and keeps your AI policy current with practice.

What’s included

  • ai-inventory: EU AI Act per-system inventory. Track each AI system's role (provider, deployer, importer, distributor, authorized representative, product manufacturer) and risk tier (prohibited, high-risk, limited,…
  • aia-generation: Run an AI impact assessment covering structured intake, risk analysis, regulatory classification per regime in scope, policy consistency diff, and recommendation with conditions. Uses the house-style structu…
  • cold-start-interview: Run the cold-start interview, which learns your AI governance practice and writes `~/.claude/plugins/config/claude-for-legal/ai-governance-legal/CLAUDE.md` from your AI policy, a reference impact assessmen…
  • customize: Guided customization of your AI governance practice profile. Change one thing without re-running the whole cold-start interview. Adjust risk posture, escalation contacts, use-case registry entries, v…
  • matter-workspace: Manage matter workspaces with new, list, switch, close, or detach (practice-level). File-management logic for keeping one client or engagement's context separate from every other. Use when working across…
  • policy-monitor: Keep the AI policy current with practice through a weekly sweep of saved AIAs, triage results, and vendor reviews to find policy drift, or a direct query for a proposed new AI practice. Use when user says "poli…
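
The kind of record ai-inventory describes can be sketched as a small data structure pairing each system with its role and risk tier. This is a minimal illustration, not the plugin's actual schema: the names `Role`, `RiskTier`, `AISystem`, and `group_by_tier`, the sample systems, and their classifications are all hypothetical. Only the tiers visible in the listing are included, since its tier list is cut off.

```python
from dataclasses import dataclass
from enum import Enum


class Role(Enum):
    """Operator roles named in the ai-inventory description."""
    PROVIDER = "provider"
    DEPLOYER = "deployer"
    IMPORTER = "importer"
    DISTRIBUTOR = "distributor"
    AUTHORIZED_REPRESENTATIVE = "authorized representative"
    PRODUCT_MANUFACTURER = "product manufacturer"


class RiskTier(Enum):
    """Only the tiers visible in the listing; this enum is incomplete."""
    PROHIBITED = "prohibited"
    HIGH_RISK = "high-risk"
    LIMITED = "limited"


@dataclass(frozen=True)
class AISystem:
    """Hypothetical inventory entry, one per AI system."""
    name: str
    roles: frozenset  # assumption: a system may carry more than one Role
    tier: RiskTier


def group_by_tier(systems):
    """Map every tier to the names of the systems assigned to it."""
    groups = {tier: [] for tier in RiskTier}
    for system in systems:
        groups[system.tier].append(system.name)
    return groups


# Hypothetical entries; the classifications are placeholders, not legal conclusions.
inventory = [
    AISystem("system-a", frozenset({Role.DEPLOYER}), RiskTier.HIGH_RISK),
    AISystem("system-b", frozenset({Role.PROVIDER, Role.DEPLOYER}), RiskTier.LIMITED),
]
by_tier = group_by_tier(inventory)
```

Storing roles as a set allows for an organization that both builds and uses the same system. Every tier appears in the result, so an empty tier shows up as an empty list rather than a missing key.
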

Superpowers

Core skills library for Claude Code: TDD, debugging, collaboration patterns, and proven techniques

ElevenLabs

Manage your ElevenAgents voice agents from chat

Vercel

Auto-connect

Analyze, debug, and manage projects and deployments

Context7

Up-to-date docs for LLMs and AI code editors

monday.com

Auto-connect

monday.com project management & CRM for projects, tasks, portfolios, boards, workflows, milestones, dependencies, forms, dashboards, cross-project portfolio status, and critical paths.

Small Business

Pre-built workflows to help you run and grow your small business. Supports most of the tools you already use. You approve every step that touches money or customers. Install it, then ask Claude to help you get onboarded.
