AI Lawyer

Legal research, contract analysis, agreement drafting, and workspace management. Read, create, update and permanently delete authorized documents, conversations and cases; draft, revise and export agreements.

What’s included

  • AI Lawyer: Connects to mcp.ailawyer.pro

  • case-organization: Organize work in AI Lawyer into cases. Create a case for a matter, move chats and documents into it, set standing instructions, and report what a case holds. Use when the user asks to create, rename o…
  • contract-review: Review a contract or other legal document kept in AI Lawyer and report what it says, what is unusual and what is missing. Use when the user asks to review, check, summarize or explain a contract, leas…
  • document-drafting: Draft, revise and export an agreement with AI Lawyer. Use when the user asks to draft or write an agreement, contract, NDA, lease or similar document, to change a clause in a drafted agreement, to sav…
  • get-started: Set up and try AI Lawyer after connecting it. Use when the user has just connected AI Lawyer, asks what it can do, asks how to start, or a tool answers that the account has no active plan.
  • legal-research: Research a legal question with AI Lawyer and report the answer with its sources and its limits. Use when the user asks what the law says, how a rule usually works, what the options are in a legal situ…

Atlassian

Auto-connect

Search, read and update Jira, Confluence, Bitbucket, Loom and other Atlassian apps with your existing Atlassian permissions.

Linear

Auto-connect

Manage issues, projects and team workflows in Linear.

ClickUp

Auto-connect

Project management and collaboration for teams and agents.

monday.com

Auto-connect

monday.com project management and CRM, covering projects, tasks, portfolios, boards, workflows, milestones, dependencies, forms, dashboards, cross-project portfolio status, and critical paths.

Small Business

Pre-built workflows to help you run and grow your small business. Supports most of the tools you already use. You approve every step that touches money or customers. Install it, then ask Claude to help you get onboarded.

Google Drive

Search, read, and upload files instantly.
