FDE App

FDE App is a Forward Deployed Engineer in your own Claude or Codex: use it to map how a company really runs, rank what slows it down, and plan, value, and roll out improvements.

What’s included

  • FDE App - Connects to fde.digitaloperationsinstitute.com

  • consult - FDE App, a Forward Deployed Engineer for a company: answers questions about the company from its saved library with the document cited, advises on decisions, and maps, plans, and scopes changes in one…
  • help - FDE App help: what FDE App can do, how to do something with it, and what to do next for this company, from what the library holds and the follow-ups due. Use when the user asks for help, what FDE App…
  • map - Map how a company really runs with FDE App: company profile, tools and data architecture, roles, workflows and step-by-step SOPs, interview plans, and intake of transcripts, documents, and exports. Us…
  • plan - Plan what to change with FDE App: rank pains around the one constraint, draft a Roadmap, turn approved candidates into Projects, sort each step (remove, code, decision model, LLM, agent, or person), d…
  • scope - Specify and roll out a change with FDE App: Technical Scopes a builder can follow, eval plans for anything with AI in it, release gates, rollout and training plans, and checks after go-live. Use to wr…
  • start - Start FDE App, a Forward Deployed Engineer for a company: set up the company, take the first evidence (a few sentences, a call transcript, SOPs, or an export), and show a first useful result. Use for…

Vercel

Auto-connect

Analyze, debug, and manage projects and deployments

Small Business

Pre-built workflows to help you run and grow your small business. Supports a majority of the tools you already use. You approve every step that touches money or customers. Install it, then ask Claude to help you get onboarded.

Google Drive

Search, read, and upload files instantly

Microsoft 365

Access SharePoint, OneDrive, Outlook, and Teams directly in Claude

Slack

Auto-connect

Send messages, create canvases, and fetch Slack data

Notion

Auto-connect

Connect your Notion workspace to search, update, and power workflows across tools
