Endor Labs Agent Kit

Endor Labs workflow agents and setup for Claude Code.

  • Installs: 4,627

Endor Labs AI Plugins brings application security scanning directly into your development workflow. It automates the installation, authentication, and configuration of endorctl, the Endor Labs CLI, so you can scan for, prioritize, and fix security risks across your software supply chain without leaving your coding environment. The plugin supports macOS (Intel/ARM), Linux, and Windows, and authenticates with either browser-based OAuth or API key credentials.
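
Supporting these platforms means an installer has to work out which one it is running on before it picks a build. Here is a minimal sketch of that check, not the plugin's actual code. The function detect_target and the labels it returns are hypothetical and are not official endorctl build names. The labels follow the platform list above, which only splits macOS into Intel and ARM.

```python
import platform


def detect_target(system=None, machine=None):
    """Map an OS name and CPU name to a platform label.

    Hypothetical helper: the returned labels are illustrative only.
    """
    # Fall back to the host's values when no override is given.
    system = (system or platform.system()).lower()
    machine = (machine or platform.machine()).lower()

    if system == "darwin":
        # macOS reports arm64 on Apple silicon and x86_64 on Intel.
        if machine == "arm64":
            return "macos-arm"
        if machine == "x86_64":
            return "macos-intel"
    elif system in ("linux", "windows"):
        # One label per OS, as in the platform list.
        return system

    raise ValueError(f"unsupported platform: {system}/{machine}")


print(detect_target("Darwin", "arm64"))  # prints macos-arm
```

Raising an error on an unknown platform stops setup early instead of installing a binary that cannot run.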

The plugin's setup skill walks through the full onboarding flow: it checks for an existing endorctl installation, downloads the CLI automatically if it is missing, collects your Endor Labs namespace, authenticates, and runs security scans. It fetches the current scan options from the Endor Labs documentation, so the latest flags and capabilities are available to you. It also includes special handling for multi-tenant environments and non-interactive sessions.
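
The order of that flow can be sketched as a small planner that lists the steps without running them. This is an illustration, not the skill's implementation: plan_onboarding, its parameters, and the step names are hypothetical. Multi-tenant and non-interactive handling is left out.

```python
import shutil


def plan_onboarding(namespace, use_api_key, which=shutil.which):
    """Return the ordered setup steps (hypothetical helper, illustrative names)."""
    steps = []

    # shutil.which returns None when the command is not on PATH.
    if which("endorctl") is None:
        steps.append("download endorctl")

    if not namespace:
        steps.append("ask for namespace")

    # Authentication uses API key credentials or browser-based OAuth.
    if use_api_key:
        steps.append("authenticate with API key")
    else:
        steps.append("authenticate with browser OAuth")

    steps.append("fetch current scan options")
    steps.append("run scan")
    return steps


# Simulate a machine where endorctl is not installed.
print(plan_onboarding("my-company.my-project", use_api_key=True,
                      which=lambda name: None))
```

Passing the lookup function as a parameter lets you try both the installed and missing cases without changing your PATH.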

How to use: After installing the plugin, try prompts like these:

  • "set up endorctl" to install and configure the CLI
  • "install and authenticate with Endor Labs" to get started with your credentials
  • "switch to namespace my-company.my-project" to change your active namespace
  • "scan this project for vulnerabilities" to run a security scan on your codebase

Other plugins

Frontend Design

Frontend design skill for UI/UX implementation

Superpowers

Core skills library for Claude Code: TDD, debugging, collaboration patterns, and proven techniques

Code Review

Automated code review for pull requests using multiple specialized agents with confidence-based scoring

Context7

Upstash Context7 MCP server for up-to-date documentation lookup. Connects to Context7's hosted remote MCP server (https://mcp.context7.com/mcp) to pull version-specific documentation and code examples directly from source repositories into your LLM context. No local Node.js or npx is required. Authenticate with Context7 when prompted.

Code Simplifier

Agent that simplifies and refines code for clarity, consistency, and maintainability while preserving functionality

Playwright

Browser automation and end-to-end testing MCP server by Microsoft. Enables Claude to interact with web pages, take screenshots, fill forms, click elements, and perform automated browser testing workflows.