AI Producer by OpusClip

Create an editable talking-head video in chat. Upload footage and direct the cuts, captions, reframing, and motion graphics, then open the AI Producer preview to refine or export the video.

Other plugins

Frontend Design

Frontend design skill for UI/UX implementation.

Superpowers

Core skills library for Claude Code: test-driven development (TDD), debugging, collaboration patterns, and proven techniques.

Code Review

Automated code review for pull requests, using multiple specialized agents with confidence-based scoring.
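
A minimal sketch of what confidence-based scoring across several agents could look like. The plugin scores each finding on a 0 to 100 confidence scale with a default threshold of 80; the Finding type, the filter_findings helper, and the sample findings are hypothetical.

```python
from dataclasses import dataclass


@dataclass(frozen=True)
class Finding:
    """Hypothetical record of one issue reported by one review agent."""
    agent: str
    location: str
    message: str
    confidence: int  # 0 to 100 confidence scale


def filter_findings(findings, threshold=80):
    """Hypothetical helper; 80 is the plugin's default threshold."""
    # When several agents report the same issue, keep the highest-scoring report.
    best = {}
    for finding in findings:
        key = (finding.location, finding.message)
        if key not in best or finding.confidence > best[key].confidence:
            best[key] = finding
    # Drop low-confidence reports and list the strongest ones first.
    kept = [f for f in best.values() if f.confidence >= threshold]
    return sorted(kept, key=lambda f: f.confidence, reverse=True)


# Hypothetical sample input from three agents.
sample = [
    Finding("bugs", "app.py:10", "possible None dereference", 85),
    Finding("style", "app.py:22", "unclear variable name", 40),
    Finding("security", "app.py:10", "possible None dereference", 92),
]

for finding in filter_findings(sample):
    print(finding.location, finding.message, finding.confidence)
```

In a scheme like this, raising the threshold trades coverage for fewer false positives.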

Context7

Upstash Context7 MCP server for up-to-date documentation lookup. Connects to Context7's hosted remote MCP server (https://mcp.context7.com/mcp) to pull version-specific documentation and code examples directly from source repositories into your LLM context. No local Node.js or npx is required. Authenticate with Context7 when prompted.
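
A rough sketch of how a client configuration entry for a hosted MCP server might look. Only the URL comes from the listing; the mcpServers, type, and url keys, the server name context7, and the remote_mcp_entry helper are assumptions, so check your client's documentation for the exact schema.

```python
import json


def remote_mcp_entry(name, url):
    """Hypothetical helper; the key names below are assumed, not confirmed."""
    # A remote server is addressed by URL, so no local launch command is listed.
    return {"mcpServers": {name: {"type": "http", "url": url}}}


# The URL is the hosted endpoint from the listing; the name is an assumption.
config = remote_mcp_entry("context7", "https://mcp.context7.com/mcp")
print(json.dumps(config, indent=2))
```

The sketch stores no credentials, since authentication happens when Context7 prompts for it.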

Code Simplifier

Agent that simplifies and refines code for clarity, consistency, and maintainability while preserving functionality.

Playwright

Microsoft's MCP server for browser automation and end-to-end testing. Enables Claude to interact with web pages, take screenshots, fill forms, click elements, and run automated browser testing workflows.