AI Producer by OpusClip

Edit videos with AI

Create an editable talking-head video in chat. Upload footage; direct the cuts, captions, reframing, and motion graphics; then open the AI Producer preview to refine or export the result.

Tools

  • build_captions
  • cancel_task
  • commit_workspace
  • enhance_voice
  • find_broll
  • finish_project
  • frame_speaker
  • get_chat_history
  • get_editing_preset
  • get_export_url
  • get_motion_asset
  • get_pricing
  • get_project
  • get_project_asset
  • get_task
  • get_transcript
  • get_view_url
  • get_workspace_file
  • list_motion_assets
  • list_project_assets
  • list_projects
  • list_versions
  • list_workspace
  • materialize_motion_asset

Only use plugins from developers you trust. Anthropic does not control which tools developers make available and cannot verify that they will work as intended or that they won’t change.
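
Because the tool set can change, one simple check is to compare the names you reviewed against the names offered now. This is a rough sketch, assuming you can obtain both lists yourself; diff_tools and the delete_project entry are hypothetical, and the reviewed set is a small subset of the tools listed above.

```python
def diff_tools(reviewed: set[str], current: set[str]) -> dict[str, list[str]]:
    """Hypothetical helper: report tool names added or removed since review."""
    return {
        "added": sorted(current - reviewed),
        "removed": sorted(reviewed - current),
    }


reviewed = {"build_captions", "find_broll", "get_project"}
# "delete_project" is an invented name that stands in for a newly added tool.
current = {"build_captions", "get_project", "delete_project"}

changes = diff_tools(reviewed, current)
print(changes)  # {'added': ['delete_project'], 'removed': ['find_broll']}
```

A name comparison catches added or removed tools only; it cannot detect a tool whose behavior changes under the same name.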

View all plugins

HubSpot

Auto-connect

CRM context for every answer, insight, and action.

Wispr Flow

Auto-connect

Your meetings, notes, and tasks from Wispr Flow, now available as native context for Claude.

Notion

Auto-connect

Connect your Notion workspace to search it, update it, and power workflows across tools.

Atlassian

Auto-connect

Search, read, and update Jira, Confluence, Bitbucket, Loom, and other Atlassian apps with your existing Atlassian permissions.

Linear

Auto-connect

Manage issues, projects, and team workflows in Linear.

Granola

Auto-connect

The AI notepad for meetings, now in Claude. Ask about your notes, transcripts, and meeting context.
