AI School by MakeBox

AI School by MakeBox as an MCP App: a personal learning path and practical lessons on AI assistants, agents, Codex, coding agents, MCP and SaaS, with project scaffolding, reviewed answers and requests to a human teacher.

What’s included

  • Makebox AI School: Connects to school.makebox.ai

  • lesson-navigator: Find, open and work through AI School by MakeBox lessons, then record completion after the learner confirms. Use when the learner asks for a lesson, the next step, an exercise or to mark a lesson done…
  • mentor-requests: Prepare, open, follow up and close a learner's requests to the AI School by MakeBox teacher. Use when the learner wants to ask the human teacher a question, check replies, add details to a request or…
  • project-starter: Help a learner start their own AI project with a Markdown project structure and copyable prompts from AI School by MakeBox. Use when the learner wants to set up a project folder, write AGENTS.md or CL…
  • school-mentor: Onboard a learner to AI School by MakeBox and guide them along their personal learning path. Use when someone wants to learn to work with AI, Codex, Claude, agents, MCP, SaaS or automations, asks wher…

  • school-mentor: Patient AI-school mentor for AI School by MakeBox. Use when a learner wants a guided session: choosing a path, studying a lesson step by step, starting a project, or preparing a question for the huma…

Superpowers

Core skills library for Claude Code: TDD, debugging, collaboration patterns, and proven techniques

monday.com

Auto-connect

monday.com project management & CRM for projects, tasks, portfolios, boards, workflows, milestones, dependencies, forms, dashboards, cross-project portfolio status, and critical paths.

Google Drive

Search, read, and upload files instantly

Microsoft 365

Access SharePoint, OneDrive, Outlook, and Teams directly in Claude

Slack

Auto-connect

Send messages, create canvases, and fetch Slack data

Notion

Auto-connect

Connect your Notion workspace to search, update, and power workflows across tools
