AI Search & SERP - Automations.app

12 independent skills covering observation of AI search answers and search engine results pages (SERPs), query panels, citations, brand visibility, locale, volatility, competitor evidence, attribution and structured reporting.

What’s included

  • ai-answer-evidence-review: Audit a captured AI answer for claim-to-visible-source alignment, citation status and uncertainty, without treating generated text as verified fact.
  • ai-brand-citation-visibility: Measure distinct brand mentions and citations in a declared AI-answer observation set with transparent denominators, aliases, deduplication and missing data.
  • ai-search-localized-observation: Plan controlled repeated search or AI-answer observations across geography, language, device and personalization settings while respecting access limitations.
  • ai-search-query-panel: Design a versioned, reproducible query panel for tracking AI answer presence, citations and traditional SERP observations across search intents.
  • ai-search-referral-attribution: Evaluate AI-answer visibility separately from observable referrals, organic visits and conversions, with clear attribution windows, denominator and missing-source caveats.
  • ai-search-surface-inventory: Classify AI search and answer surfaces, distinguishing generated answers, ordinary snippets, cited sources, linked references and conversational follow-ups.
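
The measurement described for ai-brand-citation-visibility might look roughly like the minimal sketch below. It is not the skill's implementation: the Observation record, the brand_visibility function, the "Acme" brand and the .example domains are all hypothetical. It assumes that duplicates share an observation ID and that failed captures are excluded from the denominator and reported separately.

```python
import re
from dataclasses import dataclass
from typing import Optional
from urllib.parse import urlparse


@dataclass(frozen=True)
class Observation:
    """Hypothetical record for one captured AI answer."""
    obs_id: str
    answer_text: Optional[str]  # None marks a failed or missing capture
    cited_urls: tuple = ()


def brand_visibility(observations, aliases, domains):
    """Hypothetical helper: count answers that mention or cite a brand."""
    if not aliases:
        raise ValueError("at least one alias is required")

    # Assumption: records with the same ID are duplicates; keep the first.
    unique = {}
    for obs in observations:
        unique.setdefault(obs.obs_id, obs)

    # Assumption: only successful captures form the denominator.
    captured = [o for o in unique.values() if o.answer_text is not None]

    # Match any alias as a whole token, ignoring case.
    alias_re = re.compile(
        r"(?<!\w)(?:" + "|".join(map(re.escape, aliases)) + r")(?!\w)",
        re.IGNORECASE,
    )

    def cites_brand(obs):
        # A citation counts if its host is a brand domain or a subdomain of one.
        hosts = [urlparse(url).hostname or "" for url in obs.cited_urls]
        return any(h == d or h.endswith("." + d) for h in hosts for d in domains)

    # Each answer counts at most once, however often the brand appears in it.
    mentions = sum(1 for o in captured if alias_re.search(o.answer_text))
    citations = sum(1 for o in captured if cites_brand(o))
    denominator = len(captured)
    return {
        "denominator": denominator,
        "missing": len(unique) - denominator,
        "mentions": mentions,
        "citations": citations,
        "mention_rate": mentions / denominator if denominator else None,
        "citation_rate": citations / denominator if denominator else None,
    }


# Hypothetical sample data, for illustration only.
sample = [
    Observation("q1", "Acme is popular. ACME ships fast.", ("https://www.acme.example/pricing",)),
    Observation("q1", "Acme is popular. ACME ships fast.", ("https://www.acme.example/pricing",)),
    Observation("q2", "AcmeCo is one option."),
    Observation("q3", "Several vendors exist.", ("https://notacme.example/",)),
    Observation("q4", None),
]
report = brand_visibility(sample, aliases=["Acme", "AcmeCo"], domains=["acme.example"])
print(report)
```

Mentions and citations are kept as separate counts because an answer can name a brand without linking to it. Returning the denominator and the missing count next to each rate lets a reader see how much of the declared observation set the rate covers.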