AI Search Visibility by Markifact

Measure and improve your brand's AI search visibility from within Claude. Markifact's AI Search Visibility MCP server checks how ChatGPT, Gemini, Perplexity, Claude, and Google AI Mode answer questions about your brand. It also tracks AI citations and AI crawlers with Microsoft Clarity, and reports clicks from AI Overviews and AI Mode using Search Console data.
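
To make "visibility" concrete, here is a minimal sketch of one way to score it per engine: the share of answers that mention the brand and the share that cite its domain. This is not Markifact's method or API. The Answer record, both metric definitions, the brand "Acme", the domain example.com, and the sample answers are all hypothetical.

```python
import re
from collections import defaultdict
from dataclasses import dataclass
from urllib.parse import urlparse


@dataclass(frozen=True)
class Answer:
    """Hypothetical record: one engine's reply to one question."""
    engine: str
    text: str
    cited_urls: tuple = ()


def cites_domain(url, domain):
    """True if the URL's host is the domain itself or a subdomain of it."""
    host = (urlparse(url).hostname or "").lower()
    return host == domain or host.endswith("." + domain)


def visibility(answers, brand, domain):
    """Assumed metrics: per-engine mention rate and citation rate."""
    # Whole-word, case-insensitive match so "Acme" does not match "Acmeville".
    pattern = re.compile(rf"\b{re.escape(brand)}\b", re.IGNORECASE)
    counts = defaultdict(lambda: {"total": 0, "mentions": 0, "citations": 0})
    for answer in answers:
        c = counts[answer.engine]
        c["total"] += 1
        c["mentions"] += bool(pattern.search(answer.text))
        c["citations"] += any(cites_domain(u, domain) for u in answer.cited_urls)
    return {
        engine: {
            "mention_rate": c["mentions"] / c["total"],
            "citation_rate": c["citations"] / c["total"],
        }
        for engine, c in counts.items()
    }


# Made-up sample answers, for illustration only.
sample = [
    Answer("ChatGPT", "Acme is one option.", ("https://www.example.com/pricing",)),
    Answer("ChatGPT", "Several vendors offer this."),
    Answer("Perplexity", "See this buying guide.", ("https://example.com/guide",)),
]
report = visibility(sample, brand="Acme", domain="example.com")
print(report)
```

The sketch keeps the two rates separate because an engine can cite a page without naming the brand, or name the brand without linking to it.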

Other plugins

Frontend Design

Frontend design skill for implementing UI/UX.

Superpowers

Core skills library for Claude Code, covering test-driven development (TDD), debugging, collaboration patterns, and other proven techniques.

Code Review

Automated code review for pull requests, using multiple specialized agents and confidence-based scoring of their findings.
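
Confidence-based scoring can be pictured as a filter over what the agents report. A minimal sketch, in which each finding carries a score from 0 to 100 and only findings at or above a cutoff survive. The 0 to 100 scale and the default cutoff of 80 are the plugin's own; the Finding record and the sample findings are hypothetical, not the plugin's actual logic.

```python
from dataclasses import dataclass


@dataclass(frozen=True)
class Finding:
    """Hypothetical record: one issue reported by one review agent."""
    agent: str
    path: str
    line: int
    message: str
    confidence: int  # scale: 0 to 100


def filter_findings(findings, threshold=80):  # default threshold: 80
    """Apply the cutoff."""
    kept = [f for f in findings if f.confidence >= threshold]
    # Most confident findings come first.
    return sorted(kept, key=lambda f: f.confidence, reverse=True)


# Made-up findings, for illustration only.
findings = [
    Finding("bugs", "app.py", 10, "possible None dereference", 90),
    Finding("style", "app.py", 10, "unclear variable name", 40),
    Finding("security", "db.py", 3, "SQL built by concatenation", 95),
    Finding("style", "db.py", 8, "long function", 55),
]
kept = filter_findings(findings)
for f in kept:
    print(f"{f.path}:{f.line} [{f.confidence}] {f.message}")
```

Raising the cutoff reports fewer findings, which can reduce noise at the risk of dropping real issues.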

Context7

Upstash Context7 MCP server for up-to-date documentation lookup. It connects to Context7's hosted remote MCP server (https://mcp.context7.com/mcp) and pulls version-specific documentation and code examples directly from source repositories into your LLM context. No local Node.js or npx installation is required. Authenticate with Context7 when prompted.
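
Because the server is hosted, a client entry needs a URL rather than a local command to launch. The sketch below builds such an entry as JSON. Only the URL comes from the listing; the mcpServers, type, and url keys are assumed to match your client's config format, and the server label and helper name are hypothetical.

```python
import json

CONTEXT7_URL = "https://mcp.context7.com/mcp"


def remote_server_entry(name, url):
    """Hypothetical helper: config for a remote MCP server reached over HTTP."""
    # Assumed key names; check them against your client's documentation.
    # There is no "command" key because nothing runs locally.
    return {"mcpServers": {name: {"type": "http", "url": url}}}


config = remote_server_entry("context7", CONTEXT7_URL)
print(json.dumps(config, indent=2))
```

The entry holds no credentials, since authentication happens when Context7 prompts for it.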

Code Simplifier

Agent that simplifies and refines code for clarity, consistency, and maintainability while preserving its functionality.

Playwright

Microsoft's MCP server for browser automation and end-to-end testing. It lets Claude interact with web pages, take screenshots, fill in forms, click elements, and run automated browser test workflows.
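
An MCP client drives a browser workflow like this as a sequence of JSON-RPC tools/call requests. A minimal sketch that only builds the messages, leaving out the initialization handshake and transport. The tool names browser_navigate and browser_take_screenshot, their arguments, and the target URL are assumptions; the server's tools/list response gives the real names and schemas.

```python
import json


def tool_calls(steps):
    """Hypothetical helper: turn (tool, arguments) pairs into JSON-RPC requests."""
    return [
        {
            "jsonrpc": "2.0",
            "id": request_id,  # lets the client match each response to its request
            "method": "tools/call",
            "params": {"name": name, "arguments": arguments},
        }
        for request_id, (name, arguments) in enumerate(steps, start=1)
    ]


# Assumed tool names and arguments; confirm them with tools/list.
requests = tool_calls([
    ("browser_navigate", {"url": "https://example.com"}),
    ("browser_take_screenshot", {}),
])

# Serialize one compact JSON message per line.
for request in requests:
    print(json.dumps(request, separators=(",", ":")))
```

A real client would typically wait for each response before sending the next request, since later steps depend on the page state left by earlier ones.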