AI Social Hub by MakeBox

Connect an authorized CRM location for social planning, contacts, conversations, calendars and deals. Sign in to MakeBox and connect your location; MCP access requires a separate subscription.

What’s included

  • AI Social Hub: Connects to social.makebox.ai

  • social-workflow: Helps an authorized AI Social Hub & CRM user manage social content, customer conversations, bookings and sales where the connector exposes those tools.

HubSpot

Auto-connect

CRM context for every answer, insight, and action

Small Business

Pre-built small business workflows to help you run and grow your business. Supports most of the tools you already use. You approve every step that touches money or customers. Install it, then ask Claude to help you get onboarded.

Microsoft 365

Access SharePoint, OneDrive, Outlook, and Teams directly in Claude

Shopify

Build, manage, and analyze your Shopify store

ClickUp

Auto-connect

Project management & collaboration for teams & agents

monday.com

Auto-connect

monday.com project management & CRM for projects, tasks, portfolios, boards, workflows, milestones, dependencies, forms, dashboards, cross-project portfolio status, and critical paths.
