AI Video Enhancer Studio

Control AI Video Enhancer Studio on your Windows PC from your AI agent: upscale, stabilize, denoise, and convert the frame rate of videos on an NVIDIA RTX GPU. Runs locally on your files.

Other plugins

Frontend Design

Frontend design skill for UI/UX implementation.

Superpowers

Core skills library for Claude Code: TDD, debugging, collaboration patterns, and proven techniques.

Code Review

Automated code review for pull requests, using multiple specialized agents with confidence-based scoring.
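
One way to picture confidence-based scoring is as a filter over what several agents report. This is a minimal sketch, not the plugin's own logic: the Finding type, the filter_findings helper, and the agent names are all hypothetical. The 0-100 scale and the default threshold of 80 match the plugin's.

```python
from dataclasses import dataclass


@dataclass(frozen=True)
class Finding:
    """Hypothetical record of one issue reported by one review agent."""
    agent: str
    message: str
    confidence: int  # Score on a 0-100 scale


def filter_findings(findings, threshold=80):
    """Keep findings at or above the threshold, highest score first."""
    kept = [f for f in findings if f.confidence >= threshold]
    return sorted(kept, key=lambda f: f.confidence, reverse=True)


# Hypothetical agent names and findings, for illustration only.
findings = [
    Finding("bugs", "Possible off-by-one in loop bound", 85),
    Finding("style", "Variable name could be clearer", 40),
    Finding("security", "User input reaches a shell command", 95),
]

reported = filter_findings(findings)
for f in reported:
    print(f.agent, f.confidence, f.message)
```

In a scheme like this, raising the threshold trades fewer false positives for a higher chance of dropping a real issue.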

Context7

Upstash Context7 MCP server for up-to-date documentation lookup. Connects to Context7's hosted remote MCP server (https://mcp.context7.com/mcp) to pull version-specific documentation and code examples directly from source repositories into your LLM context. No local Node.js or npx is required. Authenticate with Context7 when prompted.
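
Because the server is hosted remotely, a client entry for it may need little more than the URL. The sketch below prints such an entry as JSON. Only the URL comes from this listing; the mcpServers, type, and url keys and the entry name context7 are assumptions about the client's config format, so check them against your client's documentation.

```python
import json

# Assumption: the client reads an "mcpServers" map and accepts "type": "http".
config = {
    "mcpServers": {
        "context7": {  # hypothetical entry name
            "type": "http",
            "url": "https://mcp.context7.com/mcp",
        }
    }
}

# There is no "command" key because nothing is launched locally.
config_json = json.dumps(config, indent=2)
print(config_json)
```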

Code Simplifier

Agent that simplifies and refines code for clarity, consistency, and maintainability while preserving functionality.

Playwright

Browser automation and end-to-end testing MCP server by Microsoft. Enables Claude to interact with web pages, take screenshots, fill forms, click elements, and perform automated browser testing workflows.
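
If the server is run locally, a client entry would typically name a command to launch. This sketch prints one possible entry as JSON. The mcpServers, command, and args keys, the entry name playwright, and launching the @playwright/mcp package through npx are assumptions not stated in this listing.

```python
import json

# Assumption: the client starts local MCP servers from "command" plus "args".
config = {
    "mcpServers": {
        "playwright": {  # hypothetical entry name
            "command": "npx",  # assumes Node.js is installed locally
            "args": ["@playwright/mcp@latest"],  # assumed package name
        }
    }
}

config_json = json.dumps(config, indent=2)
print(config_json)
```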