AI Visibility - Automations.app

14 evidence-based skills covering sampled AI answer visibility, prompt panels, brand mentions, citations, recommendations, competitive gaps, factual accuracy, variation, and reporting across AI assistants. Instruction-only: no built-in network client, telemetry, or live integration.

What’s included

  • ai-visibility-answer-position: Classify documented recommendation placement without claiming a universal AI ranking.
  • ai-visibility-baseline: Define a defensible cross-assistant brand visibility baseline from sampled prompts and captured responses.
  • ai-visibility-citation-map: Analyze visible citations and linked source domains, separating attribution, mention, and actual support.
  • ai-visibility-competitor-gap: Compare named competitors on the same prompt panel and identify evidenced gaps without inventing market share.
  • ai-visibility-entity-mentions: Classify entity mentions and distinguish shortlist inclusion from incidental matches.
  • ai-visibility-executive-report: Prepare an evidence-linked briefing separating presence, citation, factual accuracy, and next actions.
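
The skills are instruction-only, so the following is not the plugin's code. It is a minimal sketch of how captured responses might be tallied for mention classification, a per-assistant baseline, cited domains, and competitor gaps. The Capture record, every function name, the brand and assistant names, the URLs, and the sample answers are hypothetical. The reviewer-labeled shortlist and the Wilson score interval are assumptions chosen for illustration.

```python
import math
import re
from collections import Counter
from dataclasses import dataclass
from urllib.parse import urlparse


@dataclass(frozen=True)
class Capture:
    """Hypothetical record: one captured answer to one panel prompt."""
    assistant: str
    prompt_id: str
    text: str
    shortlist: tuple  # assumption: brands a reviewer marked as recommended
    links: tuple      # URLs visibly cited in the answer


def classify(capture, brand):
    """Separate shortlist inclusion from an incidental text match."""
    if brand in capture.shortlist:
        return "shortlist"
    if re.search(rf"\b{re.escape(brand)}\b", capture.text, re.IGNORECASE):
        return "incidental"
    return "absent"


def wilson(hits, n, z=1.96):
    """Wilson score interval for a proportion (assumed choice, about 95%)."""
    if n == 0:
        return (0.0, 1.0)
    p = hits / n
    denom = 1 + z * z / n
    centre = (p + z * z / (2 * n)) / denom
    half = z * math.sqrt(p * (1 - p) / n + z * z / (4 * n * n)) / denom
    return (max(0.0, centre - half), min(1.0, centre + half))


def baseline(captures, brand):
    """Per assistant: (answers with the brand present, sample size, interval)."""
    result = {}
    for name in sorted({c.assistant for c in captures}):
        rows = [c for c in captures if c.assistant == name]
        hits = sum(classify(c, brand) != "absent" for c in rows)
        result[name] = (hits, len(rows), wilson(hits, len(rows)))
    return result


def cited_domains(captures):
    """Count linked hostnames; this does not check that a link supports a claim."""
    return Counter(urlparse(url).hostname for c in captures for url in c.links)


def gaps(captures, brand, rival):
    """(assistant, prompt) pairs where the rival is shortlisted and the brand is not."""
    return sorted({
        (c.assistant, c.prompt_id)
        for c in captures
        if classify(c, rival) == "shortlist" and classify(c, brand) != "shortlist"
    })


# Invented sample data, for illustration only.
PANEL = [
    Capture("assistant-a", "p1", "Try Acme or Globex.",
            ("Acme", "Globex"), ("https://example.com/review",)),
    Capture("assistant-a", "p2", "Pick Globex; some users compare it with Acme.",
            ("Globex",), ()),
    Capture("assistant-b", "p1", "Globex fits best.",
            ("Globex",), ("https://example.com/list", "https://example.org/x")),
]

if __name__ == "__main__":
    print(baseline(PANEL, "Acme"))
    print(cited_domains(PANEL))
    print(gaps(PANEL, "Acme", "Globex"))
```

Reporting counts and sample sizes per assistant keeps the result tied to the sampled panel rather than implying a universal ranking or market share. The interval treats captures as independent, which repeated runs of one prompt may not be.
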