Provides access to Aiera's financial data APIs, covering live events, filings, company publications, equities, indexes, sectors, watchlists, and Third Bridge events.
Tools
- get_available_indexes
- get_index_constituents
- get_sectors_and_subsectors
- find_events
- get_event
- get_upcoming_events
- find_equities
- get_equity_summaries
- find_filings
- get_filing
- get_available_watchlists
- get_watchlist_constituents
- find_company_docs
- get_company_doc
- get_company_doc_categories
- get_company_doc_keywords
- find_third_bridge_events
- get_third_bridge_event
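
Several tool names in the listing come in `find_*` and `get_*` forms. The listing gives no parameters or behavior for them. The minimal sketch below pairs the tools by name without calling any API; the `singular` and `pair_tools` helpers are hypothetical and not part of the plugin.

```python
# Tool names copied from the listing.
TOOLS = [
    "get_available_indexes", "get_index_constituents",
    "get_sectors_and_subsectors", "find_events", "get_event",
    "get_upcoming_events", "find_equities", "get_equity_summaries",
    "find_filings", "get_filing", "get_available_watchlists",
    "get_watchlist_constituents", "find_company_docs", "get_company_doc",
    "get_company_doc_categories", "get_company_doc_keywords",
    "find_third_bridge_events", "get_third_bridge_event",
]


def singular(noun):
    """Hypothetical helper: naive singular form, sufficient for these names."""
    if noun.endswith("ies"):
        return noun[:-3] + "y"
    return noun[:-1] if noun.endswith("s") else noun


def pair_tools(tools):
    """Hypothetical helper: map each find_* tool to its get_* name match, or None."""
    available = set(tools)
    pairs = {}
    for name in tools:
        if not name.startswith("find_"):
            continue
        # Match find_<plural> to get_<singular> by name only.
        candidate = "get_" + singular(name[len("find_"):])
        pairs[name] = candidate if candidate in available else None
    return pairs


for find_tool, get_tool in pair_tools(TOOLS).items():
    print(f"{find_tool} -> {get_tool}")
```

Under this naming rule, four of the five `find_*` tools have a direct match. `find_equities` does not, because there is no `get_equity` tool in the listing.
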
Only use plugins from developers you trust. Anthropic does not control which tools developers make available and cannot verify that they will work as intended or that they won’t change.

