Aikido Security

Aikido Security scanning for Claude Code: SAST, secrets, and IaC vulnerability detection through the Aikido MCP server.

Aikido Security scanning for Claude Code checks the code you write or modify for vulnerabilities found by static application security testing (SAST), exposed secrets, and Infrastructure-as-Code (IaC) misconfigurations. Powered by the Aikido MCP server, it scans your files in real time and guides Claude to fix issues before they ship.

The plugin automatically identifies files generated or changed during your session and runs a full security scan on them (up to 50 files per request). When the scan finds vulnerabilities, the plugin applies the remediation guidance and re-scans, repeating up to three times and stopping as soon as the code is clean. Each finding includes its title, severity, location, and line numbers.
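
The scan, fix, and re-scan cycle can be sketched as the loop below. This is a minimal illustration, not the plugin's source code. The limit of 50 files per request, the cap of three repeats, and the four finding fields come from the description above. The names Finding, scan_and_fix, toy_scan, and toy_fix are hypothetical.

```python
from dataclasses import dataclass
from typing import Callable, List, Tuple

MAX_FILES_PER_REQUEST = 50  # per-request limit from the description
MAX_FIX_ROUNDS = 3          # fix and re-scan repeats up to three times


@dataclass
class Finding:
    """Hypothetical shape for the four fields each finding reports."""
    title: str
    severity: str
    path: str
    lines: Tuple[int, int]  # first and last affected line


ScanBatch = Callable[[List[str]], List[Finding]]


def scan_and_fix(
    paths: List[str],
    scan_batch: ScanBatch,
    apply_fix: Callable[[Finding], None],
) -> Tuple[List[Finding], int]:
    """Hypothetical helper: return (remaining findings, fix rounds used)."""
    findings = scan_batch(paths)
    rounds = 0
    # Stop when the scan is clean or the round limit is reached.
    while findings and rounds < MAX_FIX_ROUNDS:
        for finding in findings:
            apply_fix(finding)
        findings = scan_batch(paths)
        rounds += 1
    return findings, rounds


# Toy in-memory project: 20 clean files and one hardcoded secret.
files = {f"mod_{i}.py": "x = 1" for i in range(20)}
files["config.py"] = 'API_KEY = "hardcoded"'
assert len(files) <= MAX_FILES_PER_REQUEST  # the toy project fits in one request


def toy_scan(batch: List[str]) -> List[Finding]:
    """Hypothetical stand-in for the scanner: a plain substring match."""
    return [
        Finding("Hardcoded secret", "high", path, (1, 1))
        for path in batch
        if 'API_KEY = "' in files[path]
    ]


def toy_fix(finding: Finding) -> None:
    """Hypothetical stand-in for remediation: read the key from the environment."""
    files[finding.path] = 'import os\nAPI_KEY = os.environ["API_KEY"]'


remaining, rounds_used = scan_and_fix(list(files), toy_scan, toy_fix)
print(remaining, rounds_used)  # prints: [] 1
```

The round limit guarantees that the loop ends even when a fix does not resolve a finding; in that case the sketch returns the unresolved findings for manual review.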

How to use: After installing the plugin, get an Aikido API key from app.aikido.dev → Settings → Integrations → IDE Plugins, then run /aikido:setup your-api-key (replacing your-api-key with that key) to configure it. Run /aikido:scan to scan new or modified files for security issues, apply fixes, and re-scan until clean.

You can also ask Claude in plain language, for example "scan my code for security vulnerabilities" or "check for exposed secrets in the files I changed."

Requires Node.js 18 or later and an Aikido API key.
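
One way to confirm the Node.js requirement before setup is a small check like the sketch below. It is not part of the plugin. It assumes the executable is named node and is on your PATH, and it relies on node --version printing a string such as v18.19.0. The helper names node_major and node_is_supported are hypothetical.

```python
import re
import shutil
import subprocess

MIN_NODE_MAJOR = 18  # minimum version required by the plugin


def node_major(version_output: str) -> int:
    """Hypothetical helper: extract the major version from e.g. 'v18.19.0'."""
    match = re.match(r"v?(\d+)\.", version_output.strip())
    if match is None:
        raise ValueError(f"unrecognized version string: {version_output!r}")
    return int(match.group(1))


def node_is_supported() -> bool:
    """Hypothetical helper: True if Node.js 18 or later is on the PATH."""
    node = shutil.which("node")  # assumption: the executable is named "node"
    if node is None:
        return False
    result = subprocess.run(
        [node, "--version"], capture_output=True, text=True, check=True
    )
    return node_major(result.stdout) >= MIN_NODE_MAJOR


if __name__ == "__main__":
    print("Node.js OK" if node_is_supported() else "Install Node.js 18 or later")
```

The major version is compared as an integer because a string comparison would wrongly rank "9" above "18".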

Other plugins

Frontend Design

Frontend design skill for UI/UX implementation

Superpowers

Core skills library for Claude Code: TDD, debugging, collaboration patterns, and proven techniques

Code Review

Automated code review for pull requests using multiple specialized agents with confidence-based scoring

Context7

Upstash Context7 MCP server for up-to-date documentation lookup. Connects to Context7's hosted remote MCP server (https://mcp.context7.com/mcp) to pull version-specific documentation and code examples directly from source repositories into your LLM context. No local Node.js or npx is required. Authenticate with Context7 when prompted.

Code Simplifier

Agent that simplifies and refines code for clarity, consistency, and maintainability while preserving functionality

Playwright

Browser automation and end-to-end testing MCP server by Microsoft. Lets Claude interact with web pages, take screenshots, fill forms, click elements, and run automated browser tests.