Airbnb Search & Listings

Search Airbnb listings with advanced filtering and get detailed property information

A Desktop Extension for searching Airbnb listings with filters such as location, dates, guest count, and price range. It also retrieves detailed information about a specific property, including amenities, policies, location details, and highlights. The extension respects robots.txt by default, with an option to override this behavior for testing purposes.
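
The robots.txt behavior can be pictured as a check that runs before each page request. This is a minimal sketch using Python's standard urllib.robotparser, not the extension's own code; the sample rules, the example.com URLs, the user agent string, the may_fetch helper, and the ignore_robots flag are all hypothetical.

```python
from urllib.robotparser import RobotFileParser

# Assumption: made-up rules for illustration, not Airbnb's actual robots.txt.
SAMPLE_ROBOTS = """\
User-agent: *
Disallow: /private/
"""


def may_fetch(robots_txt: str, user_agent: str, url: str,
              ignore_robots: bool = False) -> bool:
    """Hypothetical helper: decide whether a URL may be requested."""
    # The override (hypothetical name) skips the check; it is off by default.
    if ignore_robots:
        return True
    parser = RobotFileParser()
    parser.parse(robots_txt.splitlines())
    return parser.can_fetch(user_agent, url)


AGENT = "example-bot"  # hypothetical user agent
print(may_fetch(SAMPLE_ROBOTS, AGENT, "https://example.com/rooms/1"))    # True
print(may_fetch(SAMPLE_ROBOTS, AGENT, "https://example.com/private/1"))  # False
print(may_fetch(SAMPLE_ROBOTS, AGENT, "https://example.com/private/1",
                ignore_robots=True))                                     # True
```

Defaulting the flag to False means a caller has to opt out of the rules explicitly, which matches an override meant only for testing.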

Tools

  • airbnb_search
  • airbnb_listing_details

Only use plugins from developers you trust. Anthropic does not control which tools developers make available and cannot verify that they will work as intended or that they won’t change.
