Airfield Directory

Airfield reports, fees, and aviation data for general aviation (GA) pilots

Your AI co-pilot for flight planning. Free and public, with no account needed.

  • Search 40,000+ airfields worldwide by ICAO code, name, or city.
  • Get live METAR/TAF weather with runway-specific crosswind analysis and hazard decoding.
  • Compare landing fees and fuel prices from Aerops.
  • Read community pilot reports with insider tips on transport, facilities, and local quirks.
  • Run geographic searches.
  • View live airfield webcams.
  • Plan routes across regions, filtering by IFR capability, fuel type, runway length, and community rating.
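
Runway-specific crosswind analysis comes down to splitting the METAR wind into a component along the runway and a component across it. Here is a minimal sketch of that standard trigonometry, not the plugin's own code. The function name, the sample report, the station code XXXX, and the choice to use the gust speed when one is reported are all assumptions. It handles only wind groups with a fixed direction given in knots.

```python
import math
import re

# METAR wind group: 3-digit direction, speed, optional gust, in knots.
# Variable (VRB) winds and MPS units are not handled in this sketch.
WIND_RE = re.compile(r"\b(\d{3})(\d{2,3})(?:G(\d{2,3}))?KT\b")


def wind_components(metar: str, runway_true_heading: float) -> tuple[float, float]:
    """Hypothetical helper: return (headwind, crosswind) in knots.

    A negative headwind is a tailwind. A positive crosswind comes from
    the right of the runway heading, a negative one from the left.
    """
    match = WIND_RE.search(metar)
    if match is None:
        raise ValueError("no fixed-direction wind group in knots found")
    direction = int(match.group(1))
    # Assumption: use the gust speed when present, as the conservative case.
    speed = int(match.group(3) or match.group(2))
    angle = math.radians(direction - runway_true_heading)
    return speed * math.cos(angle), speed * math.sin(angle)


# Made-up report: wind from 300 degrees at 20 kt, runway true heading 270.
sample = "XXXX 121250Z 30020KT 9999 FEW030 15/08 Q1015"
head, cross = wind_components(sample, 270)
print(f"headwind {head:.1f} kt, crosswind {cross:.1f} kt")
# prints: headwind 17.3 kt, crosswind 10.0 kt
```

METAR wind directions are referenced to true north, while runway numbers normally follow magnetic heading, so the sketch takes the true heading to keep both angles in the same reference.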

Tools

  • taxonomy_list
  • airfield_search
  • airfield_list_by_h3
  • airfield_get
  • airfield_weather_get
  • airfield_webcam_image
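
The listing names the tools but not their parameters or response formats. As an illustration only, the sketch below shows how airfield records could be filtered by IFR capability, fuel type, runway length, and community rating. The record fields, the function name, the station codes, and all values are hypothetical and do not reflect what airfield_search actually accepts or returns.

```python
from dataclasses import dataclass


@dataclass(frozen=True)
class Airfield:
    # Hypothetical fields; the real response schema is not documented here.
    icao: str
    ifr: bool
    fuels: frozenset[str]
    longest_runway_m: int
    rating: float


def shortlist(
    airfields: list[Airfield],
    need_ifr: bool,
    fuel: str,
    min_runway_m: int,
    min_rating: float,
) -> list[Airfield]:
    """Hypothetical helper: keep airfields meeting every criterion, best rated first."""
    matches = [
        a
        for a in airfields
        if (a.ifr or not need_ifr)
        and fuel in a.fuels
        and a.longest_runway_m >= min_runway_m
        and a.rating >= min_rating
    ]
    return sorted(matches, key=lambda a: a.rating, reverse=True)


# Made-up sample records.
candidates = [
    Airfield("XXXA", True, frozenset({"100LL", "JET A-1"}), 1800, 4.1),
    Airfield("XXXB", False, frozenset({"100LL"}), 700, 4.8),
    Airfield("XXXC", True, frozenset({"100LL"}), 1200, 4.6),
]
print([a.icao for a in shortlist(candidates, True, "100LL", 1000, 4.0)])
# prints: ['XXXC', 'XXXA']
```

Passing need_ifr=False relaxes the IFR criterion rather than inverting it, so IFR-capable airfields remain in the results for a VFR trip.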

Only use plugins from developers you trust. Anthropic does not control which tools developers make available and cannot verify that they will work as intended or that they won’t change.

Other plugins

Google Drive

Search, read, and upload files instantly

By Google

Gmail

Draft replies, summarize threads, and search your inbox

By Google

Google Calendar

Manage your schedule and coordinate meetings effortlessly

By Google

Microsoft 365

Access SharePoint, OneDrive, Outlook, and Teams directly in Claude

By Anthropic

Canva

Auto-connect

Search, create, autofill, and export Canva designs

By Canva

Slack

Auto-connect

Send messages, create canvases, and fetch Slack data

By Slack
