Airmail

Manage emails, calendars, contacts, and more from Claude using Airmail's MCP server.

Airmail MCP connects Claude to the Airmail email client for macOS. Through it, Claude can read, search, compose, and organize emails, manage calendars and reminders, and search contacts. The bridge connects locally to Airmail on your Mac, but the data that AI tools retrieve is processed by your chosen AI provider.

Tools

  • manage_capabilities
  • start_convo
  • get_account_settings
  • update_account_settings
  • get_vacation_settings
  • set_vacation_settings
  • mark_messages
  • archive_messages
  • trash_messages
  • move_messages
  • copy_messages
  • snooze_messages
  • add_to_list
  • delete_messages
  • empty_folder
  • refresh_inbox
  • enable_disable_account
  • share_icloud
  • list_aliases
  • create_alias
  • update_alias
  • delete_alias
  • list_calendars
  • list_events

Only use plugins from developers you trust. Anthropic does not control which tools developers make available and cannot verify that they will work as intended or that they won’t change.
