AirOps

Craft content that wins AI search

Access your AirOps workspaces, Brand Kits, and answer engine optimization (AEO) analytics

Tools

  • list_workspaces
  • list_brand_kits
  • get_brand_kit
  • list_brand_kit_competitors
  • list_personas
  • list_topics
  • list_aeo_prompts
  • get_prompt_answers
  • query_analytics
  • list_pages
  • get_page_details
  • get_page_prompts
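
The listing gives tool names only, so here is a minimal sketch of how a client might request one of them. AirOps has a Model Context Protocol (MCP) connector, and in MCP a tool is invoked with a JSON-RPC 2.0 `tools/call` request. The tool names come from the list above, while the `build_tool_call` helper is hypothetical.

```python
import json
from typing import Any, Dict, Optional

# Tool names copied from the AirOps listing.
AIROPS_TOOLS = frozenset({
    "list_workspaces", "list_brand_kits", "get_brand_kit",
    "list_brand_kit_competitors", "list_personas", "list_topics",
    "list_aeo_prompts", "get_prompt_answers", "query_analytics",
    "list_pages", "get_page_details", "get_page_prompts",
})


def build_tool_call(request_id: int, name: str,
                    arguments: Optional[Dict[str, Any]] = None) -> str:
    """Hypothetical helper: serialize a request for one listed tool."""
    if name not in AIROPS_TOOLS:
        raise ValueError(f"unknown tool: {name}")
    # MCP invokes a tool through the JSON-RPC "tools/call" method.
    request = {
        "jsonrpc": "2.0",
        "id": request_id,
        "method": "tools/call",
        "params": {"name": name, "arguments": arguments or {}},
    }
    return json.dumps(request)


# Arguments are left empty here; the listing gives no schemas.
print(build_tool_call(1, "list_brand_kits"))
```

The sketch only builds the request text and sends nothing. A real MCP client would read each tool's argument schema from the server's `tools/list` response rather than hard-coding names.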

Only use plugins from developers you trust. Anthropic does not control which tools developers make available and cannot verify that they will work as intended or that they won’t change.

Other plugins

Metricool Social Media Management

Schedule posts, and analyze and manage social media with AI

By Metricool

Windsor.ai

Report on Instagram, Meta Ads, Google Ads, Google Analytics, Google Search Console, Google Business Profile, YouTube, TikTok, LinkedIn & 350+ sources, and manage ads and posts.

By Windsor.ai

Windsor.ai for Social Media

Analyze and post organic social content across Instagram, Facebook, TikTok, YouTube, LinkedIn, Threads and Google Business Profile. Reply to comments and reviews, and update videos and listings.

By Windsor.ai

Supermetrics Marketing Analytics

Analyze & manage ad campaigns and social media. PPC, SEO, ecommerce & social media analytics across Google Ads, Meta Ads, Facebook Ads, TikTok Ads, LinkedIn Ads, Instagram, Google Analytics, Search Console & more

By Supermetrics

Buffer

Plan, schedule and analyze your social media posts

By Buffer

Klaviyo

Report, strategize & create with real-time Klaviyo data

By Klaviyo
