Airtable

  • Installs: 1,355

Airtable is the database and operations layer for your agents, whether they run product, marketing, sales, ops, HR, or a custom business app. It combines structured data with multiplayer visual surfaces (grid, kanban, calendar, gallery, timeline) that humans and agents share. It also offers sync integrations to Jira, Salesforce, Zendesk, Google Drive, Databricks, and the rest of your stack, all backed by enterprise governance. This plugin makes Claude fluent in Airtable: creating bases and schemas, working with records, and sharing UI for collaboration. It bundles the official Airtable MCP server.
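
To give a feel for what "working with records" involves, here is a minimal sketch that shapes rows into create-record requests. It assumes the layout of Airtable's public Web API (a records list of fields objects, at most 10 records per request) and is not the plugin's or the MCP server's implementation. The base ID, table name, field names, and helper function are hypothetical.

```python
import json
from urllib.parse import quote

# Assumption: Airtable Web API root and its per-request record limit.
API_ROOT = "https://api.airtable.com/v0"
BATCH_SIZE = 10


def build_create_requests(base_id, table, rows):
    """Hypothetical helper: return (url, json_body) pairs, one per batch."""
    # Table names can contain spaces, so percent-encode them for the URL path.
    url = f"{API_ROOT}/{base_id}/{quote(table, safe='')}"
    batches = []
    for start in range(0, len(rows), BATCH_SIZE):
        chunk = rows[start:start + BATCH_SIZE]
        # Each row becomes one record whose cell values sit under "fields".
        body = {"records": [{"fields": row} for row in chunk]}
        batches.append((url, json.dumps(body)))
    return batches


# Hypothetical base, table, and fields; nothing is sent over the network.
rows = [{"Name": f"Task {i}", "Status": "Todo"} for i in range(1, 13)]
batches = build_create_requests("appEXAMPLE", "Launch Tasks", rows)
for url, body in batches:
    print(url, len(json.loads(body)["records"]))
```

Twelve rows become two requests, one with 10 records and one with 2. Actually sending them would also need an access token.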

Other plugins

Frontend Design

Frontend design skill for UI/UX implementation

Superpowers

Core skills library for Claude Code: TDD, debugging, collaboration patterns, and proven techniques

Code Review

Automated code review for pull requests using multiple specialized agents with confidence-based scoring

Context7

Upstash Context7 MCP server for up-to-date documentation lookup. Connects to Context7's hosted remote MCP server (https://mcp.context7.com/mcp), so no local Node.js or npx is required. Pulls version-specific documentation and code examples directly from source repositories into your LLM context. Authenticate with Context7 when prompted.

Code Simplifier

Agent that simplifies and refines code for clarity, consistency, and maintainability while preserving functionality

Playwright

Browser automation and end-to-end testing MCP server by Microsoft. Enables Claude to interact with web pages, take screenshots, fill forms, click elements, and perform automated browser testing workflows.
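
The Context7 and Playwright entries hint at two ways a client can reach an MCP server: over HTTP at a hosted URL, or as a local process. Here is a minimal sketch of the difference, assuming the common mcpServers JSON layout. Only the Context7 URL comes from the listing; the key names, the helper functions, and the npx launch command for Playwright are assumptions, and the plugins may be configured differently.

```python
import json


def remote_server(url):
    """Hypothetical helper: a hosted server needs only a URL, no local runtime."""
    return {"type": "http", "url": url}  # assumed key names


def local_server(command, *args):
    """Hypothetical helper: a local server is a process the client launches."""
    return {"command": command, "args": list(args)}  # assumed key names


config = {
    "mcpServers": {
        # URL taken from the Context7 listing.
        "context7": remote_server("https://mcp.context7.com/mcp"),
        # Assumption: Playwright's server is started through npx.
        "playwright": local_server("npx", "@playwright/mcp@latest"),
    }
}

print(json.dumps(config, indent=2))
```

The remote entry has no command to run, which is why it needs no local Node.js or npx.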