Airtable

Bring your structured data to Claude

Bring operational data and context into your Claude conversations. You can ask questions, create and update records, and analyze your data, all through conversation. Use Airtable data as input to the work you're doing in Claude, such as building a landing page from content you've organized in Airtable, or make quick updates to Airtable without leaving the chat. Airtable for Claude is ideal whenever a conversation needs quick access to structured internal data.

Tools

  • create_field
  • create_records_for_table
  • create_table
  • get_table_schema
  • list_bases
  • list_records_for_table
  • list_tables_for_base
  • ping
  • search_bases
  • update_field
  • update_records_for_table
  • update_table
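
Judging by their names, these tools appear to split into ones that read data and ones that change it. The following is a minimal sketch of that split, assuming each name's prefix reflects what the tool does (an inference from the names alone, not documented behavior). The tool names come from the list above; the prefix sets and the helpers `classify` and `group_tools` are hypothetical and not part of the plugin.

```python
# Tool names copied from the plugin's tool list.
TOOLS = [
    "create_field",
    "create_records_for_table",
    "create_table",
    "get_table_schema",
    "list_bases",
    "list_records_for_table",
    "list_tables_for_base",
    "ping",
    "search_bases",
    "update_field",
    "update_records_for_table",
    "update_table",
]

# Assumption: the name prefix indicates whether a tool reads or modifies data.
READ_PREFIXES = ("get_", "list_", "search_")
WRITE_PREFIXES = ("create_", "update_")


def classify(tool: str) -> str:
    """Hypothetical helper: label a tool name as read, write, or other."""
    if tool.startswith(WRITE_PREFIXES):
        return "write"
    if tool.startswith(READ_PREFIXES):
        return "read"
    # Names with an unrecognized prefix are not assumed to be read-only.
    return "other"


def group_tools(tools: list[str]) -> dict[str, list[str]]:
    """Hypothetical helper: bucket tool names by label, preserving order."""
    groups: dict[str, list[str]] = {"read": [], "write": [], "other": []}
    for tool in tools:
        groups[classify(tool)].append(tool)
    return groups


if __name__ == "__main__":
    for label, names in group_tools(TOOLS).items():
        print(f"{label}: {len(names)}")
    # read: 5
    # write: 6
    # other: 1
```

Under that assumption, five tools support asking questions and analyzing data, six support creating and updating fields, records, and tables, and `ping` falls outside both groups.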

Only use plugins from developers you trust. Anthropic does not control which tools developers make available and cannot verify that they will work as intended or that they won’t change.

Notion

Auto-connect

Connect your Notion workspace to search, update, and power workflows across tools

By Notion

Supabase

Auto-connect

Manage databases, authentication, and storage

By Supabase

Cloudflare

Build websites and applications, and manage your Cloudflare account

By Cloudflare

Lovable

Auto-connect

Build, iterate, inspect, and deploy Lovable apps

By Lovable

Google Cloud BigQuery

BigQuery: Advanced analytical insights for agents

By Google

athletedata

Connect Garmin, WHOOP, Oura, Apple Health, and 40+ apps so Claude can analyze your training, sleep, and heart rate variability (HRV), and send workouts straight to your watch

By HealthspanOS AG
