Airwallex

  • Made by Airwallex
  • Installs: 98

Airwallex CLI plugin for Claude, with skills for payments, billing, invoicing, beneficiary creation, card provisioning, and cash flow management.

Other plugins

Frontend Design

Frontend design skill for UI/UX implementation

Superpowers

Core skills library for Claude Code: TDD, debugging, collaboration patterns, and proven techniques

Code Review

Automated code review for pull requests using multiple specialized agents with confidence-based scoring

Context7

Upstash Context7 MCP server for up-to-date documentation lookup. Connects to Context7's hosted remote MCP server (https://mcp.context7.com/mcp) to pull version-specific documentation and code examples directly from source repositories into your LLM context. No local Node.js or npx is required. Authenticate with Context7 when prompted.
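
A minimal sketch of why a hosted server needs no local runtime: the client entry only has to name a URL, with no command to launch. The URL comes from the listing. The "mcpServers" / "type" / "url" layout, the server name "context7", and the helper remote_mcp_entry are assumptions for illustration, not the plugin's actual configuration.

```python
import json


def remote_mcp_entry(name: str, url: str) -> dict:
    """Hypothetical helper: describe a hosted MCP server by its URL alone."""
    # Assumed layout: a "mcpServers" map keyed by server name.
    # There is no "command" or "args" key, since nothing is started locally.
    return {"mcpServers": {name: {"type": "http", "url": url}}}


# "context7" is an assumed name; the URL is the one given in the listing.
config = remote_mcp_entry("context7", "https://mcp.context7.com/mcp")
print(json.dumps(config, indent=2))
```

The sketch stores no credentials, since authentication happens when Context7 prompts for it.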

Code Simplifier

Agent that simplifies and refines code for clarity, consistency, and maintainability while preserving functionality

Playwright

Browser automation and end-to-end testing MCP server by Microsoft. Enables Claude to interact with web pages, take screenshots, fill forms, click elements, and run automated browser testing workflows.