Airwallex AgentOS

Bring Airwallex's global financial infrastructure to Claude. Orchestrate actions across your account in plain language: for example, set up invoices from a purchase order (PO), onboard suppliers from invoices, and check your current cash position across currencies. AgentOS bundles pre-built finance Skills with MCP servers, and a public CLI connects your agent to Airwallex's capabilities.

  • Installs: 243
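
To illustrate what a cash position across currencies involves, here is a minimal sketch, assuming balances and exchange rates have already been retrieved. The function name cash_position, its parameters, and all amounts and rates are hypothetical; this is not the AgentOS or Airwallex API.

```python
from decimal import Decimal


def cash_position(balances, rates, reporting):
    """Hypothetical helper: total all balances in one reporting currency.

    balances:  currency code -> amount held in that currency
    rates:     currency code -> units of the reporting currency per 1 unit
    reporting: currency code to report the total in
    """
    total = Decimal("0")
    for currency, amount in balances.items():
        # The reporting currency needs no conversion; a missing rate raises KeyError.
        rate = Decimal("1") if currency == reporting else rates[currency]
        total += amount * rate
    # Round once at the end (assumes a two-decimal reporting currency).
    return total.quantize(Decimal("0.01"))


# Made-up balances and rates, for illustration only.
balances = {
    "USD": Decimal("1000.00"),
    "EUR": Decimal("500.00"),
    "AUD": Decimal("2000.00"),
}
rates = {"EUR": Decimal("1.10"), "AUD": Decimal("0.65")}

print(cash_position(balances, rates, "USD"))  # 2850.00
```

Decimal avoids binary floating-point error in monetary amounts, and rounding only the final total keeps per-currency rounding errors from accumulating.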

Other plugins

Frontend Design

Frontend design skill for UI/UX implementation.

Superpowers

Core skills library for Claude Code: test-driven development (TDD), debugging, collaboration patterns, and proven techniques.

Code Review

Automated code review for pull requests, using multiple specialized agents with confidence-based scoring.

Context7

Upstash Context7 MCP server for up-to-date documentation lookup. Connects to Context7's hosted remote MCP server (https://mcp.context7.com/mcp) to pull version-specific documentation and code examples directly from source repositories into your LLM context. No local Node.js or npx is required. Authenticate with Context7 when prompted.
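
A remote MCP server is described by a URL rather than a local command, which is why no Node.js or npx is needed. This minimal sketch builds such an entry as JSON. Only the URL comes from the listing; the helper remote_mcp_config is hypothetical, and the mcpServers/type/url layout is an assumption about the client's config format, not the plugin's published configuration.

```python
import json


def remote_mcp_config(name, url):
    """Hypothetical helper: describe one remote MCP server by URL."""
    # Assumed layout: an HTTP transport and a URL, with no local command to launch.
    return {"mcpServers": {name: {"type": "http", "url": url}}}


# The server name "context7" is an illustrative label.
config = remote_mcp_config("context7", "https://mcp.context7.com/mcp")
print(json.dumps(config, indent=2))
```

The entry holds no credentials, since authentication happens when Context7 prompts for it.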

Code Simplifier

Agent that simplifies and refines code for clarity, consistency, and maintainability while preserving functionality.

Playwright

Browser automation and end-to-end testing MCP server by Microsoft. Enables Claude to interact with web pages, take screenshots, fill forms, click elements, and perform automated browser testing workflows.