Airwallex

Manage global finances

Bring Airwallex's global financial capabilities to Claude. Orchestrate actions across your account in plain language: set up invoices from a purchase order (PO), onboard suppliers from invoices, check your current cash position across currencies, and more.
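
Checking a cash position across currencies comes down to converting each balance into one base currency and summing the results. The following is a minimal sketch of that arithmetic, assuming balances and exchange rates have already been fetched (plausibly with the get_account_balances and get_fx_rate tools). The cash_position function, the dictionary shapes, and all amounts and rates are hypothetical and do not reflect Airwallex's actual response formats or market data.

```python
from decimal import ROUND_HALF_UP, Decimal


def cash_position(balances, rates, base):
    """Hypothetical helper: total all balances in a single base currency.

    balances: {currency code: Decimal amount} (assumed shape)
    rates: {currency code: Decimal units of base per 1 unit} (assumed shape)
    """
    total = Decimal("0")
    for currency, amount in balances.items():
        if currency == base:
            total += amount  # already in the base currency
        elif currency in rates:
            total += amount * rates[currency]
        else:
            # Fail loudly instead of silently understating the position.
            raise KeyError(f"no {currency}/{base} rate available")
    # Assumption: the base currency uses two decimal places.
    return total.quantize(Decimal("0.01"), rounding=ROUND_HALF_UP)


# Made-up balances and rates, for illustration only.
balances = {
    "USD": Decimal("1000.00"),
    "EUR": Decimal("500.00"),
    "GBP": Decimal("200.00"),
}
rates_to_usd = {"EUR": Decimal("1.10"), "GBP": Decimal("1.25")}

position = cash_position(balances, rates_to_usd, "USD")
print(position, "USD")  # 1800.00 USD
```

The sketch uses Decimal rather than float to avoid binary rounding error in monetary amounts, and it rounds once at the end so that per-currency rounding does not accumulate in the total.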

Build and debug your integration by connecting Airwallex's documentation to Claude, so that it can apply integration best practices.

Tools

  • activate_card
  • add_billing_invoice_line_items
  • create_beneficiary
  • create_billing_coupon
  • create_billing_customer
  • create_billing_invoice
  • create_billing_meter
  • create_billing_price
  • create_billing_product
  • create_billing_subscription
  • create_card
  • create_cardholder
  • create_payment_link
  • delete_billing_invoice_line_items
  • finalize_billing_invoice
  • get_account_balances
  • get_account_details
  • get_beneficiary_schema
  • get_fx_rate
  • list_balance_history
  • list_beneficiaries
  • list_billing_coupons
  • list_billing_customers
  • list_billing_invoice_line_items

Only use plugins from developers you trust. Anthropic does not control which tools developers make available and cannot verify that they will work as intended or that they won’t change.

Atlassian

Auto-connect

Search, read, and update Jira, Confluence, Bitbucket, Loom, and other Atlassian apps with your existing Atlassian permissions.

By Atlassian

Supabase

Auto-connect

Manage databases, authentication, and storage

By Supabase

Shopify

Build, manage, and analyze your Shopify store

By Shopify

Vercel

Auto-connect

Analyze, debug, and manage projects and deployments

By Vercel

HubSpot

Auto-connect

CRM context for every answer, insight, and action

By HubSpot

Linear

Auto-connect

Manage issues, projects & team workflows in Linear

By Linear (Linear Orbit, Inc.)
