Airwallex Developer

Integrate with the Airwallex Platform using Claude

The Airwallex Developer Model Context Protocol (MCP) server helps developers integrate with Airwallex by bringing Airwallex documentation, API references, and sandbox testing tools directly into Claude. It supports the full developer lifecycle, from knowledge search and troubleshooting to simulations and go-live testing. Use your sandbox credentials to get started!
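
Because the server speaks MCP, a client can discover what it offers with the protocol's standard `tools/list` request. Here is a minimal sketch of that exchange, assuming the MCP session is already initialized and the result fits on one page. The helper names are the example's own, and the sample response uses the `get_weather` tool from the MCP specification's example, not Airwallex's published schema.

```python
import json


def list_tools_request(request_id):
    """Build the JSON-RPC 2.0 message that asks an MCP server for its tools."""
    return json.dumps({"jsonrpc": "2.0", "id": request_id, "method": "tools/list"})


def required_arguments(response_text):
    """Map each advertised tool name to its required argument names."""
    tools = json.loads(response_text)["result"]["tools"]
    # inputSchema is a JSON Schema object; "required" may be absent.
    return {t["name"]: t["inputSchema"].get("required", []) for t in tools}


# Sample response: the tool comes from the MCP specification's example.
sample_response = json.dumps({
    "jsonrpc": "2.0",
    "id": 1,
    "result": {"tools": [{
        "name": "get_weather",
        "inputSchema": {
            "type": "object",
            "properties": {"location": {"type": "string"}},
            "required": ["location"],
        },
    }]},
})

print(list_tools_request(1))
print(required_arguments(sample_response))
```

Reading each tool's `inputSchema` from the live response avoids hard-coding argument names that may change.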

Tools

  • create_transfer
  • list_transfers
  • simulate_transfer_result
  • list_beneficiaries
  • get_fx_quote
  • list_global_accounts
  • get_balances
  • simulate_create_deposit
  • create_payment_link
  • list_payment_links
  • search_public_docs
  • read_integration_best_practices

Only use plugins from developers you trust. Anthropic does not control which tools developers make available and cannot verify that they will work as intended or that they won’t change.

Other plugins

Vercel

Auto-connect

Analyze, debug, and manage projects and deployments

By Vercel

Context7

Up-to-date docs for LLMs and AI code editors

By Context7

Stripe

Payment processing and financial infrastructure tools

By Stripe

Atlassian

Auto-connect

Search, read, and update Jira, Confluence, Bitbucket, Loom, and other Atlassian apps with your existing Atlassian permissions

By Atlassian

Superpowers

Core skills library for Claude Code: TDD, debugging, collaboration patterns, and proven techniques

Skills and hooks · obra/superpowers

Supabase

Auto-connect

Manage databases, authentication, and storage

By Supabase
