Aiven

Easily deploy managed PostgreSQL (pg), Kafka, OpenSearch, ClickHouse, and other databases, streaming services, and apps. Free tier available; up and running in minutes.

What’s included

  • Aiven: Connects to mcp.aiven.live

  • aiven-getting-started: Get an agent from zero to a working Aiven service, with or without an Aiven account, without stopping to wait for a human. Use when the user asks for a database or data service: PostgreSQL ("I need a…
  • aiven-postgresql: Fully managed, open-source PostgreSQL on Aiven, in AWS, Google Cloud, Azure, DigitalOcean, OVHcloud, UpCloud or Oracle Cloud, or in the customer's own cloud account (BYOC). Use for any task that needs…

Supabase

Auto-connect

Manage databases, authentication, and storage

Cloudflare

Build websites and applications, and manage your Cloudflare account

Vercel

Auto-connect

Analyze, debug, and manage projects and deployments

Datadog

Auto-connect

Debug and resolve issues using Datadog telemetry

Netlify

Create, deploy, manage, and secure websites on Netlify

Notion

Auto-connect

Connect your Notion workspace to search, update, and power workflows across tools
