Aiwyn Tax (formerly Column Tax)

Estimate your federal & state taxes with Aiwyn's tax engine

Estimate your federal & state taxes using Aiwyn's tax engine, which has filed over 1 million returns. Give Claude your tax documents (e.g., W-2s) and get a Form 1040 PDF back.

Tools

  • check_tax
  • calculate_tax
  • tax_years
  • tax_jurisdictions
  • tax_namespace_schema
  • tax_namespaces
  • tax_simple_return
  • generate_tax_pdf_tool
  • generate_uuid_v5
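
The listing gives only tool names, not parameters. The minimal sketch here uses Python's standard library, not the plugin, to show the property standard version 5 (name-based, SHA-1) UUIDs have: the same namespace and name always yield the same UUID. The namespace, the name format, and the document_id helper are hypothetical.

```python
import uuid

# Hypothetical namespace derived from a placeholder domain.
NAMESPACE = uuid.uuid5(uuid.NAMESPACE_DNS, "example.com")


def document_id(name: str) -> uuid.UUID:
    """Hypothetical helper: derive a stable version 5 UUID from a name."""
    return uuid.uuid5(NAMESPACE, name)


# Hypothetical names for two different tax documents.
first = document_id("w2/employer-a")
again = document_id("w2/employer-a")
other = document_id("w2/employer-b")

print(first == again)  # True: same namespace and name, same UUID
print(first == other)  # False: a different name gives a different UUID
print(first.version)   # 5
```

Unlike a random (version 4) UUID, a version 5 UUID can be recomputed later from the same inputs, so it does not need to be stored to be reused.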

Only use plugins from developers you trust. Anthropic does not control which tools developers make available and cannot verify that they will work as intended or that they won’t change.

Other plugins

Small Business

Pre-built workflows to help you run and grow your small business. Supports most of the tools you already use. You approve every step that touches money or customers. Install it, then ask Claude to help you get set up.

Skills · anthropics/knowledge-work-plugins

Stripe

Payment processing and financial infrastructure tools

By Stripe

[Retiring] Intuit QuickBooks

Retiring January 2027. Send QuickBooks invoices, estimates, and payment links; get reports, bills, customers, leads, payroll, benchmarks, and loans. Move to Intuit QuickBooks to keep working in Claude.

By Intuit QuickBooks

Interactive Brokers (IBKR)

Trade, invest, analyze, and manage global markets

By Interactive Brokers

Era Context

Manage your personal finances using Claude

By Tinwell Labs Inc, DBA Era

PocketSmith Complete Access

Search and categorise transactions, track your budgets, analyse spending trends, forecast your net worth and monitor your cash flow! Work with your live PocketSmith data in plain language.

By PocketSmith Ltd
