Akil — New York City

Connect for free to explore NYC public records, with source references, context, and coverage limits.

Bring New York City public records into Claude. Explore properties and permits, public schools, city contracts and spending, organizations, and neighborhood context. Akil helps link related records by address, tax-lot ID, district, and source-specific identifier.
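To show what linking records by tax-lot ID can look like, here is a minimal sketch, not Akil's implementation. It assumes the tax-lot ID is the city's 10-digit Borough-Block-Lot (BBL) number: one borough digit, a five-digit block, and a four-digit lot. The functions make_bbl and link_by_bbl, the record fields, and the sample rows are hypothetical.

```python
from collections import defaultdict

# Borough digits used in NYC's Borough-Block-Lot (BBL) identifier.
BOROUGH_CODES = {
    "Manhattan": 1,
    "Bronx": 2,
    "Brooklyn": 3,
    "Queens": 4,
    "Staten Island": 5,
}


def make_bbl(borough, block, lot):
    """Hypothetical helper: build a zero-padded 10-digit BBL string."""
    return f"{BOROUGH_CODES[borough]}{block:05d}{lot:04d}"


def link_by_bbl(sources):
    """Hypothetical helper: group rows from several sources under a shared BBL.

    Assumes every row has "borough", "block", and "lot" fields.
    Returns {bbl: {source_name: [rows]}}.
    """
    linked = defaultdict(dict)
    for source_name, rows in sources.items():
        for row in rows:
            bbl = make_bbl(row["borough"], row["block"], row["lot"])
            # Keep the source name so each row can be traced back to its origin.
            linked[bbl].setdefault(source_name, []).append(row)
    return dict(linked)


# Made-up placeholder rows, not real records.
sample = {
    "permits": [{"borough": "Manhattan", "block": 123, "lot": 45, "id": "P-1"}],
    "violations": [
        {"borough": "Manhattan", "block": 123, "lot": 45, "id": "V-1"},
        {"borough": "Queens", "block": 7, "lot": 1, "id": "V-2"},
    ],
}
linked = link_by_bbl(sample)
print(sorted(linked["1001230045"]))  # ['permits', 'violations']
```

A numeric lot ID tends to be a steadier join key than a street address, which different sources may spell or abbreviate differently.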

Connecting to Akil is free; no credit card or paid Akil plan is required. Sign in with Google or an email code. If you are new, Akil creates your free account during sign-in. Claude may have its own plan or workspace requirements.

Akil provides read-only access to public records. Check source references, reporting periods, coverage, and result limits before drawing conclusions. An empty result does not prove that no records exist. Coverage focuses on New York City, and Akil does not make official agency determinations.
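One way to apply these checks is to report every count together with its source, period, and limit. The sketch below assumes a result carries those values; QueryResult, its fields, and describe are hypothetical names and do not describe Akil's actual response format.

```python
from dataclasses import dataclass


@dataclass
class QueryResult:
    """Hypothetical result shape, assumed for illustration only."""
    records: list
    source: str  # source reference
    period: str  # reporting period
    limit: int   # maximum number of rows the query could return


def describe(result):
    """Hypothetical helper: summarize a result without overstating it."""
    context = f"{result.source}, {result.period}"
    count = len(result.records)
    if count == 0:
        # An empty result only means nothing matched within this coverage.
        return f"No matches found ({context}); records may still exist."
    if count >= result.limit:
        # Hitting the limit means the true total may be higher.
        return f"At least {count} found ({context}); result limit reached."
    return f"{count} found ({context})."


# Placeholder values, not real data.
print(describe(QueryResult([], "example source", "example period", 50)))
```

The wording separates "nothing matched" from "nothing exists", and treats a count that reaches the limit as a lower bound.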

Tools

  • akil_311_complaints
  • akil_acris_transactions
  • akil_agency_rules
  • akil_agency_staffing
  • akil_alcohol_proximity_summary
  • akil_audit_history
  • akil_borough_president_funding
  • akil_boundary_activity_summary
  • akil_boundary_facts
  • akil_boundary_shape
  • akil_bp_ulurp_recommendations
  • akil_brownfield_sites
  • akil_budget_changes
  • akil_budget_comparison
  • akil_budget_measures
  • akil_budget_proposal
  • akil_building_permits
  • akil_building_violation_record
  • akil_building_violations
  • akil_business_licenses
  • akil_business_location_context
  • akil_campaign_bundlers
  • akil_campaign_finance
  • akil_capital_projects

Only use plugins from developers you trust. Anthropic does not control which tools developers make available and cannot verify that they will work as intended or that they won’t change.
