Aleph

Ask about, analyze, and act on financial planning and analysis (FP&A) data

Aleph connects Claude to your live finance data. Plug directly into a governed source of truth that delivers clean, structured data across systems from 200+ integrations, including your ERP, CRM, HRIS, spreadsheets, and data warehouse. Ask questions in plain language, build reports, run analyses, and power automations across tools, with every output traceable to its source. Works in Claude and Claude for Excel.

Tools

  • apply_template
  • clear_spreadsheet_range
  • compare_spreadsheet_versions
  • compare_table_versions
  • copy_or_move_block
  • delete_allowed_mcp_connector
  • delete_automation
  • delete_block
  • delete_calculated_item
  • delete_check
  • delete_custom_skill
  • delete_dashboard
  • delete_dashboard_custom_data_connect
  • delete_dashboard_page
  • delete_dashboard_section
  • delete_dashboard_theme
  • delete_dimension
  • delete_dimension_value
  • delete_exchange_rate
  • delete_folder
  • delete_mapping
  • delete_mapping_rules
  • delete_mcp_connector
  • delete_spreadsheet

Only use plugins from developers you trust. Anthropic does not control which tools developers make available and cannot verify that they will work as intended or that they won’t change.

Other plugins

Stripe

Payment processing and financial infrastructure tools

By Stripe

[Retiring] Intuit QuickBooks

Retiring January 2027. Send QuickBooks invoices, estimates, and payment links; get reports, bills, customers, leads, payroll, benchmarks, and loans. Move to Intuit QuickBooks to keep working in Claude.

By Intuit QuickBooks

Xero

Access your Xero financials from any conversation

By Xero Limited

NetSuite

Connect Claude to NetSuite data for analysis & insights

By Oracle NetSuite

freee

Draft data, register it automatically, and analyze registered data across freee products

By freee K.K.

Ramp

Auto-connect

Analyze spend and handle expenses, bills, and approvals in Ramp

By Ramp
