ALL Accor

Search and book Accor hotels

Discover, compare, and book the perfect room for your stay among 5,700+ Accor hotels and residences in 110+ countries, from smart economy to exceptional luxury.

Whether you’re looking for a practical city break with ibis or ibis Styles, a comfortable stay with Novotel or Mercure, a lifestyle experience with Mama Shelter, JO&JOE, Tribe or 25hours, or an unforgettable luxury escape with Sofitel, Fairmont, Raffles, Orient Express or Banyan Tree, Accor offers the right brand for every journey and every mood.

Ask for anything, such as "romantic spa hotel in Paris" or "budget stay tonight under €150", then compare options, explore the surroundings, and book seamlessly on ALL.com. Looking for a specific hotel? Just name it and see which rooms are available for your dates.

Simply use the ALL Accor app in Claude to describe the experience you’re looking for.

Tools

  • search_best_hotel_rates
  • search_hotel_by_name
  • get_hotel_offers

Only use plugins from developers you trust. Anthropic does not control which tools developers make available and cannot verify that they will work as intended or that they won’t change.

AccuWeather®

Hyper-local forecasts & alerts

By AccuWeather Inc.

SlickTrip

Search flights, hotels and seats, then get alerted the moment a price drops.

By SlickTrip

eDreams

Find flights and hotels

By eDreams ODIGEO

Mapbox

Location infrastructure for AI. Build maps, dashboards, and apps with live location data.

By Mapbox

LetsFG | Book the best flights or hotels

Don't book before checking here: same hotels often 20% cheaper, every airline in the world, real trip costs. Then we book it for you.

By LetsFG

Tineo

Connect Tineo to Claude to review trips, flights, hotels and activities, and add or update itinerary details. Organize and share plans with friends in Tineo.

By Tineo LLC
