Allium

Query blockchain data across 135+ chains with Allium. Search schemas, run SQL, and build Explorer queries, charts, and dashboards.

What’s included

  • allium-investigation: Investigate an onchain entity, protocol, market, or wallet question with Allium. Use when the task needs a defensible analytical answer rather than a one-off lookup: check Terminal for existing covera…
  • bridge-analysis: Methodology playbook for analyzing cross-chain bridge and messaging-protocol data on Allium: CCTP, LayerZero, Wormhole, Across, canonical/application bridges, and general lock-and-mint flows. Use whe…
  • dashboard-design: Build and update Allium Explorer dashboards with set_dashboard. Use when the user wants a dashboard created, edited, or laid out from Explorer queries.
  • data-matching: Match an analytical question to the right Allium table, metric, dashboard, or realtime endpoint. Required when selecting a new data source for a query or analysis: define the intended meaning, compare…
  • dex-analysis: Methodology playbook for analyzing DEX/AMM trade, liquidity, and pricing data on Allium: Uniswap, PancakeSwap, PumpSwap/Pump.fun, Orca, Pendle, aggregators (0x, 1inch), and perp DEXs like Hyperliquid…
  • explorer-visuals: Attach charts to Allium Explorer queries. Use when the user wants a chart, graph, pie, table, map, sankey, treemap, or value card on a query result.

  • /allium-query: Answer a blockchain data question with SQL against Allium.

  • dashboard-builder: Use this agent to create or update an Allium Explorer dashboard from queries that already exist. Trigger it whenever the user asks for a dashboard, a report page, or a set of charts laid out together…
  • docs-expert: Use this agent for questions about Allium itself: what data exists, which table holds it, what a column means, which product to use, what chains are covered, and how the APIs behave. Trigger it befor…
  • sql-expert: Use this agent to write, debug, or optimize SQL against Allium's blockchain data. Trigger it for anything beyond a single-table lookup: joins, CTEs, window functions, multi-chain logic, USD pricing,…
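
As a rough illustration of the kind of query sql-expert is meant for, here is a minimal sketch that combines a join, a CTE, a window function, multi-chain grouping, and USD pricing. It runs on an in-memory SQLite database as a stand-in (window functions need SQLite 3.25 or later). The tables, columns, chain names, tokens, and values are all hypothetical and do not reflect Allium's schemas, data, or SQL dialect.

```python
import sqlite3

# Assumption: every table, column, and row below is hypothetical toy data,
# not Allium's schema. SQLite stands in for the real query engine.
conn = sqlite3.connect(":memory:")
conn.executescript("""
CREATE TABLE transfers (chain TEXT, day TEXT, token TEXT, amount REAL);
CREATE TABLE prices (day TEXT, token TEXT, usd_price REAL);
INSERT INTO transfers VALUES
  ('chain_a', '2024-01-01', 'TKA', 10),
  ('chain_a', '2024-01-02', 'TKA', 5),
  ('chain_b', '2024-01-01', 'TKB', 100);
INSERT INTO prices VALUES
  ('2024-01-01', 'TKA', 2.0),
  ('2024-01-02', 'TKA', 3.0),
  ('2024-01-01', 'TKB', 0.5);
""")

QUERY = """
WITH daily AS (
  -- Join each transfer to that day's token price, then total USD per chain and day.
  SELECT t.chain, t.day, SUM(t.amount * p.usd_price) AS usd_volume
  FROM transfers AS t
  JOIN prices AS p ON p.token = t.token AND p.day = t.day
  GROUP BY t.chain, t.day
)
-- The window function keeps a running USD total within each chain.
SELECT chain, day, usd_volume,
       SUM(usd_volume) OVER (PARTITION BY chain ORDER BY day) AS cumulative_usd
FROM daily
ORDER BY chain, day
"""

rows = conn.execute(QUERY).fetchall()
for row in rows:
    print(row)
# ('chain_a', '2024-01-01', 20.0, 20.0)
# ('chain_a', '2024-01-02', 15.0, 35.0)
# ('chain_b', '2024-01-01', 50.0, 50.0)
```

The inner join drops any transfer that has no matching price row, so a real query would likely need to decide how to handle unpriced tokens.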

Small Business

Pre-built small business workflows to help you run and grow your business. Supports most of the tools you already use. You approve every step that touches money or customers. Install it, then ask Claude to help you get onboarded.

Notion

Auto-connect

Connect your Notion workspace to search, update, and power workflows across tools

Supabase

Auto-connect

Manage databases, authentication, and storage

Cloudflare

Build websites and applications, and manage your Cloudflare account

Airtable

Bring your structured data to Claude

Lovable

Auto-connect

Build, iterate, inspect, and deploy Lovable apps
