Allium

Query and analyze blockchain data with Allium

Query and analyze blockchain data in Claude with Allium. Find the right table in Allium's schemas and docs, run SQL across 135+ chains, or pull ready-made metrics for stablecoins, decentralized exchanges (DEXes), lending, and real-world assets (RWAs). Save results as Explorer queries, add charts, build dashboards, schedule refreshes, and share public links. Real-time APIs cover token prices, wallet balances, profit and loss (P&L) on holdings, and Hyperliquid markets.

Ask things like “Compare DEX volume across chains this month,” “Show this wallet’s holdings and P&L,” or “Chart ETH’s price over the last 90 days,” and go from question to analysis in one conversation.
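
A question like “Compare DEX volume across chains this month” plausibly comes down to a grouped sum over a date range. Here is a minimal sketch of that query shape, run against an in-memory SQLite database so it works offline. The table name dex_trades, its columns, the helper dex_volume_by_chain, and the sample rows are all hypothetical; Allium's real table names and SQL dialect may differ, so look them up in its schemas first.

```python
import sqlite3

# Hypothetical table and column names, not Allium's real schema.
QUERY = """
SELECT chain, SUM(usd_amount) AS volume_usd
FROM dex_trades
WHERE block_timestamp >= ? AND block_timestamp < ?
GROUP BY chain
ORDER BY volume_usd DESC
"""


def dex_volume_by_chain(conn, start, end):
    """Hypothetical helper: total USD volume per chain in [start, end), largest first."""
    return conn.execute(QUERY, (start, end)).fetchall()


conn = sqlite3.connect(":memory:")
conn.execute(
    "CREATE TABLE dex_trades (chain TEXT, block_timestamp TEXT, usd_amount REAL)"
)
# Made-up placeholder rows; ISO dates compare correctly as text.
conn.executemany(
    "INSERT INTO dex_trades VALUES (?, ?, ?)",
    [
        ("chain_a", "2025-01-03", 100.0),
        ("chain_b", "2025-01-10", 250.0),
        ("chain_a", "2025-01-20", 50.0),
        ("chain_a", "2025-02-01", 999.0),  # falls outside January
    ],
)

january = dex_volume_by_chain(conn, "2025-01-01", "2025-02-01")
print(january)  # [('chain_b', 250.0), ('chain_a', 150.0)]
```

The range includes its start and excludes its end, so consecutive months never count the same trade twice.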

Tools

  • browse_docs
  • create_explorer_query
  • create_explorer_visual
  • delete_dashboard
  • delete_explorer_query
  • delete_explorer_visual
  • delete_query_schedules
  • get_catalog_metric
  • get_explorer_query
  • get_explorer_visual
  • get_query_run_results
  • get_skill
  • get_terminal_results
  • list_catalog_metrics
  • list_compute_profiles
  • list_explorer_queries
  • list_query_schedules
  • list_skills
  • read_dashboard
  • run_explorer_query
  • run_sql_query
  • search_dashboards
  • search_docs
  • search_schemas

Only use plugins from developers you trust. Anthropic does not control which tools developers make available and cannot verify that they will work as intended or that they won’t change.

Other plugins

Supabase

Auto-connect

Manage databases, authentication, and storage

By Supabase

Cloudflare

Build websites and applications, and manage your Cloudflare account

By Cloudflare

Notion

Auto-connect

Connect your Notion workspace to search, update, and power workflows across tools

By Notion

Atlassian

Auto-connect

Search, read, and update Jira, Confluence, Bitbucket, Loom, and other Atlassian apps with your existing Atlassian permissions

By Atlassian

Superpowers

Core skills library for Claude Code: TDD, debugging, collaboration patterns, and proven techniques

Skills and hooks · obra/superpowers

Vercel

Auto-connect

Analyze, debug, and manage projects and deployments

By Vercel
