Allo

Send SMS, pull transcripts, and manage CRM contacts

Send and receive SMS, pull call transcripts and recordings, and manage your CRM contacts and deals, all directly from Claude. Allo is an AI-powered sales communication connector that fits into your AI workflow and keeps your conversations and CRM in sync without switching tabs.

Tools

  • allo_add_agent_knowledge_website
  • allo_add_call_tags
  • allo_add_thread_comment
  • allo_add_to_dialing_queue
  • allo_batch_get_conversation_items
  • allo_create_contact_note
  • allo_create_conversation_note
  • allo_create_summary_template
  • allo_create_thread
  • allo_crm_search
  • allo_delete_agent_knowledge
  • allo_delete_contact_note
  • allo_delete_conversation_note
  • allo_delete_summary_template
  • allo_find_thread
  • allo_get_agent
  • allo_get_calendar
  • allo_get_call_flow
  • allo_get_conversation_item
  • allo_get_conversation_note
  • allo_get_dialing_queue
  • allo_get_me
  • allo_get_summary_template
  • allo_get_team_analytics
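
The tool names above mix lookups with actions that change or remove data, which is worth knowing before granting access. Here is a minimal sketch that sorts them into three groups, assuming the verb in each name reflects what the tool actually does (the listing gives names only, so this is a guess from naming). The `classify` helper, the verb set, and the group labels are hypothetical and not part of Allo.

```python
from collections import defaultdict

# Tool names copied from the listing.
TOOLS = [
    "allo_add_agent_knowledge_website", "allo_add_call_tags",
    "allo_add_thread_comment", "allo_add_to_dialing_queue",
    "allo_batch_get_conversation_items", "allo_create_contact_note",
    "allo_create_conversation_note", "allo_create_summary_template",
    "allo_create_thread", "allo_crm_search",
    "allo_delete_agent_knowledge", "allo_delete_contact_note",
    "allo_delete_conversation_note", "allo_delete_summary_template",
    "allo_find_thread", "allo_get_agent", "allo_get_calendar",
    "allo_get_call_flow", "allo_get_conversation_item",
    "allo_get_conversation_note", "allo_get_dialing_queue",
    "allo_get_me", "allo_get_summary_template", "allo_get_team_analytics",
]

# Assumption: these verbs indicate lookups that do not modify data.
READ_VERBS = {"get", "find", "search"}


def classify(name: str) -> str:
    """Hypothetical helper: guess a tool's effect from its name."""
    # Skip the "allo" prefix and inspect the next two words, so that
    # "batch_get" and "crm_search" are recognized as well as "get".
    words = name.split("_")[1:3]
    if "delete" in words:
        return "delete"
    if READ_VERBS.intersection(words):
        return "read"
    # Anything else, including unknown verbs, is treated as a write.
    return "write"


groups = defaultdict(list)
for tool in TOOLS:
    groups[classify(tool)].append(tool)

for label in ("read", "write", "delete"):
    print(label, len(groups[label]))
# read 12
# write 8
# delete 4
```

Defaulting unknown verbs to "write" errs on the cautious side: a newly added tool is not assumed to be harmless until someone has checked what it does.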

Only use plugins from developers you trust. Anthropic does not control which tools developers make available and cannot verify that they will work as intended or that they won’t change.

Other plugins

Gmail

Draft replies, summarize threads, and search your inbox

By Google

Microsoft 365

Access SharePoint, OneDrive, Outlook, and Teams directly in Claude

By Anthropic

Slack

Auto-connect

Send messages, create canvases, and fetch Slack data

By Slack

ClickUp

Auto-connect

Project management and collaboration for teams and agents

By ClickUp

Zoho Mail

Zoho Mail MCP Server lets AI assistants access and manage emails using natural language.

By Zoho Corporation

Scriptivox

Transcribe meetings, interviews, podcasts and videos into accurate text with speaker labels, then turn them into minutes, show notes or subtitles.

By Scriptivox
