AlloyDB
Anthropic verified
Create, connect to, and interact with an AlloyDB for PostgreSQL database and its data.
- Installs: 903
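
AlloyDB is PostgreSQL-compatible, so a direct connection can be described with a standard PostgreSQL connection URI. The following is a minimal sketch of building one, not the plugin's own connection mechanism. The `build_dsn` helper, the credentials, the host address, the database name, and the choice of `sslmode=require` are all illustrative assumptions.

```python
from urllib.parse import quote


def build_dsn(user: str, password: str, host: str, dbname: str, port: int = 5432) -> str:
    """Hypothetical helper: build a PostgreSQL connection URI."""
    # Percent-encode reserved characters such as "@" and "/" so they
    # are not mistaken for URI delimiters.
    user_enc = quote(user, safe="")
    password_enc = quote(password, safe="")
    dbname_enc = quote(dbname, safe="")
    # Assumption: the instance is reached directly and TLS is required.
    return f"postgresql://{user_enc}:{password_enc}@{host}:{port}/{dbname_enc}?sslmode=require"


# Hypothetical credentials, host, and database name.
dsn = build_dsn("app_user", "p@ss/word", "10.0.0.5", "inventory")
print(dsn)
# postgresql://app_user:p%40ss%2Fword@10.0.0.5:5432/inventory?sslmode=require
```

A URI in this form should work with clients built on libpq, such as `psql`, provided the instance is reachable from the client's network.
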
Other plugins
Frontend Design
Anthropic verified
Frontend design skill for UI/UX implementation.
Superpowers
Anthropic verified
Core skills library for Claude Code: TDD, debugging, collaboration patterns, and proven techniques.
Code Review
Anthropic verified
Automated code review for pull requests, using multiple specialized agents with confidence-based scoring.
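
The Code Review plugin scores each finding on a 0 to 100 confidence scale and posts only high-confidence issues, with a default threshold of 80. This sketch illustrates that filter and is not the plugin's actual code. The `Finding` type, `merge_findings`, and the sample findings are hypothetical.

```python
from dataclasses import dataclass


@dataclass(frozen=True)
class Finding:
    """Hypothetical record for one issue reported by one agent."""
    path: str
    line: int
    issue: str
    confidence: int  # scale: 0 to 100


def merge_findings(reports: list[list[Finding]], cutoff: int = 80) -> list[Finding]:
    """Collect findings across agents and keep the confident ones."""
    # Findings below the cutoff are left out.
    kept = [f for report in reports for f in report if f.confidence >= cutoff]
    return sorted(kept, key=lambda f: f.confidence, reverse=True)


# Hypothetical output from two agents.
bug_agent = [Finding("app.py", 31, "missing cleanup", 70), Finding("db.py", 3, "SQL injection", 95)]
style_agent = [Finding("app.py", 10, "null deref", 85), Finding("app.py", 22, "naming", 40)]
merged = merge_findings([bug_agent, style_agent])
print([(f.issue, f.confidence) for f in merged])
# [('SQL injection', 95), ('null deref', 85)]
```

A higher cutoff trades missed issues for fewer false positives in the review.
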
Context7
Anthropic verified
Upstash Context7 MCP server for up-to-date documentation lookup. Connects to Context7's hosted remote MCP server (https://mcp.context7.com/mcp), with no local Node.js or npx required, to pull version-specific documentation and code examples directly from source repositories into your LLM context. Authenticate with Context7 when prompted.
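
Because the server is hosted remotely, a client entry should need a URL rather than a local command to launch. This sketch prints what such an entry might look like. Only the URL comes from the listing; the `mcpServers`, `type`, and `url` keys and the `context7` label are assumptions about the client's configuration format, so check them against your client's documentation.

```python
import json

# URL taken from the plugin description.
CONTEXT7_URL = "https://mcp.context7.com/mcp"

# Assumption: the client reads an "mcpServers" map with "type" and "url" keys.
# The "context7" label is a hypothetical name for the entry.
config = {
    "mcpServers": {
        "context7": {
            "type": "http",       # remote server, so no local process is spawned
            "url": CONTEXT7_URL,
        }
    }
}

config_text = json.dumps(config, indent=2)
print(config_text)
```

The entry holds no credentials, on the assumption that authentication happens when Context7 prompts for it.
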
Code Simplifier
Anthropic verified
Agent that simplifies and refines code for clarity, consistency, and maintainability while preserving functionality.
Playwright
Anthropic verified
Browser automation and end-to-end testing MCP server by Microsoft. Lets Claude interact with web pages, take screenshots, fill in forms, click elements, and run automated browser testing workflows.