AlloyDB Omni
Anthropic verified
Create, connect to, and interact with an AlloyDB Omni database and its data.
- Installs: 244
Other plugins
Frontend Design
Anthropic verified
Frontend design skill for UI/UX implementation.
Superpowers
Anthropic verified
Core skills library for Claude Code: TDD, debugging, collaboration patterns, and proven techniques.
Code Review
Anthropic verified
Automated code review for pull requests using multiple specialized agents with confidence-based scoring.
Context7
Anthropic verified
Upstash Context7 MCP server for up-to-date documentation lookup. Connects to Context7's hosted remote MCP server (https://mcp.context7.com/mcp) to pull version-specific documentation and code examples directly from source repositories into your LLM context. No local Node.js or npx is required. Authenticate with Context7 when prompted.
Code Simplifier
Anthropic verified
Agent that simplifies and refines code for clarity, consistency, and maintainability while preserving functionality.
Playwright
Anthropic verified
Browser automation and end-to-end testing MCP server by Microsoft. Enables Claude to interact with web pages, take screenshots, fill forms, click elements, and perform automated browser testing workflows.
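
The Context7 entry describes a hosted remote MCP server rather than a local process. As a minimal sketch of what that difference could look like in a client configuration, the snippet below builds a JSON entry that points at a URL instead of launching a command. Only the URL comes from the listing. The "mcpServers", "type", and "url" keys, the "http" transport, the server name "context7", and the helper remote_mcp_config are assumptions, and the plugin's actual configuration may differ.

```python
import json

# Endpoint taken from the Context7 listing.
CONTEXT7_URL = "https://mcp.context7.com/mcp"


def remote_mcp_config(name: str, url: str) -> dict:
    """Hypothetical helper: build a config entry for a remote MCP server."""
    # Assumption: the client reads a "mcpServers" map whose remote entries
    # use "type" and "url" keys, and the server accepts HTTP transport.
    # No local command is specified, so nothing is launched through npx.
    return {"mcpServers": {name: {"type": "http", "url": url}}}


# Assumption: "context7" is an illustrative name for the server entry.
config = remote_mcp_config("context7", CONTEXT7_URL)
print(json.dumps(config, indent=2))
```

The sketch holds no credentials, since the listing says to authenticate with Context7 when prompted.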