AllTrails

Find your next hike

Find your next outdoor adventure with AllTrails, directly in Claude. AllTrails is the world's most popular and trusted outdoor exploration platform, with more than 500,000 curated trails, complete with reviews, photos, and ratings from a community of over 90 million trail-goers. From local walks to bucket-list adventures, AllTrails helps you discover new places and connect with the outdoors.

Tools

  • find_trails_near_location
  • get_trail_weather_overview
  • find_trails_within_bounds
  • search_trails_by_name
  • get_trail_details

Only use plugins from developers you trust. Anthropic does not control which tools developers make available and cannot verify that they will work as intended or that they won’t change.

Other plugins

Strava

Analyze, summarize, and explore your Strava data

By Strava, Inc.

athletedata

Connect Garmin, WHOOP, Oura, Apple Health and 40+ apps so Claude can analyse your training, sleep and heart rate variability (HRV), and send workouts straight to your watch.

By HealthspanOS AG

Hevy

Hevy is a mobile app for tracking gym workouts. Analyse your workouts, build programs and save them to Hevy.

By Hevy Studios S.L.

Flexpa

All your health records, from your doctor's office to your health insurance, in one place

By Flexpa

Demographic and Health Surveys

Data from The Demographic and Health Surveys Program

By ICF

Zocdoc

Find in-network doctors, see ratings from real patients, and book instantly

By Zocdoc
