Alma

Your nutrition data, inside every Claude conversation.

Alma is an AI nutrition coach that tracks what you eat, monitors 25+ micronutrients per meal, and scores your diet quality in real time using Harvard's Alternate Healthy Eating Index (AHEI). Connect Alma to Claude and your full nutrition context comes with you: logged meals, nutrient gaps, Alma Score trends, and coaching history. Ask Claude about your actual diet, get personalized guidance, and close nutritional gaps faster. Alma is built for anyone serious about eating better, from everyday health optimizers to people on GLP-1 medications and performance athletes.
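
To give a feel for how an index like this turns intake into a score, here is a minimal sketch, assuming each food component earns 0 to 10 points on a linear scale between two cutoffs. It covers only three components. The cutoffs, the function names, and the sample day are all assumptions for illustration, and this is not Alma's actual scoring method.

```python
# Assumed cutoffs in servings per day: (intake scoring 0, intake scoring 10).
# For foods to limit, the cutoffs are reversed so that lower intake scores higher.
CUTOFFS = {
    "vegetables": (0.0, 5.0),
    "fruit": (0.0, 4.0),
    "sugary_drinks": (1.0, 0.0),
}


def component_score(intake: float, zero_at: float, ten_at: float) -> float:
    """Hypothetical helper: interpolate linearly, then clamp to 0..10."""
    fraction = (intake - zero_at) / (ten_at - zero_at)
    return 10.0 * min(1.0, max(0.0, fraction))


def partial_diet_score(day: dict) -> float:
    """Hypothetical helper: sum the scores of the components in CUTOFFS."""
    return sum(
        component_score(day[name], zero_at, ten_at)
        for name, (zero_at, ten_at) in CUTOFFS.items()
    )


# Made-up sample day: scores 5 + 10 (clamped) + 5.
sample_day = {"vegetables": 2.5, "fruit": 5.0, "sugary_drinks": 0.5}
print(partial_diet_score(sample_day))  # prints 20.0
```

Because each component is clamped, extra fruit cannot offset a shortfall in vegetables, so the lowest-scoring components point to the gaps worth closing.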

Tools

  • get_user_profile
  • get_meal_data
  • get_alma_score_data
  • get_goals
  • get_weight_history
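
As a rough illustration of what a call to one of these tools could look like, here is a minimal sketch, assuming they are exposed over the Model Context Protocol (MCP), where a client sends a JSON-RPC tools/call request. Only the tool names come from the list. The transport is an assumption, build_tool_call is a hypothetical helper, and the arguments are left empty because the listing does not document any parameters.

```python
import json

# Tool names as listed for Alma.
ALMA_TOOLS = (
    "get_user_profile",
    "get_meal_data",
    "get_alma_score_data",
    "get_goals",
    "get_weight_history",
)


def build_tool_call(request_id: int, name: str, arguments=None) -> str:
    """Hypothetical helper: serialize an MCP-style tools/call request."""
    if name not in ALMA_TOOLS:
        raise ValueError(f"unknown tool: {name}")
    # Assumption: the plugin uses MCP's JSON-RPC 2.0 message format.
    return json.dumps({
        "jsonrpc": "2.0",
        "id": request_id,
        "method": "tools/call",
        # Arguments default to empty since the real parameters are unknown.
        "params": {"name": name, "arguments": arguments or {}},
    })


print(build_tool_call(1, "get_goals"))
```

The sketch only builds the message. It does not authenticate or send anything.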

Only use plugins from developers you trust. Anthropic does not control which tools developers make available and cannot verify that they will work as intended or that they won’t change.

Other plugins

Strava

Analyze, summarize, and explore your Strava data

Function Health

Lab test insights, health answers, nutrition plans

HealthEx

Connect your health records for personalized insights

Health Data Avatar (HDA)

Your complete health history structured for Claude

Beckett

Save what you work on with Claude as projects, checklists, reminders, and more. Plan your week, organize notes, save recipes, build meal plans and grocery lists, or track your workouts. Open everything in Beckett on your phone or computer and keep working on it with Claude.

Elfcare

Explore your Elfcare test results
