Alpha Vantage MCP Server

Market data for quantitative finance workflows: stocks, options, fundamentals, earnings, SEC filings, indices, news, exchange rates, commodities, and other trading signals.

Get real-time quotes and historical prices for any ticker, spanning stocks, ETFs, mutual funds, options, forex, commodities, and global indices. The data is licensed by major global exchanges for institutional-grade accuracy.

Access 200+ global market indices, ETF profiles and sector allocations, and lists of top gainers, top losers, and most active tickers. Pull company fundamentals and financial statements, along with P/E ratio, EPS, market cap, and dividend yield.
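
As a rough guide to how these fundamentals relate, here is a minimal sketch using the textbook definitions. The function, its parameters, and the input figures are hypothetical. It assumes no preferred dividends, and the values the server reports may be computed differently (for example, from diluted or trailing earnings).

```python
def valuation_metrics(price, net_income, shares_outstanding, annual_dividend):
    """Hypothetical helper: derive common metrics from basic inputs."""
    # Assumption: no preferred dividends, so EPS is net income per share.
    eps = net_income / shares_outstanding
    return {
        "eps": eps,
        # P/E is not meaningful when earnings are zero or negative.
        "pe_ratio": price / eps if eps > 0 else None,
        "market_cap": price * shares_outstanding,
        # annual_dividend is per share; the yield is a fraction, not a percent.
        "dividend_yield": annual_dividend / price,
    }


# Made-up figures for illustration only.
metrics = valuation_metrics(50.0, 250_000_000, 100_000_000, 1.0)
print(metrics["eps"], metrics["pe_ratio"])  # 2.5 20.0
```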

Ingest earnings call transcripts, track earnings and IPO calendars, monitor insider transactions and institutional holdings, and review stock splits and dividends. Score news sentiment by ticker, and analyze options chains, put-call ratios, and volume/open-interest ratios to gauge market positioning and sentiment.
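
Both options ratios can be computed by summing over an options chain. The following is a minimal sketch, assuming a volume-based put-call ratio; the OptionContract type, its fields, and the sample chain are hypothetical and do not reflect the server's response format.

```python
from dataclasses import dataclass


@dataclass
class OptionContract:
    """Hypothetical record for one contract in an options chain."""
    kind: str  # "call" or "put"
    volume: int
    open_interest: int


def put_call_ratio(chain):
    # Assumption: the ratio uses traded volume rather than open interest.
    puts = sum(c.volume for c in chain if c.kind == "put")
    calls = sum(c.volume for c in chain if c.kind == "call")
    return puts / calls if calls else None


def volume_to_open_interest(chain):
    # Total traded volume relative to total outstanding contracts.
    total_oi = sum(c.open_interest for c in chain)
    return sum(c.volume for c in chain) / total_oi if total_oi else None


# Made-up chain for illustration only.
chain = [
    OptionContract("call", 400, 1000),
    OptionContract("call", 100, 500),
    OptionContract("put", 250, 1000),
]
print(put_call_ratio(chain))  # 0.5
```

A put-call ratio below 1 means more calls than puts traded in the sample.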

Query 50+ technical indicators (RSI, MACD, moving averages, Bollinger Bands, VWAP, and more), plus rolling and fixed-window analytics for volatility, correlation, and performance metrics. Use them to backtest and build trading strategies.
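
To show what one such indicator computes, and how a fixed window differs from a rolling one, here is a minimal sketch of Bollinger Bands and return volatility. The function names and prices are hypothetical. The 20-period window, the multiplier of 2, and the use of unannualized log returns are common conventions assumed here, not the server's documented defaults.

```python
from math import log
from statistics import fmean, pstdev, stdev


def bollinger_bands(closes, window=20, k=2.0):
    """Return (lower, middle, upper) for each full window of closes."""
    # Assumption: simple moving average and population standard deviation.
    bands = []
    for end in range(window, len(closes) + 1):
        chunk = closes[end - window:end]
        mid, spread = fmean(chunk), k * pstdev(chunk)
        bands.append((mid - spread, mid, mid + spread))
    return bands


def log_returns(closes):
    return [log(b / a) for a, b in zip(closes, closes[1:])]


def fixed_window_volatility(closes):
    # One value for the whole period (sample standard deviation of returns).
    return stdev(log_returns(closes))


def rolling_volatility(closes, window):
    # One value per window position, sliding forward one return at a time.
    returns = log_returns(closes)
    return [stdev(returns[end - window:end])
            for end in range(window, len(returns) + 1)]


# Made-up closing prices for illustration only.
closes = [100.0, 102.0, 101.0, 103.0, 104.0, 103.0]
print(bollinger_bands(closes, window=5))
print(fixed_window_volatility(closes))
print(rolling_volatility(closes, window=3))
```

The fixed window summarizes the period in a single number, while the rolling version shows how volatility changes over time.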

Check currency exchange rates, global commodity prices (gold, silver, oil, natural gas, agricultural goods), and economic indicators such as GDP, CPI, inflation, unemployment, Treasury yields, and the federal funds rate.
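
These series are often combined rather than read alone. The minimal sketch here derives a cross rate from two currency pairs and year-over-year inflation from two CPI readings; the function names and all numbers are hypothetical, and bid-ask spreads are ignored.

```python
def cross_rate(a_in_b, b_in_c):
    """Price of currency A in currency C, via an intermediate currency B."""
    # Assumption: mid-market rates, no spread or fees.
    return a_in_b * b_in_c


def yoy_inflation(cpi_now, cpi_year_ago):
    """Percentage change in CPI over twelve months."""
    return (cpi_now / cpi_year_ago - 1) * 100


# Made-up values for illustration only.
print(cross_rate(1.25, 160.0))  # EUR/USD times USD/JPY gives EUR/JPY: 200.0
print(round(yoy_inflation(309.0, 300.0), 2))  # 3.0
```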

Built for portfolio analysis, valuation modeling, quantitative research, and agentic workflows, from quick ticker lookups to multi-step financial analysis.

Tools

  • AD
  • ADD_TWO_NUMBERS
  • ADOSC
  • ADX
  • ADXR
  • ALL_COMMODITIES
  • ALUMINUM
  • ANALYTICS_FIXED_WINDOW
  • ANALYTICS_SLIDING_WINDOW
  • APO
  • AROON
  • AROONOSC
  • ATR
  • BALANCE_SHEET
  • BBANDS
  • BOP
  • BRENT
  • CASH_FLOW
  • CCI
  • CMO
  • COFFEE
  • COMPANY_OVERVIEW
  • COPPER
  • CORN
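
An MCP client invokes a tool by name with a JSON-RPC 2.0 "tools/call" request. This minimal sketch only builds that message for one of the tools listed; the helper function is hypothetical, and the argument name is a placeholder, so check the input schema the server returns from "tools/list" for the actual argument names.

```python
import json


def build_tool_call(request_id, tool_name, arguments):
    """Hypothetical helper: serialize an MCP tools/call request."""
    return json.dumps({
        "jsonrpc": "2.0",
        "id": request_id,
        "method": "tools/call",
        "params": {"name": tool_name, "arguments": arguments},
    })


# Placeholder: replace <argument_name> with a name from the tool's input schema.
message = build_tool_call(1, "COMPANY_OVERVIEW", {"<argument_name>": "IBM"})
print(message)
```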

Only use plugins from developers you trust. Anthropic does not control which tools developers make available and cannot verify that they will work as intended or that they won’t change.
