alphaXiv

Fast search and full-text access for arXiv preprints

Fast retrieval tools (both keyword and embedding search) across the millions of papers in the arXiv corpus. Give your agent context on the latest research papers.
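
To show roughly how the two search modes differ, here is a minimal sketch, not alphaXiv's implementation or API. The paper ids, titles, hand-written vectors, and function names are all hypothetical. Term overlap stands in for keyword scoring, and cosine similarity is assumed as the embedding metric.

```python
import math
import re

# Hypothetical toy corpus: id -> (title, hand-written stand-in for an embedding).
PAPERS = {
    "paper-a": ("Attention layers for machine translation", [0.9, 0.1, 0.0]),
    "paper-b": ("Transformer language models", [0.8, 0.2, 0.1]),
    "paper-c": ("Protein folding with graph networks", [0.0, 0.2, 0.9]),
}


def tokens(text):
    """Lowercase the text and return its set of alphanumeric words."""
    return set(re.findall(r"[a-z0-9]+", text.lower()))


def keyword_search(query):
    """Hypothetical helper: rank papers sharing at least one word with the query."""
    terms = tokens(query)
    scores = {pid: len(terms & tokens(title)) for pid, (title, _) in PAPERS.items()}
    hits = [pid for pid, score in scores.items() if score > 0]
    return sorted(hits, key=lambda pid: -scores[pid])


def cosine(u, v):
    """Cosine similarity of two nonzero vectors (assumed metric)."""
    dot = sum(a * b for a, b in zip(u, v))
    norm_u = math.sqrt(sum(a * a for a in u))
    norm_v = math.sqrt(sum(b * b for b in v))
    return dot / (norm_u * norm_v)


def embedding_search(query_vec, k=2):
    """Hypothetical helper: return the k papers closest to the query vector."""
    ranked = sorted(PAPERS, key=lambda pid: -cosine(query_vec, PAPERS[pid][1]))
    return ranked[:k]


# Keyword search only finds the title containing the literal word.
print(keyword_search("attention"))  # ['paper-a']
# Assumed query vector for "attention"; a real system would get it from a model.
print(embedding_search([1.0, 0.0, 0.0]))  # ['paper-a', 'paper-b']
```

In this toy setup, the embedding search also surfaces paper-b, whose title never uses the word "attention". Keyword search suits exact terms, while embedding search can reach related papers that use different wording.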

Tools

  • answer_pdf_queries
  • get_paper_content
  • read_files_from_github
  • embedding_similarity_search
  • full_text_papers_search
  • agentic_paper_retrieval

Only use plugins from developers you trust. Anthropic does not control which tools developers make available and cannot verify that they will work as intended or that they won’t change.

Consensus

Explore scientific research

By Consensus

PubMed

Search biomedical literature from PubMed

By Anthropic

Firecrawl

Search and extract web data

By Firecrawl

SciSpace

Search 280M+ research papers for literature reviews, then build evidence tables with AI columns for methods, results, limitations and datasets

By SciSpace

Scite

Evidence-based answers grounded in research

By Scite

Wiley Scholar Gateway

Enhance responses with scholarly research and citations

By John Wiley & Sons Inc.
