Alpic

Manage your MCP servers and MCP Apps hosted on Alpic

Manage your projects, debug deployments, and check analytics for any MCP server or MCP App you host with Alpic.ai.

Tools

  • deployment-logs
  • get-analytics
  • list-projects
  • list-teams
  • show-analytics

Only use plugins from developers you trust. Anthropic does not control which tools developers make available and cannot verify that they will work as intended or that they won’t change.

Supabase

Auto-connect

Manage databases, authentication, and storage

By Supabase

Vercel

Auto-connect

Analyze, debug, and manage projects and deployments

By Vercel

Datadog

Auto-connect

Debug and resolve issues using Datadog telemetry

By Datadog

Netlify

Create, deploy, manage, and secure websites on Netlify

By Netlify

Cloudflare

Build websites and applications, and manage your Cloudflare account

By Cloudflare

Sentry

Search, query, and debug errors intelligently

By Sentry.io
