Alteryx

Find Alteryx assets, answer business questions with Alteryx Auto Insights, and build and run workflows for governed, repeatable business analysis.

What’s included

  • Alteryx: Connects to us1.alteryxcloud.com
  • Alteryx Local: Runs on your computer

  • alteryx-asset-discovery: Find and verify existing Alteryx assets and datasets before designing or building a solution. Use when a request depends on knowing what already exists, such as locating workflows, macros, or data related to…
  • alteryx-designer: Inspect, build, edit, run, repair, and validate Alteryx workflows, macros, and analytic apps, including `.yxmd`, `.yxmc`, and `.yxwz` artifacts. Use for data preparation, reconciliation, compliance re…
  • alteryx-insights: Answer business data questions using the Alteryx One Insights toolset, powered by Alteryx Auto Insights. Use for analyzing totals, trends, changes between periods, goal variance, correlations, and out…

Notion

Auto-connect

Connect your Notion workspace to search, update, and power workflows across tools

Supabase

Auto-connect

Manage databases, authentication, and storage

Small Business

Pre-built workflows to help you run and grow your small business. Supports most of the tools you already use. You approve every step that touches money or customers. Install it, then ask Claude to help you get onboarded.

Lovable

Auto-connect

Build, iterate, inspect, and deploy Lovable apps

Google Drive

Search, read, and upload files instantly

Microsoft 365

Access SharePoint, OneDrive, Outlook, and Teams directly in Claude
