Altimate Code

Delegates dbt and warehouse work to altimate-code, a specialized CLI agent with 100+ purpose-built data tools (SQL analysis, column-level lineage, dbt build/test/run, warehouse profiling, FinOps, connectivity to Snowflake, BigQuery, Redshift, Databricks, Postgres, MySQL, DuckDB).

  • Installs: 33

Other plugins

Frontend Design

Frontend design skill for UI/UX implementation.

Superpowers

Core skills library for Claude Code: TDD, debugging, collaboration patterns, and proven techniques.

Code Review

Automated code review for pull requests, using multiple specialized agents with confidence-based scoring.
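
One plausible way to combine several agents with confidence-based scoring is to merge duplicate findings and report only those at or above a cutoff. This is a minimal sketch of that idea, not the plugin's actual code: the Finding type, the report function, the agent names, and the sample findings are all hypothetical. The 0 to 100 scale and the default threshold of 80 are the ones the plugin uses.

```python
from dataclasses import dataclass


@dataclass(frozen=True)
class Finding:
    """Hypothetical record for one issue raised by one review agent."""
    agent: str
    location: str
    message: str
    confidence: int  # The plugin's confidence scale: 0 to 100.


def report(findings, threshold=80):  # Hypothetical helper; 80 is the plugin's default threshold.
    """Merge duplicate findings, drop low-confidence ones, sort the rest."""
    best = {}
    for finding in findings:
        # Findings with the same location and message count as duplicates;
        # keep the copy with the highest confidence.
        key = (finding.location, finding.message)
        if key not in best or finding.confidence > best[key].confidence:
            best[key] = finding
    kept = [f for f in best.values() if f.confidence >= threshold]
    return sorted(kept, key=lambda f: f.confidence, reverse=True)


# Made-up sample input from three hypothetical agents.
findings = [
    Finding("bugs", "app.py:10", "possible None dereference", 70),
    Finding("history", "app.py:10", "possible None dereference", 90),
    Finding("style", "app.py:22", "unclear variable name", 40),
    Finding("bugs", "db.py:5", "connection never closed", 85),
]
reported = report(findings)
for f in reported:
    print(f.confidence, f.location, f.message)
```

A higher threshold yields fewer false positives at the cost of missing some real issues.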

Context7

Upstash Context7 MCP server for up-to-date documentation lookup. Connects to Context7's hosted remote MCP server (https://mcp.context7.com/mcp) to pull version-specific documentation and code examples directly from source repositories into your LLM context. No local Node.js or npx is required. Authenticate with Context7 when prompted.
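
A remote MCP server needs no local runtime because the client is pointed at a URL instead of a command to launch. As a minimal sketch, the following builds such a client entry; only the URL comes from the description above, while the mcpServers/type/url layout, the "context7" name, and the remote_server_config helper are assumptions that may differ from the plugin's own configuration.

```python
import json

# Hosted endpoint given in the plugin description.
CONTEXT7_URL = "https://mcp.context7.com/mcp"


def remote_server_config(name, url):  # Hypothetical helper.
    """Build a client entry for an MCP server reached over HTTP."""
    # Assumed layout: check your MCP client's documentation for its exact keys.
    # The entry holds a URL and no launch command, so nothing is started locally.
    return {"mcpServers": {name: {"type": "http", "url": url}}}


config = remote_server_config("context7", CONTEXT7_URL)  # The name is an assumption.
print(json.dumps(config, indent=2))
```

The entry contains no credentials, since authentication happens when Context7 prompts for it.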

Code Simplifier

Agent that simplifies and refines code for clarity, consistency, and maintainability while preserving functionality.

Playwright

Microsoft's MCP server for browser automation and end-to-end testing. Lets Claude interact with web pages, take screenshots, fill forms, click elements, and run automated browser testing workflows.