Amadeus Travel Builder

Build applications with travel features backed by live Amadeus data, using the Amadeus Travel Builder APIs. Expose flight search, tour and activity recommendations, real-time pricing and booking links, airport and city lookup, and other travel capabilities without reading the API docs first.

  • Developer tier: Verified (verified plugins come from developers whose identity Anthropic has verified)
  • Made by: Amadeus
  • Categories: Travel, APIs

What’s included

  • activity-search: Write application code that calls the Amadeus Travel Builder APIs for tours and activities - top activities at a destination, smart product recommendations filtered by traveler type, interests, price…
  • airline-code-lookup: Write application code that calls the Amadeus Travel Builder APIs to resolve IATA or ICAO airline codes to airline business and common names, one at a time or in batches. Use when building an app that…
  • airport-city-search: Write application code for a unified airport and city typeahead on the Amadeus Travel Builder APIs - keyword search across airports and cities by name or IATA code, ranked by traveler traffic, plus by…
  • city-search: Write application code that calls the Amadeus Travel Builder APIs to match a typed city keyword (optionally scoped to a country) to cities with their coordinates, their IATA city code when they have o…
  • flight-search: Write application code that calls the Amadeus Travel Builder APIs to search flights, returning priced offers from multiple airlines in a single call - one-way, return, and complex multi-city / open-ja…
  • nearest-airports: Write application code that calls the Amadeus Travel Builder APIs to turn a geographic coordinate (latitude/longitude) into airports within a configurable radius (up to 500 km), ranked by relevance, d…
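
Since airline-code-lookup accepts either IATA or ICAO codes, one at a time or in batches, an app might clean its input before making any call. Here is a minimal sketch of that step, relying on the fact that IATA airline designators have two characters and ICAO designators have three letters. The function names and the batch size of 20 are hypothetical and are not part of the Amadeus APIs.

```python
import re
from typing import Iterable, List, Optional

# IATA airline designator: two letters, or one letter plus one digit.
IATA_RE = re.compile(r"[A-Z]{2}|[A-Z][0-9]|[0-9][A-Z]")
# ICAO airline designator: three letters.
ICAO_RE = re.compile(r"[A-Z]{3}")


def classify_airline_code(code: str) -> Optional[str]:
    """Hypothetical helper: return 'IATA', 'ICAO', or None if the format is invalid."""
    code = code.strip().upper()
    if IATA_RE.fullmatch(code):
        return "IATA"
    if ICAO_RE.fullmatch(code):
        return "ICAO"
    return None


def batch_codes(codes: Iterable[str], size: int = 20) -> List[List[str]]:
    """Hypothetical helper: normalize, deduplicate, drop malformed codes, and chunk.

    The default size is an assumption, not a documented API limit.
    """
    if size < 1:
        raise ValueError("size must be at least 1")
    normalized = (code.strip().upper() for code in codes)
    # dict.fromkeys removes duplicates while keeping first-seen order.
    valid = [c for c in dict.fromkeys(normalized) if classify_airline_code(c)]
    return [valid[i:i + size] for i in range(0, len(valid), size)]


print(batch_codes(["ba", "BAW", "BA", "??", "LH"], size=2))
# prints [['BA', 'BAW'], ['LH']]
```

This checks only the format of a code. Whether a well-formed code belongs to a real airline is what the lookup itself answers.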
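
The typeahead behavior described for airport-city-search and city-search (match by name or IATA code, optional country scope, ranking by traveler traffic) can be sketched over an in-memory list. The Location fields, prefix matching, and traffic scores are assumptions made for illustration; they do not reflect the actual response format or matching rules.

```python
from dataclasses import dataclass
from typing import List, Optional


@dataclass(frozen=True)
class Location:
    """Hypothetical record shape, not the Amadeus response schema."""
    name: str
    kind: str                 # "city" or "airport"
    country: str              # two-letter country code
    iata_code: Optional[str]  # some cities have no IATA code
    traffic: int              # made-up popularity score, higher is busier


def typeahead(locations: List[Location], keyword: str,
              country: Optional[str] = None, limit: int = 5) -> List[Location]:
    """Return prefix matches on name or IATA code, busiest first."""
    needle = keyword.strip().casefold()
    if not needle:
        return []

    def matches(loc: Location) -> bool:
        if country is not None and loc.country != country.upper():
            return False
        code = (loc.iata_code or "").casefold()
        # Assumption: prefix matching; the real service may match differently.
        return loc.name.casefold().startswith(needle) or code.startswith(needle)

    hits = [loc for loc in locations if matches(loc)]
    return sorted(hits, key=lambda loc: loc.traffic, reverse=True)[:limit]


# Traffic values are placeholders chosen only to show the ordering.
SAMPLE = [
    Location("London", "airport", "CA", "YXU", 10),
    Location("London Heathrow", "airport", "GB", "LHR", 90),
    Location("London", "city", "GB", "LON", 100),
]

print([loc.iata_code for loc in typeahead(SAMPLE, "lon")])
# prints ['LON', 'LHR', 'YXU']
```

Ranking by traffic puts the most likely destination first when several places share a name, and the country filter narrows the results when the user's intent is already known.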
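
The trip shapes listed for flight-search differ only in how the legs connect. This sketch assumes the truncated "open-ja…" refers to open-jaw trips and labels a list of legs with a simplified rule. The function name and the rule are hypothetical, not how the API classifies requests.

```python
from typing import Sequence, Tuple

# A leg is an (origin, destination) pair of location codes.
Leg = Tuple[str, str]


def trip_shape(legs: Sequence[Leg]) -> str:
    """Hypothetical helper: label an itinerary by how its legs connect."""
    if not legs:
        raise ValueError("an itinerary needs at least one leg")
    if len(legs) == 1:
        return "one-way"
    if len(legs) == 2:
        (out_from, out_to), (back_from, back_to) = legs
        departs_where_landed = back_from == out_to
        ends_where_started = back_to == out_from
        if departs_where_landed and ends_where_started:
            return "return"
        # Simplifying assumption: exactly one mismatched endpoint is an open jaw.
        if departs_where_landed or ends_where_started:
            return "open-jaw"
    return "multi-city"


print(trip_shape([("MAD", "CDG"), ("AMS", "MAD")]))
# prints open-jaw
```

Modeling every search as a list of legs lets one form and one code path cover all four shapes. Under this rule, a two-leg trip where neither endpoint lines up is labeled multi-city.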
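
The radius search behind nearest-airports can be approximated locally with the haversine great-circle distance. In this minimal sketch only the 500 km cap comes from the listing. The haversine formula, the spherical Earth radius, sorting by distance in place of relevance, the function names, and the sample airports are all assumptions.

```python
from math import asin, cos, radians, sin, sqrt
from typing import Dict, List, Tuple

EARTH_RADIUS_KM = 6371.0  # assumption: spherical Earth, mean radius
MAX_RADIUS_KM = 500       # upper limit stated in the listing

Point = Tuple[float, float]  # (latitude, longitude) in degrees


def haversine_km(a: Point, b: Point) -> float:
    """Great-circle distance between two points, in kilometers."""
    lat1, lon1, lat2, lon2 = map(radians, (*a, *b))
    h = (sin((lat2 - lat1) / 2) ** 2
         + cos(lat1) * cos(lat2) * sin((lon2 - lon1) / 2) ** 2)
    # min() guards against rounding pushing the argument slightly above 1.
    return 2 * EARTH_RADIUS_KM * asin(min(1.0, sqrt(h)))


def airports_within(origin: Point, airports: Dict[str, Point],
                    radius_km: float) -> List[Tuple[str, float]]:
    """Hypothetical helper: (code, distance) pairs inside the radius, nearest first."""
    if not 0 < radius_km <= MAX_RADIUS_KM:
        raise ValueError(f"radius must be in (0, {MAX_RADIUS_KM}] km")
    distances = ((code, haversine_km(origin, pos)) for code, pos in airports.items())
    nearby = [(code, km) for code, km in distances if km <= radius_km]
    # Swapped-in ranking: plain distance rather than a relevance score.
    return sorted(nearby, key=lambda pair: pair[1])


# Placeholder codes and coordinates along the equator, not real airport data.
SAMPLE_AIRPORTS = {"CCC": (0.0, 5.0), "BBB": (0.0, 3.0), "AAA": (0.0, 1.0)}

result = airports_within((0.0, 0.0), SAMPLE_AIRPORTS, radius_km=500)
print([(code, round(km, 1)) for code, km in result])
# prints [('AAA', 111.2), ('BBB', 333.6)]
```

CCC lies about 556 km away and falls outside the maximum radius. Checking the radius on the client side catches an out-of-range value before any request is sent.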

Other plugins

Small Business

Pre-built workflows to help you run and grow your small business. Supports most of the tools you already use. You approve every step that touches money or customers. Install it, then ask Claude to help you get onboarded.

Booking.com

Find hotels, homes and more

Vercel

Build and deploy web apps and agents

Expedia

Plan travel: search flights and hotels with real-time prices and maps

Kiwi.com

Search flights in Claude

Sales

Prep for calls, summarize them and follow up, research accounts, review deals and pipeline, and write the forecast, using uploaded files or the CRM, email, calendar, and chat tools your team already uses. Updates records, drafts or sends email, posts to chat, and books meetings when you ask.
