# Amass Connector

Life sciences intelligence, unified: publications, trials, drugs, genes, regulatory approvals, and patents in one cross-linked connector

**The biomedical intelligence layer for AI**

Search and reason across 60M+ cross-linked life science records from a single connector, including peer-reviewed publications, conference abstracts, clinical trials, drugs, genes, regulatory approvals, and patents.

Instead of searching individual databases one at a time, Claude uses Amass to access a unified biomedical knowledge layer in which entities are linked across sources. These links enable richer retrieval, evidence synthesis, and scientific reasoning with full source attribution.
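
To make "linked across sources" concrete, here is a minimal sketch of the idea: start from one record, follow its links breadth-first, and keep the source of every record you reach. The `Record` fields, the IDs, the links, and the `gather_evidence` helper are all hypothetical placeholders, not Amass's actual schema or data.

```python
from collections import deque
from dataclasses import dataclass


@dataclass(frozen=True)
class Record:
    """Hypothetical record shape; the real schema may differ."""
    id: str
    source: str        # where the record came from, kept for attribution
    links: tuple = ()  # IDs of related records


# Placeholder records for illustration only (not real data).
RECORDS = {r.id: r for r in [
    Record("drug:A", "ChEMBL", ("approval:B", "trial:C")),
    Record("approval:B", "FDA"),
    Record("trial:C", "ClinicalTrials.gov", ("publication:D",)),
    Record("publication:D", "PubMed"),
]}


def gather_evidence(start_id, max_hops=2):
    """Breadth-first walk returning (record ID, source) pairs within max_hops links."""
    seen = {start_id}
    queue = deque([(start_id, 0)])
    evidence = []
    while queue:
        record_id, hops = queue.popleft()
        record = RECORDS[record_id]
        evidence.append((record.id, record.source))
        if hops == max_hops:
            continue  # keep this record, but do not follow its links
        for link in record.links:
            if link not in seen:
                seen.add(link)
                queue.append((link, hops + 1))
    return evidence


for record_id, source in gather_evidence("drug:A"):
    print(f"{record_id} (source: {source})")
```

Because each result carries its source, any summary built from the walk can cite where every piece of evidence came from.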

## What you can do

Use Amass to power workflows such as:

- Scientific literature reviews

- Drug and target discovery

- Clinical trial landscape analysis

- Regulatory intelligence (FDA & EMA)

- Drug approval and label comparison

- Patent landscape and freedom-to-operate research

- Gene, target, and biomarker exploration

- Due diligence and competitive intelligence

- Building AI agents that require grounded biomedical evidence

## Included Cores

**BioMedCore**

43M+ records, covering peer-reviewed publications from PubMed/PMC and conference abstracts from society meetings.

**TrialCore**

1.2M+ clinical trials from ClinicalTrials.gov and international registries (ChiCTR, CTRI, EU-CTR, JPRN, IRCT, and more), linked to drugs, diseases, publications, and regulatory outcomes.

**DrugCore**

22K+ harmonized drugs and molecules (including 5,200+ approved), with modality, mechanism of action, targets, development stage, synonyms, structures, and ChEMBL relationships.

**RegulatoryCore**

7K+ FDA and EMA approvals, backed by 466K+ parsed document sections covering labels, SmPCs, EPARs, review documents, and regulatory history.

**GeneCore**

42K+ human genes enriched with target intelligence, druggability, clinical evidence, tractability, DepMap essentiality, safety liabilities, and cross-links to drugs, trials, and publications.

**PatentCore** *(Preview)*

16M+ life science patents with full-text search, CPC/IPC classifications, patent families, assignees, inventors, and chemical compounds.
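
As a rough check, the per-Core counts add up to the 60M+ headline figure. This small sketch treats each "+" figure as a lower bound and uses the 7K+ approvals figure for RegulatoryCore, leaving out its 466K+ document sections; the variable names are illustrative.

```python
# Lower-bound record counts, taken from the figures listed for each Core.
core_counts = {
    "BioMedCore": 43_000_000,
    "TrialCore": 1_200_000,
    "DrugCore": 22_000,
    "RegulatoryCore": 7_000,  # approvals only, sections excluded
    "GeneCore": 42_000,
    "PatentCore": 16_000_000,
}

total = sum(core_counts.values())
print(f"{total:,}")  # prints 60,271,000

# Approximate share of the total contributed by each Core.
shares = {name: count / total for name, count in core_counts.items()}
for name, share in shares.items():
    print(f"{name}: {share:.2%}")
```

On these figures, BioMedCore and PatentCore together account for roughly 98% of the records.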

## Tools

- `get_amass_biomedcore_record`
- `get_amass_drugcore_record`
- `get_amass_genecore_record`
- `get_amass_patentcore_record`
- `get_amass_regulatorycore_document_section`
- `get_amass_regulatorycore_record`
- `get_amass_trialcore_record`
- `search_amass_biomedcore_records`
- `search_amass_drugcore_records`
- `search_amass_genecore_records`
- `search_amass_patentcore_records`
- `search_amass_regulatorycore_records`
- `search_amass_trialcore_records`
- `send_feedback`

Only use plugins from developers you trust. Anthropic does not control which tools developers make available and cannot verify that they will work as intended or that they won’t change.
