Amazon Ads by Markifact

Create, manage and report on Amazon Ads in Claude. Markifact's Amazon Ads MCP builds Sponsored Products, Sponsored Brands and Sponsored Display campaigns; manages budgets, bids, keywords and targets; and runs advertising cost of sales (ACoS) and search term reports. Every change waits for your approval.
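ACoS is ad spend divided by ad-attributed sales, expressed as a percentage. Here is a minimal sketch of how that figure could be rolled up per search term. The function name, the row fields (`search_term`, `spend`, `sales`) and the sample numbers are all hypothetical and do not reflect Markifact's report format.

```python
from collections import defaultdict


def acos_by_search_term(rows):
    """Return {search term: ACoS in percent}, or None when a term has no sales.

    Hypothetical helper; the row field names are assumptions.
    """
    spend = defaultdict(float)
    sales = defaultdict(float)
    for row in rows:
        # Sum spend and sales first, so the ratio is taken over the totals.
        spend[row["search_term"]] += row["spend"]
        sales[row["search_term"]] += row["sales"]
    return {
        # ACoS is undefined with zero sales, so report None instead of dividing.
        term: (100 * spend[term] / sales[term] if sales[term] else None)
        for term in spend
    }


# Made-up rows, for illustration only.
sample = [
    {"search_term": "running shoes", "spend": 10.0, "sales": 50.0},
    {"search_term": "running shoes", "spend": 20.0, "sales": 70.0},
    {"search_term": "trail socks", "spend": 5.0, "sales": 0.0},
]
report = acos_by_search_term(sample)
print(report)  # {'running shoes': 25.0, 'trail socks': None}
```

Summing before dividing matters: averaging the per-row percentages would give a low-sales row the same weight as a high-sales one.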

Other plugins

Frontend Design

Frontend design skill for UI/UX implementation.

Superpowers

Core skills library for Claude Code: test-driven development (TDD), debugging, collaboration patterns, and proven techniques.

Code Review

Automated code review for pull requests, using multiple specialized agents with confidence-based scoring.

Context7

Upstash Context7 MCP server for up-to-date documentation lookup. Connects to Context7's hosted remote MCP server (https://mcp.context7.com/mcp) to pull version-specific documentation and code examples directly from source repositories into your LLM context. No local Node.js or npx is required. Authenticate with Context7 when prompted.
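Because the server is hosted, a client needs only its URL rather than a local command to launch. This is a rough sketch of what such a connection entry might look like. The URL comes from the description; the `mcpServers` layout, the `type` field and the server name `context7` are assumptions about the client's config format, and the plugin may already set this up for you.

```python
import json

# Assumed config layout; check your MCP client's documentation.
config = {
    "mcpServers": {
        "context7": {  # hypothetical server name
            "type": "http",  # assumed transport label for a remote server
            "url": "https://mcp.context7.com/mcp",
        }
    }
}

# Serialize the entry as JSON; no "command" key appears because nothing runs locally.
config_text = json.dumps(config, indent=2)
print(config_text)
```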

Code Simplifier

Agent that simplifies and refines code for clarity, consistency, and maintainability while preserving functionality.

Playwright

Browser automation and end-to-end testing MCP server by Microsoft. Enables Claude to interact with web pages, take screenshots, fill forms, click elements, and perform automated browser testing workflows.