Amazon Ads Optimizer – Automations.app

12 Amazon Ads skills for Sponsored Products, Sponsored Brands, display, keyword and ASIN targeting, bids, budgets, ACoS, ROAS, and reporting.

What’s included

  • amazon-ads-account-audit: Review an Amazon Ads account export to identify measurable opportunities across campaign types, budgets, targeting and retail readiness.
  • amazon-ads-acos-roas: Calculate and explain Amazon Ads ACoS, ROAS and contribution-based targets using mature attributed sales.
  • amazon-ads-amc-measurement: Design privacy-safe Amazon Marketing Cloud measurement briefs from authorized aggregate outputs and known datasets.
  • amazon-ads-attribution-qa: Reconcile Amazon Ads reported sales and purchases across ad products, totals and attribution definitions.
  • amazon-ads-budget-pacing: Diagnose Amazon Ads campaign pacing and propose budget allocation changes within the approved total.
  • amazon-ads-display-review: Review Amazon display campaigns by goal, audience and attribution; suggest non-mutating optimization tests.
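
The arithmetic behind amazon-ads-acos-roas can be sketched as follows. ACoS (advertising cost of sales) is spend divided by attributed sales, and ROAS (return on ad spend) is its reciprocal. This is a minimal sketch, not the skill's actual code. The names AdMetrics and ad_metrics and all figures are hypothetical.

```python
from dataclasses import dataclass


@dataclass(frozen=True)
class AdMetrics:  # hypothetical container for the results
    acos: float
    roas: float
    break_even_acos: float


def ad_metrics(spend: float, attributed_sales: float,
               contribution_margin: float) -> AdMetrics:
    """Hypothetical helper. The margin is a fraction of sales, before ad spend."""
    if spend <= 0 or attributed_sales <= 0:
        raise ValueError("spend and attributed_sales must be positive")
    return AdMetrics(
        acos=spend / attributed_sales,
        roas=attributed_sales / spend,
        # At this ACoS, ad spend consumes the entire contribution margin.
        break_even_acos=contribution_margin,
    )


# Illustrative figures only.
m = ad_metrics(spend=250.0, attributed_sales=1000.0,
               contribution_margin=0.40)
print(f"ACoS {m.acos:.0%}, ROAS {m.roas:.1f}, "
      f"break-even {m.break_even_acos:.0%}")
# prints: ACoS 25%, ROAS 4.0, break-even 40%
```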
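
One way to picture the reconciliation in amazon-ads-attribution-qa is to sum sales per ad product, compare the sum with the reported total, and flag rows that use different attribution windows. This is a rough sketch under those assumptions and does not reflect the skill's internals. The reconcile function, the field names, the 1% tolerance, and all figures (including the window lengths) are hypothetical.

```python
def reconcile(rows: list, reported_total: float, tolerance: float = 0.01) -> dict:
    """Hypothetical helper: compare per-product sales with a reported total."""
    summed = sum(row["sales"] for row in rows)
    difference = reported_total - summed
    windows = {row["window_days"] for row in rows}
    return {
        "difference": difference,
        # Assumption: a gap above `tolerance` of the total needs review.
        "within_tolerance": abs(difference) <= tolerance * abs(reported_total),
        # More than one window means the rows are not like for like.
        "mixed_windows": len(windows) > 1,
    }


# Illustrative data; field names and window lengths are assumptions.
rows = [
    {"product": "Sponsored Products", "sales": 6000.0, "window_days": 7},
    {"product": "Sponsored Brands", "sales": 2500.0, "window_days": 14},
    {"product": "Display", "sales": 1000.0, "window_days": 14},
]
report = reconcile(rows, reported_total=9800.0)
print(report)
# prints: {'difference': 300.0, 'within_tolerance': False, 'mixed_windows': True}
```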
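
The constraint in amazon-ads-budget-pacing, that changes stay within the approved total, can be illustrated with a simple reallocation. This sketch assumes spend continues at its average daily rate and moves budget from under-pacing campaigns to over-pacing ones in proportion to each gap; the skill may well use a different method. The propose_budgets function, campaign names, and figures are hypothetical.

```python
def propose_budgets(budgets: dict, spend: dict,
                    days_elapsed: int, days_total: int) -> dict:
    """Hypothetical helper: return new budgets with the same overall total."""
    # Assumption: linear projection of spend to the end of the period.
    gaps = {name: spend[name] * days_total / days_elapsed - budget
            for name, budget in budgets.items()}
    shortfall = sum(gap for gap in gaps.values() if gap > 0)  # over-pacing
    surplus = -sum(gap for gap in gaps.values() if gap < 0)   # under-pacing
    moved = min(shortfall, surplus)  # bounded by what is free and what is needed

    proposal = {}
    for name, budget in budgets.items():
        gap = gaps[name]
        if gap > 0:    # receives a share proportional to its shortfall
            proposal[name] = budget + moved * gap / shortfall
        elif gap < 0:  # gives up a share proportional to its surplus
            proposal[name] = budget + moved * gap / surplus
        else:
            proposal[name] = budget
    return proposal


# Illustrative figures: day 15 of a 30-day period.
budgets = {"sp_core": 3000.0, "sb_brand": 1500.0}
spend = {"sp_core": 1000.0, "sb_brand": 900.0}
proposal = propose_budgets(budgets, spend, days_elapsed=15, days_total=30)
print(proposal)
# prints: {'sp_core': 2700.0, 'sb_brand': 1800.0}
```

The amount added to over-pacing campaigns equals the amount removed from under-pacing ones, so the total stays at 4,500. The function only returns a proposal and changes nothing in the account.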

Shopify

Build, manage, and analyze your Shopify store

Metricool Social Media Management

Schedule posts, and analyze and manage social media with AI

Windsor.ai

Covers Instagram, Meta Ads, Google Ads, Google Analytics, Google Search Console, Google Business Profile, YouTube, TikTok, LinkedIn, and 350+ sources. Report on them and manage ads and posts.

Small Business

Pre-built workflows to help you run and grow your small business. Supports most of the tools you already use. You approve every step that touches money or customers. Install it, then ask Claude to help you get set up.

Windsor.ai for Social Media

Analyze and post organic social content across Instagram, Facebook, TikTok, YouTube, LinkedIn, Threads, and Google Business Profile. Reply to comments and reviews, and update videos and listings.

Stripe

Payment processing and financial infrastructure tools
