Amazon Location Service

Guides developers through adding maps, places search, geocoding, routing, and other geospatial features with Amazon Location Service, including authentication setup, SDK integration, and best practices.

  • Installs: 3,328

This plugin helps developers integrate geospatial features into their applications with Amazon Location Service. It covers six capability areas: interactive maps with MapLibre GL JS, places search and geocoding, route calculation and optimization, geofences and device tracking, address verification, and API key management. It also includes reference documentation on authentication setup, SDK integration patterns, and common pitfalls to avoid.
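
To give a feel for how geocoding and API key authentication fit together, here is a minimal sketch that builds a geocode request and reads the top match from the response. The endpoint URL, the `key` query parameter, and the `QueryText`, `MaxResults`, `ResultItems`, `Title`, and `Position` fields are assumptions based on the Places v2 REST API, so check them against the current AWS reference. The helpers `buildGeocodeRequest` and `topMatch` are hypothetical and not part of the plugin.

```typescript
// Assumed response shape, trimmed to the fields this sketch reads.
interface GeocodeResponse {
  ResultItems?: { Title: string; Position?: [number, number] }[];
}

interface GeocodeMatch {
  label: string;
  lat: number;
  lng: number;
}

// Hypothetical helper: returns a URL and options suitable for fetch(url, init).
function buildGeocodeRequest(region: string, apiKey: string, address: string) {
  return {
    // Assumed endpoint; the API key is sent as a query parameter.
    url: `https://places.geo.${region}.amazonaws.com/v2/geocode?key=${encodeURIComponent(apiKey)}`,
    init: {
      method: "POST",
      headers: { "Content-Type": "application/json" },
      body: JSON.stringify({ QueryText: address, MaxResults: 1 }),
    },
  };
}

// Hypothetical helper: returns the first result, or null if it is missing or has no position.
function topMatch(response: GeocodeResponse): GeocodeMatch | null {
  const item = response.ResultItems?.[0];
  if (!item || !item.Position) {
    return null;
  }
  // Position is assumed to be ordered [longitude, latitude].
  const [lng, lat] = item.Position;
  return { label: item.Title, lat, lng };
}
```

Unpacking the position into named `lat` and `lng` fields as soon as the response arrives guards against swapping the two coordinates later.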

The plugin connects to the AWS MCP server for live API access. It bundles implementation guides for dynamic map rendering (with style customization, markers, and popups), text and nearby search with autocomplete, multi-stop route calculation with turn-by-turn navigation, and address input workflows. It emphasizes best practices such as using resourceless operations, which simplify deployment because no map, place index, or route calculator resource has to be created first, and using the bundled JavaScript client to simplify web integration.
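
The difference that resourceless operations make shows up in the style URL handed to MapLibre GL JS. The sketch below contrasts a URL that names a built-in style with one that names a map resource you must create beforehand. Both URL patterns and the four style names are assumptions to verify against the AWS documentation, and the three helper functions are hypothetical.

```typescript
// Assumed set of built-in style names.
type MapStyle = "Standard" | "Monochrome" | "Hybrid" | "Satellite";

// Hypothetical helper, resourceless: the (assumed) URL names a built-in style directly.
function resourcelessStyleUrl(region: string, apiKey: string, style: MapStyle): string {
  const key = encodeURIComponent(apiKey);
  return `https://maps.geo.${region}.amazonaws.com/v2/styles/${style}/descriptor?key=${key}`;
}

// Hypothetical helper, resource-based: the (assumed) URL names a map resource
// that must already exist in the account.
function resourceStyleUrl(region: string, apiKey: string, mapName: string): string {
  const key = encodeURIComponent(apiKey);
  const name = encodeURIComponent(mapName);
  return `https://maps.geo.${region}.amazonaws.com/maps/v0/maps/${name}/style-descriptor?key=${key}`;
}

// Hypothetical helper: builds the options object for the MapLibre Map constructor.
function mapOptions(containerId: string, styleUrl: string, lng: number, lat: number) {
  const center: [number, number] = [lng, lat]; // MapLibre expects [longitude, latitude]
  return { container: containerId, style: styleUrl, center, zoom: 12 };
}
```

In a page that loads MapLibre GL JS, you would pass the result to the constructor, for example `new maplibregl.Map(mapOptions("map", resourcelessStyleUrl(region, apiKey, "Standard"), -122.33, 47.61))`.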

How to use: Ask Claude to help you add location features to your project. Example prompts:

  • "Add an interactive map to my web app using Amazon Location Service"
  • "Implement a places search autocomplete with Amazon Location Service"
  • "Calculate a driving route between two addresses and display it on a map"
  • "Set up geocoding to convert addresses to coordinates in my app"
  • "Add address verification to my checkout form using Amazon Location Service"
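
For the driving-route prompt above, once the addresses are geocoded, the remaining work is to request a route and turn its geometry into something a map can draw. Here is a rough sketch of those two steps, not the code the plugin generates. The request fields (`Origin`, `Destination`, `Waypoints`, `TravelMode`, `LegGeometryFormat`, `TravelStepType`) and the `Legs[].Geometry.LineString` response shape are assumptions based on the Routes v2 API, and `buildRouteBody` and `routeToGeoJson` are hypothetical helpers.

```typescript
type LngLat = [number, number]; // [longitude, latitude]

// Assumed response shape for one route, trimmed to the fields this sketch reads.
interface RouteResult {
  Legs: { Geometry: { LineString: LngLat[] } }[];
}

// Hypothetical helper: first stop is the origin, last is the destination,
// and any stops in between become waypoints in the given order.
function buildRouteBody(stops: LngLat[]) {
  if (stops.length < 2) {
    throw new Error("A route needs at least an origin and a destination");
  }
  return {
    Origin: stops[0],
    Destination: stops[stops.length - 1],
    Waypoints: stops.slice(1, -1).map((stop) => ({ Position: stop })),
    TravelMode: "Car",
    LegGeometryFormat: "Simple", // assumed to return plain coordinates, not an encoded polyline
    TravelStepType: "TurnByTurn", // assumed value for turn-by-turn steps
  };
}

// Hypothetical helper: emits one GeoJSON line per leg of the route.
function routeToGeoJson(route: RouteResult) {
  return {
    type: "Feature" as const,
    properties: {},
    geometry: {
      type: "MultiLineString" as const,
      coordinates: route.Legs.map((leg) => leg.Geometry.LineString),
    },
  };
}
```

The resulting feature can be added to a MapLibre map as a `geojson` source and drawn with a `line` layer. A MultiLineString keeps each leg as its own line, so the legs need no stitching.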

Other plugins

Frontend Design

Frontend design skill for UI/UX implementation

Superpowers

Core skills library for Claude Code: TDD, debugging, collaboration patterns, and proven techniques

Code Review

Automated code review for pull requests using multiple specialized agents with confidence-based scoring

Context7

Upstash Context7 MCP server for up-to-date documentation lookup. Connects to Context7's hosted remote MCP server (https://mcp.context7.com/mcp) to pull version-specific documentation and code examples directly from source repositories into your LLM context. No local Node.js or npx is required. Authenticate with Context7 when prompted.

Code Simplifier

Agent that simplifies and refines code for clarity, consistency, and maintainability while preserving functionality

Playwright

Browser automation and end-to-end testing MCP server by Microsoft. Enables Claude to interact with web pages, take screenshots, fill forms, click elements, and perform automated browser testing workflows.