Amazon Selling Partner

Connect your Amazon Seller Central account to Claude. Ask about sales, inventory, and listing performance, and get recommendations grounded in your own data, not generic advice. Review and approve every action without switching back to Seller Central. Currently in beta.

What’s included

  • fba-inbound-management: Guides a seller end-to-end through sending inventory to Amazon's fulfillment network: creating an inbound plan, packing, placement, transportation, delivery windows, and shipment confirmation, plus s…
  • finance-month-end-closer: Closes and reconciles a seller's completed Amazon month: it retrieves the monthly activity, the settlements overlapping the month, the balances carried across month boundaries, and the payout statuses…
  • invite-secondary-users: Helps the account owner, an administrator, or a permissions manager of a Seller Central account invite their secondary users to use the Selling Partner plugin. Runs right after the Amazon Selling Part…
  • listing-buyability: Diagnoses why a seller's listing isn't buyable and relays the specific reason plus the next step. Checks the three things that make a listing buyable: a complete product, a valid purchasable offer, a…
  • listing-compliance: Pre-flight compliance gate before any listing write. Identifies which Amazon listing and regulatory requirements (FDA, EPA, CPSC, FCC, FTC, disclosures, GTIN, category gating) apply, asks the seller o…
  • listing-issues: Fixes listing problems that surface as reported issues on a listing: missing or invalid attributes, and suppressions tied to an issue. Reads the listing's issues (severity + enforcement), prioritizes…

  • /sp-fix-listing: Find your suppressed/inactive listings and fix them (with your approval)
  • /sp-sales-drop: Diagnose why your Amazon sales dropped and get safe next steps
  • /sp-stockout-check: Check your FBA inventory for stockout risk and get restock/price options (with your approval)

Small Business

Pre-built small business workflows to help you run and grow your business. Supports most of the tools you already use. You approve every step that touches money or customers. Install it, then ask Claude to help you get onboarded.

Notion

Auto-connect

Connect your Notion workspace to search, update, and power workflows across tools

Atlassian

Auto-connect

Search, read and update Jira, Confluence, Bitbucket, Loom and other Atlassian apps with your existing Atlassian permissions.

HubSpot

Auto-connect

CRM context for every answer, insight, and action

Linear

Auto-connect

Manage issues, projects & team workflows in Linear

ClickUp

Auto-connect

Project management & collaboration for teams & agents
