Ambiguous

The workspace built for human-AI collaboration: 17 productivity apps reimagined so work flows between your team and agents.

Ambiguous is the workspace for human-AI collaboration, with 17 productivity apps rebuilt from scratch to make work flow across Docs, Mail, Chat, Sheets, CRM, Calendar, and more. Each AI coworker has its own identity and works in the same apps and on the same data as the rest of the team. You can send it an email, message it in chat, assign it a task, or @mention it in a comment. Teams of up to five can use all 17 apps for free, and agents can get started through the CLI or MCP in under a minute.

Tools

  • ack_mentions_activity
  • ack_thread_activity
  • add_conditional_format
  • add_connected_element
  • add_deal_line_item
  • add_forwarding_address
  • add_mail_thread_comment_reaction
  • add_pipeline_member
  • add_shared_drive_member
  • add_sheet_column
  • add_sheet_rows
  • add_sheet_tab
  • add_slide
  • add_task_attachment
  • add_task_comment_reaction
  • add_team_member
  • admin_integration_delete
  • admin_integration_update
  • admin_integrations_list
  • admin_integrations_slack_channels
  • admin_invite_delete
  • admin_invite_resend
  • admin_invites_list
  • admin_mail_suppression_create
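
For a rough picture of how an agent might use these tools, here is a minimal sketch, assuming they are exposed as standard MCP tools. It only builds the JSON-RPC 2.0 messages for MCP's `tools/list` and `tools/call` methods and leaves out transport, authentication, and the initialization handshake. The tool name `add_sheet_tab` comes from the list above. The helpers `build_request` and `build_tool_call` are hypothetical.

```python
import itertools
import json

# Each JSON-RPC request needs its own id so responses can be matched to it.
_ids = itertools.count(1)


def build_request(method, params=None):
    """Hypothetical helper: build a JSON-RPC 2.0 request as a dict."""
    message = {"jsonrpc": "2.0", "id": next(_ids), "method": method}
    if params is not None:
        message["params"] = params
    return message


def build_tool_call(name, arguments):
    """Hypothetical helper: build an MCP tools/call request for one tool."""
    return build_request("tools/call", {"name": name, "arguments": arguments})


# Ask the server which tools it offers.
list_request = build_request("tools/list")

# The arguments are left empty here; fill them in from the tool's
# inputSchema in the tools/list response.
call_request = build_tool_call(
    "add_sheet_tab",
    {},
)

print(json.dumps(list_request))
print(json.dumps(call_request))
```

In MCP, the `tools/list` response includes an `inputSchema` for each tool, so an agent can read the real argument names from there instead of hard-coding them.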

Only use plugins from developers you trust. Anthropic does not control which tools developers make available and cannot verify that they will work as intended or that they won’t change.

ClickUp

Auto-connect

Project management & collaboration for teams & agents

By ClickUp

Wispr Flow

Auto-connect

Your meetings, notes, and tasks from Wispr Flow, now available as native context for Claude

By Wispr Flow

Gmail

Draft replies, summarize threads, and search your inbox

By Google

Microsoft 365

Access SharePoint, OneDrive, Outlook, and Teams directly in Claude

By Anthropic

Slack

Auto-connect

Send messages, create canvases, and fetch Slack data

By Slack

Notion

Auto-connect

Connect your Notion workspace to search, update, and power workflows across tools

By Notion
