AMD Skills

AMD's verified Agent Skills in one plugin: route image and audio tasks through local AI on Ryzen AI, serve LLMs on AMD Instinct GPUs with vLLM, optimize inference throughput with Hyperloom, and analyze performance from GPU kernels and PyTorch traces.

  • Installs: 446
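
To make the vLLM serving use case concrete, here is a minimal client-side sketch, assuming a model is already being served through vLLM's OpenAI-compatible HTTP server. It is not part of the plugin. The address http://localhost:8000, the model name "my-model", and both helper functions are hypothetical names chosen for illustration.

```python
import json
import urllib.request


def build_chat_request(base_url, model, prompt, max_tokens=128):
    """Hypothetical helper: build a POST request for an OpenAI-style chat endpoint."""
    payload = {
        "model": model,
        "messages": [{"role": "user", "content": prompt}],
        "max_tokens": max_tokens,
    }
    return urllib.request.Request(
        url=f"{base_url.rstrip('/')}/v1/chat/completions",
        data=json.dumps(payload).encode("utf-8"),
        headers={"Content-Type": "application/json"},
        method="POST",
    )


def send_chat_request(request):
    """Hypothetical helper: send the request and return the first reply's text."""
    with urllib.request.urlopen(request, timeout=60) as response:
        body = json.load(response)
    return body["choices"][0]["message"]["content"]


# Assumption: the address and model name below are placeholders.
# Building the request makes no network call.
request = build_chat_request("http://localhost:8000", "my-model", "Hello")
```

With a server running at that address, send_chat_request(request) would return the model's reply. The client talks only to the HTTP API, so it contains nothing specific to the GPU behind the server.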

Other plugins

Frontend Design

Frontend design skill for UI/UX implementation

Superpowers

Core skills library for Claude Code: TDD, debugging, collaboration patterns, and proven techniques

Code Review

Automated code review for pull requests using multiple specialized agents with confidence-based scoring
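
Confidence-based scoring is sketched here: each finding is scored on a 0 to 100 scale by an independent scorer, one per issue, and only findings that reach the threshold (80 by default) are reported. This is an illustration, not the plugin's actual code. The Finding type, the filter_findings function, and the sample findings are placeholders.

```python
from dataclasses import dataclass


@dataclass(frozen=True)
class Finding:
    """Hypothetical record of one issue reported by one review agent."""
    agent: str
    issue: str
    confidence: int  # 0 (not confident, false positive) to 100 (absolutely certain).


def filter_findings(findings, threshold=80):
    """Drop findings scored below the threshold."""
    kept = [f for f in findings if f.confidence >= threshold]
    # Report the most confident findings first.
    return sorted(kept, key=lambda f: f.confidence, reverse=True)


# Made-up sample input from two hypothetical agents.
findings = [
    Finding("style", "long function", 40),
    Finding("style", "unchecked None", 90),
    Finding("bugs", "off-by-one in loop", 95),
]
reported = filter_findings(findings)
```

Raising the cutoff trades recall for precision: fewer comments reach the pull request, but each is more likely to be a real problem.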

Context7

Upstash Context7 MCP server for up-to-date documentation lookup. Connects to Context7's hosted remote MCP server (https://mcp.context7.com/mcp) to pull version-specific documentation and code examples directly from source repositories into your LLM context. No local Node.js or npx is required. Authenticate with Context7 when prompted.
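
To show why a hosted server needs no local runtime, this sketch builds a JSON entry that points an MCP client at the URL above. Only the URL comes from the listing. The "mcpServers", "type", and "url" keys, the server name "context7", and the remote_mcp_config helper are assumptions, so check them against your client's configuration format.

```python
import json


def remote_mcp_config(name, url):
    """Hypothetical helper: describe one remote MCP server as a config dict."""
    # Assumption: the client reads servers from an "mcpServers" map and
    # accepts an HTTP transport entry. There is no command to launch,
    # because the server runs remotely.
    return {"mcpServers": {name: {"type": "http", "url": url}}}


config = remote_mcp_config("context7", "https://mcp.context7.com/mcp")
config_json = json.dumps(config, indent=2)
print(config_json)
```

The entry holds no credentials, which fits the listing's note that authentication happens when prompted.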

Code Simplifier

Agent that simplifies and refines code for clarity, consistency, and maintainability while preserving functionality

Playwright

Browser automation and end-to-end testing MCP server by Microsoft. Enables Claude to interact with web pages, take screenshots, fill forms, click elements, and run automated browser tests.