Ample Computer
Website and app hosting that Claude runs for you: deploy websites, web apps and APIs, publish them online with a live URL, and add databases, file storage and servers.
Ample Computer is website and app hosting that Claude runs for you. Tell Claude what you want to build, or share your code, and Claude deploys it and publishes it online with a live web link. You don't need to set up servers, Docker or a cloud dashboard.
Ample Computer automatically sets up static websites and apps written in Node.js, Python, Go, Ruby, PHP, Java, .NET, Elixir or Rust. For any other language, Claude can create a server, install what the app needs and run it there.
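To give a sense of the kind of code you might share with Claude, here is a minimal sketch of a small Python API that uses only the standard library. The /health route and the --serve flag are hypothetical.

```python
import json
import sys
from wsgiref.simple_server import make_server


def app(environ, start_response):
    """A tiny WSGI app with one JSON route and a 404 fallback."""
    if environ.get("PATH_INFO") == "/health":  # hypothetical route
        status, payload = "200 OK", {"ok": True}
    else:
        status, payload = "404 Not Found", {"error": "not found"}
    body = json.dumps(payload).encode("utf-8")
    start_response(status, [
        ("Content-Type", "application/json"),
        ("Content-Length", str(len(body))),
    ])
    return [body]


# Hypothetical flag: only start listening when run as `python app.py --serve`.
if "--serve" in sys.argv:
    port = 8000
    # 0.0.0.0 accepts connections on every network interface, not just localhost.
    with make_server("0.0.0.0", port, app) as server:
        server.serve_forever()
```

The wsgiref server is a simple reference server that keeps this sketch free of dependencies; a real app would more likely use a framework and a production server.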
What Claude can do with Ample Computer:
• Websites and web apps: deploy and host websites, web apps and APIs, and update them each time you make a change
• Web links: give each app a memorable name and a link like yourapp.ample.run
• Databases: create Postgres, MySQL, Redis or MongoDB databases and connect them to your app
• File storage: create storage buckets for images, uploads and other files, and share files with a public link
• Email: send email from your app's own address, such as hello@yourapp.ample.run (paid plans)
• Scheduled jobs: run a task on a timer, such as a report every night or a cleanup every hour
• Servers: create a server, run commands on it and keep bots and background workers running
• Logs: read build and app logs; when a deploy fails, Ample Computer tells Claude what went wrong, who needs to fix it and how
• Your apps: list, check, rename and delete them
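The hourly cleanup mentioned under scheduled jobs could be as small as the sketch below, which deletes files older than a given age. The cleanup function, the CLEANUP_DIR variable and the one-hour cutoff are hypothetical. The sketch covers only the task itself and assumes the timer is set up separately.

```python
import os
import time
from pathlib import Path


def cleanup(directory, max_age_seconds, now=None):
    """Hypothetical task: delete files older than max_age_seconds, return their names."""
    now = time.time() if now is None else now
    removed = []
    for path in sorted(Path(directory).iterdir()):
        # Skip subdirectories; a file's age is based on its last modification time.
        if path.is_file() and now - path.stat().st_mtime > max_age_seconds:
            path.unlink()
            removed.append(path.name)
    return removed


if __name__ == "__main__":
    # Assumption: the folder to clean is passed in CLEANUP_DIR (hypothetical name).
    target = os.environ.get("CLEANUP_DIR")
    if target:
        for name in cleanup(target, max_age_seconds=3600):  # assumed one-hour cutoff
            print(f"removed {name}")
```

The task is safe to repeat: an immediate second run finds nothing left to delete, which suits a job that runs on a timer.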
Sign in with Google or with a code sent to your email. New accounts start on the free plan, and you don't need a credit card.
Tools
- ample_app_delete
- ample_app_get
- ample_app_list
- ample_app_rename
- ample_bucket_create
- ample_bucket_credentials
- ample_bucket_delete
- ample_bucket_get
- ample_bucket_list
- ample_bucket_publish
- ample_bucket_put
- ample_database_create
- ample_database_delete
- ample_database_get
- ample_database_list
- ample_deploy
- ample_email_disable
- ample_email_enable
- ample_email_get
- ample_email_preview
- ample_email_send
- ample_email_status
- ample_email_template
- ample_execution_get
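Most of these tool names appear to follow the pattern ample_resource_action, with ample_deploy as the exception. The sketch below groups names by that pattern so you can see which actions each resource offers. The group_tools helper is hypothetical, and the pattern is inferred from the names alone, not from any documented rule.

```python
from collections import defaultdict


def group_tools(names, prefix="ample_"):
    """Hypothetical helper: map each resource to the actions found in the tool names."""
    groups = defaultdict(list)
    for name in names:
        # Assumption: every name starts with the prefix, then resource_action.
        resource, _, action = name[len(prefix):].partition("_")
        # A name with no action part, such as ample_deploy, is listed under itself.
        groups[resource].append(action or resource)
    return dict(groups)


sample = ["ample_app_delete", "ample_app_list", "ample_bucket_publish", "ample_deploy"]
print(group_tools(sample))
# {'app': ['delete', 'list'], 'bucket': ['publish'], 'deploy': ['deploy']}
```

Grouped this way, actions whose names suggest they remove or expose data, such as delete and publish, are easy to spot.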
Only use plugins from developers you trust. Anthropic does not control which tools developers make available and cannot verify that they will work as intended or that they won’t change.


