Amplitude

Use Amplitude like an expert: instrument analytics, discover product opportunities, analyze charts, create dashboards, manage experiments, and understand users and accounts

  • Installs: 2,318

Use Amplitude as an expert analyst would: instrument Amplitude, discover product opportunities, analyze charts, create dashboards, manage experiments, and understand users and accounts.
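
To make "instrument" concrete, here is a minimal sketch of sending one event to Amplitude. It is not code from the plugin, which may instrument a project differently (for example, through an SDK). The endpoint and payload fields are assumed from Amplitude's HTTP V2 API and should be checked against the current documentation. The build_request helper, the AMPLITUDE_API_KEY variable, the user ID, the event name, and the properties are hypothetical.

```python
import json
import os
import time
import urllib.request

# Assumption: Amplitude's HTTP V2 ingestion endpoint.
ENDPOINT = "https://api2.amplitude.com/2/httpapi"


def build_request(api_key, user_id, event_type, properties):
    """Hypothetical helper: wrap one event in a POST request without sending it."""
    # Assumption: field names follow the HTTP V2 payload format.
    payload = {
        "api_key": api_key,
        "events": [
            {
                "user_id": user_id,
                "event_type": event_type,
                "event_properties": properties,
                "time": int(time.time() * 1000),  # milliseconds since the epoch
            }
        ],
    }
    return urllib.request.Request(
        ENDPOINT,
        data=json.dumps(payload).encode("utf-8"),
        headers={"Content-Type": "application/json"},
        method="POST",
    )


# Hypothetical environment variable, user ID, event name, and properties.
api_key = os.environ.get("AMPLITUDE_API_KEY")
request = build_request(
    api_key or "placeholder-key", "user-12345", "Checkout Completed", {"plan": "pro"}
)

if api_key:
    # A key is set, so send the event and print the HTTP status code.
    with urllib.request.urlopen(request) as response:
        print(response.status)
else:
    # No key is set, so print the request body instead of sending it.
    print(request.data.decode("utf-8"))
```

Building the request separately from sending it lets you review event names and properties before any data reaches your charts and dashboards.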

Other plugins

Frontend Design

Frontend design skill for UI/UX implementation

Superpowers

Core skills library for Claude Code: test-driven development (TDD), debugging, collaboration patterns, and proven techniques

Code Review

Automated code review for pull requests, performed by multiple specialized agents with confidence-based scoring

Context7

Upstash Context7 MCP server for up-to-date documentation lookup. Connects to Context7's hosted remote MCP server (https://mcp.context7.com/mcp) to pull version-specific documentation and code examples directly from source repositories into your LLM context. No local Node.js or npx is required. Authenticate with Context7 when prompted.

Code Simplifier

Agent that simplifies and refines code for clarity, consistency, and maintainability while preserving functionality

Playwright

Browser automation and end-to-end testing MCP server by Microsoft. Enables Claude to interact with web pages, take screenshots, fill forms, click elements, and perform automated browser testing workflows.
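
Context7 and Playwright are both MCP servers, and the sketch below shows how a hosted server and a locally launched one might differ in a client configuration. Only the Context7 URL comes from the listing above. The mcpServers layout, the type, url, command, and args keys, and launching Playwright locally as @playwright/mcp through npx are assumptions, and the is_remote helper is hypothetical. The plugins may register these servers differently on install.

```python
import json

# Assumption: the client reads an "mcpServers" map shaped like this.
config = {
    "mcpServers": {
        # Hosted server: the client needs a URL rather than a local process.
        "context7": {"type": "http", "url": "https://mcp.context7.com/mcp"},
        # Assumption: the client starts this server locally through npx.
        "playwright": {"command": "npx", "args": ["@playwright/mcp@latest"]},
    }
}


def is_remote(server):
    """Hypothetical helper: treat any entry that has a URL as a remote server."""
    return "url" in server


# Report how each server is reached, then print the config as JSON.
for name, server in config["mcpServers"].items():
    print(name, "remote" if is_remote(server) else "local")
print(json.dumps(config, indent=2))
```

Under these assumptions, only the local entry depends on Node.js being installed, because only it runs a command on your machine.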