Amplitude

Search, access, and draw insights from your Amplitude data

Connect your AI workflows to Amplitude's behavioral analytics and experimentation platform. The Amplitude MCP (Model Context Protocol) server links AI assistants to your product data, so you can search, analyze, and query charts, dashboards, experiments, feature flags, and metrics directly from your AI interface.

Tools

  • get_amp_session_replay_info
  • get_amp_taxonomy
  • get_amp_user_data
  • get_amplitude_agent_analytics_info
  • get_amplitude_charts
  • get_amplitude_context
  • get_data_warehouse_destinations
  • get_from_url
  • get_session_replay_timeline
  • manage_amp_entities
  • manage_amp_events
  • manage_amp_properties
  • query_amplitude_data
  • render_amplitude_chart
  • run_amp
  • search_amp_data_taxonomy
  • search_amp_entities
  • use_amp_ai_visibility
  • use_amp_dashboards
  • use_amp_experiments
  • use_amp_flags
  • use_amp_notebooks
  • use_amp_skill
  • use_amplitude_ai_feedback
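
An AI assistant reaches these tools through MCP's JSON-RPC 2.0 messages: "tools/list" to discover them and "tools/call" to invoke one. The sketch below only builds those two messages, to show their general shape; it does not connect to Amplitude. The tool name comes from the list above, but the helper functions are hypothetical, and the arguments are left empty, since this page does not document any tool's parameters.

```python
import json
from itertools import count

# Each JSON-RPC request carries an id so its response can be matched to it.
_request_ids = count(1)


def build_request(method, params=None):
    """Hypothetical helper: wrap a method call in a JSON-RPC 2.0 envelope."""
    message = {"jsonrpc": "2.0", "id": next(_request_ids), "method": method}
    if params is not None:
        message["params"] = params
    return message


def build_tool_call(tool_name, arguments):
    """Hypothetical helper: build an MCP tools/call request for one tool."""
    return build_request("tools/call", {"name": tool_name, "arguments": arguments})


# Step 1: ask the server which tools it offers.
list_request = build_request("tools/list")

# Step 2: invoke a tool by name.
# The arguments are left empty here; fill them in from the tool's inputSchema.
call_request = build_tool_call("search_amp_entities", {})

print(json.dumps(list_request))
print(json.dumps(call_request))
```

In practice a client would take the real argument names from the inputSchema that "tools/list" returns for each tool, and an MCP client library would normally handle the initial handshake, transport, and authentication.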

Only use plugins from developers you trust. Anthropic does not control which tools developers make available and cannot verify that they will work as intended or that they won’t change.
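
Because a plugin's tools can change, one possible safeguard is to record the tool definitions you reviewed and compare them with what the server advertises later. This is a minimal sketch of that idea, not a feature of Claude or Amplitude. The tool names come from this page; the descriptions and helper functions are hypothetical.

```python
import hashlib
import json


def fingerprint(tool):
    """Hypothetical helper: hash a tool definition, ignoring key order."""
    canonical = json.dumps(tool, sort_keys=True)
    return hashlib.sha256(canonical.encode("utf-8")).hexdigest()


def diff_tools(reviewed, current):
    """Hypothetical helper: report tools that were added, removed, or changed."""
    old = {tool["name"]: fingerprint(tool) for tool in reviewed}
    new = {tool["name"]: fingerprint(tool) for tool in current}
    return {
        "added": sorted(new.keys() - old.keys()),
        "removed": sorted(old.keys() - new.keys()),
        # Same name in both snapshots, but the definition differs.
        "changed": sorted(n for n in old.keys() & new.keys() if old[n] != new[n]),
    }


# ASSUMPTION: the descriptions below are placeholders, not Amplitude's text.
reviewed = [
    {"name": "get_amp_taxonomy", "description": "placeholder v1"},
    {"name": "use_amp_flags", "description": "placeholder v1"},
]
current = [
    {"name": "get_amp_taxonomy", "description": "placeholder v1"},
    {"name": "use_amp_flags", "description": "placeholder v2"},
    {"name": "manage_amp_events", "description": "placeholder v1"},
]

report = diff_tools(reviewed, current)
print(report)
```

A check like this detects changes only in the advertised definitions; it cannot show that a tool behaves as described, so trust in the developer still matters.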

Other plugins

PostHog

Auto-connect

Query, analyze, and manage your PostHog insights

By PostHog

Mixpanel

Auto-connect

Analyze, query, and manage your Mixpanel data

By Mixpanel

Pendo

Auto-connect

Connect to Pendo for product and user insights

By Pendo

Fullstory

Product analytics with receipts. Build segments, compute metrics, and analyze conversions from your Fullstory behavioral data, then pull the real sessions that back up the results.

By Fullstory

Enterpret

Get answers from your unified customer feedback.

By Enterpret Inc

Craft.io

Manage your end-to-end product lifecycle (backlog, PRDs, customer feedback, roadmaps, and strategic OKRs) with Claude connected directly to your Craft.io data.

By Craft.io
