Ampolletta

Claude's usage limits always in view, in plain words.

  • Developer tier: Verified (verified plugins come from developers whose identity Anthropic has verified)
  • Made by: GLP Labs
  • Categories: Claude settings

What’s included

register.tsx (Hook)

Other plugins

Desktop Commander

MCP server for terminal commands, process management, and file operations across text, code, PDF, DOCX, Excel, images, and structured data.

Plugin Management

Create, customize, and manage plugins tailored to your organization's tools and workflows. Configure MCP servers, adjust plugin behavior, and adapt templates to match how your team works.

Hookify

Easily create hooks that prevent unwanted behaviors, based on an analysis of conversation patterns.

Lawve AI

Discover expert-written skills for legal work.

Claude for Microsoft 365 Install

Provisions direct cloud access (Vertex AI, Bedrock, Azure AI Foundry, or an LLM gateway) for the Claude Office add-in. Generates the customized add-in manifest, walks through Azure admin consent, and writes per-user config via Microsoft Graph extension attributes.

pg-aiguide

Search PostgreSQL and Tiger docs, and learn database skills.
