Analytics Agent

Ask a question about your data in plain English. Get the number, how it's calculated, and what it's based on. Analytics Agent looks for the calculation rule your team already uses in your dashboards, models, and SQL files, and, if you agree, in past queries. It works with Snowflake, Databricks, and other warehouses and databases your AI tool can query, as well as CSV and SQLite files. It only sends SELECT statements.
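
To see what SELECT-only access can look like in practice, here is a minimal sketch for SQLite. It uses SQLite's authorizer callback and is a standalone illustration, separate from the plugin. The helper name select_only, the orders table, and its rows are hypothetical.

```python
import sqlite3

# These three actions are enough for plain SELECT queries like the one below.
ALLOWED_ACTIONS = {
    sqlite3.SQLITE_SELECT,    # running a SELECT
    sqlite3.SQLITE_READ,      # reading a table column
    sqlite3.SQLITE_FUNCTION,  # calling a function such as SUM
}


def select_only(conn):
    """Hypothetical helper: deny every action not needed for a SELECT."""
    def authorize(action, arg1, arg2, db_name, trigger):
        # SQLite calls this while it compiles each statement.
        if action in ALLOWED_ACTIONS:
            return sqlite3.SQLITE_OK
        return sqlite3.SQLITE_DENY

    conn.set_authorizer(authorize)
    return conn


# Hypothetical sample data, written before the guard is installed.
conn = sqlite3.connect(":memory:")
conn.execute("CREATE TABLE orders (order_id INTEGER, amount INTEGER)")
conn.executemany("INSERT INTO orders VALUES (?, ?)", [(1, 120), (2, 80)])
conn.commit()

select_only(conn)
total = conn.execute("SELECT SUM(amount) FROM orders").fetchone()[0]
print(total)  # prints 200

try:
    conn.execute("DELETE FROM orders")
except sqlite3.DatabaseError as err:
    print("blocked:", err)  # the write is rejected before it runs
```

Checking actions inside the database engine is generally safer than checking whether the SQL text starts with SELECT, because the engine sees what the statement would actually do.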

What’s included

ask (Skill): Get a number from data and show how it was calculated, as a card. Use when a question needs a number from a warehouse, database, CSV or SQLite file: totals, rates, trends, 'how do we calculate this?'. …
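
As a rough illustration of such a card, the sketch below answers a rate question from a CSV file and returns the number together with its calculation and its basis. The Card fields, the refund_rate_card helper, the CSV columns, the sample rows, and the refund-rate rule are all hypothetical; the skill's actual card layout may differ.

```python
import csv
import io
import sqlite3
from dataclasses import dataclass


@dataclass(frozen=True)
class Card:
    """Hypothetical card layout: the number plus its justification."""
    question: str
    value: float
    calculation: str  # the SELECT statement that produced the value
    basis: str        # which data the value comes from


def refund_rate_card(csv_text, source_name):
    """Hypothetical helper: load the CSV into SQLite and run one SELECT."""
    rows = list(csv.DictReader(io.StringIO(csv_text)))
    conn = sqlite3.connect(":memory:")
    conn.execute("CREATE TABLE orders (order_id INTEGER, status TEXT)")
    conn.executemany("INSERT INTO orders VALUES (:order_id, :status)", rows)

    # Assumed team rule: refunded orders divided by all orders.
    # The comparison yields 1 or 0 per row, so its average is the rate.
    sql = "SELECT AVG(status = 'refunded') FROM orders"
    value = conn.execute(sql).fetchone()[0]
    conn.close()

    basis = f"{len(rows)} rows from {source_name}"
    return Card("What is our refund rate?", value, sql, basis)


# Hypothetical sample file: one refund out of four orders.
sample = "order_id,status\n1,paid\n2,refunded\n3,paid\n4,paid\n"
card = refund_rate_card(sample, "orders.csv")
print(card.value)  # prints 0.25
print(card.basis)  # prints 4 rows from orders.csv
```

Keeping the query and the source next to the value lets a reader check the number against the team's own definition.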

Notion

Auto-connect

Connect your Notion workspace to search it, update it, and power workflows across tools.

Small Business

Pre-built small business workflows to help you run and grow your business. Supports most of the tools you already use. You approve every step that touches money or customers. Install it, then ask Claude to help you get onboarded.

Google Drive

Search, read, and upload files instantly.

Microsoft 365

Access SharePoint, OneDrive, Outlook, and Teams directly in Claude.

Slack

Auto-connect

Send messages, create canvases, and fetch Slack data.

Atlassian

Auto-connect

Search, read, and update Jira, Confluence, Bitbucket, Loom, and other Atlassian apps with your existing Atlassian permissions.
