Analytics Agent

Build an agent that answers your data questions, using either a demo or your own data. I extract the context from your dashboards and past queries, add detailed information to it and validate it. You then store it here or save it to Atlan Trident, ask it questions and build a dashboard. When you start a build or an accuracy check, I can run helper agents in your session, and I tell you before I do.

  • Developer tier: Verified (verified plugins come from developers whose identity Anthropic has verified)
  • Made by: Atlan
  • Categories: Data, Databases

What’s included

  • accuracy-check: Test your agent on an eval set (a list of questions with known answers), score it and explain each wrong answer. Use when asked to test or score accuracy, or to show a question of a ch…
  • analytics-ask: Answer data questions from metrics and saved queries in Atlan Trident, or from a setup kept on this machine. Use for totals, rates, trends, breakdowns and follow-ups. Not for setup or writ…
  • analytics-build: Set up, resume or hand off metrics on your data. Use for metrics in .atlan-analytics/: a metric's details, SQL or checks, what's ready, saving, a new workspace, or questions on a fold…
  • analytics-demo: Guide an Analytics Agent demo with sample data, metrics and dashboards. Use when someone wants to try or learn Analytics Agent, resume a demo or recover a paused sample after a setup error. Not for th…
  • analytics-toolkit: The Analytics Toolkit, the shared commands for a job's state, questions, sources, metrics and chips. Use when an Analytics Agent skill says to run one. Not for a request on its own (a…
  • eval-generation: Write an eval set to test your agent (20 questions your team already asks, each with a known answer), kept here or saved to Atlan Trident. Use when asked to build evals or golden quest…
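
The idea behind eval-generation and accuracy-check (questions with known answers, scored against the agent's replies) can be sketched in a few lines. This is a minimal illustration, not the plugin's implementation: EvalCase, normalize, score, fake_agent, the sample questions and the exact-match scoring rule are all hypothetical.

```python
from dataclasses import dataclass
from typing import Callable


@dataclass(frozen=True)
class EvalCase:
    """Hypothetical eval entry: a question and its known answer."""
    question: str
    expected: str


def normalize(text: str) -> str:
    # Ignore case and extra whitespace when comparing answers.
    return " ".join(text.lower().split())


def score(cases: list[EvalCase], ask: Callable[[str], str]):
    """Return (accuracy, misses), where each miss is (case, actual answer)."""
    misses = []
    for case in cases:
        actual = ask(case.question)
        # Assumed rule: an answer is correct only if it matches after normalizing.
        if normalize(actual) != normalize(case.expected):
            misses.append((case, actual))
    accuracy = (len(cases) - len(misses)) / len(cases) if cases else 0.0
    return accuracy, misses


# Made-up questions and answers, for illustration only.
eval_set = [
    EvalCase("Which region had the most orders?", "North"),
    EvalCase("How many orders shipped late?", "12"),
]


def fake_agent(question: str) -> str:
    # Hypothetical stand-in for the real agent, with canned replies.
    replies = {
        "Which region had the most orders?": " north ",
        "How many orders shipped late?": "15",
    }
    return replies[question]


accuracy, misses = score(eval_set, fake_agent)
print(f"accuracy: {accuracy:.0%}")  # accuracy: 50%
for case, actual in misses:
    print(f"{case.question} expected {case.expected!r}, got {actual!r}")
```

Returning the misses alongside the score keeps each wrong answer available to explain afterwards. A real check would likely need looser matching, such as a tolerance for numeric answers.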

Other plugins

Notion

Auto-connect

Connect your Notion workspace to search, update, and power workflows across tools

Supabase

Auto-connect

Manage databases, authentication, and storage

Cloudflare

Build websites and applications, and manage your Cloudflare account

Small Business

Pre-built small business workflows to help you run and grow your business. Supports a majority of the tools you already use. You approve every step that touches money or customers. Install and then ask Claude to help you get onboarded.

Airtable

Bring your structured data to Claude

Lovable

Auto-connect

Build, iterate, inspect, and deploy Lovable apps
