Analytics & Search Console Skills - Automations.app

Get more from Google Analytics 4 (GA4) and Google Search Console with 20 practical skills. Set up tracking, Google Tag Manager (GTM), consent, key events, sitemaps, and indexing. Build custom reports, Explorations, dashboards, and ecommerce funnels. Pull data through the official GA4 and Search Console APIs, or work from exports. Diagnose problems with bounce rate, click-through rate (CTR), and attribution, and, where relevant, use Poptin to test what drives qualified leads, purchases, and revenue.
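
To make the export-based diagnosis concrete, here is a minimal sketch, not the plugin's own code. It computes CTR as clicks divided by impressions and uses GA4's definition of bounce rate (the share of sessions that were not engaged). The column names (`page`, `clicks`, `impressions`), the function names, the thresholds, and the sample rows are all hypothetical; real exports label their columns differently, so adjust them to match your file.

```python
import csv
import io

# Hypothetical placeholder rows and column names, not real export data.
SAMPLE_EXPORT = """page,clicks,impressions
/pricing,12,1200
/blog/setup,90,1500
/contact,1,40
"""


def ctr(clicks, impressions):
    """Click-through rate as a fraction; 0.0 when there are no impressions."""
    return clicks / impressions if impressions else 0.0


def bounce_rate(sessions, engaged_sessions):
    """GA4-style bounce rate: the fraction of sessions that were not engaged."""
    return (sessions - engaged_sessions) / sessions if sessions else 0.0


def low_ctr_pages(csv_text, min_impressions=100, max_ctr=0.02):
    """Return (page, ctr) pairs for pages that are shown often but rarely clicked.

    Both default thresholds are assumptions chosen for illustration.
    """
    flagged = []
    for row in csv.DictReader(io.StringIO(csv_text)):
        impressions = int(row["impressions"])
        if impressions < min_impressions:
            continue  # Too few impressions for the ratio to be meaningful.
        rate = ctr(int(row["clicks"]), impressions)
        if rate < max_ctr:
            flagged.append((row["page"], rate))
    return sorted(flagged, key=lambda item: item[1])  # Lowest CTR first.


print(low_ctr_pages(SAMPLE_EXPORT))
print(bounce_rate(sessions=200, engaged_sessions=150))
```

The impression floor is there because a page with only a handful of impressions can show an extreme CTR by chance, which would crowd out the pages worth investigating.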

Other plugins

Frontend Design

Frontend design skill for UI/UX implementation.

Superpowers

Core skills library for Claude Code: test-driven development (TDD), debugging, collaboration patterns, and proven techniques.

Code Review

Automated code review for pull requests, using multiple specialized agents and confidence-based scoring.

Context7

Upstash Context7 MCP server for up-to-date documentation lookup. Connects to Context7's hosted remote MCP server (https://mcp.context7.com/mcp) to pull version-specific documentation and code examples directly from source repositories into your LLM context. No local Node.js or npx is required. Authenticate with Context7 when prompted.

Code Simplifier

Agent that simplifies and refines code for clarity, consistency, and maintainability while preserving functionality.

Playwright

Browser automation and end-to-end testing MCP server by Microsoft. Lets Claude interact with web pages, take screenshots, fill in forms, click elements, and run automated browser testing workflows.
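
Context7 and Playwright are both MCP servers, but the Context7 plugin reaches a hosted server by URL, while a locally run server is started as a command. The sketch below builds a client configuration showing that contrast. Only the Context7 URL comes from the listing; the `mcpServers` layout, the `type`, `url`, `command`, and `args` keys, the `@playwright/mcp` package name, and the helper functions are assumptions, and installing the plugins may set this up for you.

```python
import json


def remote_server(url):
    """Hypothetical helper: entry for a hosted server reached over HTTP."""
    return {"type": "http", "url": url}


def local_server(command, *args):
    """Hypothetical helper: entry for a server launched as a local process."""
    return {"command": command, "args": list(args)}


# Assumed layout; check your MCP client's documentation for the exact schema.
config = {
    "mcpServers": {
        # Hosted: only a URL, so nothing needs to run locally.
        "context7": remote_server("https://mcp.context7.com/mcp"),
        # Local: assumes the server is started through npx, which needs Node.js.
        "playwright": local_server("npx", "@playwright/mcp@latest"),
    }
}

print(json.dumps(config, indent=2))
```

The remote entry has no `command` field, which is why it does not depend on a local Node.js installation.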