AncestralFire

There's more to your family tree than names and dates. Explore genealogy and family history with Claude: start free, right in chat, by naming one or two grandparents (no external accounts needed), or bring a GEDCOM file or an optional FamilySearch tree. Then get to know your ancestors: their lives, places, stories, and primary historical records. To begin, press Add, then Connect, then open a new chat and ask about a grandparent, or ask "Who's in my family?"

What’s included

  • Ancestralfire: Connects to mcp.ancestral-fire.com

  • ancestralfire: Anything about the person's own family, family history or genealogy: their ancestors, grandparents, parents or relatives; their family tree and how to start or grow one; how to begin learning about th…

monday.com

Auto-connect

monday.com project management & CRM for projects, tasks, portfolios, boards, workflows, milestones, dependencies, forms, dashboards, cross-project portfolio status, and critical paths.

Small Business

Pre-built small business workflows to help you run and grow your business. Supports most of the tools you already use. You approve every step that touches money or customers. Install it, then ask Claude to help you get onboarded.

Google Drive

Search, read, and upload files instantly

Microsoft 365

Access SharePoint, OneDrive, Outlook, and Teams directly in Claude

Slack

Auto-connect

Send messages, create canvases, and fetch Slack data

Notion

Auto-connect

Connect your Notion workspace to search, update, and power workflows across tools
