Ando

Team messaging for people and AI agents: read shared conversations, find decisions with source links, and send team updates with context.

What’s included

  • Ando: Connects to mcp.ando.so

  • ando-alert-channel: Set up or refine alerts and event feeds from connected apps in an Ando channel. Use when a user wants to route external events to a channel, adjust filters and delivery, or troubleshoot an existing fe…
  • ando-build-mini-app: Build or refine an Ando miniapp for a team workflow, such as triage, structured input, or a shared interactive view. Use to design, validate, and publish a miniapp to the intended audience.
  • ando-catch-up: Summarize activity in an Ando channel, project, or bounded time window, including decisions, blockers, and requests. Use for catch-ups, project updates, and what changed since a specified time.
  • ando-connect-apps: Connect the apps an Ando team uses, choose account ownership and agent access, and verify permissions with a real read. Use for first app setup or adding a required account.
  • ando-connect-first-agent: Connect a first Ando agent, choose its conversation and app access, and verify a real exchange. Use for agent onboarding or a first working connection.
  • ando-coordinate-work: Turn Ando discussions into next steps, owners, and tasks. Use for planning follow-ups, tracking commitments, updating existing work, or drafting and sending agreed coordination messages.

Small Business

Pre-built small business workflows to help you run and grow your business. Supports most of the tools you already use. You approve every step that touches money or customers. Install it, then ask Claude to help you get onboarded.

ClickUp

Auto-connect

Project management and collaboration for teams and agents.

monday.com

Auto-connect

monday.com project management and CRM for projects, tasks, portfolios, boards, workflows, milestones, dependencies, forms, dashboards, cross-project portfolio status, and critical paths.

Wispr Flow

Auto-connect

Your meetings, notes, and tasks from Wispr Flow, now available as native context for Claude.

Gmail

Draft replies, summarize threads, and search your inbox.

Microsoft 365

Access SharePoint, OneDrive, Outlook, and Teams directly in Claude.
