Android-MCP

Lightweight MCP server for the Android operating system

Android-MCP is a lightweight, open-source tool that bridges AI agents and Android devices. Running as an MCP server, it lets LLM agents perform real-world tasks such as **app navigation, UI interaction, and automated QA testing** without relying on traditional computer-vision pipelines or preprogrammed scripts.

**KEY FEATURES**

- **Native Android Integration**: Interact with UI elements via ADB and the Android Accessibility API.

- **Bring Your Own LLM/VLM**: Works with any language or vision-language model.

- **Rich Toolset for Mobile Automation**: Pre-built tools for gestures, keystrokes, capture, device state, and more.

- **Real-Time Interaction**: Typical latency between actions ranges from 2 to 4 seconds.
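
To see how UI elements can be located without computer vision, here is a minimal sketch that reads an element's position from the UI hierarchy instead of from pixels. It assumes XML shaped like the output of `adb shell uiautomator dump`, which may not be the mechanism Android-MCP uses internally. The sample data and the helper `find_tap_point` are hypothetical.

```python
import re
import xml.etree.ElementTree as ET

# Assumption: XML shaped like `adb shell uiautomator dump` output.
# The labels and coordinates below are made up for illustration.
SAMPLE_DUMP = """<hierarchy rotation="0">
  <node text="Settings" clickable="false" bounds="[0,0][1080,200]" />
  <node text="Save" clickable="true" bounds="[100,400][300,500]" />
</hierarchy>"""

# Bounds are written as [left,top][right,bottom] in screen pixels.
BOUNDS = re.compile(r"\[(\d+),(\d+)\]\[(\d+),(\d+)\]")


def find_tap_point(dump_xml: str, label: str) -> tuple[int, int]:
    """Hypothetical helper: center of the first clickable node with this text."""
    for node in ET.fromstring(dump_xml).iter("node"):
        if node.get("text") == label and node.get("clickable") == "true":
            match = BOUNDS.fullmatch(node.get("bounds", ""))
            if match:
                left, top, right, bottom = map(int, match.groups())
                return (left + right) // 2, (top + bottom) // 2
    raise LookupError(f"no clickable element labeled {label!r}")


print(find_tap_point(SAMPLE_DUMP, "Save"))  # (200, 450)
```

Because the hierarchy is plain text, a text-only model can reason about it without needing a screenshot.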

**MINIMUM REQUIREMENTS**

- Python 3.13 or higher

- Android Debug Bridge (ADB)

  Ensure ADB is installed and your device is connected and authorized.

- UV Package Manager

  This MCP server requires UV, a fast Python package manager.

  Installation:

  `curl -LsSf https://astral.sh/uv/install.sh | sh`

  For detailed installation instructions, [see the UV documentation](https://github.com/astral-sh/uv).
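
The three requirements can be checked with a short script. This is a sketch, not part of Android-MCP: the helpers `parse_adb_devices` and `check_requirements` are hypothetical, and it assumes `adb` and `uv` should be on your `PATH` and that `adb devices` prints one tab-separated serial and state per device.

```python
import shutil
import subprocess
import sys


def parse_adb_devices(output: str) -> dict[str, str]:
    """Hypothetical helper: map each device serial to its state."""
    states = {}
    for line in output.splitlines():
        # Assumption: device rows look like "<serial>\t<state>";
        # the header line has no tab, so it is skipped.
        serial, tab, state = line.partition("\t")
        if tab:
            states[serial] = state.strip()
    return states


def check_requirements() -> list[str]:
    """Hypothetical helper: return a message for each unmet requirement."""
    problems = []
    # Only checks the interpreter running this script.
    if sys.version_info < (3, 13):
        problems.append("Python 3.13 or higher is required")
    if shutil.which("uv") is None:
        problems.append("uv was not found on PATH")
    if shutil.which("adb") is None:
        problems.append("adb was not found on PATH")
    else:
        result = subprocess.run(
            ["adb", "devices"], capture_output=True, text=True
        )
        # The state "device" means connected and authorized.
        if "device" not in parse_adb_devices(result.stdout).values():
            problems.append("no connected and authorized device found")
    return problems


if __name__ == "__main__":
    for message in check_requirements() or ["all requirements met"]:
        print(message)
```

A device listed as `unauthorized` usually still needs the USB debugging prompt accepted on its screen.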

**TOOLS**

- Click
- Snapshot
- LongClick
- Swipe
- Type
- Drag
- Press
- Notification
- Wait
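
As a rough mental model, several of these tools have a counterpart in ADB's `input` command. The sketch below builds those commands for Click, LongClick, Swipe, Type, and Press. The mapping, function names, parameters, and default durations are all assumptions for illustration; they are not Android-MCP's actual tool signatures or implementation.

```python
import shlex

# All helpers are hypothetical and only build argument lists; nothing is executed.
ADB_INPUT = ["adb", "shell", "input"]


def click(x: int, y: int) -> list[str]:
    """Tap once at (x, y)."""
    return [*ADB_INPUT, "tap", str(x), str(y)]


def swipe(x1: int, y1: int, x2: int, y2: int, duration_ms: int = 300) -> list[str]:
    """Swipe from (x1, y1) to (x2, y2); the default duration is an assumption."""
    return [*ADB_INPUT, "swipe", *map(str, (x1, y1, x2, y2, duration_ms))]


def long_click(x: int, y: int, duration_ms: int = 1000) -> list[str]:
    """Emulate a long press as a swipe that starts and ends at the same point."""
    return swipe(x, y, x, y, duration_ms)


def type_text(text: str) -> list[str]:
    """Encode spaces as %s, then quote the text for the device-side shell."""
    return [*ADB_INPUT, "text", shlex.quote(text.replace(" ", "%s"))]


def press(keycode: str) -> list[str]:
    """Send a key event such as KEYCODE_BACK or KEYCODE_HOME."""
    return [*ADB_INPUT, "keyevent", keycode]


print(" ".join(long_click(200, 450)))  # adb shell input swipe 200 450 200 450 1000
```

Each list can be passed to `subprocess.run` to send the action to a connected device.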

Only use plugins from developers you trust. Anthropic does not control which tools developers make available and cannot verify that they will work as intended or that they won’t change.
