AngelList

Turn your fund into something you can talk to.

Fund managers spend too much time on lookups that should be instant: capital call status, limited partner (LP) holdings, valuations, and documents. AngelList MCP (Model Context Protocol) puts your entire fund at the other end of a prompt. Authenticate once to query capital accounts, distributions, and documents across every vehicle, backed by financials that refresh daily instead of once a quarter. It's the system of record your fund already runs on, now queryable from wherever you work.

Every answer comes with a path back to its source: ask for the underlying document and verify it on your own terms. Investment decisions are made on current numbers, LP questions are answered on the spot, and workflows that used to take an email chain are handled in a single prompt. AngelList runs more of a fund's operations than any other platform: formation, banking, capital calls, distributions, taxes, and reporting. AngelList MCP makes all of it available to query.

Tools

  • download_document
  • get_capital_account
  • get_capital_call
  • get_close
  • get_company
  • get_deployment
  • get_distribution
  • get_document
  • get_financial_statement
  • get_firm
  • get_me
  • get_rolling_fund
  • get_subscription
  • get_vehicle
  • list_assets
  • list_capital_accounts
  • list_capital_calls
  • list_closes
  • list_companies
  • list_deployments
  • list_distributions
  • list_financial_statements
  • list_firms
  • list_partners

Only use plugins from developers you trust. Anthropic does not control which tools developers make available and cannot verify that they will work as intended or that they won’t change.
