ANJU Singapore Property Search

Search, compare and check Singapore homes for sale and for rent on ANJU (anjuspace.com) from a conversation: HDB flats, condos, executive condos and landed houses. The plugin teaches Claude to set ANJU's search filters from your request (falling back to plain-words search only when the filters can't express it), show how ANJU interpreted the request, and use ANJU's tools to compare homes, check HDB price history, see what's nearby and look up commute times.

  • Developer tier: Verified (verified plugins come from developers whose identity Anthropic has verified)
  • Made by Shark Bunny Studio Pte. Ltd.
  • Categories: Travel, Websites

What’s included

  • Anju: Connects to anjuspace.com

  • anju-property-search: Searches ANJU (anjuspace.com) for Singapore homes to buy or rent (HDB flats, condos, executive condos, landed houses) and helps the user decide between them. Sets ANJU's search filters from the user's…

Other plugins

Shopify

Build, manage, and analyze your Shopify store

HubSpot

Auto-connect

CRM context for every answer, insight, and action

Firecrawl

Search and extract web data

Playwright

Browser automation and end-to-end testing MCP server by Microsoft. Enables Claude to interact with web pages, take screenshots, fill forms, click elements, and perform automated browser testing workflows.

Netlify

Create, deploy, manage, and secure websites on Netlify.

Lovable

Auto-connect

Build, iterate, inspect, and deploy Lovable apps
