Ankra

Build, ship and operate Kubernetes with Ankra. This plugin connects Claude to the hosted Ankra MCP server and adds agent skills for clusters, stacks and Helm addons, GitOps, CI/CD, secrets, observability, security and troubleshooting. It also adds slash commands to stand up a cluster, ship a service and triage a failure. Some tools pass work to Ankra AI, a model service run by Ankra AB through OpenRouter and Groq; the README lists which ones.

What’s included

  • Ankra: Connects to platform.ankra.app

  • ankra-ai-agents: Run and govern Ankra's AI agents - choosing the model provider and catalogue (Ankra, Anthropic, OpenRouter, or an OpenAI-compatible endpoint such as LiteLLM or vLLM), a member's own Anthropic or OpenR…
  • ankra-ai-gateway: Configure Ankra's AI Gateway across Slack, Microsoft Teams, GitHub, GitLab, and Bitbucket - per-connection Ask/Agent safety modes, the AI code review on every pull request (per-repository rules, relat…
  • ankra-alerts-webhooks: Route Ankra's platform notifications to Slack, Microsoft Teams, Discord, PagerDuty or a custom webhook - creating destinations (webhook URLs or bot channels), routing rules that filter by kind, severi…
  • ankra-app-integrations: Connect an application to services and secrets that already exist in an Ankra organisation - an LLM gateway such as LiteLLM or vLLM, a container registry such as Harbor, a database, an object store, o…
  • ankra-applications: Take source code from a Git repository to a running deployment on one or many Ankra clusters - registering an application, the generated Dockerfile, chart and `.ankra/pipeline.yaml` (Ankra Pipelines,…
  • ankra-backups: Protect every stateful stack into a backup vault and restore from it - `ankra backup vaults` (the S3-compatible buckets cluster backups and migration data move through), protecting a stack or an appli…

  • /ankra-connect-app: Connect an application to an existing platform service and its secrets (LiteLLM, Harbor, a database, an internal API)
  • /ankra-harden: Run a security pass over an Ankra organisation: tokens, access grants, secrets, and image findings
  • /ankra-new-cluster: Stand up a new Ankra cluster: provider, region, instance family, GitOps, ingress, DNS and TLS
  • /ankra-profile: Capture a working cluster stack as a reusable, parameterised stack profile for the fleet
  • /ankra-promote: Promote a verified change from dev or staging to production across one or many clusters
  • /ankra-ship-service: Ship the code in this repository to a live, verified deployment on Ankra Pipelines and wire day 2
  • /ankra-triage: Investigate a failing workload, deployment, or Ankra operation and propose the fix

Other plugins

Supabase

Auto-connect

Manage databases, authentication, and storage

Vercel

Auto-connect

Analyze, debug, and manage projects and deployments

Cloudflare

Build websites and applications, and manage your Cloudflare account

Netlify

Create, deploy, manage, and secure websites on Netlify

Datadog

Auto-connect

Debug and resolve issues using Datadog telemetry

Superpowers

Core skills library for Claude Code: TDD, debugging, collaboration patterns, and proven techniques
