Anrok

Read and update Anrok tax data

Connect Anrok to read transactions, filings, nexus status, customers, exemption certificates, and product mappings. Then take action: create a transaction, add a customer, upload a certificate, or map a new product to the right tax category.

Tools

  • archive_certificate
  • create_certificate
  • create_certificate_request
  • create_customer
  • create_or_update_transaction
  • create_product
  • estimate_transaction_tax
  • get_certificate
  • get_currency_conversion_rates
  • get_customer
  • get_filing_summary
  • get_nexus_status
  • get_product
  • get_transaction
  • get_transaction_summary
  • list_certificates
  • list_customers
  • list_filing_remittances
  • list_filing_transaction_ids
  • list_filings
  • list_jurisdictions
  • list_product_id_mappings
  • list_product_tax_categories
  • list_products

Only use plugins from developers you trust. Anthropic does not control which tools developers make available and cannot verify that they will work as intended or that they won’t change.

Intuit QuickBooks

Categorize bank transactions, reconcile accounts, send invoices, and run reports with QuickBooks in Claude.

By Intuit QuickBooks

Intuit Accountant Suite

Beta

Categorize, reconcile, close, and report on QuickBooks client books. Built for accounting and bookkeeping firms.

By Intuit QuickBooks

Pennylane

Ask Claude about your Pennylane data: invoices, bank transactions, ledger, financial statements, and VAT. Access is read-only.

By Pennylane

AnythingMCP

Connect Claude to SAP, weclapp, DATEV, Odoo, Etsy, Shopware, Billbee, Sendcloud, Deutsche Bahn, Telegram, Bundesbank, and 180+ business APIs, or turn any REST, SOAP, GraphQL, or SQL API into MCP tools.

By helpcode.ai

Gemini

Connect AI assistants to live crypto markets, prediction markets, and your trading accounts, all through our secure, read-only plugin.

By Gemini Space Station, LLC

etoro

etoro. Where Our Collective Intelligence Meets Your Claude

By etoro
