Anry

Connects Claude to your website and your ads so it can tell you, based on what actually happened, where you're losing customers, what each leak costs, and what to change. It also covers what AI assistants answer about you and how you're found on Google, using the playbooks Anry's own analysts reason from. It reads sessions recorded on your own site by the tag you install, which you disclose to your visitors. Form inputs are masked inside the browser, and a browser sending Global Privacy Control is not recorded.
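
The two privacy rules (skip browsers that send Global Privacy Control, mask form inputs before anything leaves the page) can be pictured with a minimal sketch. This is not Anry's tag: the types, function names, and the fixed "***" mask are hypothetical. It assumes the signal is read from navigator.globalPrivacyControl, the property that supporting browsers expose.

```typescript
// Hypothetical sketch for illustration only; not Anry's actual tag code.

// The part of the browser's navigator object this sketch reads.
// The property is absent in browsers that do not support the signal.
type PrivacySignals = { globalPrivacyControl?: boolean };

// Hypothetical shape of a captured form input.
type FieldEvent = { field: string; value: string };

// Record only when the browser is not sending Global Privacy Control.
function shouldRecord(signals: PrivacySignals): boolean {
  return signals.globalPrivacyControl !== true;
}

// Replace any typed value with a fixed mask (assumption: "***").
// Empty fields stay empty, so "skipped" and "filled in" remain distinct.
function maskField(event: FieldEvent): FieldEvent {
  return { field: event.field, value: event.value.length > 0 ? "***" : "" };
}

// Build what would be sent: nothing for opted-out browsers,
// masked events for everyone else.
function buildPayload(
  signals: PrivacySignals,
  events: FieldEvent[],
): FieldEvent[] {
  if (!shouldRecord(signals)) {
    return [];
  }
  return events.map(maskField);
}

const sample: FieldEvent[] = [{ field: "email", value: "a@example.com" }];

console.log(JSON.stringify(buildPayload({}, sample)));
// prints [{"field":"email","value":"***"}]
console.log(JSON.stringify(buildPayload({ globalPrivacyControl: true }, sample)));
// prints []
```

A fixed-length mask hides how long the typed value was while still showing which fields a visitor filled in. Because masking happens before the payload is built, the raw value never has to be sent.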

  • Developer tier: Verified. Verified plugins come from developers whose identity Anthropic has verified.
  • Made by Flowganise Pty Ltd

What’s included

  • Anry: Connects to mcp.anry.io

  • anry-bootstrap: Use for any question about a site's revenue, conversions, paid ads performance, setup, or what visitors did; how it is found on Google; or what ChatGPT, Perplexity, Google AI Mode or Claude answer abo…

Other plugins

Shopify

Build, manage, and analyze your Shopify store

HubSpot

Auto-connect

CRM context for every answer, insight, and action

Firecrawl

Search and extract web data

Playwright

Browser automation and end-to-end testing MCP server by Microsoft. Enables Claude to interact with web pages, take screenshots, fill forms, click elements, and perform automated browser testing workflows.

Small Business

Pre-built small business workflows to help you run and grow your business. Supports a majority of the tools you already use. You approve every step that touches money or customers. Install and then ask Claude to help you get onboarded.

Netlify

Create, deploy, manage, and secure websites on Netlify.
