Answering Service Care

Check your Answering Service Care messages, set up follow-up To Dos, update who's on call and how they're reached, and view your balance along with a secure link to pay it in the Client Portal.

  • Made by Answering Service Care

Other plugins

Frontend Design

Frontend design skill for UI/UX implementation.

Superpowers

Core skills library for Claude Code: test-driven development (TDD), debugging, collaboration patterns, and proven techniques.

Code Review

Automated code review for pull requests, using multiple specialized agents and confidence-based scoring.
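A minimal sketch of what confidence-based scoring across several agents can look like: discard low-confidence findings, merge duplicates, and rank the rest. The 0 to 100 scale and the default threshold of 80 match the plugin. The Finding type, the merge rule, and the sample data are hypothetical and are not taken from the plugin.

```python
from dataclasses import dataclass


@dataclass(frozen=True)
class Finding:
    """Hypothetical record of one issue reported by one review agent."""
    agent: str
    location: str
    message: str
    confidence: int  # scale: 0 to 100


def filter_findings(findings: list[Finding], threshold: int = 80) -> list[Finding]:
    """Keep findings at or above the threshold, highest confidence first."""
    best: dict[tuple[str, str], Finding] = {}
    for finding in findings:
        if finding.confidence < threshold:
            continue  # too uncertain to report
        # Assumed merge rule: same location and message means the same issue.
        key = (finding.location, finding.message)
        if key not in best or finding.confidence > best[key].confidence:
            best[key] = finding
    return sorted(best.values(), key=lambda f: f.confidence, reverse=True)


# Hypothetical output from three agents.
sample = [
    Finding("bugs", "app.py:10", "possible None dereference", 85),
    Finding("history", "app.py:10", "possible None dereference", 92),
    Finding("style", "app.py:22", "unclear variable name", 40),
    Finding("bugs", "db.py:7", "connection never closed", 88),
]
reported = filter_findings(sample)
for item in reported:
    print(item.confidence, item.location, item.message)
```

Raising the threshold trades coverage for fewer false positives on the pull request.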

Context7

Upstash Context7 MCP server for up-to-date documentation lookup. Connects to Context7's hosted remote MCP server (https://mcp.context7.com/mcp), so no local Node.js or npx is required, and pulls version-specific documentation and code examples directly from source repositories into your LLM context. Authenticate with Context7 when prompted.
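A minimal sketch of why a hosted server needs nothing installed locally: the client entry holds a URL rather than a command to launch. Only the URL comes from the listing; the mcpServers, type, and url keys, the context7 entry name, and the remote_server_config helper are assumptions, so check them against your client's documentation.

```python
import json


def remote_server_config(name: str, url: str) -> dict:
    """Hypothetical helper that builds a client entry for a remote MCP server."""
    # Assumed schema: a "mcpServers" map of entries with "type" and "url" keys.
    # There is no "command" key because no local process is started.
    return {"mcpServers": {name: {"type": "http", "url": url}}}


# The URL is from the listing; the entry name "context7" is an assumption.
config = remote_server_config("context7", "https://mcp.context7.com/mcp")
print(json.dumps(config, indent=2))
```

The sketch stores no credentials, since authentication happens when Context7 prompts for it.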

Code Simplifier

Agent that simplifies and refines code for clarity, consistency, and maintainability while preserving functionality.

Playwright

Browser automation and end-to-end testing MCP server by Microsoft. Enables Claude to interact with web pages, take screenshots, fill forms, click elements, and perform automated browser testing workflows.
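A rough sketch of how browser actions like these can be expressed as MCP tools/call requests in JSON-RPC 2.0. It only builds the messages and sends nothing. The tool names browser_navigate and browser_take_screenshot, their arguments, the example URL, and the tool_call helper are assumptions; the server's tools/list response gives the actual names and schemas.

```python
import itertools
import json

_request_ids = itertools.count(1)  # each JSON-RPC request gets a unique id


def tool_call(name: str, arguments: dict) -> dict:
    """Hypothetical helper that wraps a tool invocation as a JSON-RPC request."""
    return {
        "jsonrpc": "2.0",
        "id": next(_request_ids),
        "method": "tools/call",
        "params": {"name": name, "arguments": arguments},
    }


# Assumed tool names and arguments: open a page, then capture it.
workflow = [
    tool_call("browser_navigate", {"url": "https://example.com"}),
    tool_call("browser_take_screenshot", {}),
]
for request in workflow:
    print(json.dumps(request))
```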