Antwork

Plan, draft, schedule and publish across 14 networks from chat: Instagram, TikTok, LinkedIn, YouTube, X, Facebook, Threads, Pinterest, Bluesky, Mastodon, Discord, Telegram, Slack and Google Business Profile. A free plan is available, sign-in uses OAuth, and no API key is required. The plugin adds skills for content calendars, repurposing one piece across platforms, campaigns, post ideas, variations on posts that went viral, brand voice, analytics and audits, plus 5 audit agents.

What’s included

  • Antwork: Connects to api.antwork.io

  • antwork: Router for the Antwork social-media toolkit. Use when the user wants a multi-step Antwork workflow through its MCP connector: a content calendar, repurposing one piece across platforms, a campaign or…
  • antwork-analytics: Use when the user wants to understand how their social content is performing through Antwork: pulling engagement metrics, ranking top posts, spotting per-platform trends, comparing time periods, or t…
  • antwork-audit: Use when the user wants a full audit, health check, or scorecard of their social-media presence managed through Antwork: engagement performance, voice consistency, posting cadence, content quality, a…
  • antwork-calendar: Use when the user wants to plan and batch-schedule a content calendar through Antwork: filling a week or month with posts across accounts, spacing them at the workspace's preferred times, and avoidin…
  • antwork-campaign: Use when the user wants to run a multi-post campaign or launch week through Antwork: a sequence of posts spread over days that build toward a goal (product launch, event, sale, announcement, content…
  • antwork-ideas: Use when the user wants content ideas, hooks, or angles for their social posts grounded in what has actually worked for their account, not generic brainstorming. Trigger on phrases like "give me post…
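
To make the antwork-calendar description concrete, here is a minimal sketch of spacing posts over a week at a workspace's preferred times. It is not Antwork's scheduler or API: the function spread_posts, its parameters, the even-spacing rule and the sample times are all assumptions for illustration.

```python
from datetime import date, datetime, time, timedelta


def spread_posts(posts, start, days, preferred_times):
    """Hypothetical helper: assign each post to a preferred-time slot."""
    # Every candidate slot in the window, in chronological order.
    slots = [
        datetime.combine(start + timedelta(days=offset), t)
        for offset in range(days)
        for t in sorted(preferred_times)
    ]
    if len(posts) > len(slots):
        raise ValueError("more posts than preferred-time slots")
    # Assumption: step through the slots at a roughly even stride so the
    # posts are spread across the window instead of filling the first days.
    return [
        (post, slots[i * len(slots) // len(posts)])
        for i, post in enumerate(posts)
    ]


# Hypothetical input: three posts, one week, two preferred times per day.
plan = spread_posts(
    ["teaser", "launch", "recap"],
    start=date(2025, 1, 6),
    days=7,
    preferred_times=[time(9, 0), time(17, 0)],
)
for post, when in plan:
    print(post, when)
# teaser 2025-01-06 09:00:00
# launch 2025-01-08 09:00:00
# recap 2025-01-10 17:00:00
```

The sketch covers a single account and ignores time zones.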

  • antwork-cadence: Read-only analysis agent for the Antwork audit. Owns the Cadence & Timing dimension: posting frequency, gaps and clustering, whether posts hit the preferred posting times, and the scheduling backlog.…
  • antwork-content: Read-only analysis agent for the Antwork audit. Owns the Content Quality dimension: hook strength, CTA presence, hashtag use, char-limit fit, and AI "tells" in the actual copy. Invoked by antwork-aud…
  • antwork-growth: Read-only analysis agent for the Antwork audit. Owns the Platform Coverage & Growth dimension: which platforms are connected and healthy, missing high-value channels, campaign usage, and repurposing…
  • antwork-performance: Read-only analysis agent for the Antwork audit. Owns the Performance dimension: engagement totals, trends over time, top/bottom posts, and which platforms convert. Invoked by antwork-audit; not for d…
  • antwork-voice-analyst: Read-only analysis agent for the Antwork audit. Owns the Voice Consistency dimension: whether each account's posts read as one recognizable author, and whether Antwork-drafted posts match the account…
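
The "gaps and clustering" that antwork-cadence looks at can be sketched as a comparison of consecutive post timestamps. This is only one plausible reading, not the agent's actual logic: the function cadence_report, the 3-day and 2-hour thresholds and the sample timestamps are assumptions.

```python
from datetime import datetime, timedelta


def cadence_report(posted_at,
                   gap=timedelta(days=3),        # assumed threshold
                   cluster=timedelta(hours=2)):  # assumed threshold
    """Hypothetical helper: flag consecutive posts too far apart or too close."""
    ordered = sorted(posted_at)  # new list; the input is left unmodified
    pairs = list(zip(ordered, ordered[1:]))  # each post with its successor
    return {
        "gaps": [(a, b) for a, b in pairs if b - a > gap],
        "clusters": [(a, b) for a, b in pairs if b - a < cluster],
    }


# Hypothetical posting history for one account.
report = cadence_report([
    datetime(2025, 1, 6, 9, 0),
    datetime(2025, 1, 6, 10, 0),
    datetime(2025, 1, 7, 9, 0),
    datetime(2025, 1, 13, 9, 0),
])
print(len(report["gaps"]), len(report["clusters"]))  # 1 1
```

Like the agents above, the sketch is read-only: it reports on the history without changing it.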

Small Business

Pre-built workflows to help you run and grow your small business. Supports most of the tools you already use. You approve every step that touches money or customers. Install it, then ask Claude to help you get onboarded.

Gmail

Draft replies, summarize threads, and search your inbox

Microsoft 365

Access SharePoint, OneDrive, Outlook, and Teams directly in Claude

Canva

Auto-connect

Search, create, autofill, and export Canva designs

Slack

Auto-connect

Send messages, create canvases, and fetch Slack data

Figma

Auto-connect

Generate diagrams and better code from Figma context
