AnythingMCP

Connect Claude to SAP, weclapp, DATEV, Odoo, Etsy, Shopware, Billbee, Sendcloud, Deutsche Bahn, Telegram, Bundesbank & 180+ business APIs, or turn any REST, SOAP or GraphQL API or SQL database into MCP tools.

AnythingMCP turns the APIs your business already runs on into tools Claude can use, without you writing a connector.

180+ ready-made connectors, one click each:

• German & European business software: weclapp, DATEV, easybill, Billbee, Xentral, Personio, Lexware, Shopware, Scopevisio, Odoo, Bitrix24, Deutsche Bahn

• E-commerce & marketplaces: Etsy, WooCommerce, Magento, Amazon Seller Central, eBay, Kaufland, Vinted, Mercado Libre

• Shipping: DHL, DPD, GLS, Sendcloud, Shipcloud

• Payments & finance: Mollie, GoCardless, Adyen, Wise, Stripe, Bundesbank, VIES VAT validation

• CRM & sales: Pipedrive, Zoho, Close, Attio, Apollo, HubSpot

• Messaging & social: Telegram, WhatsApp Business, Discord, Reddit, Pinterest, LINE

• Open data: Deutsche Bahn, Destatis, Handelsregister, OpenPLZ, Companies House, Nominatim, NINA

…and many more.

Or bring your own API. Paste an OpenAPI/Swagger URL, a WSDL, a GraphQL endpoint, a Postman collection or a database connection string, and AnythingMCP generates the tools, schemas and auth. Works with REST, SOAP, GraphQL, PostgreSQL, MySQL and SQL Server.
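
For a feel of what generating tools from a spec can involve, here is a minimal sketch for the OpenAPI case, assuming one tool per operation. It is not AnythingMCP's generator: the function openapi_to_tools and the sample quotations API are hypothetical, and auth, request bodies and $ref resolution are left out.

```python
import json
import re

HTTP_METHODS = {"get", "post", "put", "patch", "delete"}


def openapi_to_tools(spec):
    """Hypothetical helper: map each OpenAPI 3 operation to an MCP tool definition."""
    tools = []
    for path, item in spec.get("paths", {}).items():
        for method, op in item.items():
            if method not in HTTP_METHODS:
                continue  # skip path-level keys such as "summary"
            properties, required = {}, []
            for param in op.get("parameters", []):
                # Reuse the parameter's schema as the tool argument's schema.
                properties[param["name"]] = param.get("schema", {})
                if param.get("required"):
                    required.append(param["name"])
            # Assumption: derive a name from method and path if operationId is missing.
            fallback = re.sub(r"\W+", "_", f"{method}_{path}").strip("_")
            tools.append({
                "name": op.get("operationId", fallback),
                "description": op.get("summary", ""),
                "inputSchema": {
                    "type": "object",
                    "properties": properties,
                    "required": required,
                },
            })
    return tools


# Hypothetical spec, for illustration only.
spec = {
    "openapi": "3.0.3",
    "paths": {
        "/quotations": {
            "get": {
                "operationId": "listQuotations",
                "summary": "List quotations by status",
                "parameters": [
                    {"name": "status", "in": "query", "required": True,
                     "schema": {"type": "string"}},
                ],
            }
        }
    },
}

tools = openapi_to_tools(spec)
print(json.dumps(tools, indent=2))
```

MCP describes tool inputs with JSON Schema, and OpenAPI parameter schemas are close enough that simple ones carry over unchanged.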

Try asking:

• "What is the 10-year Bund yield today?"

• "Is DE811569869 a valid EU VAT number?"

• "Show my open weclapp quotations older than two weeks."

• "Which Etsy listings sold last week?"

• "Any active civil-protection warnings in Germany right now?"

Your credentials stay yours: every call runs with the API keys or OAuth tokens you configured, inside your own workspace, with a per-tool audit log. During sign-in you choose exactly which MCP servers Claude may reach, and you can change or revoke that access at any time without reconnecting.

Self-hosted (AGPL) or cloud. EU-hosted in Frankfurt, GDPR-ready. Built in Freiburg, Germany.

Tools

  • anythingmcp_describe_tool
  • anythingmcp_get_configuration_url
  • anythingmcp_get_workspace_guide
  • anythingmcp_list_connectors
  • anythingmcp_run_read_tool
  • anythingmcp_run_write_tool
  • anythingmcp_search_tools
  • kg_how_to_obtain

Only use plugins from developers you trust. Anthropic does not control which tools developers make available and cannot verify that they will work as intended or that they won’t change.
