API Connections - Automations.app

12 independent API connection skills for secure authentication, validation, field discovery, read-only queries, pagination, sync, caching, quotas, normalization, permissions and credential lifecycle.

  • Developer tier: Verified (verified plugins come from developers whose identity Anthropic has verified)
  • Made by: Automations.app
  • Categories: Data, APIs

What’s included

  • api-account-permission-planning: Design workspace-to-account/property authorization, multi-account selection and immediate revocation checks for API reports.
  • api-auth-method-mapping: Design least-privilege authentication for an API connector, including API keys, bearer tokens, OAuth and vendor-specific methods, without sharing real secrets.
  • api-cache-and-freshness: Design scoped API report caching, fresh retrieval, stale-result labeling and invalidation without cross-account leaks.
  • api-connection-validation: Design a bounded read-only API health check that verifies account identity, approved scopes, selected resources and a real data response.
  • api-connector-selection: Compare authorized APIs for a business reporting use case and build a connector decision matrix covering access, resources, freshness, quotas, and data-sharing rights.
  • api-credential-lifecycle: Draft a secure API credential lifecycle plan for encrypted storage, expiration, rotation, disconnect and revocation verification.
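
The permission and caching skills above describe ideas that interact: scoped caching, stale-result labeling, and immediate revocation checks. The following is a minimal sketch of how they could fit together, assuming a single-process in-memory store and a fixed time-to-live (TTL). It is not code from the plugin; ScopedReportCache, Report, the fetch callback, and the use of ConnectionError to signal an upstream outage are all hypothetical.

```python
import time
from dataclasses import dataclass
from typing import Any, Callable


@dataclass(frozen=True)
class Report:
    """Hypothetical result type that carries its own freshness label."""
    data: Any
    fetched_at: float
    stale: bool


class ScopedReportCache:
    """Hypothetical in-memory cache keyed by (workspace, account, query)."""

    def __init__(self, ttl: float, clock: Callable[[], float] = time.time):
        self._ttl = ttl      # seconds a cached report counts as fresh (assumed policy)
        self._clock = clock  # injectable so expiry can be tested without waiting
        self._grants = set()  # authorized (workspace, account) pairs
        self._entries = {}    # (workspace, account, query) -> (data, fetched_at)

    def grant(self, workspace: str, account: str) -> None:
        self._grants.add((workspace, account))

    def revoke(self, workspace: str, account: str) -> None:
        # Drop the grant and purge every report cached under it.
        self._grants.discard((workspace, account))
        for key in [k for k in self._entries if k[:2] == (workspace, account)]:
            del self._entries[key]

    def get(self, workspace: str, account: str, query: str,
            fetch: Callable[[str, str], Any], force: bool = False) -> Report:
        # Check authorization before the cache lookup, so revocation applies at once.
        if (workspace, account) not in self._grants:
            raise PermissionError(f"{workspace} may not read {account}")

        key = (workspace, account, query)
        cached = self._entries.get(key)
        now = self._clock()
        if cached is not None and not force and now - cached[1] < self._ttl:
            return Report(cached[0], cached[1], stale=False)

        try:
            data = fetch(account, query)  # hypothetical read-only API call
        except ConnectionError:  # assumed signal for an upstream outage
            if cached is None:
                raise
            # Serve the previous result, labeled as stale.
            return Report(cached[0], cached[1], stale=True)

        self._entries[key] = (data, now)
        return Report(data, now, stale=False)
```

Including both the workspace and the account in the cache key keeps one account's report from being served for another. Falling back to stale data only on a connection failure means that any other error raised by fetch, such as an upstream authorization failure, still reaches the caller.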

Small Business

Pre-built small business workflows to help you run and grow your business. Supports most of the tools you already use. You approve every step that touches money or customers. Install it, then ask Claude to help you get onboarded.

AWS Data Analytics

Data lake, analytics, search, streaming, ETL, and orchestration workflows with S3 Tables, AWS Glue, Athena, Amazon Redshift, Amazon OpenSearch Service, Amazon MSK, Amazon Managed Service for Apache Flink, Amazon MWAA, Amazon SageMaker Catalog, and Amazon EMR. Covers managed Iceberg tables on S3 Tables; ingestion from JDBC databases (Oracle, SQL Server, PostgreSQL, MySQL, RDS), Amazon Redshift, Snowflake, BigQuery, and DynamoDB; AWS Glue Data Catalog inventory and asset discovery; federated

Oracle AI Data Platform Workbench Spark Connectors

Oracle AI Data Platform Workbench Spark connectors for Claude Code. 26 connector skills covering Oracle, OCI, SaaS, JDBC, object storage, streaming, REST, Excel, and multi-cloud data sources, including dedicated DB2 and Azure SQL guidance.

Allium

Query blockchain data across 135+ chains with Allium. Search schemas, run SQL, and build Explorer queries, charts, and dashboards.

ETL Integrator

Generate ETL scripts, REST and GraphQL connectors, and webhook handlers from Claude Code with Fibtec's ETL Integrator. Drives the etlgen command-line client.

Open Targets

Drug target discovery and prioritisation platform. The Open Targets Platform supports systematic identification and prioritisation of potential therapeutic drug targets by integrating publicly available datasets to build and score target-disease associations.
