Apify

Run ready-made Actors from Apify, the largest marketplace of tools for AI, or build and publish your own.

What’s included

  • apify-actor-development: Develop, debug, and deploy Apify Actors - serverless cloud programs for web scraping, automation, and data processing. Use when creating new Actors, modifying existing ones, or troubleshooting Actor c…
  • apify-actorization: Convert existing projects into Apify Actors - serverless cloud programs. Actorize JavaScript/TypeScript (SDK with Actor.init/exit), Python (async context manager), or any language (CLI wrapper). Use w…
  • apify-generate-output-schema: Generate output schemas (dataset_schema.json, output_schema.json, key_value_store_schema.json) for an Apify Actor by analyzing its source code. Use when creating or updating Actor output schemas.
  • apify-sdk-integration: Integrate Apify into an existing JavaScript/TypeScript or Python application using the apify-client package. Use when adding web scraping, automation, or data extraction capabilities to an existing ap…
  • apify-ultimate-scraper: Universal AI-powered web scraper for any platform. Scrape data from Instagram, Facebook, TikTok, YouTube, LinkedIn, X/Twitter, Google Maps, Google Search, Google Trends, Reddit, Airbnb, Yelp, and 15+…

  • apify: Apify agent for web scraping, automation, and Actor development. Routes user requests to the appropriate skill or MCP tool based on intent.
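
The actorization entry above mentions an async context manager for Python. Here is a minimal sketch of that pattern: existing logic is wrapped in an "async with" block that handles startup and shutdown. It runs offline by using FakeActor, a hypothetical stand-in rather than the Apify SDK class. The method names get_input and push_data are assumed to mirror the SDK, and count_words and the "texts" input field are invented for illustration.

```python
import asyncio


class FakeActor:
    """Hypothetical stand-in for the SDK's Actor; records calls in memory."""

    def __init__(self, actor_input):
        self._input = actor_input
        self.events = []   # lifecycle steps, in order
        self.dataset = []  # items pushed as output

    async def __aenter__(self):
        self.events.append("init")  # plays the role of Actor.init
        return self

    async def __aexit__(self, exc_type, exc, tb):
        self.events.append("exit")  # plays the role of Actor.exit
        return False  # do not swallow exceptions

    async def get_input(self):  # assumed method name
        return self._input

    async def push_data(self, item):  # assumed method name
        self.dataset.append(item)


def count_words(text):
    """Hypothetical existing project logic, left unchanged by the wrapper."""
    return len(text.split())


async def main(actor):
    # The context manager runs the exit step even if the body raises.
    async with actor:
        actor_input = await actor.get_input() or {}
        for text in actor_input.get("texts", []):  # "texts" is a made-up field
            await actor.push_data({"text": text, "words": count_words(text)})


actor = FakeActor({"texts": ["hello world", "one two three"]})
asyncio.run(main(actor))
print(actor.events)  # ['init', 'exit']
```

Keeping the project logic in a plain function means only the thin wrapper in main needs to know about the Actor lifecycle.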

Playwright

Browser automation and end-to-end testing MCP server by Microsoft. Enables Claude to interact with web pages, take screenshots, fill forms, click elements, and perform automated browser testing workflows.

Lovable

Auto-connect

Build, iterate, inspect, and deploy Lovable apps

Google Drive

Search, read, and upload files instantly

Microsoft 365

Access SharePoint, OneDrive, Outlook, and Teams directly in Claude

Slack

Auto-connect

Send messages, create canvases, and fetch Slack data

Notion

Auto-connect

Connect your Notion workspace to search and update its content and to power workflows across tools
