Apify

Use thousands of tools to extract data from any website.

Apify is the world’s largest marketplace of tools for web scraping, crawling, data extraction, and web automation. You can use these tools (called Actors) to extract structured data from social media, e-commerce, search engines, maps, travel sites, or any other website.
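
To make the idea of an Actor concrete, here is a minimal sketch of running one directly over HTTP and reading back structured records. It is not how the plugin itself is implemented. The base URL, the `run-sync-get-dataset-items` endpoint, bearer-token authentication, the `apify/website-content-crawler` Actor ID, and the `startUrls` input field are assumptions to check against Apify's API reference and the Actor's input schema. The helper names and the `APIFY_TOKEN` environment variable are hypothetical.

```python
import json
import os
import urllib.request

# Assumption: base URL of Apify's v2 REST API.
API_BASE = "https://api.apify.com/v2"


def build_run_request(actor_id, actor_input, token):
    """Hypothetical helper: build (but do not send) a POST that runs an Actor."""
    # Assumption: URL paths write "owner/name" Actor IDs as "owner~name".
    path_id = actor_id.replace("/", "~")
    return urllib.request.Request(
        # Assumption: this endpoint waits for the run and returns dataset items.
        f"{API_BASE}/acts/{path_id}/run-sync-get-dataset-items",
        data=json.dumps(actor_input).encode("utf-8"),
        headers={
            "Content-Type": "application/json",
            "Authorization": f"Bearer {token}",
        },
        method="POST",
    )


def run_actor(actor_id, actor_input, token):
    """Hypothetical helper: send the request and decode the JSON response."""
    request = build_run_request(actor_id, actor_input, token)
    with urllib.request.urlopen(request, timeout=330) as response:
        return json.load(response)


# The network call only happens when a token is configured.
if os.environ.get("APIFY_TOKEN"):
    items = run_actor(
        "apify/website-content-crawler",  # assumed Actor ID
        {"startUrls": [{"url": "https://example.com"}]},  # assumed input field
        os.environ["APIFY_TOKEN"],
    )
    print(f"Received {len(items)} records")
```

Waiting synchronously suits short jobs. For long crawls it is usually safer to start the run, poll its status, and fetch the results once it finishes.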

Tools

  • abort-actor-run
  • apify--rag-web-browser
  • apify--screenshot-url
  • apify--web-fetch
  • apify--website-content-crawler
  • fetch-actor-details
  • fetch-actor-details-widget
  • fetch-apify-docs
  • get-actor-run
  • get-actor-run-list
  • get-actor-run-log
  • get-dataset
  • get-dataset-items
  • get-dataset-list
  • get-dataset-schema
  • get-key-value-store
  • get-key-value-store-keys
  • get-key-value-store-list
  • get-key-value-store-record
  • report-problem
  • search-actors
  • search-actors-widget
  • search-apify-docs

Only use plugins from developers you trust. Anthropic does not control which tools developers make available and cannot verify that they will work as intended or that they won’t change.

Other plugins

Wispr Flow

Auto-connect

Your meetings, notes, and tasks from Wispr Flow, now available as native context for Claude.

By Wispr Flow

Notion

Auto-connect

Connect your Notion workspace to search and update content and to power workflows across tools.

By Notion

Atlassian

Auto-connect

Search, read, and update Jira, Confluence, Bitbucket, Loom, and other Atlassian apps using your existing Atlassian permissions.

By Atlassian

HubSpot

Auto-connect

CRM context for every answer, insight, and action.

By HubSpot

Linear

Auto-connect

Manage issues, projects, and team workflows in Linear.

By Linear (Linear Orbit, Inc.)

Granola

Auto-connect

The AI notepad for meetings, now in Claude. Ask about your notes, transcripts, and meeting context.

By Granola
