Apify

Extract data from any website using the thousands of scrapers, crawlers, and automations on Apify Store.

Apify is the world's largest marketplace of tools for web scraping, crawling, data extraction, and web automation. Get structured data from social media, e-commerce, search engines, maps, travel sites, or any other website.

Tools

  • readme

Only use plugins from developers you trust. Anthropic does not control which tools developers make available and cannot verify that they will work as intended or that they won’t change.

Google Drive

Search, read, and upload files instantly

By Google

Gmail

Draft replies, summarize threads, and search your inbox

By Google

Google Calendar

Manage your schedule and coordinate meetings effortlessly

By Google

Microsoft 365

Access SharePoint, OneDrive, Outlook, and Teams directly in Claude

By Anthropic

Canva

Auto-connect

Search, create, autofill, and export Canva designs

By Canva

Slack

Auto-connect

Send messages, create canvases, and fetch Slack data

By Slack
