Apollo

Prospect, enrich leads, load outreach sequences, and query sales analytics with Apollo.io through a one-click Model Context Protocol (MCP) server integration for Claude Code and Cowork.

The Apollo plugin offers three pre-built skills that chain multiple Apollo APIs into complete sales workflows, with no manual steps or tab switching. Enrich any contact from a name, email, or LinkedIn URL. Describe your ideal customer profile (ICP) in plain English and get ranked leads. Find, enrich, and load contacts into a sequence in one shot.

Instant contact enrichment:
"Who is the CEO of Figma?" Apollo returns a full contact card (email, phone, title, location, and company details) in seconds, even for fuzzy lookups where no exact match is available.
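
To picture how a lookup can still succeed without an exact match, here is a minimal sketch of an exact-then-fuzzy search. It is not Apollo's matching logic or API: the Contact fields, the lookup helper, the made-up directory, the use of difflib string similarity, and the 0.8 cutoff are all assumptions for illustration.

```python
from dataclasses import dataclass
from difflib import SequenceMatcher
from typing import List, Optional


@dataclass(frozen=True)
class Contact:
    """Hypothetical, trimmed-down contact card."""
    name: str
    email: str
    title: str
    company: str


# Made-up records standing in for a real contact database.
DIRECTORY = [
    Contact("Dana Example", "dana@example.com", "CEO", "Example Corp"),
    Contact("Lee Sample", "lee@example.org", "CFO", "Sample Labs"),
]


def lookup(query: str, contacts: List[Contact],
           cutoff: float = 0.8) -> Optional[Contact]:
    """Hypothetical helper: exact match first, then the closest name."""
    q = query.strip().lower()

    # Exact, case-insensitive match on name or email.
    for contact in contacts:
        if q in (contact.name.lower(), contact.email.lower()):
            return contact

    # Fuzzy fallback: score each name by string similarity (0.0 to 1.0).
    scored = [(SequenceMatcher(None, q, c.name.lower()).ratio(), c)
              for c in contacts]
    score, best = max(scored, key=lambda pair: pair[0], default=(0.0, None))

    # The 0.8 cutoff is an assumption; weaker matches are rejected.
    return best if score >= cutoff else None


match = lookup("Dana Exampel", DIRECTORY)  # misspelled on purpose
print(match.email if match else "no match")  # prints "dana@example.com"
```

The cutoff trades coverage for accuracy: lowering it finds more contacts from rough input but also returns the wrong person more often.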

ICP-driven prospecting:
"Find me 20 CFOs at Series B fintech companies in the US with over 200 employees." Apollo searches for matching companies, bulk-enriches their firmographic data, finds the decision-makers, and returns a lead table ranked with ICP fit scores.
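
One simple way to turn that prompt into a ranked table is to treat each clause as a criterion and score leads by how many they meet. The sketch below assumes equal weights for every criterion; the Lead fields, the helper names, the sample leads, and the scoring rule are hypothetical and do not reflect Apollo's actual fit score.

```python
from dataclasses import dataclass
from typing import Callable, List, Tuple


@dataclass(frozen=True)
class Lead:
    """Hypothetical enriched lead record."""
    name: str
    title: str
    stage: str
    industry: str
    country: str
    employees: int


# One predicate per clause of the example prompt.
ICP: List[Callable[[Lead], bool]] = [
    lambda lead: lead.title == "CFO",
    lambda lead: lead.stage == "Series B",
    lambda lead: lead.industry == "fintech",
    lambda lead: lead.country == "US",
    lambda lead: lead.employees > 200,
]


def fit_score(lead: Lead) -> int:
    """Percentage of criteria met. Equal weighting is an assumption."""
    hits = sum(1 for criterion in ICP if criterion(lead))
    return 100 * hits // len(ICP)


def rank_leads(leads: List[Lead], limit: int = 20) -> List[Tuple[str, int]]:
    """Return up to `limit` (name, score) pairs, best fit first."""
    ranked = sorted(leads, key=fit_score, reverse=True)
    return [(lead.name, fit_score(lead)) for lead in ranked[:limit]]


# Made-up leads for illustration only.
leads = [
    Lead("Lead A", "CFO", "Series A", "fintech", "US", 120),
    Lead("Lead B", "CFO", "Series B", "fintech", "US", 350),
    Lead("Lead C", "VP Finance", "Series B", "fintech", "US", 500),
]
table = rank_leads(leads)
print(table)  # [('Lead B', 100), ('Lead C', 80), ('Lead A', 60)]
```

Scoring instead of hard filtering keeps near misses, such as a VP of Finance at a matching company, visible lower in the table.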

One-shot sequence loading:
"Find and enroll decision-makers at my top 10 target accounts into my Q1 outbound sequence." Apollo finds the contacts, enriches and deduplicates them, and bulk-loads them into your sequence, with a full summary both before and after enrollment.
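
The deduplicate-then-load step can be sketched as follows, assuming contacts are identified by a normalized email address and the sequence is just an in-memory list. The function names, summary fields, and sample addresses are hypothetical; this is an illustration of the flow, not Apollo's API.

```python
from typing import Dict, List, Tuple


def normalize(email: str) -> str:
    """Assumed dedup key: the trimmed, lowercased email address."""
    return email.strip().lower()


def load_sequence(found: List[str],
                  sequence: List[str]) -> Tuple[Dict[str, int], Dict[str, int]]:
    """Hypothetical helper: dedupe, bulk-load, and summarize before and after."""
    seen = {normalize(email) for email in sequence}
    to_enroll = []
    for email in found:
        key = normalize(email)
        # Skips repeats within the batch and contacts already in the sequence.
        if key not in seen:
            seen.add(key)
            to_enroll.append(key)

    before = {"found": len(found), "to_enroll": len(to_enroll),
              "skipped": len(found) - len(to_enroll)}
    sequence.extend(to_enroll)  # stand-in for the real bulk-load call
    after = {"enrolled": len(to_enroll), "sequence_size": len(sequence)}
    return before, after


# Made-up addresses: one in-batch repeat and one already enrolled.
q1_outbound = ["lee@example.org"]
found = ["dana@example.com", "Dana@Example.com",
         "lee@example.org", "kim@example.net"]
before, after = load_sequence(found, q1_outbound)
print(before)  # {'found': 4, 'to_enroll': 2, 'skipped': 2}
print(after)   # {'enrolled': 2, 'sequence_size': 3}
```

Checking against existing members as well as the new batch means running the same request twice enrolls no one a second time.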

Other plugins

Frontend Design

Frontend design skill for UI/UX implementation

Superpowers

Core skills library for Claude Code: test-driven development (TDD), debugging, collaboration patterns, and proven techniques

Code Review

Automated code review for pull requests using multiple specialized agents with confidence-based scoring

Context7

Upstash Context7 MCP server for up-to-date documentation lookup. Connects to Context7's hosted remote MCP server (https://mcp.context7.com/mcp) to pull version-specific documentation and code examples directly from source repositories into your LLM context. No local Node.js or npx is required. Authenticate with Context7 when prompted.

Code Simplifier

Agent that simplifies and refines code for clarity, consistency, and maintainability while preserving functionality

Playwright

Microsoft's MCP server for browser automation and end-to-end testing. Enables Claude to interact with web pages, take screenshots, fill forms, click elements, and run automated browser tests.