Apollo.io

Find leads by hiring and funding signals, enrich contacts, and manage outreach sequences

Apollo is a B2B sales intelligence and sales engagement platform connected to Claude. Search Apollo's database for people by title, seniority, location, and time in role, and for companies by industry, size, technology stack, funding, hiring, and headcount growth. Find companies using a specific technology and the senior people who work there.

Surface hiring, funding, and headcount-growth signals from company data and job postings, then save people as contacts and companies as accounts and organize them in lists. Enrich people with work emails and, where available, phone numbers; revealing phone numbers uses additional credits. Enrich companies by website domain, one at a time or in batches, to find their industry, headcount, revenue, and funding details.

Keep your pipeline moving: create and search deals, log phone calls, and manage tasks. Draft personalized, multi-step email sequences and create them in Apollo for your review. Add contacts to existing sequences with your confirmation, and track sent emails, opens, and replies by sequence.

Tools

  • apollo_enrich_organization
  • apollo_enrich_person
  • apollo_bulk_enrich_people
  • apollo_search_people
  • apollo_search_organizations
  • apollo_search_contacts
  • apollo_get_job_postings
  • apollo_create_contacts
  • apollo_update_contacts
  • apollo_search_sequences
  • apollo_add_contacts_to_sequence
  • apollo_remove_contacts_from_sequence
  • apollo_list_email_accounts

Only use plugins from developers you trust. Anthropic does not control which tools developers make available and cannot verify that they will work as intended or that they won’t change.

Other plugins

HubSpot

Auto-connect

CRM context for every answer, insight, and action

By HubSpot

Shopify

Build, manage, and analyze your Shopify store

By Shopify

monday.com

Auto-connect

Project management and CRM in monday.com: projects, tasks, portfolios, boards, workflows, milestones, dependencies, forms, dashboards, cross-project portfolio status, and critical paths.

By monday.com

[Retiring] Intuit QuickBooks

Retiring January 2027. Send QuickBooks invoices, estimates, and payment links; get reports, bills, customers, leads, payroll, benchmarks, and loans. Move to Intuit QuickBooks to keep working in Claude.

By Intuit QuickBooks

Salesforce - Beta

Sell, serve, and operate at scale with Salesforce.

By Salesforce

Pipedrive

Find deals, update records, manage activities, and work with your live CRM data using natural language.

By Pipedrive
