Apollo Skills

Agent skills for AI coding agents working with Apollo GraphQL tools and technologies

  • Installs: 800

Apollo GraphQL agent skills for Claude Code, spanning Apollo Client, Server, Federation, Connectors, Router, Rover CLI, iOS, Kotlin, and the Apollo MCP server. Covers schema design, query optimization, and GraphQL best practices.

Other plugins

Frontend Design

Frontend design skill for UI/UX implementation

Superpowers

Core skills library for Claude Code: TDD, debugging, collaboration patterns, and proven techniques

Code Review

Automated code review for pull requests using multiple specialized agents with confidence-based scoring

Context7

Upstash Context7 MCP server for up-to-date documentation lookup. Connects to Context7's hosted remote MCP server (https://mcp.context7.com/mcp) to pull version-specific documentation and code examples directly from source repositories into your LLM context. No local Node.js or npx is required. Authenticate with Context7 when prompted.

Code Simplifier

Agent that simplifies and refines code for clarity, consistency, and maintainability while preserving functionality

Playwright

Browser automation and end-to-end testing MCP server by Microsoft. Enables Claude to interact with web pages (take screenshots, fill forms, click elements) and run automated browser testing workflows.