AppFolio Realm-X

Operate your portfolio directly from Claude

Use Claude to get real work done in AppFolio. Analyze your data in depth, create reports and presentations, build and trigger complex workflows that run in AppFolio, and drive actions across leasing, maintenance, accounting, and communications. Your AppFolio user permissions securely govern all activity. Through this connector, Claude gets more than API access: it can talk agent-to-agent with Realm-X and handle multi-step processes from prompt to completion. Extend your AppFolio experience to Claude and get work done wherever you work best.

Tools

  • chat

Only use plugins from developers you trust. Anthropic does not control which tools developers make available and cannot verify that they will work as intended or that they won’t change.

Small Business

Pre-built small business workflows to help you run and grow your business. Supports most of the tools you already use. You approve every step that touches money or customers. Install it, then ask Claude to help you get onboarded.

ClickUp

Auto-connect

Project management & collaboration for teams & agents

Gmail

Draft replies, summarize threads, & search your inbox

Microsoft 365

Access SharePoint, OneDrive, Outlook, and Teams directly in Claude

Slack

Auto-connect

Send messages, create canvases, and fetch Slack data

Atlassian

Auto-connect

Search, read, and update Jira, Confluence, Bitbucket, Loom, and other Atlassian apps with your existing Atlassian permissions
