AppFollow AI Toolkit

Find and track apps, understand what users complain about, and spot keyword opportunities, with analyst workflows that run over the AppFollow MCP using your own OAuth-authenticated session.

  • Developer tier: Verified (verified plugins come from developers whose identity Anthropic has verified)
  • Categories: Product, APIs, Websites

What’s included

  • Appfollow: Connects to mcp.appfollow.io

  • aso-audit: Read-only ASO audit of one app on the App Store or Google Play, per market, with eight scored checks (listing fill, top terms in the text, terms close to page one, keyword gaps against search rivals, sear…
  • competitors: Find an app's real competitors in one region on one or both platforms, add the chosen ones to tracking, and build a competitive audit covering share of search across live store results, newly discovered comp…
  • feedback-analysis: Analyze app or collection feedback over a time window (KPIs with previous-window deltas, rating/volume/sentiment trends, anomaly callouts, and ranked top bugs and feature requests), then emit a structured find…
  • keyword-tracking: Track an app's keywords over time. A first full review sets a baseline of where the tracked keywords rank; later check-ins (two keyword-list reads each) compare against the skill's own tracking log an…
  • search: Find an app on the App Store / Google Play and start tracking it in AppFollow, then hand structured app references to the feedback-analysis and keyword-tracking skills. Read-only search + dedupe works…
  • using-appfollow: Always-loaded rules for every AppFollow toolkit skill. Read this before calling any AppFollow MCP tool. Enforces the preview→approval→confirm write ritual, the shared MCP error-code vocabulary, a…
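
The preview→approval→confirm write ritual that using-appfollow enforces can be pictured with a minimal sketch: dedupe and preview the change, ask the user, and write only after a yes. Everything here is an assumption for illustration. Preview, track_apps, the approve callback, and the app IDs are hypothetical, and an in-memory set stands in for AppFollow's tracking list; none of these are AppFollow MCP tool names.

```python
from dataclasses import dataclass
from typing import Callable


@dataclass(frozen=True)
class Preview:
    """Hypothetical description of a pending write, shown to the user."""
    action: str
    items: tuple[str, ...]


def track_apps(
    app_ids: list[str],
    tracked: set[str],
    approve: Callable[[Preview], bool],
) -> bool:
    """Hypothetical gated write. Returns True only if something was written."""
    # Preview (read-only): drop repeated IDs and apps that are already tracked.
    new_ids = tuple(a for a in dict.fromkeys(app_ids) if a not in tracked)
    preview = Preview(action="start tracking", items=new_ids)
    if not preview.items:
        return False  # Nothing to write, so there is nothing to approve.

    # Approval: the user sees exactly what would change and may decline.
    if not approve(preview):
        return False

    # Confirm: apply only the items that were previewed and approved.
    tracked.update(preview.items)
    return True


# Made-up app IDs; the set stands in for the real tracking list (assumption).
tracked = {"app-a"}
declined = track_apps(["app-a", "app-b"], tracked, approve=lambda p: False)
accepted = track_apps(["app-a", "app-b"], tracked, approve=lambda p: True)
print(declined, accepted, sorted(tracked))  # False True ['app-a', 'app-b']
```

Freezing the preview keeps the confirmed write identical to what the user approved.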

  • /aso-analysis: Renamed to /keyword-tracking. This alias will be removed in a later release.
  • /aso-audit: Run a read-only ASO audit of one app, with eight scored checks per market, up to three dated priorities, and the credit cost stated before the first paid call.
  • /competitors: Find an app's real competitors in one region, add the chosen ones to tracking, and build a competitive audit covering share of search, newly discovered rivals, category position, and 30-day rating velocity.
  • /feedback-analysis: Build an AppFollow feedback report (KPIs, trends, anomalies, top bugs and requests) over a time window for an app, a collection, or a chosen subset of a collection's apps.
  • /keyword-tracking: Track an app's keywords over time (a full review sets the baseline, weekly check-ins tell you what moved, and you can add or remove tracked keywords) for an app, a collection, or a chosen subset of…
  • /search: Find an app on the App Store / Google Play via the AppFollow MCP and start tracking it, then hand structured app references to the report skills.
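
To show what a /keyword-tracking check-in amounts to, here is a minimal sketch that compares current ranks against a baseline and groups what moved. The check_in function, the min_move threshold, the use of None for "not ranked", and the sample keywords and ranks are all hypothetical; the skill's actual log format and rules may differ.

```python
from typing import Optional

# Assumed shape: keyword -> search rank (1 is best), None when not ranked.
Ranks = dict[str, Optional[int]]


def check_in(baseline: Ranks, current: Ranks, min_move: int = 3) -> dict[str, list[str]]:
    """Hypothetical check-in: group keywords by how their rank changed."""
    report: dict[str, list[str]] = {"up": [], "down": [], "entered": [], "dropped": []}
    # Only keywords present in both snapshots can be compared.
    for keyword in sorted(baseline.keys() & current.keys()):
        before, now = baseline[keyword], current[keyword]
        if before is None and now is not None:
            report["entered"].append(keyword)
        elif before is not None and now is None:
            report["dropped"].append(keyword)
        elif before is not None and now is not None:
            gain = before - now  # Positive means the app moved closer to rank 1.
            if gain >= min_move:
                report["up"].append(keyword)
            elif gain <= -min_move:
                report["down"].append(keyword)
    return report


# Made-up sample data, not real store rankings.
baseline: Ranks = {"budget app": 14, "expense tracker": 5, "money manager": None,
                   "bill reminder": 22, "savings goal": 9}
current: Ranks = {"budget app": 9, "expense tracker": 11, "money manager": 30,
                  "bill reminder": None, "savings goal": 10}
report = check_in(baseline, current)
print(report["up"], report["down"])  # ['budget app'] ['expense tracker']
```

The assumed threshold filters out small shifts, so "savings goal" (9 to 10) is not reported as a move.
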