Appointment Booking for GoHighLevel

See your GoHighLevel week, find free times, and book, move or cancel appointments once you approve. The plugin also confirms tomorrow's visits, lists no-shows and blocks time off in your calendars. You get all MakeBox tools for GoHighLevel, not only the appointment tools: more than 700 actions for contacts, conversations, deals, workflows, invoices, emails, social posts, AI agents and more. One MakeBox plan covers all the tools and all MakeBox plugins for GoHighLevel.

What’s included

  • Makebox Ghl: Connects to mcp.makebox.ai

  • block-time-off: Block hours or days in a GoHighLevel calendar so nobody can book them, change a block or remove it, after approval. Use when someone says block, close or take off time, I am away, on vacation, holiday…
  • book-appointment: Book an appointment in a GoHighLevel calendar for an existing or new customer, after approval. Use when someone says book, schedule, put in the calendar, make an appointment, sign up or add a visit…
  • confirm-visits: Check which upcoming GoHighLevel appointments are confirmed, read what customers answered, and send a short confirmation text to the rest after approval. Use when someone asks who confirmed, wants to co…
  • find-free-times: Find free appointment times in a GoHighLevel calendar and turn them into an offer for a customer. Use when someone asks when am I free, for open slots, availability or the next opening, wants a few ti…
  • handle-no-shows: List GoHighLevel customers who missed their appointment, note who came and who did not, and write a message to rebook them. Use when someone asks about no-shows, missed appointments, who did not come…
  • more-gohighlevel-tools: Read or change any part of GoHighLevel other than appointments, and show everything MakeBox can do there. Use when no other installed skill fits, always before the first tool call, also for a short co…
  • move-or-cancel-appointment: Move a GoHighLevel appointment to another time or cancel it, after approval, with a free time checked first. Use when someone says reschedule, move, change, push back, postpone, cancel or call off a v…
  • show-schedule: Show the GoHighLevel calendar for today, tomorrow or this week with each visit, customer, time and status. Use when someone asks what is on my calendar, my schedule, my appointments or bookings, who i…
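
The rules behind move-or-cancel-appointment (booked visits and blocked time count as busy, a new time is checked first, and nothing changes until you approve) can be sketched roughly as follows. This is a minimal illustration, not MakeBox or GoHighLevel code: the names Slot, overlaps, move_appointment and approve are hypothetical.

```python
from dataclasses import dataclass
from datetime import datetime
from typing import Callable, List


@dataclass
class Slot:
    """Hypothetical time range: a visit or a block of time off."""
    start: datetime
    end: datetime


def overlaps(a: Slot, b: Slot) -> bool:
    # Ranges that only touch (one ends as the other starts) do not overlap.
    return a.start < b.end and b.start < a.end


def move_appointment(busy: List[Slot], current: Slot, target: Slot,
                     approve: Callable[[Slot, Slot], bool]) -> bool:
    # Check the new time first, ignoring the visit that is being moved.
    if any(overlaps(target, b) for b in busy if b is not current):
        return False
    # Hypothetical approval step: leave the visit unchanged on a refusal.
    if not approve(current, target):
        return False
    current.start, current.end = target.start, target.end
    return True
```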