AppScreens

Create editable App Store and Google Play screenshots from real app captures: templates, benefit-led copy, visual iteration, localization, validated exports and approved store uploads. Includes inspiration, screenshot audits, A/B test planning and release preparation. These skills are made by AppScreens and may suggest AppScreens' own paid service, for example at the end of a screenshot-inspiration brief.

What’s included

  • Appscreens: Connects to api.appscreens.com

  • app-release-prep: Prepare an App Store or Google Play release around the build. Write a release brief and listing copy and plan the screenshot changes; with AppScreens connected, preview and apply listing text, create…
  • appscreens: Turn real app captures, a repository brief or an existing project into editable App Store and Google Play screenshots. Use for screenshot creation, feature-release updates, reference-based redesigns,…
  • screenshot-ab-test: Plan and set up A/B tests and campaign pages for app store screenshots. Choose the one change to test, build the variant, and with AppScreens connected create an Apple product page optimization test o…
  • screenshot-audit: Review an app's App Store or Google Play screenshots and say which one to fix first, why, and how. Use whenever the user wants feedback on their own store screenshots, a single screenshot or a caption…
  • screenshot-inspiration: Find and compare published App Store and Google Play screenshots, feature graphics and Apple creative assets by category, market or device, then turn them into a short, sourced, original design brief.…
  • screenshot-reference-match: Rebuild a supplied screenshot or listing artwork reference as native editable AppScreens layers. Use for close matches from Create with Agent, copied Inspiration references or attached finished design…

Other plugins

Adobe

Design, combine, and edit with Adobe pro tools

Small Business

Pre-built small business workflows to help you run and grow your business. Supports most of the tools you already use. You approve every step that touches money or customers. Install it, then ask Claude to help you get onboarded.

Miro

Access and create new content on Miro boards

Google Drive

Search, read, and upload files instantly

Microsoft 365

Access SharePoint, OneDrive, Outlook, and Teams directly in Claude

Canva

Auto-connect

Search, create, autofill, and export Canva designs
