AppTweak

Ask questions and analyze apps, keywords, competitors, and markets using AppTweak data.

What’s included

  • AppTweak MCP: Connects to app.apptweak.com

  • apptweak-guidance: Explains the two AppTweak AI plugins, the AppTweak plugin (this plugin; interactive analysis of AppTweak data) and AppTweak API (for developers building on the AppTweak API), and when each is the ri…

Small Business

Pre-built workflows to help you run and grow your small business. Supports most of the tools you already use. You approve every step that touches money or customers. Install it, then ask Claude to help you get onboarded.

ASOSpy

App Store and Google Play market intelligence for Claude: find apps and read install and revenue estimates, top charts, keyword research, user reviews, and ad data through the ASOSpy MCP server, with six research skills.

Microsoft Docs

Access official Microsoft documentation, API references, and code samples for Azure, .NET, Windows, and more.

NetSuite AI Companion

Guides AI assistants that use the NetSuite AI Connector.

Microsoft Dataverse

Microsoft Dataverse plugin for coding agents, covering record CRUD, bulk data operations, advanced queries, schema and metadata, administration, security, environment management, and solution lifecycle through MCP, CLI, and SDK workflows.

Claude for Microsoft 365 Install

Provisions direct cloud access (Vertex AI, Bedrock, Azure AI Foundry, or an LLM gateway) for the Claude Office add-in. Generates the customized add-in manifest, walks through Azure admin consent, and writes per-user config via Microsoft Graph extension attributes.