AppTweak API

Explore the AppTweak API documentation and execute API requests from your coding agent.

  • Developer tier: Verified (verified plugins come from developers whose identity Anthropic has verified)
  • Made by: AppTweak
  • Categories: Engineering, APIs

What’s included

  • AppTweak API MCP: Connects to app.apptweak.com
  • apptweak-api-guidance: Explains the two AppTweak AI plugins, AppTweak API (this plugin, for developers building on the AppTweak API) and the AppTweak plugin (for interactive analysis of AppTweak data), and when each is the ri…

Atlassian

Auto-connect

Search, read, and update Jira, Confluence, Bitbucket, Loom, and other Atlassian apps with your existing Atlassian permissions.

Superpowers

Core skills library for Claude Code: test-driven development (TDD), debugging, collaboration patterns, and proven techniques.

Supabase

Auto-connect

Manage databases, authentication, and storage.

Vercel

Auto-connect

Analyze, debug, and manage projects and deployments.

Linear

Auto-connect

Manage issues, projects, and team workflows in Linear.

Context7

Up-to-date documentation for LLMs and AI code editors.
