Appwrite

Appwrite tools for Claude Code, including SDK skills, the hosted Appwrite MCP server, and deployment commands.

  • Installs: 725

Other plugins

Frontend Design

Frontend design skill for UI/UX implementation.

Superpowers

Core skills library for Claude Code: test-driven development (TDD), debugging, collaboration patterns, and proven techniques.

Code Review

Automated code review for pull requests, using multiple specialized agents with confidence-based scoring.

Context7

Upstash Context7 MCP server for up-to-date documentation lookup. Connects to Context7's hosted remote MCP server (https://mcp.context7.com/mcp) to pull version-specific documentation and code examples directly from source repositories into your LLM context. No local Node.js or npx is required. Authenticate with Context7 when prompted.

Code Simplifier

Agent that simplifies and refines code for clarity, consistency, and maintainability while preserving functionality.

Playwright

Browser automation and end-to-end testing MCP server by Microsoft. Enables Claude to interact with web pages, take screenshots, fill forms, click elements, and perform automated browser testing workflows.
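The Context7 entry notes that no local Node.js or npx is required, because a hosted server is reached by URL rather than launched as a local process. A minimal sketch of what such a client entry might look like follows. Only the URL comes from this listing. The `mcpServers`, `type`, and `url` keys and the `context7` entry name are assumptions about the client's config format, and `remote_server` is a hypothetical helper, not the plugin's actual configuration.

```python
import json


def remote_server(url: str) -> dict:
    """Hypothetical helper: describe a hosted MCP server reached over HTTP."""
    # Assumption: the client accepts "type" and "url" keys for remote servers.
    # There is no local command to run, so no Node.js or npx is involved.
    return {"type": "http", "url": url}


# Assumption: servers are listed by name under a top-level "mcpServers" key.
# The entry name "context7" is illustrative; the URL is the one in the listing.
config = {
    "mcpServers": {
        "context7": remote_server("https://mcp.context7.com/mcp"),
    }
}

# Serialize the entry as JSON text.
config_json = json.dumps(config, indent=2)
print(config_json)
```

The sketch stores no credentials, since authentication with Context7 happens when prompted.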