Aptus.AI - NextOS

Aptus.AI NextOS in your assistant: find what a law, regulation or court ruling provides on your point, with quotations and links to the full text on Aptus.AI.

Aptus.AI - NextOS brings the Aptus.AI legal platform into your assistant. Today it provides NextOS's legal research. Ask in natural language and it finds:

  • what a named law, regulation or supervisory document provides on your point
  • what a court ruling holds, given its citation
  • which legislation and case law bear on a question you describe

Each answer is a report in your language (Italian, English or French) that sets out what each source provides, with short verbatim quotations, the in-force status of the act and a link to the full text on the Aptus.AI platform. The connector retrieves and reports; your assistant draws the conclusions.

Coverage: Italian and EU law in depth; Luxembourg in depth for financial-market regulation; plus legislation and regulatory sources from other jurisdictions, including France, the UK, the US, San Marino, Hong Kong and Singapore. Case law covers Italy and the Court of Justice of the EU. Full list of sources: https://aptus.ai/en/enterprise/our-technology/#sources

Read-only: it makes no changes to your account and never returns the full text of a source. Requires an Aptus.AI account with an active subscription.

Tools

  • find_legal_sources
  • get_court_ruling
  • get_legal_source_provisions

Only use plugins from developers you trust. Anthropic does not control which tools developers make available and cannot verify that they will work as intended or that they won’t change.

RIA Sign

Electronic document signing via WhatsApp

By RIA

Arca FDA, Trials & PubMed

Free biomedical research and regulatory intelligence: FDA guidance, warning letters, drug labels, device approvals and scientific literature, with original-source citations. No account needed.

By Arca

Clio

Research the law, analyze dockets and develop case strategy with Clio Library and Clio Docket, with citations back to the sources.

By Themis Solutions Inc. (DBA Clio)

DocSend

Manage data rooms, track engagement, and move deals forward with Dropbox DocSend in Claude.

By Dropbox DocSend

Airwallex

Manage global finances

By Airwallex

Zoho Sign

Zoho Sign MCP Server lets AI assistants manage document signing workflows using natural language.

By Zoho Corporation
