Aqua

AQUA - AI-powered Quality & Unified Application Engineering. A staged workflow that takes either a new idea or an existing codebase to shipped features. An existing codebase starts with adaptation; a new project starts with stack research, deployment setup and cold start. Both then move through toolkit and agent setup into a feature loop built on GitHub Spec Kit, Ponytail and security skills.
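
The two entry paths can be pictured as a small router. This is a minimal sketch, assuming stages run strictly in order and that adaptation stands in for Discover, Deploy and Init, as the aqua-adapt description says. The stage labels and the functions plan and next_stage are hypothetical and do not come from AQUA's own code.

```python
# Hypothetical model of the stage order; all names here are illustrative.
NEW_PROJECT = ["discover", "deploy", "init"]
EXISTING_PROJECT = ["adapt"]  # stands in for discover, deploy and init
SHARED = ["toolkit", "agents", "feature"]


def plan(has_code: bool) -> list:
    """Return the ordered stages for a new or an existing project."""
    entry = EXISTING_PROJECT if has_code else NEW_PROJECT
    return entry + SHARED


def next_stage(has_code: bool, done: set) -> str:
    """Return the first unfinished stage, or "feature" once all are done."""
    for stage in plan(has_code):
        if stage not in done:
            return stage
    # Assumption: the feature stage repeats for every later change.
    return "feature"


print(plan(has_code=True))              # ['adapt', 'toolkit', 'agents', 'feature']
print(next_stage(False, {"discover"}))  # deploy
```

Only the entry stages differ, so both kinds of project end up in the same feature loop.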

What’s included

  • aqua - AQUA (AI-powered Quality & Unified Application Engineering): the entry point and router for a staged project workflow. Use when the user says "aqua", wants to start a new project from an idea, wants t…
  • aqua-adapt - AQUA stage 1 for existing code, in place of Discover, Deploy and Init. Brings a project that already exists into AQUA, so work continues as if AQUA had built it. Surveys the code, runs the project's o…
  • aqua-agents - AQUA stage 5. Creates the project's subagents. Designs a small team of agents, each with one job, the skills it uses and the tools it may touch, and writes them to .claude/agents. Use after aqua-toolk…
  • aqua-deploy - AQUA stage 2: containerization and deployment setup. Decides whether the app runs in Docker, where and how it will be hosted, and collects access to the hosting accounts so the setup can be done for t…
  • aqua-discover - AQUA stage 1. Defines the project. Captures the goal, the problem being solved and the users, then settles the technology direction: takes the user's stack preferences, or researches options and prese…
  • aqua-feature - AQUA stage 6. Builds a feature or a change in an AQUA project. Sizes the work first. A small change takes a lean path under Ponytail. A large feature gets research, at least 3 questions, the full GitH…

  • PreToolUse - Runs before a tool call
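
The listing does not say what AQUA's PreToolUse hook checks, so here is a minimal sketch of the general shape such a hook can take. It assumes the Claude Code convention that the hook receives a JSON event with tool_name and tool_input on stdin, and that exit code 2 blocks the call while stderr carries the reason. The function run_hook and the blocked patterns are hypothetical.

```python
import io
import json

# Hypothetical deny list, chosen only for illustration.
BLOCKED = ("rm -rf", "git push --force")


def run_hook(stdin, stderr) -> int:
    """Return an exit code: 0 raises no objection, 2 blocks the tool call."""
    # Assumption: the event has "tool_name" and "tool_input" fields.
    event = json.load(stdin)
    if event.get("tool_name") != "Bash":
        return 0  # this sketch only inspects shell commands
    command = event.get("tool_input", {}).get("command", "")
    for pattern in BLOCKED:
        if pattern in command:
            print(f"Blocked: command contains '{pattern}'", file=stderr)
            return 2
    return 0


# Simulate one event with in-memory streams instead of real stdin/stderr.
sample = {"tool_name": "Bash", "tool_input": {"command": "rm -rf build"}}
print(run_hook(io.StringIO(json.dumps(sample)), io.StringIO()))  # 2
```

As a standalone hook script, it would import sys and end with sys.exit(run_hook(sys.stdin, sys.stderr)). Substring matching is easy to sidestep, so a check like this catches slips rather than enforcing a security boundary.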

Supabase

Auto-connect

Manage databases, authentication, and storage

Superpowers

Core skills library for Claude Code: TDD, debugging, collaboration patterns, and proven techniques

Vercel

Auto-connect

Analyze, debug, and manage projects and deployments

Cloudflare

Build websites and applications, and manage your Cloudflare account

Netlify

Create, deploy, manage, and secure websites on Netlify.

Atlassian

Auto-connect

Search, read and update Jira, Confluence, Bitbucket, Loom and other Atlassian apps with your existing Atlassian permissions.
