ARAG Spain Insurance Products

Explore ARAG insurance products in Spain. The initial release covers ARAG Home Rental: learn about the product and request an indicative annual price.

Bring ARAG insurance into your AI conversations.

The ARAG Spain connector helps you discover which ARAG products may fit your needs, understand their protection in plain language and take the next step with confidence. It combines ARAG-approved product information, guided qualification and access to ARAG pricing services, so answers remain grounded in official information.

At launch, the connector supports ARAG Home Rental, designed for landlords of residential properties in Spain. Ask in your own words about unpaid rent, legal disputes, tenant-caused damage or other concerns related to renting out a home. The connector can explain the available protection, ask the minimum questions needed to check initial suitability, let you review your answers and request an indicative annual price based on the rental and property details you provide.
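
The ask, review and price sequence can be pictured as a small state machine. This is a minimal sketch, not the connector's implementation: the QuoteSession class, the question keys and the step names are all hypothetical. Only the audience (landlords of residential properties in Spain) and the order of the steps come from the description above.

```python
from dataclasses import dataclass, field

# Hypothetical question keys; the connector's real questions are not listed here.
SUITABILITY_KEYS = ("is_landlord", "residential_in_spain")
PRICING_KEYS = ("monthly_rent_eur",)


@dataclass
class QuoteSession:
    """Hypothetical model of the ask, review and price sequence."""

    answers: dict = field(default_factory=dict)
    reviewed: bool = False

    def answer(self, key, value):
        self.answers[key] = value

    def confirm_review(self):
        self.reviewed = True

    def next_step(self):
        # Ask the first question that has no answer yet.
        for key in SUITABILITY_KEYS + PRICING_KEYS:
            if key not in self.answers:
                return f"ask:{key}"
        # Follow the order in the description: review, then request a price.
        return "request_price" if self.reviewed else "review"


session = QuoteSession()
session.answer("is_landlord", True)
session.answer("residential_in_spain", True)
session.answer("monthly_rent_eur", 900)  # illustrative value
print(session.next_step())  # review
session.confirm_review()
print(session.next_step())  # request_price
```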

ARAG Home Rental combines unpaid-rent protection with legal assistance for tenancy disputes, property-damage claims and issues involving repair and maintenance services, neighbours, owners’ associations and other landlord-related matters. Cover, limits, deductibles and exclusions are subject to the General and Particular Conditions.

The connector does not issue policies, collect payments, submit applications or leads, manage claims or confirm insurance acceptance. If you want to learn more or continue the purchase process, it provides approved ARAG Direct Sales contact details and opening hours.

Approved product sources are available in Spanish, Catalan and English. Other languages may be supported as long as responses remain grounded in ARAG-approved documentation. Additional ARAG products may be added in future phases. The connector is published and operated by InfiniteWatch with ARAG’s authorisation.

Tools

  • calculate_rental_price
  • get_arag_contact_details
  • get_rental_product_information
  • record_ui_action
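
As a rough guide to how these tools may line up with the connector's scope, the sketch below maps user intents to tool names. The tool names and the unsupported actions come from this listing; the intent labels, the route function and the mapping itself are assumptions inferred from the names. record_ui_action is left out because its purpose is not described.

```python
# Assumed intent-to-tool mapping, inferred only from the tool names.
TOOL_FOR_INTENT = {
    "explain_cover": "get_rental_product_information",
    "indicative_price": "calculate_rental_price",
    "continue_purchase": "get_arag_contact_details",
}

# Actions the listing says the connector does not perform (labels are hypothetical).
UNSUPPORTED = {
    "issue_policy",
    "collect_payment",
    "submit_application",
    "submit_lead",
    "manage_claim",
    "confirm_acceptance",
}


def route(intent):
    """Hypothetical helper: return a tool name, or None if out of scope."""
    if intent in UNSUPPORTED:
        return None
    if intent not in TOOL_FOR_INTENT:
        raise ValueError(f"unknown intent: {intent}")
    return TOOL_FOR_INTENT[intent]


print(route("indicative_price"))  # calculate_rental_price
print(route("manage_claim"))      # None
```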

Only use plugins from developers you trust. Anthropic does not control which tools developers make available and cannot verify that they will work as intended or that they won’t change.

Other plugins

Intuit Accountant Suite (Beta)

Categorize, reconcile, close and report on QuickBooks client books. Built for accounting and bookkeeping firms.

Intuit QuickBooks

Categorize bank transactions, reconcile accounts, send invoices, and run reports with QuickBooks in Claude.

Pennylane

Ask Claude about your Pennylane data with read-only access: invoices, bank transactions, ledger, financial statements and VAT.

AnythingMCP

Connect Claude to SAP, weclapp, DATEV, Odoo, Etsy, Shopware, Billbee, Sendcloud, Deutsche Bahn, Telegram, Bundesbank and 180+ business APIs, or turn any REST, SOAP, GraphQL or SQL API into MCP tools.

Gemini

Connect AI assistants to live crypto markets, prediction markets and your trading accounts, all through our secure read-only plugin.

etoro

etoro. Where Our Collective Intelligence Meets Your Claude
