Arca FDA, Trials & PubMed

Free biomedical research and regulatory intelligence: FDA guidance, warning letters, drug labels, device approvals & scientific literature, with original-source citations. No account needed.

Arca Life Sciences searches public regulatory, clinical and scientific records with citations to original sources. Free, with no Arca account or API key.

FDA records and databases: openFDA, Drugs@FDA, FDA approvals (including drug approvals), warning letters, complete response letters (CRLs), Form 483s, inspections, import refusals and enforcement reports.

Drug information: drug labels (package inserts, prescribing information, boxed warnings), DailyMed, National Drug Code (NDC) directory and lookup, drug shortages, Orange Book, Purple Book, patents and exclusivity, biosimilars, generic drugs, product-specific guidance and postmarketing requirements. Research medications, their labeling and published evidence on drug interactions.

Drug safety and pharmacovigilance: adverse event reports (FAERS for drugs, VAERS for vaccines, MAUDE for devices), drug and device recalls, and post-market surveillance.

Medical devices: 510(k) database search, premarket approval (PMA), predicate devices, substantial equivalence, GUDID and unique device identifiers (UDI), AI-enabled devices, EU MDR and IVDR.
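
Several of the FDA categories above (labels, adverse events, enforcement reports, 510(k) clearances) are also exposed by the public openFDA API, so a result can be cross-checked at the original source. Below is a minimal sketch that builds openFDA query URLs without sending any requests. It does not describe how Arca retrieves records. The helper openfda_url and the search values are hypothetical, and the endpoint and field names should be confirmed against the openFDA documentation.

```python
from urllib.parse import urlencode

OPENFDA_BASE = "https://api.fda.gov"


def openfda_url(endpoint: str, field: str, value: str, limit: int = 5) -> str:
    """Hypothetical helper: build a URL that searches one field for a phrase."""
    # Quoting the value asks openFDA to treat it as a phrase.
    query = urlencode({"search": f'{field}:"{value}"', "limit": limit})
    return f"{OPENFDA_BASE}/{endpoint}.json?{query}"


# Illustrative search values; assumed endpoint and field names.
urls = {
    "label": openfda_url("drug/label", "openfda.generic_name", "metformin"),
    "event": openfda_url("drug/event", "patient.drug.medicinalproduct", "metformin"),
    "recall": openfda_url("drug/enforcement", "classification", "Class I"),
    "510k": openfda_url("device/510k", "device_name", "pulse oximeter"),
}

for name, url in urls.items():
    print(name, url)
```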

Clinical research: ClinicalTrials.gov records, including phase 3 trials and clinical evidence. Literature search: biomedical papers from PubMed and Europe PMC, including systematic reviews, meta-analyses and open access papers, with citation counts. Public health research includes CDC data.
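
Searches such as "phase 3 trials" or "meta-analyses" can be repeated at the original sources to confirm a citation. This sketch builds the URLs only, assuming the public NCBI E-utilities esearch endpoint for PubMed and the ClinicalTrials.gov v2 API. Both helper functions and the search term are hypothetical, the phase filter syntax is an assumption to verify against the API documentation, and none of this is Arca's own interface.

```python
from urllib.parse import urlencode


def pubmed_url(topic: str, publication_type: str, retmax: int = 5) -> str:
    """Hypothetical helper: PubMed search limited to one publication type."""
    params = {
        "db": "pubmed",
        "term": f"{topic} AND {publication_type}[pt]",  # [pt] = publication type
        "retmode": "json",
        "retmax": retmax,
    }
    base = "https://eutils.ncbi.nlm.nih.gov/entrez/eutils/esearch.fcgi"
    return f"{base}?{urlencode(params)}"


def trials_url(condition: str, phase: int, page_size: int = 5) -> str:
    """Hypothetical helper: trials for a condition, limited to one phase."""
    params = {
        "query.cond": condition,
        "filter.advanced": f"AREA[Phase]PHASE{phase}",  # assumed filter syntax
        "pageSize": page_size,
    }
    return f"https://clinicaltrials.gov/api/v2/studies?{urlencode(params)}"


print(pubmed_url("asthma", "meta-analysis"))
print(trials_url("asthma", 3))
```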

For work in life sciences, pharma, biotech, drug development, regulatory affairs, regulatory intelligence, medical affairs, quality assurance and medical research. Available filters vary by source, and missing metadata is reported.
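
One way to picture source-specific filters and missing-metadata reporting is the sketch below, which separates the filters a source supports from those it does not and lists empty fields instead of guessing them. Every source name, filter, field and function here is hypothetical; the listing does not publish Arca's actual filter sets or logic.

```python
# Hypothetical filter sets, for illustration only.
SUPPORTED_FILTERS = {
    "trials": {"condition", "phase"},
    "papers": {"year", "open_access"},
}


def split_filters(source: str, requested: dict) -> tuple:
    """Return the filters this source can apply and the names it cannot."""
    supported = SUPPORTED_FILTERS[source]
    applied = {k: v for k, v in requested.items() if k in supported}
    unsupported = sorted(set(requested) - supported)
    return applied, unsupported


def missing_fields(record: dict, expected: list) -> list:
    """List expected fields that are absent, None or an empty string."""
    return [f for f in expected if record.get(f) in (None, "")]


applied, unsupported = split_filters("papers", {"year": 2023, "phase": 3})
record = {"title": "Example record", "year": None}  # made-up record
missing = missing_fields(record, ["title", "year", "doi"])

print(applied, unsupported)  # {'year': 2023} ['phase']
print(missing)               # ['year', 'doi']
```

Surfacing unsupported filters matters because a silently dropped filter makes a broad result set look narrower than it is.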

Search is read-only and covers the records Arca mirrors, not the full contents of every database. It has no access to private documents, patient data or non-public FDA correspondence, and it cannot file reports or submissions. Results are research material, not medical advice.

Tools

  • fetch_source_record
  • list_datasets
  • search_medical
  • search_papers

Only use plugins from developers you trust. Anthropic does not control which tools developers make available and cannot verify that they will work as intended or that they won’t change.
