Archera

Archera enables companies to understand and commit to the cloud on the best terms for their business

Archera connects Claude to your AWS, Azure, and Google Cloud commitment portfolio, so you can plan, analyze, and act on your cloud commitments in plain language, without opening a dashboard.

Archera is a free platform (and AWS partner) for planning, buying, and managing commitments across all three clouds: Reserved Instances, Savings Plans, and Committed Use Discounts.

Its differentiator is Guaranteed Commitments: standard cloud commitments that Archera stands behind, giving you committed-rate savings with a term as short as 30 days instead of a 1- or 3-year lock-in. If your usage changes, you're covered: Archera rebates what you don't use, or releases you from the commitment entirely. Everything runs in your own cloud account, with no account takeover, no bulk-buying, and no arbitrage.

Visibility, forecasting, planning, automation, and native commitment management are free forever. Archera charges a premium only on the Guaranteed Commitments you choose to buy, and only while they're saving you money.

With this connector you can:

  • Check portfolio health per cloud: savings rate, coverage, utilization, expiring commitments, and prioritized next actions.
  • Inspect individual commitments: which are active, expiring, or underutilized, their daily utilization, and the resources each one covers.
  • Explore savings and spend: daily savings, costs, premiums, rebates, and total cloud spend over any date range, plus invoices and allocation/showback reports.
  • Search your live resource inventory and the purchasable SKU catalog, and compare commitment offers for a given SKU and quantity.
  • Build, compare, edit, and apply commitment plans (Recommended, Balanced, High Savings, and Agent-Built), and model renewals and exchanges.
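
The portfolio health metrics named above can be sketched with common working definitions: utilization is the share of committed hours used, coverage is the share of usage covered by commitments, and savings rate is the reduction against an all on-demand bill. These definitions, the Commitment record, the single on-demand rate, the 30-day expiry window, and all numbers are assumptions; Archera may compute its metrics differently.

```python
from dataclasses import dataclass
from datetime import date, timedelta


@dataclass
class Commitment:
    """Hypothetical record, not the connector's schema."""
    committed_hours: int
    used_hours: int
    committed_rate: int  # cents per hour
    end_date: date


def portfolio_health(commitments, total_usage_hours, on_demand_rate,
                     today, window_days=30):
    committed = sum(c.committed_hours for c in commitments)
    covered = sum(min(c.used_hours, c.committed_hours) for c in commitments)
    # Committed hours are paid whether used or not; uncovered usage is on-demand.
    actual = sum(c.committed_hours * c.committed_rate for c in commitments)
    actual += (total_usage_hours - covered) * on_demand_rate
    # Assumption: one on-demand rate applies to all usage.
    baseline = total_usage_hours * on_demand_rate
    cutoff = today + timedelta(days=window_days)
    return {
        "utilization": covered / committed,
        "coverage": covered / total_usage_hours,
        "savings_rate": (baseline - actual) / baseline,
        "expiring": sum(today <= c.end_date <= cutoff for c in commitments),
    }


portfolio = [
    Commitment(600, 600, 6, date(2025, 1, 20)),
    Commitment(400, 200, 5, date(2025, 12, 31)),
]
health = portfolio_health(portfolio, 1600, 10, today=date(2025, 1, 1))
print(health)
# {'utilization': 0.8, 'coverage': 0.5, 'savings_rate': 0.15, 'expiring': 1}
```

Reading the metrics together matters: low utilization suggests committed hours are going unused, while low coverage suggests usage is still being billed at on-demand rates.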

Tools

  • apply_commitment_plan
  • apply_exchange_recommendations
  • catalog_sku_attributes
  • catalog_sku_details
  • catalog_sku_offer_comparison
  • commitment_attributes
  • commitment_comparison
  • commitment_details
  • commitment_plan_comparison
  • commitment_plan_covered_resources
  • commitment_plan_covered_resources_attributes
  • commitment_plan_covered_resources_summary
  • commitment_plan_details
  • commitment_plan_line_items
  • commitment_plan_recommended
  • commitment_plan_renewal_commitments
  • commitment_plan_template_details
  • commitment_plans_default
  • commitment_types
  • commitments
  • commitments_metrics
  • commitments_summary
  • copy_commitment_plan
  • cost_explorer

Only use plugins from developers you trust. Anthropic does not control which tools developers make available and cannot verify that they will work as intended or that they won’t change.
