Areta

Bring your real-life context to Claude

Bring the context of your real life into Claude. Areta turns conversations captured with your wearable into memories you can return to and build on. Connect Areta to recall what was said, link ideas across conversations, and turn past discussions into useful drafts and next steps. Reflect on your week, recover commitments, or develop a project from the goals and constraints you have already discussed. Search your own memories and those explicitly shared with you, and check the details against supporting transcript excerpts.
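
The search behavior described above (your own memories plus those explicitly shared with you, each backed by transcript excerpts) can be pictured with a minimal sketch. It is not Areta's implementation or API: the Memory record, its fields, the visible_to and toy_search helpers, the sample conversations, and the plain case-insensitive substring match are all hypothetical stand-ins.

```python
from dataclasses import dataclass


# Hypothetical record; Areta's real data model is not described here.
@dataclass(frozen=True)
class Memory:
    memory_id: str
    owner: str
    transcript: tuple[str, ...]
    shared_with: frozenset[str] = frozenset()


def visible_to(memory: Memory, user: str) -> bool:
    """Assumed rule: the user owns the memory or it was explicitly shared."""
    return memory.owner == user or user in memory.shared_with


def toy_search(
    memories: list[Memory], user: str, query: str
) -> list[tuple[str, list[str]]]:
    """Hypothetical search: return (memory_id, matching lines) for visible memories."""
    needle = query.lower()  # substring matching is a stand-in for real retrieval
    hits = []
    for memory in memories:
        if not visible_to(memory, user):
            continue  # unshared memories are never searched
        excerpts = [line for line in memory.transcript if needle in line.lower()]
        if excerpts:
            hits.append((memory.memory_id, excerpts))
    return hits


# Invented sample data, for illustration only.
memories = [
    Memory("m1", "ana", ("I'll send the budget on Friday.", "Lunch at noon?")),
    Memory("m2", "ben", ("Budget review moved to Monday.",), frozenset({"ana"})),
    Memory("m3", "ben", ("Private budget note.",)),
]

results = toy_search(memories, "ana", "budget")
for memory_id, excerpts in results:
    print(memory_id, excerpts)
```

In this sketch ana gets her own memory (m1) and the one ben shared with her (m2), but not ben's unshared one (m3). Each hit carries the transcript lines that matched, so a recalled commitment can be checked against what was said.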

Tools

  • fetch_transcript
  • get_live_context
  • list_memory
  • search_memory
  • read_memory_notes

Only use plugins from developers you trust. Anthropic does not control which tools developers make available and cannot verify that they will work as intended or that they won’t change.

Other plugins

Wispr Flow

Auto-connect

Your meetings, notes, and tasks from Wispr Flow, now native context for Claude.

By Wispr Flow

Notion

Auto-connect

Connect your Notion workspace to search it, update it, and power workflows across tools.

By Notion

Atlassian

Auto-connect

Search, read, and update Jira, Confluence, Bitbucket, Loom, and other Atlassian apps with your existing Atlassian permissions.

By Atlassian

HubSpot

Auto-connect

CRM context for every answer, insight, and action.

By HubSpot

Linear

Auto-connect

Manage issues, projects, and team workflows in Linear.

By Linear (Linear Orbit, Inc.)

Granola

Auto-connect

The AI notepad for meetings, now in Claude. Ask about your notes, transcripts, and meeting context.

By Granola
