Arfiti

The Arfiti finance system inside Claude: the Arfiti connector, the operating guide to its tools, the procedures Arfiti's own agents follow, financial reports, budgets, cost allocation, migration from another system and country setup.

What’s included

  • Arfiti: Connects to mcp.arfiti.com

  • arfiti-account-choice: Choose the ledger account for one purchase in Arfiti - a card charge the bank agent posts or a line of a supplier bill - from the records, in a fixed order of authority (client rule, vendor default, v…
  • arfiti-bank-statement-lines: Settle one bank account's (or card programme's) unreconciled statement lines in Arfiti through the MCP tools - confirm a payment-batch line, post a bank entry or payment through submit anchored to the…
  • arfiti-bill-processing: Process one incoming vendor bill in Arfiti end to end through the MCP tools only - read the document, find or delegate the vendor, choose accounts and tax codes from vendor defaults, history and the o…
  • arfiti-billing: Run billing for one legal entity in Arfiti through the MCP tools and get the usage it is missing - run the governed billing operation, read which contracts were billed, skipped or held and why, and fo…
  • arfiti-configuration: Resolve one accounting-configuration problem in Arfiti through the MCP tools - accounts, posting profiles, transaction-type posting links, fiscal periods, payment terms, tax codes, a confirmed entity…
  • arfiti-erp: Operate the Arfiti ERP through its MCP connector - post transactions and manage customers, vendors, employees, banking, payroll, expenses, fixed assets, budgets, projects, tax and period close. Use for a…
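
The "fixed order of authority" behind arfiti-account-choice can be pictured as a chain of lookups in which the first source with an answer wins. This is a minimal sketch, not Arfiti's implementation. It covers only the two sources named in full above (client rule, then vendor default). The record shape, helper names, vendor name and account numbers are all hypothetical.

```python
from dataclasses import dataclass
from typing import Optional


@dataclass(frozen=True)
class Purchase:
    """Hypothetical shape for a card charge or one supplier-bill line."""
    vendor: str
    description: str


# Hypothetical records; the description, vendor and account numbers are made up.
CLIENT_RULES = {"Visitor parking": "6200"}  # description -> account
VENDOR_DEFAULTS = {"Acme Office": "6100"}   # vendor name -> account


def by_client_rule(purchase: Purchase) -> Optional[str]:
    return CLIENT_RULES.get(purchase.description)


def by_vendor_default(purchase: Purchase) -> Optional[str]:
    return VENDOR_DEFAULTS.get(purchase.vendor)


# Earlier entries outrank later ones.
AUTHORITIES = [
    ("client rule", by_client_rule),
    ("vendor default", by_vendor_default),
]


def choose_account(purchase: Purchase) -> Optional[tuple[str, str]]:
    """Return (account, deciding source), or None if no source applies."""
    for source, lookup in AUTHORITIES:
        account = lookup(purchase)
        if account is not None:
            return account, source
    return None


print(choose_account(Purchase("Acme Office", "Visitor parking")))
# ('6200', 'client rule')
```

Returning the deciding source alongside the account makes each choice traceable to the record that produced it.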

  • /aged-payables: Present the server's AP aging with certification, overdue (1+ days) vendors, amounts coming due, credits and optional days payables outstanding over the real period. Uses format_aging.py.
  • /aged-receivables: Present the server's AR aging with certification, overdue (1+ days) figures, credits, optional days sales outstanding over the real period, and labelled example follow-up. Uses format_aging.py.
  • /author-country-plugin: Design your own country plugin (a payroll calculator or a VAT declaration) that works with your Arfiti company through the same connector.
  • /balance-sheet: Present the server's balance sheet with its reconciliation verdict, earnings bridge, optional comparison and labelled liquidity ratios. Uses format_balance_sheet.py.
  • /cash-flow: Present the server's cash flow statement with its opening-to-closing cash bridge and reconciliation verdict. No formatter; the server's rows and totals are shown as returned.
  • /close-migration: Finalize your ERP migration. Runs final verification, presents a migration summary, and advises on next steps for going live with Arfiti.
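
The reporting commands above present figures from the server, but the arithmetic behind their terms is short. The sketch below shows the 1+ day overdue cut-off, days sales or payables outstanding over a period, and the opening-to-closing cash bridge. It is not format_aging.py or the server's logic. The function names and amounts are hypothetical.

```python
from datetime import date
from decimal import Decimal


def split_open_items(items, as_of):
    """Total (due_date, amount) pairs as overdue or coming due."""
    totals = {key: Decimal("0") for key in ("overdue", "coming_due")}
    for due, amount in items:
        if (as_of - due).days >= 1:    # overdue from one day past due
            totals["overdue"] += amount
        else:                          # due today or later
            totals["coming_due"] += amount
    return totals


def days_outstanding(balance, flow, start, end):
    """Balance / flow * days: receivables over sales (DSO), or payables
    over purchases or cost of sales (DPO)."""
    days = (end - start).days + 1
    return balance * days / flow


def cash_bridge_reconciles(opening, net_flows, closing):
    """True when opening cash plus the net flows equals closing cash."""
    return opening + sum(net_flows, Decimal("0")) == closing


# Hypothetical quarter: 3,000 receivable on 9,000 of sales over 90 days.
dso = days_outstanding(Decimal("3000"), Decimal("9000"),
                       date(2025, 1, 1), date(2025, 3, 31))
print(dso)  # 30
```

Counting the period's actual days matters: scaling one quarter's sales by a fixed 365 would overstate the result roughly fourfold.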

  • balance-sheet-analyzer: Analyzes a balance sheet or trial balance document, extracts structured account lines, maps them to the entity's chart of accounts, and runs advisory intelligence to detect what additional data is nee…
  • payroll-specialist: Researches a country's payroll taxes and contributions, their brackets and ceilings, the authorities an employer pays, and statutory per-diem and mileage limits from official sources, and returns date…
  • tax-researcher: Researches a country's indirect taxes (VAT/GST/sales tax), tax authorities and jurisdictions, filing forms and calendars, and withholding tax on payments from official sources, and returns dated, sour…
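
To show how the brackets and ceilings that payroll-specialist researches are typically applied, here is a minimal sketch assuming marginal brackets and a flat contribution on pay up to a ceiling. The thresholds, rates and function names are hypothetical and do not describe any country or Arfiti's data format.

```python
from decimal import Decimal

# Hypothetical (upper bound, rate) pairs; None marks the open-ended top band.
BRACKETS = [
    (Decimal("10000"), Decimal("0")),
    (Decimal("40000"), Decimal("0.20")),
    (None, Decimal("0.30")),
]


def bracket_tax(income, brackets):
    """Tax each slice of income at the rate of the band it falls in."""
    tax, lower = Decimal("0"), Decimal("0")
    for upper, rate in brackets:
        top = income if upper is None else min(income, upper)
        if top <= lower:  # no income left to tax
            break
        tax += (top - lower) * rate
        lower = top
    return tax


def capped_contribution(pay, rate, ceiling):
    """Apply a flat rate only to pay at or below the ceiling."""
    return min(pay, ceiling) * rate


pay = Decimal("50000")
tax = bracket_tax(pay, BRACKETS)  # 30,000 * 0.20 + 10,000 * 0.30 = 9,000
# Hypothetical 10% contribution capped at 30,000 of pay = 3,000
contribution = capped_contribution(pay, Decimal("0.10"), Decimal("30000"))
```
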