Arfiti Estonia

Estonia country pack for the Arfiti ERP. It covers the monthly VAT return (KMD2 CSV and XSD-validated XML with the KMD INF annex, a pre-close validation gate, and the EC Sales List), gross-to-net payroll with the TSD declaration, the annual report with XBRL for the e-Business Register, and a guided build of a full year's books.
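
To illustrate what a gross-to-net payroll step involves, here is a minimal sketch, assuming employee contributions and a basic exemption are deducted before income tax is applied. The names (`PayrollRates`, `gross_to_net`, `to_cents`), the rounding rule, and every rate are hypothetical placeholders; they are not Arfiti's code or current Estonian statutory values.

```python
from dataclasses import dataclass
from decimal import Decimal, ROUND_HALF_UP

CENT = Decimal("0.01")


def to_cents(amount: Decimal) -> Decimal:
    # Assumption: each component is rounded half-up to whole cents.
    return amount.quantize(CENT, rounding=ROUND_HALF_UP)


@dataclass(frozen=True)
class PayrollRates:
    # Hypothetical parameter set; real values must come from current law.
    unemployment: Decimal     # employee unemployment insurance rate
    pension: Decimal          # employee funded pension rate
    income_tax: Decimal       # flat income tax rate
    basic_exemption: Decimal  # monthly tax-free amount


def gross_to_net(gross: Decimal, rates: PayrollRates) -> dict:
    # Hypothetical helper: employee-side deductions only.
    unemployment = to_cents(gross * rates.unemployment)
    pension = to_cents(gross * rates.pension)
    # Assumption: contributions and the exemption reduce the taxable base,
    # which is floored at zero.
    taxable = max(gross - unemployment - pension - rates.basic_exemption,
                  Decimal("0"))
    income_tax = to_cents(taxable * rates.income_tax)
    return {
        "unemployment": unemployment,
        "pension": pension,
        "income_tax": income_tax,
        "net": gross - unemployment - pension - income_tax,
    }


# Placeholder rates chosen for round numbers, not statutory values.
example_rates = PayrollRates(Decimal("0.01"), Decimal("0.02"),
                             Decimal("0.20"), Decimal("500.00"))
print(gross_to_net(Decimal("2000.00"), example_rates)["net"])  # prints 1652.00
```

Using `Decimal` rather than floats keeps cent amounts exact, and returning each component separately leaves them available for reporting.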

Other plugins

Frontend Design

Frontend design skill for UI/UX implementation.

Superpowers

Core skills library for Claude Code: TDD, debugging, collaboration patterns, and proven techniques.

Code Review

Automated code review for pull requests, using multiple specialized agents with confidence-based scoring.
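
One way confidence-based scoring could combine several agents' output is sketched here. In the plugin, each finding carries a 0 to 100 score and only high-confidence findings (default threshold: 80) are reported. The `Finding` fields, the `select_findings` helper, and the per-location deduplication are this example's own, not the plugin's actual logic.

```python
from dataclasses import dataclass


@dataclass(frozen=True)
class Finding:
    # Hypothetical record emitted by one review agent.
    agent: str
    path: str
    line: int
    message: str
    confidence: int  # 0 to 100


def select_findings(findings, threshold=80):
    # Hypothetical helper; 80 matches the plugin's default threshold.
    best = {}
    for finding in findings:
        key = (finding.path, finding.line)
        # Keep only the highest-scoring finding for each location.
        if key not in best or finding.confidence > best[key].confidence:
            best[key] = finding
    kept = [f for f in best.values() if f.confidence >= threshold]
    # Most confident findings first.
    return sorted(kept, key=lambda f: f.confidence, reverse=True)


# Made-up findings for illustration.
sample = [
    Finding("bugs", "app.py", 10, "possible None dereference", 90),
    Finding("style", "app.py", 10, "missing None check", 70),
    Finding("style", "util.py", 3, "unclear variable name", 40),
]
print([f.message for f in select_findings(sample)])
# prints ['possible None dereference']
```

Raising the threshold trades missed issues for fewer false positives in the review.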

Context7

Upstash Context7 MCP server for up-to-date documentation lookup. Connects to Context7's hosted remote MCP server (https://mcp.context7.com/mcp) to pull version-specific documentation and code examples directly from source repositories into your LLM context. No local Node.js or npx is required. Authenticate with Context7 when prompted.
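
A minimal sketch of a client entry for the hosted server, assuming an MCP client that reads a JSON config with `mcpServers`, `type`, and `url` keys. Only the URL comes from the listing; the key names, the `context7` label, and the `remote_server_config` helper are assumptions to check against your client's documentation.

```python
import json


def remote_server_config(name: str, url: str) -> str:
    # Hypothetical helper; the key names are an assumed client convention.
    # A remote entry gives a URL instead of a local command to launch.
    config = {"mcpServers": {name: {"type": "http", "url": url}}}
    return json.dumps(config, indent=2)


print(remote_server_config("context7", "https://mcp.context7.com/mcp"))
```

The entry holds no credentials, since authentication happens when Context7 prompts for it.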

Code Simplifier

Agent that simplifies and refines code for clarity, consistency, and maintainability while preserving functionality.

Playwright

Browser automation and end-to-end testing MCP server by Microsoft. Enables Claude to interact with web pages, take screenshots, fill forms, click elements, and run automated browser testing workflows.