Articulate

Build interactive training right from Claude

This plugin connects Claude to Articulate. Describe the training you're creating: its topic, goals, audience, and level of depth. Then open the generated outline in Articulate, review it, and generate the full content for your interactive training. You can also search and browse your existing courses.

Key use cases:

- Create a training outline
- List your existing training courses

Tools:

- generate_course_outline
- list_courses

Only use plugins from developers you trust. Anthropic does not control which tools developers make available and cannot verify that they will work as intended or that they won’t change.

Other plugins

Coursera

Transform your prompts into active skill-building

By Coursera

Brisk Teaching

Turn your ideas into interactive student activities, standards-aligned materials, and teaching resources

By Brisk Teaching

ClickFunnels

Connect Claude to ClickFunnels to view, create, and update your funnels, contacts, courses, and store data.

By ClickFunnels

O’Reilly

Discover O’Reilly’s expert learning content

By O’Reilly Media

DataCamp

DataCamp catalog and team admin for your AI assistant

By DataCamp

Udemy Business

Search and explore skill-building resources

By Udemy, Inc.
