Asana

Asana project management integration. Connects Claude Code to Asana's V2 MCP server (https://mcp.asana.com/v2/mcp) to create and manage tasks, search projects, update assignments, and track progress. Requires a one-time setup of your own Asana OAuth app: run /asana-setup after installing.

  • Installs: 10,796

Connect Claude Code to Asana's work management platform with more than 30 tools for project and task management. Create tasks, track project status, manage assignments, search across workspaces, and update goals, all through natural-language commands in your development environment.
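
Claude Code discovers these tools for you, but it can help to see roughly what that looks like on the wire. The minimal sketch here builds (and does not send) an MCP `tools/list` request. It assumes the Asana endpoint uses MCP's Streamable HTTP transport with an OAuth bearer token; the helper name `build_list_tools_request` and the token value are hypothetical.

```python
import json
import urllib.request

ASANA_MCP_URL = "https://mcp.asana.com/v2/mcp"


def build_list_tools_request(access_token: str, request_id: int = 1) -> urllib.request.Request:
    """Hypothetical helper: build, but do not send, a tools/list request."""
    # MCP messages are JSON-RPC 2.0 objects.
    payload = {"jsonrpc": "2.0", "id": request_id, "method": "tools/list"}
    return urllib.request.Request(
        ASANA_MCP_URL,
        data=json.dumps(payload).encode("utf-8"),
        headers={
            "Content-Type": "application/json",
            # Assumption: Streamable HTTP, where the reply may be JSON or an event stream.
            "Accept": "application/json, text/event-stream",
            # Assumption: the OAuth access token is sent as a bearer token.
            "Authorization": f"Bearer {access_token}",
        },
        method="POST",
    )


request = build_list_tools_request("HYPOTHETICAL_TOKEN")  # placeholder token
print(request.get_method(), request.full_url)
```

A real MCP client must also include the request metadata headers on each POST request, so this shows only the shape of one message.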

Key capabilities include task creation and management, project tracking and status updates, user and team organization, goal updates, typeahead search, and section management. The integration authenticates to your Asana account with OAuth for secure access to your workspace data.
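
To illustrate where your own OAuth app fits in, here is a minimal sketch of the first step of a generic authorization code flow with PKCE. It is not the plugin's implementation. The flow type and the authorization endpoint are assumptions, and the client ID, redirect URI, and helper names are hypothetical.

```python
import base64
import hashlib
import secrets
import urllib.parse

# Assumption: Asana's OAuth authorization endpoint; check the current docs.
AUTHORIZE_URL = "https://app.asana.com/-/oauth_authorize"


def pkce_challenge(verifier: str) -> str:
    """Hypothetical helper: S256 challenge, i.e. unpadded base64url(SHA-256(verifier))."""
    digest = hashlib.sha256(verifier.encode("ascii")).digest()
    return base64.urlsafe_b64encode(digest).rstrip(b"=").decode("ascii")


def build_authorize_url(client_id: str, redirect_uri: str, verifier: str, state: str) -> str:
    """Hypothetical helper: URL the user opens in a browser to grant access."""
    query = urllib.parse.urlencode({
        "client_id": client_id,
        "redirect_uri": redirect_uri,
        "response_type": "code",
        "state": state,  # echoed back on redirect to guard against CSRF
        "code_challenge": pkce_challenge(verifier),
        "code_challenge_method": "S256",
    })
    return f"{AUTHORIZE_URL}?{query}"


verifier = secrets.token_urlsafe(32)  # kept local until the token exchange
state = secrets.token_urlsafe(16)
# Hypothetical client ID and redirect URI.
url = build_authorize_url("YOUR_CLIENT_ID", "http://localhost:8080/callback", verifier, state)
print(url)
```

Only the hashed challenge appears in the browser URL. The verifier is sent later, when the returned code is exchanged for a token, so an intercepted code is not enough on its own.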

How to use: After connecting your Asana account, describe what you want in plain language. Try prompts like:

  • "Find all my incomplete tasks due this week"
  • "Create a new task in the Marketing project assigned to me"
  • "List all sections in the Product Launch project"
  • "Show me the status of the Q2 Planning project"
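
A prompt like "Find all my incomplete tasks due this week" amounts to a filter on completion status and due date. The sketch here makes that logic explicit. It assumes a Monday-to-Sunday week and task records with `completed` and `due_on` fields; the function name and sample tasks are hypothetical, and the actual tools may resolve the request differently.

```python
from datetime import date, timedelta


def incomplete_due_this_week(tasks: list[dict], today: date) -> list[str]:
    """Hypothetical helper: names of open tasks due in the week containing `today`."""
    # Assumption: weeks run Monday (weekday 0) through Sunday.
    start = today - timedelta(days=today.weekday())
    end = start + timedelta(days=6)
    return [
        task["name"]
        for task in tasks
        if not task["completed"]
        and task["due_on"] is not None  # skip tasks with no due date
        and start <= date.fromisoformat(task["due_on"]) <= end
    ]


# Hypothetical sample data; field names are assumptions.
sample_tasks = [
    {"name": "Draft brief", "completed": False, "due_on": "2025-06-13"},
    {"name": "Book venue", "completed": True, "due_on": "2025-06-10"},
    {"name": "Review budget", "completed": False, "due_on": "2025-06-20"},
    {"name": "Collect ideas", "completed": False, "due_on": None},
]

result = incomplete_due_this_week(sample_tasks, today=date(2025, 6, 11))
print(result)  # ['Draft brief']
```

Because "this week" can be read more than one way, naming explicit dates in a prompt removes the ambiguity.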

Other plugins

Frontend Design

Frontend design skill for UI/UX implementation

Superpowers

Core skills library for Claude Code: TDD, debugging, collaboration patterns, and proven techniques

Code Review

Automated code review for pull requests using multiple specialized agents with confidence-based scoring

Context7

Upstash Context7 MCP server for up-to-date documentation lookup. Connects to Context7's hosted remote MCP server (https://mcp.context7.com/mcp) to pull version-specific documentation and code examples directly from source repositories into your LLM context. No local Node.js or npx is required. Authenticate with Context7 when prompted.

Code Simplifier

Agent that simplifies and refines code for clarity, consistency, and maintainability while preserving functionality

Playwright

Browser automation and end-to-end testing MCP server by Microsoft. Enables Claude to interact with web pages, take screenshots, fill forms, click elements, and perform automated browser testing workflows.