Asana

Connect to Asana to coordinate tasks, projects, and goals

Access Asana’s Work Graph directly from Claude to search, create, update, and track tasks, projects, and goals. Coordinate work across teams while connecting AI insights to real deliverables. The plugin complements your Asana workspace with 30+ tools for managing work alongside your team’s existing workflows.

Tools

  • create_project_preview
  • create_task_preview
  • search_tasks_preview
  • get_status_overview
  • get_items_for_portfolio
  • get_portfolio
  • get_portfolios
  • get_project
  • get_projects
  • get_task
  • get_tasks
  • get_user
  • get_workspace_users
  • search_objects
  • update_task
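
To give a rough sense of what invoking one of these tools involves, here is a minimal sketch, assuming the plugin is exposed over the Model Context Protocol (MCP), where a tool is invoked with a JSON-RPC 2.0 "tools/call" request. The tool names come from the list above. The helper build_tool_call is hypothetical, and the argument names and values are placeholders; the real argument names would come from each tool's published input schema.

```python
import json


def build_tool_call(request_id, name, arguments):
    """Hypothetical helper: build an MCP-style tools/call request.

    Assumption: the plugin speaks MCP (JSON-RPC 2.0).
    """
    return {
        "jsonrpc": "2.0",
        "id": request_id,
        "method": "tools/call",
        "params": {"name": name, "arguments": arguments},
    }


# "<argument_name>" and "<value>" are placeholders.
read_request = build_tool_call(1, "get_task", {"<argument_name>": "<value>"})
write_request = build_tool_call(
    2, "update_task", {"<argument_name>": "<value>"}
)

# Only serializes the messages; nothing is sent to Asana.
for request in (read_request, write_request):
    print(json.dumps(request))
```

Under this assumption, reads and writes share the same envelope, and only the tool name and its arguments differ.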

Only use plugins from developers you trust. Anthropic does not control which tools developers make available and cannot verify that they will work as intended or that they won’t change.
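
Since a developer's tools can change, one possible safeguard is to compare the tool names currently on offer against a set you reviewed earlier. This is a minimal sketch, not a feature of Claude or Asana: the REVIEWED set, the diff_tools helper, and the name example_new_tool are hypothetical, and it assumes you can obtain the current tool names as a list of strings.

```python
# Hypothetical snapshot: a subset of the listed tools, reviewed earlier.
REVIEWED = frozenset({"get_task", "get_tasks", "search_objects", "update_task"})


def diff_tools(current_names, reviewed=REVIEWED):
    """Hypothetical helper: report names added or removed since the review."""
    current = set(current_names)
    return {
        "added": sorted(current - reviewed),    # offered now, never reviewed
        "removed": sorted(reviewed - current),  # reviewed, no longer offered
    }


# "example_new_tool" is a made-up name standing in for a newly added tool.
changes = diff_tools(["get_task", "get_tasks", "update_task", "example_new_tool"])
print(changes)
# {'added': ['example_new_tool'], 'removed': ['search_objects']}
```

A name comparison like this catches only added or removed tools; a tool that keeps its name but changes its behavior would pass unnoticed.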

Other plugins

Atlassian

Auto-connect

Search, read, and update Jira, Confluence, Bitbucket, Loom, and other Atlassian apps with your existing Atlassian permissions.

By Atlassian

HubSpot

Auto-connect

CRM context for every answer, insight, and action

By HubSpot

Linear

Auto-connect

Manage issues, projects & team workflows in Linear

By Linear (Linear Orbit, Inc.)

ClickUp

Auto-connect

Project management & collaboration for teams & agents

By ClickUp

monday.com

Auto-connect

monday.com project management & CRM for projects, tasks, portfolios, boards, workflows, milestones, dependencies, forms, dashboards, cross-project portfolio status, and critical paths.

By monday.com

Wispr Flow

Auto-connect

Your meetings, notes, and tasks from Wispr Flow, now available to Claude as native context.

By Wispr Flow
