Ashby

Search, analyze, and act on your recruiting data

Connect Ashby to Claude for instant access to your applicant tracking system (ATS) data, including your pipeline, candidate profiles, open roles, and applications. Ask questions, dig into hiring data, and take action by adding notes, moving applications between stages, or sending emails directly from the conversation. Ashby connects Claude to your live recruiting data through secure, user-level OAuth. Every request and action respects your existing permissions, and your data stays protected.

Tools

  • describe_object_fields
  • filter_records
  • search_records_by_name
  • get_record_details
  • get_candidate
  • get_interview_plan
  • get_interview_details
  • get_job_pipeline
  • get_pending_tasks
  • get_submitted_feedback
  • get_upcoming_interviews
  • search_product_docs
  • add_note_to_candidate
  • change_application_stage
  • consider_candidate_for_job
  • create_candidate

Only use plugins from developers you trust. Anthropic does not control which tools developers make available and cannot verify that they will work as intended or that they won’t change.

Other plugins

Gmail

Draft replies, summarize threads, & search your inbox

By Google

Microsoft 365

Access SharePoint, OneDrive, Outlook, and Teams directly in Claude

By Anthropic

Slack

Auto-connect

Send messages, create canvases, and fetch Slack data

By Slack

Notion

Auto-connect

Connect your Notion workspace to search, update, and power workflows across tools

By Notion

Granola

Auto-connect

The AI notepad for meetings, now in Claude. Ask about your notes, transcripts, and meeting context.

By Granola

ClickUp

Auto-connect

Project management & collaboration for teams & agents

By ClickUp
