Ask Analytics

Search Rystad Energy's analytics library and bring the latest research, insights and data commentary into Claude.

Ask Analytics connects Claude to Rystad Energy's analytics library: research reports, market insights, data commentary and forecasts across oil and gas, power and renewables, supply chain, energy transition and macro. Ask a question in plain language and Claude finds the most relevant Rystad documents, with dates and references, so answers are grounded in Rystad analysis rather than general web content.

What it does:

  • Finds relevant documents by query, with optional date filters, and returns their key content and metadata
  • Reports when the library was last synced, so you know how current the material is
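The sync date matters most when a date filter runs up to the present. A minimal sketch of that check; the helper coverage_gap_days and the dates are hypothetical and are not part of the connector:

```python
from datetime import date
from typing import Optional


def coverage_gap_days(last_sync: date, range_end: Optional[date], today: date) -> int:
    """Hypothetical helper: days of the requested range that fall after the last sync."""
    # An open-ended or future end date is capped at today.
    effective_end = min(range_end or today, today)
    # A range that ends on or before the sync date has no gap.
    return max((effective_end - last_sync).days, 0)


# Illustrative dates only: a "this year" filter checked four days after a sync.
gap = coverage_gap_days(date(2026, 3, 10), date(2026, 12, 31), date(2026, 3, 14))
print(gap)  # 4
```

A gap above zero means the most recent days of the range fall after the library's last sync.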

Access: you need an active Rystad Energy subscription with the Ask Analytics entitlement, and you sign in with your existing Rystad credentials. The connector is read-only and never modifies data in your Rystad account.

Typical questions:

  • "What has Rystad published on floating offshore wind costs this year?"
  • "Summarize Rystad's view on Brent price drivers for 2027 with sources"
  • "Which recent reports cover LNG supply in Asia?"

Tools

  • get_latest_sync_date
  • get_relevant_documents

Only use plugins from developers you trust. Anthropic does not control which tools developers make available and cannot verify that they will work as intended or that they won’t change.
