Ask Vazen

Conversational analytics on your Vazen retail data, covering shelf, sales and shoppers.

What’s included

  • Vazen: Connects to mcp.vazen.com

  • present-retail-data: Sets how to present retail figures. Covers money, percentages, shares and counts, chart colours and layout, and naming the source. Use whenever an answer reports sales, space, share or shopper figures…

Notion

Auto-connect

Connect your Notion workspace to search, update, and power workflows across tools

Supabase

Auto-connect

Manage databases, authentication, and storage

Shopify

Build, manage, and analyze your Shopify store

HubSpot

Auto-connect

CRM context for every answer, insight, and action

Cloudflare

Build websites and applications, and manage your Cloudflare account

Small Business

Pre-built small business workflows to help you run and grow your business. Supports most of the tools you already use. You approve every step that touches money or customers. Install it, then ask Claude to help you get onboarded.
