ASOSpy

App Store and Google Play market intelligence for Claude: find apps and look up installs, revenue estimates, top charts, keyword research, user reviews, and ad data through the ASOSpy MCP server. Includes six research skills.

Other plugins

Frontend Design

Frontend design skill for UI/UX implementation.

Superpowers

Core skills library for Claude Code: TDD, debugging, collaboration patterns, and proven techniques.

Code Review

Automated code review for pull requests, using multiple specialized agents with confidence-based scoring.
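
One way confidence-based scoring could work is sketched here: findings from several agents are merged, and only the high-confidence ones are reported. This is a minimal sketch, not the plugin's implementation. The 0 to 100 scale and the default threshold of 80 match the plugin's documentation. The Finding type, the filter_findings function, and the sample findings are all hypothetical.

```python
from dataclasses import dataclass


@dataclass(frozen=True)
class Finding:
    """Hypothetical record of one issue raised by one review agent."""
    agent: str
    line: int
    message: str
    confidence: int  # scale: 0 to 100


def filter_findings(findings, threshold=80):
    """Hypothetical merge step; 80 is the plugin's default threshold."""
    best = {}
    for f in findings:
        # Treat the same message on the same line as one issue,
        # keeping the copy with the highest confidence.
        key = (f.line, f.message)
        if key not in best or f.confidence > best[key].confidence:
            best[key] = f
    # Drop low-confidence issues and list the most confident first.
    kept = [f for f in best.values() if f.confidence >= threshold]
    return sorted(kept, key=lambda f: f.confidence, reverse=True)


# Made-up findings, for illustration only.
sample = [
    Finding("bugs", 12, "possible None dereference", 90),
    Finding("style", 12, "possible None dereference", 70),
    Finding("style", 40, "rename variable", 45),
]
report = filter_findings(sample)
for f in report:
    print(f.line, f.message, f.confidence)
```

A higher threshold reports fewer issues, trading some missed problems for less noise.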

Context7

Upstash Context7 MCP server for up-to-date documentation lookup. Connects to Context7's hosted remote MCP server (https://mcp.context7.com/mcp) to pull version-specific documentation and code examples directly from source repositories into your LLM context. No local Node.js or npx is required. Authenticate with Context7 when prompted.
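
Because the server is hosted, a client entry needs a URL rather than a local command to launch. This minimal sketch builds such an entry as JSON. Only the URL comes from the listing; the "mcpServers", "type", and "url" keys, the "http" value, the "context7" entry name, and the remote_server_config helper are assumptions, so check them against your MCP client's documentation.

```python
import json


def remote_server_config(name, url):
    """Hypothetical helper: describe one remote MCP server.

    The key names and the "http" value are assumptions about the client's
    config format.
    """
    # No local command or arguments: the server runs remotely.
    return {"mcpServers": {name: {"type": "http", "url": url}}}


# "context7" is an assumed entry name; the URL is the hosted endpoint.
config = remote_server_config("context7", "https://mcp.context7.com/mcp")
print(json.dumps(config, indent=2))
```

The sketch stores no credentials, on the assumption that authentication happens at the prompt.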

Code Simplifier

Agent that simplifies and refines code for clarity, consistency, and maintainability while preserving functionality.
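
As a rough illustration of simplifying code while preserving functionality, this sketch shows a nested function, a flatter equivalent, and a check that both agree on every combination of boolean inputs. Both functions are hypothetical and are not output from the agent.

```python
from itertools import product


def can_edit_before(active, is_admin, is_owner):
    """Hypothetical original: nested branches."""
    if active:
        if is_admin:
            return True
        else:
            if is_owner:
                return True
            else:
                return False
    else:
        return False


def can_edit_after(active, is_admin, is_owner):
    """Hypothetical simplified version: one boolean expression."""
    return active and (is_admin or is_owner)


# Compare both versions on all eight combinations of boolean inputs.
same_behavior = all(
    can_edit_before(*args) == can_edit_after(*args)
    for args in product([False, True], repeat=3)
)
print(same_behavior)
```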

Playwright

Browser automation and end-to-end testing MCP server by Microsoft. Enables Claude to interact with web pages, take screenshots, fill forms, click elements, and run automated browser tests.