Assemble Pro
Anthropic verified
Construction takeoff and estimating: measure PDF drawings, price jobs from your library, and build and send estimates in Assemble.
- Made by Assemble Pro
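
The arithmetic behind a takeoff-and-estimate workflow (measure a drawing, then price it from a library) can be sketched roughly as below. This is a minimal illustration, not Assemble's implementation or API: the function names, the price library and its values, the 1:100 scale, and the metric units are all hypothetical.

```python
from decimal import Decimal

# Hypothetical price library: item name -> price per metre (made-up values).
PRICE_LIBRARY = {
    "partition": Decimal("42.50"),
    "skirting": Decimal("8.00"),
}


def to_real_metres(drawing_mm: Decimal, scale: int) -> Decimal:
    """Convert a length measured on a 1:scale drawing (mm) to real metres."""
    return drawing_mm * scale / 1000


def estimate(takeoff, scale, library):
    """Hypothetical helper: price each measured item, return (lines, total)."""
    lines = []
    for item, drawing_mm in takeoff:
        metres = to_real_metres(drawing_mm, scale)
        lines.append((item, metres, metres * library[item]))
    total = sum((cost for _, _, cost in lines), Decimal("0"))
    return lines, total


# Hypothetical measurements taken from a drawing at an assumed 1:100 scale.
takeoff = [("partition", Decimal("120")), ("skirting", Decimal("250"))]
lines, total = estimate(takeoff, 100, PRICE_LIBRARY)
print(f"Total: {total:.2f}")  # prints "Total: 710.00"
```

The sketch uses Decimal rather than float so that currency amounts do not pick up binary rounding error.
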
Other plugins
Frontend Design
Anthropic verified
Frontend design skill for UI/UX implementation.
Superpowers
Anthropic verified
Core skills library for Claude Code: TDD, debugging, collaboration patterns, and proven techniques.
Code Review
Anthropic verified
Automated code review for pull requests using multiple specialized agents with confidence-based scoring.
Context7
Anthropic verified
Upstash Context7 MCP server for up-to-date documentation lookup. Connects to Context7's hosted remote MCP server (https://mcp.context7.com/mcp) to pull version-specific documentation and code examples directly from source repositories into your LLM context. No local Node.js or npx is required. Authenticate with Context7 when prompted.
Code Simplifier
Anthropic verified
Agent that simplifies and refines code for clarity, consistency, and maintainability while preserving functionality.
Playwright
Anthropic verified
Browser automation and end-to-end testing MCP server by Microsoft. Enables Claude to interact with web pages, take screenshots, fill forms, click elements, and perform automated browser testing workflows.
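
The Context7 and Playwright entries are both MCP servers, and a side-by-side client configuration may help show why a hosted server needs no local Node.js or npx. This is a minimal sketch, not the configuration these plugins ship with. Only the Context7 URL comes from this listing; the "mcpServers" layout, the "type", "url", "command", and "args" keys, the server names, and the "@playwright/mcp@latest" package are assumptions to check against your client's documentation.

```python
import json

# Assumed layout: an "mcpServers" object keyed by a name you choose.
config = {
    "mcpServers": {
        # Remote server: the client only needs a URL, so nothing runs locally.
        "context7": {
            "type": "http",  # assumed key and value
            "url": "https://mcp.context7.com/mcp",
        },
        # Local server: the client launches a process, here through npx.
        "playwright": {
            "command": "npx",
            "args": ["@playwright/mcp@latest"],  # assumed package name
        },
    }
}


def needs_local_process(server: dict) -> bool:
    """Hypothetical helper: True if the entry names a command to launch."""
    return "command" in server


# Serialize the configuration as JSON, ready to save to a config file.
rendered = json.dumps(config, indent=2)
print(rendered)
```

No credentials appear in the Context7 entry, since the listing says authentication happens when prompted.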