Astravue App

Manage projects, tasks, and team workload in one place

Access your Astravue workspace directly from Claude to search, create, and update tasks, projects, and spaces. Track overdue work, review blockers and dependencies, log time, manage checklists and comments, and get a live view of team workload without leaving the conversation.

Every request runs with your own Astravue permissions, so Claude sees exactly what you see and nothing more. Write actions are explicit and scoped to the work items you name.

Interactive task and project views open inline for review before you act.

The app works alongside the workflows your team already uses, complementing your Astravue workspace with tools for tasks, subtasks, dependencies, custom fields, statuses, tags, time tracking, saved filters, and workspace members.

Tools

  • astravue_add_dependency
  • astravue_add_project_member
  • astravue_add_tag_to_task
  • astravue_add_task_comment
  • astravue_bulk_create_tags
  • astravue_bulk_create_tasks
  • astravue_bulk_delete_tasks
  • astravue_bulk_update_tasks
  • astravue_create_checklist_item
  • astravue_create_custom_field
  • astravue_create_custom_field_option
  • astravue_create_filter
  • astravue_create_personal_task
  • astravue_create_project
  • astravue_create_space
  • astravue_create_subtask
  • astravue_create_tag
  • astravue_create_task
  • astravue_create_task_status
  • astravue_delete_attachment
  • astravue_delete_checklist_item
  • astravue_delete_custom_field
  • astravue_delete_custom_field_option
  • astravue_delete_filter
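
The listed names appear to follow one pattern: the astravue_ prefix, an optional bulk_ marker, an action, then a target. A minimal sketch that splits a name along those lines, assuming the pattern holds; ToolName, parse_tool_name, needs_extra_review, and the review rule itself are hypothetical and not part of the app.

```python
from typing import NamedTuple

PREFIX = "astravue_"
BULK = "bulk_"


class ToolName(NamedTuple):  # Hypothetical helper type.
    action: str
    target: str
    bulk: bool


def parse_tool_name(name):
    """Split a name, assuming the form astravue_[bulk_]<action>_<target>."""
    if not name.startswith(PREFIX):
        raise ValueError(f"unexpected tool name: {name}")
    rest = name[len(PREFIX):]
    bulk = rest.startswith(BULK)
    if bulk:
        rest = rest[len(BULK):]
    # The first word is the action; everything after it is the target.
    action, _, target = rest.partition("_")
    return ToolName(action, target, bulk)


def needs_extra_review(name):
    """Assumed rule of thumb: flag deletes and any bulk change."""
    tool = parse_tool_name(name)
    return tool.action == "delete" or tool.bulk


sample = [
    "astravue_create_task",
    "astravue_bulk_update_tasks",
    "astravue_delete_filter",
]
flagged = [name for name in sample if needs_extra_review(name)]
```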

Only use plugins from developers you trust. Anthropic does not control which tools developers make available and cannot verify that they will work as intended or that they won’t change.

Other plugins

Atlassian

Auto-connect

Search, read and update Jira, Confluence, Bitbucket, Loom and other Atlassian apps with your existing Atlassian permissions.

By Atlassian

HubSpot

Auto-connect

CRM context for every answer, insight, and action

By HubSpot

Linear

Auto-connect

Manage issues, projects & team workflows in Linear

By Linear (Linear Orbit, Inc.)

Asana

Auto-connect

Connect to Asana to coordinate tasks, projects, and goals

By Asana

ClickUp

Auto-connect

Project management & collaboration for teams & agents

By ClickUp

monday.com

Auto-connect

monday.com project management & CRM for projects, tasks, portfolios, boards, workflows, milestones, dependencies, forms, dashboards, cross-project portfolio status, and critical paths.

By monday.com
