Astronomer Data Agents

Apache Airflow/Astronomer: author DAGs, debug failures, trace lineage, profile tables, migrate 2→3, manage deployments

A data engineering toolkit for Apache Airflow and Astronomer. This plugin equips Claude with 22+ specialized skills spanning the full data pipeline lifecycle: authoring DAGs that follow best practices, debugging pipeline failures, tracing data lineage, profiling warehouse tables, and managing local and cloud deployments. It includes an Airflow MCP server with full REST API integration for managing and triggering DAGs, reading task logs, and monitoring system health.
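
To show roughly how those operations map onto HTTP calls, here is a minimal sketch that builds (but does not send) the corresponding requests. It assumes an Airflow 3 API server at localhost:8080, the /api/v2 endpoint paths, and bearer-token authentication; check the paths against your Airflow version. The helper names are hypothetical, and this is not the MCP server's actual code.

```python
import json
import urllib.request
from urllib.parse import quote

# Assumption: a local Airflow 3 API server exposing the v2 REST API.
BASE_URL = "http://localhost:8080/api/v2"


def build_request(method, path, token, body=None):
    """Hypothetical helper: build an authenticated JSON request without sending it."""
    data = None if body is None else json.dumps(body).encode("utf-8")
    headers = {"Authorization": f"Bearer {token}", "Content-Type": "application/json"}
    return urllib.request.Request(BASE_URL + path, data=data, headers=headers, method=method)


def list_dags(token):
    return build_request("GET", "/dags", token)


def trigger_run(token, dag_id, conf=None):
    # Assumption: a null logical_date requests a run with no logical date.
    body = {"logical_date": None, "conf": conf or {}}
    return build_request("POST", f"/dags/{quote(dag_id, safe='')}/dagRuns", token, body)


def task_log(token, dag_id, run_id, task_id, try_number):
    # Run IDs often contain ":" and "+", so each path segment is percent-encoded.
    dag, run, task = (quote(part, safe="") for part in (dag_id, run_id, task_id))
    path = f"/dags/{dag}/dagRuns/{run}/taskInstances/{task}/logs/{try_number}"
    return build_request("GET", path, token)


def health(token):
    return build_request("GET", "/monitor/health", token)


# "TOKEN" is a placeholder credential.
request = trigger_run("TOKEN", "etl_pipeline")
print(request.get_method(), request.full_url)
```

Against a live server, passing one of these requests to urllib.request.urlopen would send it.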

Key capabilities include a structured DAG authoring workflow with validation checkpoints, failure diagnosis with root cause analysis, upstream and downstream data lineage tracing (down to the column level), table profiling with data quality scoring, and a guided Airflow 2-to-3 migration path driven by automated Ruff lint rules. The plugin also integrates with dbt via Cosmos for analytics engineering workflows and supports 25+ warehouse backends, including Snowflake, BigQuery, and PostgreSQL.
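
Upstream and downstream lineage tracing can be pictured as walking a directed graph of columns in one direction or the other. The following is a minimal sketch using breadth-first search; the edge list, column names, and trace function are hypothetical, and the plugin may derive and traverse lineage differently.

```python
from collections import defaultdict, deque

# Hypothetical column-level lineage: (source column, derived column).
EDGES = [
    ("raw_orders.id", "stg_orders.order_id"),
    ("raw_orders.amount", "stg_orders.amount"),
    ("stg_orders.order_id", "orders_fact.order_id"),
    ("stg_orders.amount", "orders_fact.revenue"),
    ("fx_rates.rate", "orders_fact.revenue"),
]


def trace(edges, start, upstream):
    """Hypothetical helper: return every column reachable from start, sorted."""
    neighbors = defaultdict(list)
    for source, target in edges:
        # Upstream tracing follows each edge backwards, from target to source.
        if upstream:
            neighbors[target].append(source)
        else:
            neighbors[source].append(target)

    seen = {start}
    queue = deque([start])
    while queue:
        for column in neighbors[queue.popleft()]:
            if column not in seen:  # Visit each column once, even with shared ancestors.
                seen.add(column)
                queue.append(column)
    return sorted(seen - {start})


print(trace(EDGES, "orders_fact.revenue", upstream=True))
# ['fx_rates.rate', 'raw_orders.amount', 'stg_orders.amount']
print(trace(EDGES, "raw_orders.id", upstream=False))
# ['orders_fact.order_id', 'stg_orders.order_id']
```

The upstream direction answers where a value comes from; the downstream direction answers what could break if a source column changes.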

The plugin also provides the af CLI for working with Airflow from the terminal, so you can list DAGs, trigger runs, inspect task logs, and check environment health without leaving your coding session.

How to use: Skills are invoked automatically based on your prompts, or you can trigger them directly. Try prompts like:

  • "Write a DAG that loads CSV files from S3 into Snowflake on a daily schedule"
  • "Debug why my etl_pipeline DAG failed last night"
  • "Trace where the orders_fact table gets its data from"
  • "Profile the customers table and check data quality"
  • "Migrate my Airflow 2 DAGs to Airflow 3"
  • "Set up a new Astro project and deploy it locally"
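
As a rough illustration of what the profiling prompt asks for, here is a minimal sketch that counts nulls and distinct values per column and reduces them to a single completeness score. It uses an in-memory SQLite database as a stand-in for a warehouse; the customers columns, sample rows, helper names, and scoring formula are all assumptions, not the plugin's own scoring method.

```python
import sqlite3


def quote_identifier(name):
    """Quote a SQL identifier, escaping embedded double quotes."""
    return '"' + name.replace('"', '""') + '"'


def profile_table(conn, table):
    """Hypothetical helper: row count, per-column stats, and a completeness score."""
    quoted_table = quote_identifier(table)
    # PRAGMA table_info returns one row per column; index 1 is the column name.
    columns = [row[1] for row in conn.execute(f"PRAGMA table_info({quoted_table})")]
    (rows,) = conn.execute(f"SELECT COUNT(*) FROM {quoted_table}").fetchone()

    stats = {}
    for column in columns:
        quoted = quote_identifier(column)
        # COUNT(column) skips NULLs, so the gap to COUNT(*) is the null count.
        non_null, distinct = conn.execute(
            f"SELECT COUNT({quoted}), COUNT(DISTINCT {quoted}) FROM {quoted_table}"
        ).fetchone()
        stats[column] = {"nulls": rows - non_null, "distinct": distinct}

    # Assumed score: the fraction of all cells that are not NULL.
    cells = rows * len(columns)
    nulls = sum(s["nulls"] for s in stats.values())
    score = 1 - nulls / cells if cells else 1.0
    return {"rows": rows, "columns": stats, "completeness": score}


# Hypothetical sample data.
conn = sqlite3.connect(":memory:")
conn.execute("CREATE TABLE customers (id INTEGER, email TEXT, country TEXT)")
conn.executemany(
    "INSERT INTO customers VALUES (?, ?, ?)",
    [
        (1, "a@example.com", "US"),
        (2, None, "US"),
        (3, "c@example.com", "DE"),
        (4, "d@example.com", None),
    ],
)

report = profile_table(conn, "customers")
print(round(report["completeness"], 2))  # 0.83 (10 of 12 cells are populated)
```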

Other plugins

Frontend Design

Frontend design skill for UI/UX implementation

Superpowers

Core skills library for Claude Code: TDD, debugging, collaboration patterns, and proven techniques

Code Review

Automated code review for pull requests using multiple specialized agents with confidence-based scoring

Context7

Upstash Context7 MCP server for up-to-date documentation lookup. Connects to Context7's hosted remote MCP server (https://mcp.context7.com/mcp) to pull version-specific documentation and code examples directly from source repositories into your LLM context. No local Node.js or npx is required. Authenticate with Context7 when prompted.

Code Simplifier

Agent that simplifies and refines code for clarity, consistency, and maintainability while preserving functionality

Playwright

Microsoft's MCP server for browser automation and end-to-end testing. Enables Claude to interact with web pages, take screenshots, fill forms, click elements, and run automated browser tests.