athenahealth (beta)

Your athenahealth records, securely connected to Claude

Link Claude to your athenahealth medical record with the athenaPatient MCP connector to better understand your health information. Ask Claude to explain a lab result, review what happened at a recent visit, or chart lab values or vitals such as blood pressure and heart rate. Claude helps you understand your existing records; it doesn't diagnose conditions or make clinical decisions, and it always points you back to your care team for medical advice. You decide what information Claude can access, and you can update or revoke that permission at any time.

Tools

  • get_patient_allergies_and_intolerances
  • get_patient_care_plan
  • get_patient_current_health_conditions
  • get_patient_current_medications
  • get_patient_diagnostic_reports
  • get_patient_encounter_notes
  • get_patient_encounters
  • get_patient_goals
  • get_patient_info
  • get_patient_lab_results
  • get_patient_procedures
  • get_patient_vaccinations
  • get_patient_vitals_observations
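
As a rough illustration of how an MCP client invokes one of these tools, here is a minimal sketch that builds the JSON-RPC 2.0 "tools/call" message defined by the Model Context Protocol. The tool names come from the list above. The helper build_tool_call is hypothetical, the caller supplies the arguments object (this listing does not give the tools' input schemas), and transport and authentication are left out.

```python
import json

# Tool names copied from the connector's listing.
TOOLS = {
    "get_patient_allergies_and_intolerances",
    "get_patient_care_plan",
    "get_patient_current_health_conditions",
    "get_patient_current_medications",
    "get_patient_diagnostic_reports",
    "get_patient_encounter_notes",
    "get_patient_encounters",
    "get_patient_goals",
    "get_patient_info",
    "get_patient_lab_results",
    "get_patient_procedures",
    "get_patient_vaccinations",
    "get_patient_vitals_observations",
}


def build_tool_call(request_id, name, arguments):
    """Hypothetical helper: serialize an MCP tools/call request as JSON."""
    if name not in TOOLS:
        # Reject names the connector does not list.
        raise ValueError(f"unknown tool: {name}")
    message = {
        "jsonrpc": "2.0",
        "id": request_id,
        "method": "tools/call",
        "params": {"name": name, "arguments": arguments},
    }
    return json.dumps(message)
```

In practice, a client would first send a "tools/list" request and read each tool's input schema from the response rather than hard-coding names and arguments.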

Only use plugins from developers you trust. Anthropic does not control which tools developers make available and cannot verify that they will work as intended or that they won’t change.

Other plugins

Strava

Analyze, summarize, and explore your Strava data

athletedata

Connect Garmin, WHOOP, Oura, Apple Health, and 40+ apps so Claude can analyze your training, sleep, and HRV and send workouts straight to your watch.

Hevy

Hevy is a mobile app for tracking gym workouts. Analyze your workouts, build programs, and save them to Hevy.

Flexpa

All your health records, from your doctor's office to your health insurance, in one place

Demographic and Health Surveys

Data from The Demographic and Health Surveys Program

Zocdoc

Find in-network doctors, see ratings from real patients, and book instantly
