AthenaHQ

Analyze and improve your brand's AI visibility with metrics, sources, competitor benchmarks, and content workflows in Claude.

AthenaHQ is a Generative Engine Optimization (GEO) and Answer Engine Optimization (AEO) platform for measuring and improving how brands appear across AI answer engines. Authorized users can analyze visibility and manage their AthenaHQ workspace from Claude.

Key capabilities:

• Analytics: share of voice, mention rate, citation rate, average position, trends, prompts, sources, attributes, and competitor benchmarks

• Workspace management: create and manage prompts, topics, locations, tags, saved views, brand facts, content pillars, and tracked URLs

• Content workflows: create, revise, approve, publish, move, restore, and delete briefs, drafts, and content

• Account context: accessible websites, date ranges, authorized user lookups, and credit usage

Access is limited to the organization and websites available to the authenticated AthenaHQ account. In Claude-authenticated sessions, returned results exclude Claude-sourced answer text, along with the prompt, source, and finding records derived from those answers. Results from other supported engines remain available. Authentication uses AthenaHQ OAuth or an API key.
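
The two access rules combine: results are scoped to the account's websites, and in a Claude-authenticated session both Claude-sourced answers and the records derived from them are dropped. The sketch below illustrates that logic only. It assumes each derived record points back to its answer by ID; the types, field names, engine labels, and `visible_results` function are hypothetical and do not reflect AthenaHQ's actual implementation.

```python
from dataclasses import dataclass


@dataclass(frozen=True)
class EngineAnswer:
    """Hypothetical answer record; field names are assumptions."""
    id: int
    website: str
    engine: str  # assumed label, e.g. "claude" or "other_engine"


@dataclass(frozen=True)
class DerivedRecord:
    """Hypothetical prompt, source, or finding tied to one answer."""
    kind: str
    answer_id: int


def visible_results(answers, records, allowed_websites, claude_session):
    """Return the answers and derived records this session may see."""
    kept = [
        a for a in answers
        # Rule 1: only websites available to the authenticated account.
        if a.website in allowed_websites
        # Rule 2: no Claude-sourced answers in a Claude-authenticated session.
        and not (claude_session and a.engine == "claude")
    ]
    kept_ids = {a.id for a in kept}
    # A derived record is visible only if its parent answer is visible.
    return kept, [r for r in records if r.answer_id in kept_ids]


# Made-up sample data for illustration only.
answers = [
    EngineAnswer(1, "acme.example", "claude"),
    EngineAnswer(2, "acme.example", "other_engine"),
    EngineAnswer(3, "globex.example", "other_engine"),
]
records = [
    DerivedRecord("source", 1),
    DerivedRecord("finding", 2),
    DerivedRecord("prompt", 3),
]

kept_answers, kept_records = visible_results(
    answers, records, {"acme.example"}, claude_session=True
)
print([a.id for a in kept_answers])    # [2]
print([r.kind for r in kept_records])  # ['finding']
```

Filtering derived records through their parent answer keeps the rules in one place: whatever hides an answer also hides the records derived from it.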

Tools

  • add_brand_facts
  • approve_brief
  • create_content
  • create_location
  • create_pillar
  • create_prompts
  • create_saved_view
  • create_topic
  • delete_brand_facts
  • delete_content
  • delete_location
  • delete_pillars
  • delete_prompt
  • delete_topic
  • edit_content
  • get_ai_search_value
  • get_attribute_metrics
  • get_attribute_time_series
  • get_attributes
  • get_brand_facts
  • get_citation_rate_cumulative
  • get_citation_rate_time_series
  • get_competitor_attribute_metrics
  • get_competitors

Only use plugins from developers you trust. Anthropic does not control which tools developers make available and cannot verify that they will work as intended or that they won’t change.
