athletedata

Connect Garmin, WHOOP, Oura, Apple Health and 40+ other apps so Claude can analyse your training, sleep and heart rate variability (HRV), then send workouts straight to your watch.

Your AI fitness coach inside Claude, built for runners, cyclists, triathletes, and HYROX and strength athletes. athletedata connects Garmin, WHOOP, Oura, COROS, Polar, Suunto, Apple Health, Withings, Hevy, intervals.icu, TrainingPeaks, Wahoo, Zwift, MyFitnessPal and 30+ more apps, giving Claude one place to read your training data and act on it.

Ask about your training in plain language and Claude answers from your own numbers. It can report your training load, fitness, fatigue and form and how each is trending, and break down every workout in detail: laps, heart rate, power and pace, zones, personal records, functional threshold power (FTP), VO2max, and power or pace curves. It also compares your sleep, HRV, resting heart rate and readiness against your own baseline, shows how your training time splits between easy and hard efforts, and assesses whether your marathon, half or Ironman goal is realistic in the time you have.
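
To give a feel for what fitness, fatigue and form can mean as numbers, here is a minimal sketch of one common approach: two exponentially weighted averages of daily training load, with form as the gap between them. This listing does not say how athletedata computes these values, so the model, the 42-day and 7-day time constants, and the names DayState and load_trend are all assumptions for illustration.

```python
from dataclasses import dataclass

# Assumption: conventional time constants, not values confirmed for athletedata.
FITNESS_DAYS = 42
FATIGUE_DAYS = 7


@dataclass(frozen=True)
class DayState:
    """Hypothetical record of one day's modelled values."""
    fitness: float
    fatigue: float
    form: float


def load_trend(daily_loads, fitness=0.0, fatigue=0.0):
    """Hypothetical helper: return one DayState per daily load score."""
    trend = []
    for load in daily_loads:
        # Form is taken going into the day, before today's load is applied.
        form = fitness - fatigue
        # Each average moves toward today's load by 1 / time constant.
        fitness += (load - fitness) / FITNESS_DAYS
        fatigue += (load - fatigue) / FATIGUE_DAYS
        trend.append(DayState(fitness, fatigue, form))
    return trend


if __name__ == "__main__":
    # Made-up week of load scores, starting from a steady level of 50.
    week = [60, 90, 0, 110, 40, 150, 0]
    for day, state in enumerate(load_trend(week, 50.0, 50.0), start=1):
        print(f"day {day}: fitness {state.fitness:.1f}, "
              f"fatigue {state.fatigue:.1f}, form {state.form:.1f}")
```

Because fatigue reacts faster than fitness in this model, a hard block pushes form negative and a few easy days bring it back up.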

Claude can also put the plan into action. Ask for a single session or a full training plan and it builds structured workouts in your own zones, then sends them straight to your Garmin, COROS, Suunto or Apple Watch, ready to start with one tap. It can also schedule and move workouts in intervals.icu and TrainingPeaks, create strength routines and log workouts in Hevy, log meals, and add training to your Google Calendar.
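
A structured workout "in your own zones" can be pictured as a template of relative targets scaled to a personal threshold. The sketch below assumes a cycling session with targets written as percentages of FTP. The Step type, the interval_session and to_watts helpers, the percentages and the 250 W example are hypothetical, and this is not athletedata's workout format or any watch's API.

```python
from dataclasses import dataclass


@dataclass(frozen=True)
class Step:
    """Hypothetical workout step with a target range in percent of FTP."""
    name: str
    seconds: int
    low_pct: int
    high_pct: int


def interval_session(repeats):
    """Hypothetical template: warm-up, work/recovery pairs, cool-down."""
    # Assumption: illustrative durations and intensities, not coaching advice.
    steps = [Step("warm-up", 600, 56, 72)]
    for _ in range(repeats):
        steps.append(Step("work", 180, 106, 120))
        steps.append(Step("recovery", 180, 50, 60))
    steps.append(Step("cool-down", 600, 50, 60))
    return steps


def to_watts(steps, ftp):
    """Scale each step's percent range to whole watts for one athlete."""
    return [
        (s.name, s.seconds,
         round(ftp * s.low_pct / 100), round(ftp * s.high_pct / 100))
        for s in steps
    ]


if __name__ == "__main__":
    # Assumption: an example athlete with an FTP of 250 W.
    for name, seconds, low, high in to_watts(interval_session(4), ftp=250):
        print(f"{name}: {seconds // 60} min at {low}-{high} W")
```

Keeping the template in percentages means the same session rescales automatically when FTP changes.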

Tools

  • analyze_dose_response
  • analyze_pattern
  • apple_calendar_get_events
  • apple_health_get_body_composition
  • apple_health_get_hrv
  • apple_health_get_resting_hr
  • apple_health_get_run_stream
  • apple_health_get_sleep
  • apple_health_get_vo2max
  • apple_health_get_workouts
  • athletedata_subscription_status
  • coaching_note_create
  • coaching_note_delete
  • coaching_note_get
  • concept2_get_result
  • concept2_get_results
  • concept2_get_strokes
  • delete_workout_from_watch
  • eight_sleep_get_sleep
  • food_log_delete
  • food_log_entry
  • food_log_get
  • food_log_update
  • garmin_get_activities

Only use plugins from developers you trust. Anthropic does not control which tools developers make available and cannot verify that they will work as intended or that they won’t change.
