Atlan

Atlan data catalog plugin for Claude Code. Search, explore, govern, and manage your data assets through natural language. The plugin is powered by the Atlan MCP server, which provides semantic search, lineage traversal, glossary management, data quality rules, and more.

  • Installs: 1,978

Connect Claude Code to your Atlan data catalog and interact with your entire data estate through natural language. This plugin provides 15 MCP tools (12 enabled by default, 3 behind feature flags) for discovering, exploring, governing, and managing data assets. All of them are powered by the Atlan MCP server, which authenticates with OAuth 2.1 and requires no API keys.
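
To see how a login can work without a long-lived API key, here is a minimal sketch of PKCE, the mechanism OAuth 2.1 specifies for the authorization code flow. It is a generic illustration, not Atlan's or Claude Code's implementation; the endpoint, client ID, redirect URI, and helper names are all hypothetical.

```python
import base64
import hashlib
import secrets
from urllib.parse import urlencode


def s256_challenge(verifier: str) -> str:
    """Return base64url(SHA-256(verifier)) without padding (PKCE method S256)."""
    digest = hashlib.sha256(verifier.encode("ascii")).digest()
    return base64.urlsafe_b64encode(digest).rstrip(b"=").decode("ascii")


def build_login_url(endpoint: str, client_id: str, redirect_uri: str):
    """Hypothetical helper: build the browser URL plus the values kept locally."""
    verifier = secrets.token_urlsafe(32)  # one-time secret, 43 URL-safe characters
    state = secrets.token_urlsafe(16)     # compared on redirect to reject forged callbacks
    query = urlencode({
        "response_type": "code",
        "client_id": client_id,
        "redirect_uri": redirect_uri,
        "state": state,
        "code_challenge": s256_challenge(verifier),  # only the hash goes in the URL
        "code_challenge_method": "S256",
    })
    return f"{endpoint}?{query}", verifier, state


# Assumption: placeholder values, not real Atlan endpoints or credentials.
url, verifier, state = build_login_url(
    "https://auth.example.com/authorize",
    "example-client",
    "http://127.0.0.1:8765/callback",
)
print(url)
```

The client later sends the verifier together with the authorization code to obtain a token, so an intercepted code is useless on its own and no static key has to be stored.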

Core capabilities include semantic search across your data catalog; upstream and downstream lineage traversal; asset metadata updates; glossary management (glossaries, terms, and categories); data mesh operations (domains and data products); and creating, scheduling, and managing data quality rules. Three additional tools, for structured asset search, DSL-based querying, and SQL execution, are available through tenant feature flags.
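
Lineage traversal can be pictured as a walk over a directed graph of assets. The following is a minimal sketch, assuming lineage is stored as (source, target) edges and walked breadth-first; the edges, the sample asset names, and the lineage function are hypothetical and do not reflect how the Atlan MCP server implements it.

```python
from collections import defaultdict, deque

# Hypothetical lineage edges: data flows from source to target.
EDGES = [
    ("raw_orders", "stg_orders"),
    ("stg_orders", "orders_fact"),
    ("customers_dim", "orders_fact"),
    ("orders_fact", "revenue_dashboard"),
]


def lineage(edges, asset, direction):
    """Hypothetical helper: list reachable assets, nearest first."""
    if direction not in ("upstream", "downstream"):
        raise ValueError("direction must be 'upstream' or 'downstream'")
    neighbors = defaultdict(list)
    for source, target in edges:
        if direction == "downstream":
            neighbors[source].append(target)  # follow the data flow
        else:
            neighbors[target].append(source)  # walk against the data flow
    seen, queue, found = {asset}, deque([asset]), []
    while queue:
        for nxt in neighbors[queue.popleft()]:
            if nxt not in seen:  # visit each asset once, even if edges form a cycle
                seen.add(nxt)
                found.append(nxt)
                queue.append(nxt)
    return found


print(lineage(EDGES, "orders_fact", "upstream"))
# ['stg_orders', 'customers_dim', 'raw_orders']
print(lineage(EDGES, "orders_fact", "downstream"))
# ['revenue_dashboard']
```

Upstream results show where an asset's data comes from; downstream results show what a change to it could affect.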

How to use: After installing, run /mcp in Claude Code to authenticate; this opens a browser-based login flow. Then interact with your catalog using natural-language prompts such as:

  • "Search for all tables related to customer revenue"
  • "Show me the upstream lineage for the orders_fact table"
  • "Create a glossary term called 'Monthly Active Users' with a definition"
  • "Set the certification status of the payments table to VERIFIED"
  • "Create a data quality rule to check for null values in the email column"
  • "List all data products in the Finance domain"

Other plugins

Frontend Design

Frontend design skill for UI/UX implementation

Superpowers

Core skills library for Claude Code: TDD, debugging, collaboration patterns, and proven techniques

Code Review

Automated code review for pull requests using multiple specialized agents with confidence-based scoring

Context7

Upstash Context7 MCP server for up-to-date documentation lookup. Connects to Context7's hosted remote MCP server (https://mcp.context7.com/mcp), with no local Node.js or npx required, to pull version-specific documentation and code examples directly from source repositories into your LLM context. Authenticate with Context7 when prompted.

Code Simplifier

Agent that simplifies and refines code for clarity, consistency, and maintainability while preserving functionality

Playwright

Browser automation and end-to-end testing MCP server by Microsoft. Enables Claude to interact with web pages, take screenshots, fill forms, click elements, and perform automated browser testing workflows.