Atlar

Query your live treasury data (accounts, balances, transactions, and forecasts) directly from Claude.

Atlar is the AI-native treasury platform for finance teams, unifying cash management, payments, forecasting, bank reconciliation, and investments through bank and ERP connections in 100+ countries. This connector lets Claude query your live Atlar data, such as bank accounts, balances, cash flows, transactions, payments, forecasts, and treasury policies, with the same role-based permissions and audit trail that apply inside Atlar itself.
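
To make "role-based permissions and audit trail" concrete, here is a minimal sketch of the general pattern: check each tool call against the caller's role and record the decision either way. Only the tool names come from this listing. The role names, grants, `ToolGateway` class, and log fields are hypothetical and do not describe how Atlar implements access control.

```python
from dataclasses import dataclass, field
from datetime import datetime, timezone

# Hypothetical roles and grants; not Atlar's actual permission model.
ROLE_TOOLS = {
    "analyst": {"search_accounts", "cashflow_forecast"},
    "treasurer": {"search_accounts", "cashflow_forecast", "get_payment_details"},
}


@dataclass
class ToolGateway:
    """Hypothetical gate that authorizes tool calls and logs every decision."""

    audit_log: list = field(default_factory=list)

    def authorize(self, user: str, role: str, tool: str) -> bool:
        # An unknown role maps to an empty set, so it is denied by default.
        allowed = tool in ROLE_TOOLS.get(role, set())
        # Both allowed and denied attempts are appended to the log.
        self.audit_log.append({
            "at": datetime.now(timezone.utc).isoformat(),
            "user": user,
            "role": role,
            "tool": tool,
            "allowed": allowed,
        })
        return allowed


gateway = ToolGateway()
print(gateway.authorize("ana", "analyst", "search_accounts"))      # True
print(gateway.authorize("ana", "analyst", "get_payment_details"))  # False
print(len(gateway.audit_log))                                      # 2
```

Logging denials alongside successes is a deliberate choice in this sketch, since a trail that only shows granted calls would hide attempted access.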

Tools

  • analytics_describe_dataset
  • analytics_raw_data
  • analytics_statistics
  • cashflow_forecast
  • forecast
  • get_account_groups
  • get_payment_details
  • get_transaction_details
  • get_treasury_policies
  • query_approval_chains
  • query_categorization_rules
  • query_credit_transfer_batches
  • query_credit_transfer_templates
  • query_entities
  • query_external_accounts
  • query_holding_activities
  • query_holdings
  • query_payment_schedules
  • query_portfolios
  • query_roles
  • query_scenarios
  • query_sweeping_rules
  • query_third_parties
  • search_accounts
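
As a rough illustration of how a client might invoke one of these tools, the sketch below assumes the connector speaks the Model Context Protocol (MCP), which this listing does not state. It only builds the JSON-RPC 2.0 messages and sends nothing. The helpers `rpc` and `call_tool` are hypothetical; the real argument names would come from the input schema returned by `tools/list`.

```python
import itertools
import json

# Monotonic request ids: 1, 2, 3, ...
_ids = itertools.count(1)


def rpc(method, params=None):
    """Hypothetical helper: build a JSON-RPC 2.0 request as a dict."""
    message = {"jsonrpc": "2.0", "id": next(_ids), "method": method}
    if params is not None:
        message["params"] = params
    return message


def call_tool(name, arguments):
    """Hypothetical helper: wrap a tool name and arguments in a tools/call request."""
    return rpc("tools/call", {"name": name, "arguments": arguments})


# Step 1 (assumes MCP): ask the server which tools exist and what inputs they take.
discover = rpc("tools/list")

# Step 2: call a listed tool. Replace the placeholders using the input schema from tools/list.
request = call_tool("search_accounts", {"<argument_name>": "<value>"})

print(json.dumps(discover))
print(json.dumps(request))
```

Discovering the schema first avoids hard-coding argument names that the developer may later change.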

Only use plugins from developers you trust. Anthropic does not control which tools developers make available and cannot verify that they will work as intended or that they won’t change.

Stripe

Payment processing and financial infrastructure tools

By Stripe

Retiring January 2027. Send QuickBooks invoices, estimates, payment links; get reports, bills, customers, leads, payroll, benchmarks and loans. Move to Intuit QuickBooks to keep working in Claude.

By Intuit QuickBooks

Xero

Access your Xero financials from any conversation

By Xero Limited

NetSuite

Connect Claude to NetSuite data for analysis & insights

By Oracle NetSuite

freee

Draft data, register it automatically, and analyze registered data across freee products

By freee K.K.

Ramp

Auto-connect

Analyze spend and handle expenses, bills and approvals in Ramp

By Ramp
