atlasFindings

Search, investigate, and act on Atlas data

Investigate findings, query assets, and act on tickets across your eSentire Atlas environment.

Tools

  • create_ticket
  • find_org_list
  • get_asset
  • get_finding
  • get_organization
  • get_organization_tree
  • get_signal_data
  • get_ticket
  • get_ticket_comments
  • get_ticket_options
  • get_vulnerability
  • list_assets
  • list_findings
  • list_missing_patches
  • list_tickets
  • list_vulnerabilities
  • update_finding
  • update_ticket
  • verify_child_customer

Only use plugins from developers you trust. Anthropic does not control which tools developers make available and cannot verify that they will work as intended or that they won’t change.
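
Because the available tools can change, one precaution is to compare the names a plugin currently exposes against a set you reviewed earlier. This is a minimal sketch, assuming you can obtain the current tool names yourself; the diff_tools helper and the delete_ticket name are hypothetical and not part of this plugin.

```python
from typing import Dict, Iterable, List


def diff_tools(reviewed: Iterable[str], current: Iterable[str]) -> Dict[str, List[str]]:
    """Hypothetical helper: report tool names added or removed since review."""
    reviewed_set, current_set = set(reviewed), set(current)
    return {
        "added": sorted(current_set - reviewed_set),    # new, not yet reviewed
        "removed": sorted(reviewed_set - current_set),  # no longer offered
    }


# A small subset of the listed tools, standing in for an earlier review.
reviewed = ["get_ticket", "list_tickets", "update_ticket"]
# Assumption: "delete_ticket" is an invented name used only to show a change.
current = ["get_ticket", "list_tickets", "delete_ticket"]

changes = diff_tools(reviewed, current)
print(changes)
# {'added': ['delete_ticket'], 'removed': ['update_ticket']}
```

A name comparison only catches tools that appear or disappear; it cannot detect a tool whose behavior changes under the same name.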

Other plugins

Atlassian

Auto-connect

Search, read and update Jira, Confluence, Bitbucket, Loom and other Atlassian apps with your existing Atlassian permissions.

By Atlassian

HubSpot

Auto-connect

CRM context for every answer, insight, and action

By HubSpot

Linear

Auto-connect

Manage issues, projects & team workflows in Linear

By Linear (Linear Orbit, Inc.)

Asana

Auto-connect

Connect to Asana to coordinate tasks, projects, and goals

By Asana

ClickUp

Auto-connect

Project management & collaboration for teams & agents

By ClickUp

monday.com

Auto-connect

Project management & CRM on monday.com, covering projects, tasks, portfolios, boards, workflows, milestones, dependencies, forms, dashboards, cross-project portfolio status, and critical paths.

By monday.com
