Atlassian MCP

Connect to Atlassian products, including Jira and Confluence. Search and create issues, read documentation, manage sprints, and tie your development workflow into Atlassian's collaboration tools.

  • Installs: 92,289

Connect Claude Code to your Atlassian Cloud products, including Jira, Confluence, and Compass. Using natural-language commands, you can search your organization's knowledge base, create and manage issues, generate status reports, and automate common workflows. The integration authenticates with OAuth 2.1 and respects your existing Jira and Confluence permissions.
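OAuth 2.1 builds PKCE (RFC 7636) into the authorization code flow. The minimal sketch below shows how a client could start such a sign-in: it generates a secret verifier and sends only its SHA-256 challenge with the authorization request. The URL, client ID, redirect URI, and function names are hypothetical placeholders, not Atlassian's endpoints or the plugin's own code.

```python
import base64
import hashlib
import secrets
from urllib.parse import urlencode

# Assumptions: hypothetical placeholder values, not real Atlassian settings.
AUTHORIZE_URL = "https://auth.example.com/authorize"
CLIENT_ID = "example-client-id"
REDIRECT_URI = "http://127.0.0.1:8765/callback"


def s256_challenge(verifier: str) -> str:
    """PKCE S256 method: unpadded base64url of SHA-256(verifier)."""
    digest = hashlib.sha256(verifier.encode("ascii")).digest()
    return base64.urlsafe_b64encode(digest).rstrip(b"=").decode("ascii")


def start_authorization() -> tuple[str, str, str]:
    """Hypothetical helper: return (browser URL, verifier, state)."""
    verifier = secrets.token_urlsafe(32)  # 32 random bytes -> 43 characters
    state = secrets.token_urlsafe(16)     # compared on the redirect back
    query = urlencode({
        "response_type": "code",
        "client_id": CLIENT_ID,
        "redirect_uri": REDIRECT_URI,
        "state": state,
        "code_challenge": s256_challenge(verifier),
        "code_challenge_method": "S256",
    })
    return f"{AUTHORIZE_URL}?{query}", verifier, state


url, verifier, state = start_authorization()
print(url)
```

The verifier stays on the client until the token exchange, so an intercepted authorization code cannot be redeemed without it.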

Key capabilities include searching and summarizing content across Jira, Compass, and Confluence; creating issues and pages from natural-language requests; and automating workflows such as converting meeting notes into Jira tickets or turning specification documents into backlogs organized under Epics.
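To illustrate what an Epic hierarchy involves, the sketch below turns a spec into one Epic with child tickets. It assumes a heading-based spec ("#" for the Epic, "##" for each child) in place of the plugin's natural-language reading, and payload fields modeled loosely on Jira's issue fields. The project key ENG, the helper names, and the in-memory stand-in for Jira are all hypothetical.

```python
from itertools import count
from typing import Callable


def parse_spec(text: str) -> tuple[str, list[str]]:
    """Assumed format: first '# ' line is the Epic, '## ' lines are children."""
    epic, children = None, []
    for line in text.splitlines():
        if line.startswith("## "):
            children.append(line[3:].strip())
        elif line.startswith("# ") and epic is None:
            epic = line[2:].strip()
    if epic is None:
        raise ValueError("spec has no top-level heading")
    return epic, children


def build_backlog(spec: str, project: str,
                  create_issue: Callable[[dict], str]) -> list[str]:
    """Hypothetical helper: create the Epic, then link each child to it."""
    epic_title, child_titles = parse_spec(spec)
    epic_key = create_issue({
        "project": {"key": project},
        "summary": epic_title,
        "issuetype": {"name": "Epic"},
    })
    child_keys = [
        create_issue({
            "project": {"key": project},
            "summary": title,
            "issuetype": {"name": "Task"},
            "parent": {"key": epic_key},  # needs the key returned above
        })
        for title in child_titles
    ]
    return [epic_key, *child_keys]


# Hypothetical in-memory stand-in for Jira; it assigns sequential keys.
created: dict[str, dict] = {}
_ids = count(1)


def fake_create_issue(fields: dict) -> str:
    key = f"{fields['project']['key']}-{next(_ids)}"
    created[key] = fields
    return key


spec = "# Login revamp\n## Add SSO\n## Audit sessions\n"
keys = build_backlog(spec, "ENG", fake_create_issue)
print(keys)  # ['ENG-1', 'ENG-2', 'ENG-3']
```

The Epic is created first because each child ticket refers to its key.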

How to use: After connecting your Atlassian Cloud account, try prompts like these:

  • "Create Jira tasks from these meeting notes"
  • "Generate a weekly status report for the Engineering project and publish to Confluence"
  • "Search our Confluence for documentation about the authentication system"
  • "Convert this spec document into a backlog with an Epic and child tickets"
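As a rough picture of what the weekly status report prompt asks for, the sketch below builds a JQL query for issues updated in the last seven days and groups the results by status. The project key ENG, the sample issues, the report layout, and the helper names are hypothetical; the plugin may query and format its reports differently.

```python
from collections import defaultdict


def weekly_jql(project: str) -> str:
    """Hypothetical helper: JQL for issues updated in the last 7 days."""
    return f'project = "{project}" AND updated >= -7d ORDER BY updated DESC'


def render_report(title: str, issues: list[dict]) -> str:
    """Hypothetical layout: one section per status, sorted by status name."""
    by_status: dict[str, list[dict]] = defaultdict(list)
    for issue in issues:
        by_status[issue["status"]].append(issue)
    lines = [title]
    for status in sorted(by_status):
        group = by_status[status]
        lines.append(f"{status} ({len(group)})")
        lines.extend(f"  {i['key']}: {i['summary']}" for i in group)
    return "\n".join(lines)


# Hypothetical sample data standing in for the query results.
sample = [
    {"key": "ENG-2", "summary": "Add SSO", "status": "In Progress"},
    {"key": "ENG-3", "summary": "Audit sessions", "status": "Done"},
    {"key": "ENG-4", "summary": "Rotate keys", "status": "Done"},
]
report = render_report("Engineering weekly status", sample)
print(weekly_jql("ENG"))
print(report)
```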

Available skills include:

  • /capture-tasks-from-meeting-notes: extract action items and create assigned Jira tickets
  • /spec-to-backlog: convert Confluence specs into structured Jira backlogs
  • /generate-status-report: create and publish project updates
  • /search-company-knowledge: query your internal documentation
  • /triage-issue: categorize and prioritize issues
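The extract-then-assign idea behind /capture-tasks-from-meeting-notes can be sketched with a regular expression, swapped in here for the natural-language extraction. The "- @owner: task" note format, the directory of account IDs, and all names are hypothetical assumptions, not the skill's implementation.

```python
import re
from dataclasses import dataclass
from typing import Optional

# Assumed note format: "- @owner: task description"
ACTION_ITEM = re.compile(r"^\s*-\s*@(?P<owner>\w+):\s*(?P<task>.+?)\s*$")


@dataclass
class TicketDraft:
    """Hypothetical draft of a Jira ticket, before it is created."""
    summary: str
    assignee_id: Optional[str]


def extract_tasks(notes: str, directory: dict[str, str]) -> list[TicketDraft]:
    """Turn each matching line into a draft; other lines are ignored."""
    drafts = []
    for line in notes.splitlines():
        match = ACTION_ITEM.match(line)
        if match:
            # Owners missing from the directory are left unassigned (None).
            assignee = directory.get(match["owner"].lower())
            drafts.append(TicketDraft(match["task"], assignee))
    return drafts


# Hypothetical notes and name-to-account-ID directory.
notes = """Discussed the release timeline.
- @Ana: Update the runbook
- @Guest: Send the vendor quote
"""
drafts = extract_tasks(notes, {"ana": "acct-001"})
for draft in drafts:
    print(draft)
```

Leaving unknown owners unassigned avoids routing a ticket to the wrong person.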

Other plugins

Frontend Design

Frontend design skill for UI/UX implementation.

Superpowers

Core skills library for Claude Code: test-driven development (TDD), debugging, collaboration patterns, and proven techniques.

Code Review

Automated code review for pull requests, using multiple specialized agents with confidence-based scoring.

Context7

Upstash Context7 MCP server for up-to-date documentation lookup. Connects to Context7's hosted remote MCP server (https://mcp.context7.com/mcp) to pull version-specific documentation and code examples directly from source repositories into your LLM context. No local Node.js or npx is required. Authenticate with Context7 when prompted.

Code Simplifier

Agent that simplifies and refines code for clarity, consistency, and maintainability while preserving functionality.

Playwright

Microsoft's MCP server for browser automation and end-to-end testing. Lets Claude interact with web pages, take screenshots, fill forms, click elements, and run automated browser tests.