Atlassian

Search, read and update Jira, Confluence, Bitbucket, Loom and other Atlassian apps with your existing Atlassian permissions.

Atlassian's Rovo MCP Server provides secure, permission-aware access to Jira, Confluence, Loom, Bitbucket and more. It supports summarization, content creation and multi-step actions, so teams can draw on structured enterprise knowledge wherever they work. It preserves data privacy and builds on Atlassian's open, interoperable Teamwork Graph foundation.

Claude sees a core set of Jira, Confluence, Loom, Rovo Search and Teamwork Graph tools directly, and it can discover additional tools for Bitbucket, Goals, Projects, Teams, Focus and Talent on demand.

Every action runs with your existing Atlassian permissions. Your admin's Rovo MCP server settings control which read, write and delete operations are available; Jira delete and project-administration tools are off unless your organization admin enables them. Every tool call is recorded in your organization's audit log.
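The access rules described above can be pictured as two checks that must both pass: the admin has enabled the operation, and the user already holds the matching Atlassian permission. This is a minimal sketch of that idea, not Atlassian's implementation. The `ToolGate` class and the operation names are hypothetical.

```python
from dataclasses import dataclass, field

# Hypothetical operation names, not Atlassian's real permission identifiers.
ALL_OPERATIONS = frozenset(
    {"jira:read", "jira:write", "jira:delete", "jira:project-admin"}
)
# Jira delete and project-administration tools stay off until an admin enables them.
OFF_BY_DEFAULT = frozenset({"jira:delete", "jira:project-admin"})


@dataclass
class ToolGate:
    """Hypothetical model of admin settings combined with user permissions."""

    admin_enabled: set[str] = field(
        default_factory=lambda: set(ALL_OPERATIONS - OFF_BY_DEFAULT)
    )

    def authorize(self, permissions: set[str], operation: str) -> bool:
        # Both the admin setting and the user's own permission must allow the call.
        return operation in self.admin_enabled and operation in permissions


gate = ToolGate()
alice_permissions = {"jira:read", "jira:write", "jira:delete"}

print(gate.authorize(alice_permissions, "jira:delete"))  # False
gate.admin_enabled.add("jira:delete")  # the admin turns delete tools on
print(gate.authorize(alice_permissions, "jira:delete"))  # True
```

In this model, enabling a tool never grants a user more than they already have: someone without the delete permission is still refused after the admin switches delete tools on.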

Tools

  • atlassianUserInfo
  • getAccessibleAtlassianResources
  • discover
  • executeRead
  • executeWrite
  • executeDestructive
  • getJiraIssue
  • createJiraIssue
  • editJiraIssue
  • transitionJiraIssue
  • addOrEditJiraIssueComment
  • searchJiraIssuesUsingJql
  • getConfluenceContent
  • createConfluenceContent
  • updateConfluenceContent
  • searchConfluence
  • getTeamworkGraphContext
  • getTeamworkGraphObject
  • addTeamworkGraphContext
  • search
  • getLoomVideo

Only use plugins from developers you trust. Anthropic does not control which tools developers make available and cannot verify that they will work as intended or that they won’t change.

Other plugins

Linear

Auto-connect

Manage issues, projects & team workflows in Linear

By Linear (Linear Orbit, Inc.)

ClickUp

Auto-connect

Project management & collaboration for teams & agents

By ClickUp

monday.com

Auto-connect

monday.com project management & CRM for projects, tasks, portfolios, boards, workflows, milestones, dependencies, forms, dashboards, cross-project portfolio status, and critical paths.

By monday.com

Google Drive

Search, read, and upload files instantly

By Google

Microsoft 365

Access SharePoint, OneDrive, Outlook, and Teams directly in Claude

By Anthropic

Slack

Auto-connect

Send messages, create canvases, and fetch Slack data

By Slack
