Atlassian Forge Skills

Skill bundle for building Atlassian Forge apps, packaged with a Forge MCP configuration.

  • Installs: 779

Skills and MCP configuration for Atlassian Forge: scaffold and deploy apps (forge create, templates, dev spaces), build Teamwork Graph connectors for Rovo Search and Rovo Chat, review apps before deployment, debug systematically, and look up Forge docs and the Atlassian Design System via MCP.
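The scaffold, review, and deploy sequence can be sketched as a short script around the Forge CLI. This is a minimal sketch rather than what the skills run internally: forge lint stands in for the pre-deploy review, the helper names and the app name my-app are hypothetical, and it assumes forge create writes the app to a directory named after it.

```python
import subprocess


def forge_steps(app_name, environment="development"):
    """Return (command, working directory) pairs. Hypothetical helper."""
    return [
        # Scaffold the app; the CLI may prompt for details such as a template.
        (["forge", "create", app_name], "."),
        # Assumption: the new app lives in a directory named app_name.
        # forge lint stands in for a fuller pre-deploy review.
        (["forge", "lint"], app_name),
        (["forge", "deploy", "--environment", environment], app_name),
    ]


def run_steps(steps, dry_run=True):
    """Return each command as text; execute it only when dry_run is False."""
    lines = []
    for command, cwd in steps:
        lines.append(" ".join(command))
        if not dry_run:
            # check=True raises on a non-zero exit code, skipping later steps.
            subprocess.run(command, cwd=cwd, check=True)
    return lines


# "my-app" is a hypothetical app name; the dry run executes nothing.
for line in run_steps(forge_steps("my-app")):
    print(line)
```

Defaulting to a dry run lets you inspect the commands before anything is created or deployed.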

Other plugins

Frontend Design

Frontend design skill for UI/UX implementation.

Superpowers

Core skills library for Claude Code: test-driven development (TDD), debugging, collaboration patterns, and proven techniques.

Code Review

Automated code review for pull requests, using multiple specialized agents with confidence-based scoring.
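One way confidence-based scoring could combine several agents' output is to deduplicate findings by location and drop the low-scoring ones. The plugin scores each finding on a 0 to 100 confidence scale with a default threshold of 80; the Finding fields, the deduplication step, and merge_findings are this example's own.

```python
from dataclasses import dataclass


@dataclass(frozen=True)
class Finding:
    """Hypothetical record for one issue reported by one agent."""
    path: str
    line: int
    message: str
    confidence: int  # scored from 0 to 100


def merge_findings(per_agent, threshold=80):
    """Merge agents' findings; 80 is the plugin's default threshold."""
    best = {}
    for findings in per_agent:
        for finding in findings:
            key = (finding.path, finding.line)
            # Keep only the highest-confidence finding per location.
            if key not in best or finding.confidence > best[key].confidence:
                best[key] = finding
    # Drop findings below the threshold and list the strongest first.
    kept = [f for f in best.values() if f.confidence >= threshold]
    return sorted(kept, key=lambda f: f.confidence, reverse=True)


# Hypothetical output from two agents.
bug_agent = [Finding("app.py", 10, "possible None access", 90)]
style_agent = [
    Finding("app.py", 10, "unclear name", 60),
    Finding("util.py", 3, "long line", 40),
]
report = merge_findings([bug_agent, style_agent])
```

Raising the threshold trades missed issues for fewer false positives in the review.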

Context7

Upstash Context7 MCP server for up-to-date documentation lookup. Connects to Context7's hosted remote MCP server (https://mcp.context7.com/mcp) to pull version-specific documentation and code examples directly from source repositories into your LLM context. No local Node.js or npx is required. Authenticate with Context7 when prompted.
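A hosted server is reached by URL rather than launched as a local process. The sketch below builds a client entry for it; only the URL comes from the listing, while the mcpServers layout, the http transport type, the server name context7, and the helper are assumptions that may differ from the plugin's own configuration.

```python
import json


def remote_server_config(name, url):
    """Build an MCP client entry for a hosted server. Hypothetical helper."""
    # Assumption: the client reads an "mcpServers" map with "type" and "url".
    # There is no "command" key because nothing runs locally.
    return {"mcpServers": {name: {"type": "http", "url": url}}}


# "context7" is an assumed server name; the URL is the hosted endpoint.
config = remote_server_config("context7", "https://mcp.context7.com/mcp")
print(json.dumps(config, indent=2))
```

The entry holds no credentials, on the assumption that authentication happens at the prompt.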

Code Simplifier

Agent that simplifies and refines code for clarity, consistency, and maintainability while preserving functionality.

Playwright

Microsoft's MCP server for browser automation and end-to-end testing. Lets Claude interact with web pages (click elements, fill forms, take screenshots) and run automated browser tests.
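A browser automation server is typically launched as a local process that the client starts on demand. A minimal sketch of such an entry follows; the listing gives no configuration, so the mcpServers layout, the npx launcher, the package name @playwright/mcp, the server name, and the helper are assumptions.

```python
import json


def local_server_config(name, command, args):
    """Build an MCP client entry for a local server. Hypothetical helper."""
    # Assumption: the client spawns "command" with "args" as a subprocess.
    return {"mcpServers": {name: {"command": command, "args": list(args)}}}


# Assumed server name, launcher, and package; requires Node.js locally.
config = local_server_config("playwright", "npx", ["@playwright/mcp@latest"])
print(json.dumps(config, indent=2))
```

Replacing the latest tag with a fixed version keeps test runs reproducible.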