Atlassian Teamwork Graph CLI

Teamwork Graph CLI is Atlassian's agent-first interface to your entire work context: Jira issues, Confluence pages, Bitbucket PRs, and your connected third-party data sources. It is purpose-built for coding agents like Claude Code (terminal or desktop) and powered by Atlassian's context graph. Try: "draft a Jira issue from this PR and link it to the epic." Using Claude Code in the browser? Install the Atlassian Rovo MCP plugin instead. Run /twg-setup after installing to connect your Atlassian account.

The CLI connects Claude Code to Jira issues, Confluence pages, Bitbucket PRs, Jira Service Management, Trello, Loom, Goals, and 15+ Atlassian products, plus third-party sources like Google Drive, Slack, GitHub, and Salesforce. Atlassian's context graph maps people, content, activities, and relationships across your tools in a permission-aware way, so your agent can query and act across your whole organization from the terminal.
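
To make "permission-aware" concrete, here is a minimal sketch of one way such a graph query could work: a breadth-first search that only returns, and only walks through, items the requesting user can view. It is an illustration, not Atlassian's implementation or API. Node, ContextGraph, related, max_hops, the per-item viewer sets, and all IDs and user names are hypothetical.

```python
from collections import deque
from dataclasses import dataclass, field


@dataclass(frozen=True)
class Node:
    """Hypothetical work item (issue, page, PR, ...)."""
    id: str
    viewers: frozenset[str]  # Assumption: permissions are a flat set of users.


@dataclass
class ContextGraph:
    """Hypothetical in-memory graph; not Atlassian's data model."""
    nodes: dict[str, Node] = field(default_factory=dict)
    edges: dict[str, set[str]] = field(default_factory=dict)

    def add(self, node_id: str, *viewers: str) -> None:
        self.nodes[node_id] = Node(node_id, frozenset(viewers))

    def link(self, a: str, b: str) -> None:
        # Relationships are stored in both directions.
        self.edges.setdefault(a, set()).add(b)
        self.edges.setdefault(b, set()).add(a)

    def related(self, start: str, user: str, max_hops: int = 2) -> list[str]:
        """Return items within max_hops of start, using only visible nodes."""
        if user not in self.nodes[start].viewers:
            return []
        seen = {start}
        found: list[str] = []
        queue = deque([(start, 0)])
        while queue:
            current, hops = queue.popleft()
            if hops == max_hops:
                continue
            # Sorting keeps the result order deterministic.
            for neighbor in sorted(self.edges.get(current, ())):
                if neighbor in seen:
                    continue
                seen.add(neighbor)
                # Hidden items are neither returned nor traversed.
                if user not in self.nodes[neighbor].viewers:
                    continue
                found.append(neighbor)
                queue.append((neighbor, hops + 1))
        return found


# Hypothetical data: a PR linked to an issue (and its epic) and to a
# restricted page that in turn links to a shared document.
graph = ContextGraph()
for item in ("pr-1", "issue-1", "epic-1", "doc-1"):
    graph.add(item, "alice", "bob")
graph.add("page-1", "alice")
graph.link("pr-1", "issue-1")
graph.link("issue-1", "epic-1")
graph.link("pr-1", "page-1")
graph.link("page-1", "doc-1")

print(graph.related("pr-1", "alice"))  # ['issue-1', 'page-1', 'epic-1', 'doc-1']
print(graph.related("pr-1", "bob"))    # ['issue-1', 'epic-1']
```

In this sketch, bob can view doc-1 but does not get it back, because the only path to it runs through a page he cannot see. Checking permissions during traversal, rather than filtering the results afterward, avoids revealing relationships that pass through restricted content.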

Use natural language to work across your Atlassian ecosystem without switching tools. Draft Jira issues from a PR, look up related Confluence docs, summarize your week's work, surface risks and dependencies, or link issues to epics, all from your coding session. The plugin installs a lightweight CLI that authenticates via OAuth; the plugin itself does not bundle a binary.

How to use: After installing, run /twg-setup to authenticate and connect your Atlassian account. Then try prompts like:

  • "Draft a Jira issue from this PR and link it to the epic"
  • "What are my open Jira issues?"
  • "Summarize the work I did this week"
  • "Find the Confluence page related to this feature"
  • "Create a Bitbucket PR for my current branch"

Note: If you're using Claude Code in the browser, install the Atlassian Rovo MCP plugin instead.

Other plugins

Frontend Design

Frontend design skill for UI/UX implementation

Superpowers

Core skills library for Claude Code: TDD, debugging, collaboration patterns, and proven techniques

Code Review

Automated code review for pull requests using multiple specialized agents with confidence-based scoring

Context7

Upstash Context7 MCP server for up-to-date documentation lookup. Connects to Context7's hosted remote MCP server (https://mcp.context7.com/mcp) to pull version-specific documentation and code examples directly from source repositories into your LLM context. No local Node.js or npx is required. Authenticate with Context7 when prompted.

Code Simplifier

Agent that simplifies and refines code for clarity, consistency, and maintainability while preserving functionality

Playwright

Browser automation and end-to-end testing MCP server by Microsoft. Lets Claude interact with web pages, take screenshots, fill forms, click elements, and run automated browser tests.