Atomic Agents

Build AI agents with the Atomic Agents framework. Includes specialized tools and best-practice validation.

  • Installs: 17,460

A comprehensive development workflow for building AI agents with the Atomic Agents framework. It includes specialized agents for schema design, architecture planning, code review, and tool development, along with guided workflows, progressive-disclosure skills, and best-practice validation.

Google Drive

Search, read, and upload files instantly

Gmail

Draft replies, summarize threads, and search your inbox

Google Calendar

Manage your schedule and coordinate meetings effortlessly

Microsoft 365

Access SharePoint, OneDrive, Outlook, and Teams directly in Claude

Canva

Auto-connect

Search, create, autofill, and export Canva designs

Slack

Auto-connect

Send messages, create canvases, and fetch Slack data
