Attention

Search, analyze, and act on client conversations

Search, analyze, and act on your sales conversations directly from Claude. Attention captures every call and email, extracts key insights, and automatically syncs them to your other apps. With this connector, you can use natural language to query call transcripts across your team, surface objections and trends, review scorecards, analyze deal health, and create shareable snippets. Turn every customer conversation into structured data, coaching opportunities, and closed deals without leaving Claude.

Tools

  • search_calls
  • get_call_details
  • ask_attention
  • create_snippet
  • get_org_overview
  • get_scorecards
  • list_teams
  • get_team
  • get_team_members
  • list_reps
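Claude normally chooses among these tools on its own from your natural-language request. As a rough illustration of what such a call might look like, here is a minimal sketch, assuming the connector is exposed over the Model Context Protocol (MCP), where a tool is invoked with a JSON-RPC 2.0 "tools/call" request. Only the tool names come from this listing; the helper build_tool_call is hypothetical and the argument name is a placeholder, since the listing does not document each tool's inputs.

```python
import json

# Tool names copied from the listing above.
LISTED_TOOLS = frozenset({
    "search_calls", "get_call_details", "ask_attention", "create_snippet",
    "get_org_overview", "get_scorecards", "list_teams", "get_team",
    "get_team_members", "list_reps",
})


def build_tool_call(request_id: int, name: str, arguments: dict) -> str:
    """Hypothetical helper: serialize an MCP-style "tools/call" request.

    Assumption: the connector speaks MCP. Nothing is sent over the network.
    """
    # Reject names that do not appear in the published tool list.
    if name not in LISTED_TOOLS:
        raise ValueError(f"unlisted tool: {name}")
    return json.dumps({
        "jsonrpc": "2.0",
        "id": request_id,
        "method": "tools/call",
        "params": {"name": name, "arguments": arguments},
    })


# "<argument_name>" is a placeholder: use a name from the tool's input schema.
request = build_tool_call(1, "search_calls", {"<argument_name>": "pricing objections"})
print(request)
```

In MCP, a server reports each tool's actual input schema in its "tools/list" response, so that is the place to confirm real argument names.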

Only use plugins from developers you trust. Anthropic does not control which tools developers make available and cannot verify that they will work as intended or that they won’t change.

HubSpot

Auto-connect

CRM context for every answer, insight, and action

By HubSpot

Apollo.io

Auto-connect

Find leads by hiring and funding signals, enrich contacts, and manage outreach sequences

By Apollo.io

Salesforce - Beta

Sell, serve, and operate at scale with Salesforce

By Salesforce

Pipedrive

Find deals, update records, manage activities, and work with your live CRM data using natural language

By Pipedrive

Jotform

Create forms, surveys, and quizzes, and analyze submissions

By Jotform

Tally

Create beautiful forms

By Tally Forms
