Attentive

Attentive, inside the AI tools you already use.

The Attentive MCP server connects your Attentive account to Claude and other AI assistants. Marketers can build, launch, and analyze messaging programs by describing what they want in plain language. Available channels and features depend on your Attentive account and enabled capabilities.

If you have access to more than one Attentive account, you can switch between them. The MCP server instructs AI assistants to ask for your confirmation before they create or change content, schedule sends, or modify live programs.

Key features:

Campaigns: Create campaigns and message groups; write SMS, RCS, push, and email content; and schedule, pause, or resume sends.

Journeys: Build automated journeys from templates or supported triggers. Add or edit steps and branches, then publish, pause, or archive the journey.

Segments: Create and update audience segments from your account's subscriber and product attributes, and check segment sizes before you send.

Email design: Create and edit email templates, apply brand kit styles and fonts, and use your existing brand assets.

Copy generation: Draft message copy that follows your brand voice settings or guidance you provide, and create tracked short links.

Reporting: Query campaign and journey performance using the metrics available for your account.

Tools

  • add_journey_node
  • archive_journey
  • create_campaign
  • create_campaign_message
  • create_campaign_message_group
  • create_email_template
  • create_journey
  • create_journey_draft
  • create_segment
  • create_short_link
  • delete_campaign
  • delete_campaign_message
  • delete_campaign_message_group
  • delete_journey
  • delete_journey_node
  • delete_segment
  • generate_copy
  • get_campaign
  • get_campaign_message_group
  • get_campaign_metrics
  • get_creative
  • get_email_branding_styles
  • get_email_template
  • get_journey
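
Your assistant invokes these tools for you. For a sense of what it sends, this minimal sketch builds an MCP tools/call request, which is a JSON-RPC 2.0 message carrying a tool name and its arguments. The tools_call_request helper is hypothetical, and the argument name and value are placeholders; a client would normally read each tool's actual input schema from the server's tools/list response.

```python
import json


def tools_call_request(request_id: int, name: str, arguments: dict) -> str:
    # JSON-RPC 2.0 envelope for the MCP tools/call method.
    return json.dumps({
        "jsonrpc": "2.0",
        "id": request_id,  # echoed in the response so the client can match the two
        "method": "tools/call",
        "params": {"name": name, "arguments": arguments},
    })


# "<argument_name>" and "<value>" are placeholders; the real names come from the tool's input schema.
request = tools_call_request(1, "get_campaign", {"<argument_name>": "<value>"})
print(request)
```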

Only use plugins from developers you trust. Anthropic does not control which tools developers make available and cannot verify that they will work as intended or that they won’t change.
