Attio

Search, manage, and update your Attio CRM from Claude

Access your entire CRM directly from Claude. Look up contacts and companies, find decision makers, and discover email addresses. Log notes from calls and meetings, track engagement history, and create follow-up tasks with deadlines. Search and filter your pipeline by stage, funding round, role, or location. Tap into meeting intelligence: search call recordings, read transcripts, and surface key insights. With Attio in your AI workflow, you can manage relationships and close deals faster without switching tools.

Tools

  • create-note
  • create-record
  • create-task
  • get-call-recording
  • get-email-content
  • get-note-body
  • get-records-by-ids
  • list-attribute-definitions
  • list-records
  • list-workspace-members
  • list-workspace-teams
  • search-call-recordings-by-metadata
  • search-emails-by-metadata
  • search-meetings
  • search-notes-by-metadata
  • search-records
  • semantic-search-emails
  • semantic-search-notes
  • update-task
  • update-record
  • upsert-record
  • whoami
  • list-tasks
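
Some of these tools look up CRM data and others appear to change it. The following is a minimal sketch that separates the two groups, assuming the verb at the start of each tool name reflects what the tool does. The tool names come from the list above; `WRITE_PREFIXES` and `split_tools` are hypothetical names introduced for illustration and are not part of Attio or Claude.

```python
# Tool names copied from the Attio listing.
TOOLS = [
    "create-note",
    "create-record",
    "create-task",
    "get-call-recording",
    "get-email-content",
    "get-note-body",
    "get-records-by-ids",
    "list-attribute-definitions",
    "list-records",
    "list-workspace-members",
    "list-workspace-teams",
    "search-call-recordings-by-metadata",
    "search-emails-by-metadata",
    "search-meetings",
    "search-notes-by-metadata",
    "search-records",
    "semantic-search-emails",
    "semantic-search-notes",
    "update-task",
    "update-record",
    "upsert-record",
    "whoami",
    "list-tasks",
]

# Assumption (hypothetical): only tools with these name prefixes modify data.
WRITE_PREFIXES = ("create-", "update-", "upsert-")


def split_tools(tools: list[str]) -> tuple[list[str], list[str]]:
    """Hypothetical helper: return (lookup tools, write tools), judged by name only."""
    lookups = [name for name in tools if not name.startswith(WRITE_PREFIXES)]
    writes = [name for name in tools if name.startswith(WRITE_PREFIXES)]
    return lookups, writes


lookups, writes = split_tools(TOOLS)
print(f"{len(lookups)} lookup tools, {len(writes)} write tools")
# prints "17 lookup tools, 6 write tools"
```

A name prefix is only a hint about behavior, so treat the split as a starting point for deciding which tools to review first.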

Only use plugins from developers you trust. Anthropic does not control which tools developers make available and cannot verify that they will work as intended or that they won’t change.

Other plugins

HubSpot

Auto-connect

CRM context for every answer, insight, and action

By HubSpot

ClickUp

Auto-connect

Project management & collaboration for teams & agents

By ClickUp

monday.com

Auto-connect

Project management & CRM covering projects, tasks, portfolios, boards, workflows, milestones, dependencies, forms, dashboards, cross-project portfolio status, and critical paths.

By monday.com

Wispr Flow

Auto-connect

Your meetings, notes, and tasks from Wispr Flow, now available as native context for Claude.

By Wispr Flow

Apollo.io

Auto-connect

Find leads by hiring and funding signals, enrich contacts, and manage outreach sequences

By Apollo.io

Gmail

Draft replies, summarize threads, & search your inbox

By Google
