Attribution PPC & Organic - Automations.app

16 read-only skills for paid and organic acquisition, attribution models, tracking QA, reporting reconciliation, incrementality, and channel investment.

What’s included

  • attribution-ads-ga4: Compare conversion action, event, counting method, interaction-date and conversion-date columns, attribution eligibility, and modeled inclusion. Use when comparing Google Ads with GA4 is the primary task.
  • attribution-brand-cannibalization: Separate brand paid and organic search intent using approved query classification and aggregated keyword reports; preserve unknown query buckets. Use when brand PPC and organic overlap is the primary…
  • attribution-budget-decisions: Translate observed performance into a bounded plan, separating observed averages from incremental projections. Use when paid and organic investment recommendations are the primary task.
  • attribution-channel-economics: Calculate total deduplicated paid spend in the same currency and window as verified first-party outcomes. Use when blended acquisition economics is the primary task.
  • attribution-conversion-lag: Choose a consistent acquisition-date or conversion-date basis and estimate maturation only from available, comparable historical cohorts. Use when conversion lag and cohort maturity are the primary task.
  • attribution-executive-readout: First describe what changed in independently deduplicated business outcomes, then show source-attributed credit separately. Use when an attribution executive summary is the primary task.
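
The query handling described for attribution-brand-cannibalization can be pictured with a minimal sketch, not the plugin's implementation. It assumes exact-match approved lists and aggregated report rows of (channel, query, clicks); the lists, function names, and numbers are all hypothetical.

```python
from collections import defaultdict

# Hypothetical approved classification; exact matching is an assumption.
APPROVED_BRAND = {"acme", "acme login"}
APPROVED_NON_BRAND = {"crm software"}


def classify(query):
    """Label a query using only the approved lists."""
    normalized = query.strip().lower()
    if normalized in APPROVED_BRAND:
        return "brand"
    if normalized in APPROVED_NON_BRAND:
        return "non_brand"
    # Unapproved queries keep their own bucket instead of being guessed.
    return "unknown"


def clicks_by_intent(rows):
    """Sum clicks per (channel, intent) pair from aggregated rows."""
    totals = defaultdict(int)
    for channel, query, clicks in rows:
        totals[(channel, classify(query))] += clicks
    return dict(totals)


# Illustrative rows, not real report data.
report_rows = [
    ("paid", "Acme", 120),
    ("organic", "acme login", 300),
    ("paid", "crm software", 80),
    ("organic", "unlisted query", 500),
]

intent_totals = clicks_by_intent(report_rows)
print(intent_totals)
```

Keeping the unknown bucket visible shows how much traffic the brand versus non-brand split does not cover.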
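
One way to read the attribution-channel-economics description is as a sketch like the following, which is an illustration rather than the plugin's code. It assumes one spend row per (platform, campaign, day) and a unique ID per outcome, and it divides spend by outcomes to get a blended cost per outcome. The field names, function name, and values are hypothetical.

```python
from datetime import date
from decimal import Decimal


def blended_cost_per_outcome(spend_rows, outcomes, currency, start, end):
    """Deduplicated spend divided by verified outcomes in one window."""
    spend = {}
    for row in spend_rows:
        if not start <= row["day"] <= end:
            continue
        if row["currency"] != currency:
            raise ValueError("convert spend to one currency first")
        # Assumed dedup key: one true amount per platform, campaign, and day.
        key = (row["platform"], row["campaign"], row["day"])
        if key in spend and spend[key] != row["amount"]:
            raise ValueError(f"conflicting amounts for {key}")
        spend[key] = row["amount"]

    # A set of IDs counts each verified, in-window outcome once.
    verified = {
        o["id"] for o in outcomes if o["verified"] and start <= o["day"] <= end
    }
    if not verified:
        return None
    return sum(spend.values(), Decimal(0)) / len(verified)


# Illustrative data; the first spend row and outcome "o1" appear twice.
day = date(2024, 1, 10)
search = {"platform": "search", "campaign": "a", "day": day,
          "currency": "USD", "amount": Decimal("100.00")}
social = {"platform": "social", "campaign": "b", "day": day,
          "currency": "USD", "amount": Decimal("50.00")}
spend_rows = [search, dict(search), social]
outcomes = [
    {"id": "o1", "day": day, "verified": True},
    {"id": "o1", "day": day, "verified": True},
    {"id": "o2", "day": day, "verified": True},
    {"id": "o3", "day": day, "verified": True},
    {"id": "o4", "day": day, "verified": False},
]

cost = blended_cost_per_outcome(
    spend_rows, outcomes, "USD", date(2024, 1, 1), date(2024, 1, 31)
)
print(cost)
```

With these rows, 150 USD of unique spend over three verified outcomes gives 50 USD each. That figure is an observed average, not an incremental cost.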
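
The maturation estimate mentioned for attribution-conversion-lag might look like this minimal sketch, which uses a pooled cumulative-share method chosen here for illustration (the listing does not name a method). It assumes an acquisition-date basis and fully matured, comparable cohorts stored as conversion counts per lag day; the function names and counts are hypothetical.

```python
def maturity_share(mature_cohorts, age_days):
    """Pooled share of final conversions seen by lag day `age_days`."""
    final = sum(sum(cohort) for cohort in mature_cohorts)
    if final == 0:
        return None
    # Index 0 is the acquisition day, so the slice includes `age_days`.
    seen = sum(sum(cohort[: age_days + 1]) for cohort in mature_cohorts)
    return seen / final


def project_final(observed, age_days, mature_cohorts):
    """Scale a young cohort's count; None when history gives no basis."""
    share = maturity_share(mature_cohorts, age_days)
    if not share:
        return None
    return observed / share


# Illustrative history, assumed mature and comparable to the young cohort.
history = [
    [50, 30, 20],
    [60, 20, 20],
]

share_by_day_1 = maturity_share(history, age_days=1)
projection = project_final(observed=40, age_days=1, mature_cohorts=history)
print(share_by_day_1, projection)
```

Here 160 of 200 historical conversions arrived by lag day 1, so 40 observed conversions project to about 50. Returning None when no history exists avoids an estimate with nothing behind it.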

Notion

Auto-connect

Connect your Notion workspace to search, update, and power workflows across tools

Small Business

Pre-built small business workflows to help you run and grow your business. Supports most of the tools you already use. You approve every step that touches money or customers. Install it, then ask Claude to help you get onboarded.

Lovable

Auto-connect

Build, iterate, inspect, and deploy Lovable apps

Google Drive

Search, read, and upload files instantly

Microsoft 365

Access SharePoint, OneDrive, Outlook, and Teams directly in Claude

Slack

Auto-connect

Send messages, create canvases, and fetch Slack data
