Audible

Ask for audiobook recommendations & preview audiobooks

Use this connector to get audiobook recommendations and previews from Audible. Ask by genre, mood, topic, or anything else that comes to mind.

Note: If you're outside the United States, results may redirect you to your local marketplace. Audiobook availability varies by region.

Tools

  • Recommend

Only use plugins from developers you trust. Anthropic does not control which tools developers make available and cannot verify that they will work as intended or that they won’t change.

Other plugins

Spotify

Music and podcast recommendations, just for you.

Readwise

Save, read, search, and learn

O’Reilly

Discover O’Reilly’s expert learning content

Beckett

Save what you work on with Claude as projects, checklists, reminders, and more. Plan your week, organize notes, save recipes, build meal plans and grocery lists, or track your workouts. Open everything in Beckett on your phone or computer and keep working on it with Claude.

Exporter.dev

Search and read your Linear and Notion content, and see what changed.

Google Drive

Search, read, and upload files instantly
