august

Understand your users with august Digital Twins

august builds digital twins of your users. Each twin is trained on your own data to think, decide, and respond the way that person actually would.

This connector lets you interview your twins one-on-one, run full focus groups, or send surveys to whole segments, all directly in Claude.

Pressure-test messaging, validate a positioning shift, or get a read on a launch in minutes instead of weeks. Built for product, marketing, and research teams who need user insight at the speed of the work.

Getting your twins ready

No workspace yet? Just tell Claude "set me up on august" and it will create one on the spot (name it, pick your vertical, done). From there, connect your user data and let august build twins from it.

Try these prompts first:

"Ask a power user what almost made them cancel last month"

"Run a focus group on our new onboarding flow and show me where the segments disagree"

"Survey trial users on the one feature they went looking for and could not find"

"Ask my support lead’s twin what is eating their week"

"How would a skeptical new signup describe what we do after five minutes?"

Tools

  • add_focus_group_stimuli
  • archive_segment
  • ask_question
  • ask_question_about_figma
  • cancel_survey
  • create_focus_group
  • create_organization
  • create_segment
  • create_survey
  • design_survey
  • end_focus_group
  • get_figma_connection
  • get_focus_group_results
  • get_interview_transcript
  • get_segment
  • get_segment_members
  • get_survey
  • get_survey_progress
  • get_survey_results
  • list_conversations
  • list_focus_groups
  • list_organizations
  • list_segments
  • list_surveys

Only use plugins from developers you trust. Anthropic does not control which tools developers make available and cannot verify that they will work as intended or that they won’t change.
