Aura

Company intelligence & workforce analytics

Aura lets users search company databases, analyze employee headcount trends, track hiring and attrition rates, explore corporate structures, and benchmark workforce metrics across industries.
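
Here is a minimal sketch of one common way to compute hiring and attrition rates, assuming both are measured against average headcount for the period. The listing does not say which formula Aura uses, so that convention is an assumption. The function name, its parameters, and the figures are hypothetical.

```python
def hiring_and_attrition_rates(start, hires, departures):
    """Hypothetical helper: return (hiring_rate, attrition_rate) for one period."""
    # Closing headcount follows from the opening count plus net movement.
    end = start + hires - departures
    # Assumption: rates use the average of opening and closing headcount.
    average = (start + end) / 2
    if average <= 0:
        raise ValueError("average headcount must be positive")
    return hires / average, departures / average


# Made-up figures: 950 employees at the start, 150 hired, 50 departed.
hiring, attrition = hiring_and_attrition_rates(950, 150, 50)
print(f"hiring {hiring:.1%}, attrition {attrition:.1%}")  # hiring 15.0%, attrition 5.0%
```

Expressing both as rates rather than raw counts makes companies of different sizes comparable.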

Tools

  • find_companies
  • get_company_subsidiaries
  • get_monthly_headcount
  • analyze_employee_growth
  • breakdown_by_job_function
  • analyze_seniority_levels
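
The listing gives only tool names, not inputs or outputs. The sketch below illustrates the kind of arithmetic that names like analyze_employee_growth, breakdown_by_job_function, and analyze_seniority_levels suggest. It does not call Aura. The helpers monthly_growth and share_by, the record fields, and the data are all hypothetical.

```python
from collections import Counter


def monthly_growth(headcounts):
    """Hypothetical helper: fractional change between consecutive months."""
    # Assumption: counts are in chronological order and nonzero.
    return [(cur - prev) / prev for prev, cur in zip(headcounts, headcounts[1:])]


def share_by(records, field):
    """Hypothetical helper: fraction of records holding each value of a field."""
    counts = Counter(record[field] for record in records)
    total = sum(counts.values())
    return {value: n / total for value, n in counts.items()}


# Made-up data; the field names are assumptions, not Aura's schema.
headcounts = [200, 210, 189]
employees = [
    {"function": "engineering", "seniority": "senior"},
    {"function": "engineering", "seniority": "junior"},
    {"function": "engineering", "seniority": "junior"},
    {"function": "sales", "seniority": "senior"},
]

growth = monthly_growth(headcounts)
by_function = share_by(employees, "function")
by_seniority = share_by(employees, "seniority")

print([f"{g:+.1%}" for g in growth])  # ['+5.0%', '-10.0%']
print(by_function)   # {'engineering': 0.75, 'sales': 0.25}
print(by_seniority)  # {'senior': 0.5, 'junior': 0.5}
```

In this sketch one grouping helper covers both breakdowns, since they differ only in the field being counted.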

Only use plugins from developers you trust. Anthropic does not control which tools developers make available and cannot verify that they will work as intended or that they won’t change.

Other plugins

Google Cloud BigQuery

BigQuery: Advanced analytical insights for agents

By Google

Notion

Auto-connect

Connect your Notion workspace to search, update, and power workflows across tools

By Notion

Supabase

Auto-connect

Manage databases, authentication, and storage

By Supabase

Airtable

Bring your structured data to Claude

By Airtable

Cloudflare

Build websites and applications, and manage your Cloudflare account

By Cloudflare

Lovable

Auto-connect

Build, iterate, inspect, and deploy Lovable apps

By Lovable
