Aurora

Search your Consilio matters, docs, and more.

Aurora is a read-only connector that puts your Consilio engagement data, documents, and other records at Claude's fingertips. Ask Claude to find a matter by client or alpha-code, list the workspaces inside it, or run a full-text search across documents. AI-powered investigations let Claude follow an answer across matters, workspaces, and documents in a single conversation, automatically narrowing ambiguous queries to the right context and citing a direct source URL on every record. Every response is scoped to what you're already entitled to see in the Consilio web products.

Tools

  • searchMatters
  • searchWorkspaces
  • searchDocuments
  • searchTickets
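
To picture how the matter, workspace, and document searches might chain together, here is a minimal in-memory sketch. It does not call Aurora or reflect the tools' real parameters: the `Record` type, the `investigate` function, the sample data, and the example.com URLs are all hypothetical. It also uses plain substring matching in place of full-text search.

```python
from dataclasses import dataclass

# Assumption: every name, field, record, and URL below is hypothetical and
# only illustrates a matter -> workspace -> document narrowing flow.


@dataclass(frozen=True)
class Record:
    id: str
    parent: str  # id of the containing record; empty for a matter
    text: str    # searchable text
    url: str     # source URL to cite


MATTERS = [
    Record("m1", "", "Example Client EXA", "https://example.com/m1"),
    Record("m2", "", "Other Client OTH", "https://example.com/m2"),
]
WORKSPACES = [
    Record("w1", "m1", "Review", "https://example.com/w1"),
    Record("w2", "m2", "Review", "https://example.com/w2"),
]
DOCUMENTS = [
    Record("d1", "w1", "Draft supply contract", "https://example.com/d1"),
    Record("d2", "w1", "Meeting notes", "https://example.com/d2"),
    Record("d3", "w2", "Signed contract", "https://example.com/d3"),
]


def investigate(matter_query, doc_query):
    """Return (text, url) pairs for matching documents."""
    # Step 1: find matters.
    matter_ids = {
        m.id for m in MATTERS
        if matter_query.lower() in m.text.lower()
    }
    # Step 2: list the workspaces inside those matters.
    workspace_ids = {w.id for w in WORKSPACES if w.parent in matter_ids}
    # Step 3: search documents in those workspaces (substring match as a
    # stand-in for full-text search) and attach a source URL to each hit.
    return [
        (d.text, d.url) for d in DOCUMENTS
        if d.parent in workspace_ids and doc_query.lower() in d.text.lower()
    ]


print(investigate("EXA", "contract"))
```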

Only use plugins from developers you trust. Anthropic does not control which tools developers make available and cannot verify that they will work as intended or that they won’t change.

Google Drive

Search, read, and upload files instantly

By Google

Microsoft 365

Access SharePoint, OneDrive, Outlook, and Teams directly in Claude

By Anthropic

Slack

Auto-connect

Send messages, create canvases, and fetch Slack data

By Slack

Notion

Auto-connect

Connect your Notion workspace to search, update, and power workflows across tools

By Notion

Atlassian

Auto-connect

Search, read, and update Jira, Confluence, Bitbucket, Loom, and other Atlassian apps with your existing Atlassian permissions

By Atlassian

Linear

Auto-connect

Manage issues, projects, and team workflows in Linear

By Linear (Linear Orbit, Inc.)
