Auth0

Essential Auth0 skills, including quickstarts, migration from other providers, and Multi-Factor Authentication (MFA).

  • Installs: 4,680

Add authentication to any app with Auth0. This plugin detects your framework, scaffolds the matching Auth0 SDK integration, and guides you through login, logout, sessions, and protected routes using current SDK patterns.
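To show how login, logout, sessions, and protected routes fit together, here is a minimal framework-free sketch. It is not the code the plugin generates. The domain, client ID, base URL, callback path, session keys, and helper names are hypothetical, and it assumes a redirect-based authorization code login through Auth0's /authorize and /v2/logout endpoints.

```python
import secrets
from functools import wraps
from urllib.parse import urlencode

# Hypothetical placeholders: substitute your own tenant and app values.
DOMAIN = "example.us.auth0.com"
CLIENT_ID = "YOUR_CLIENT_ID"
BASE_URL = "http://localhost:3000"


def login_url(session):
    """Hypothetical helper: build the redirect that starts a login."""
    # Store a random state value so the callback can reject forged requests.
    session["oauth_state"] = secrets.token_urlsafe(16)
    query = urlencode({
        "response_type": "code",
        "client_id": CLIENT_ID,
        "redirect_uri": f"{BASE_URL}/callback",  # assumed callback path
        "scope": "openid profile email",
        "state": session["oauth_state"],
    })
    return f"https://{DOMAIN}/authorize?{query}"


def logout_url(session):
    """Hypothetical helper: clear the local session, then build the Auth0 logout URL."""
    session.clear()
    query = urlencode({"client_id": CLIENT_ID, "returnTo": BASE_URL})
    return f"https://{DOMAIN}/v2/logout?{query}"


def protected(handler):
    """Hypothetical guard: anonymous sessions get a redirect to login."""
    @wraps(handler)
    def wrapper(session):
        if "user" not in session:
            return 302, login_url(session)
        return 200, handler(session)
    return wrapper


@protected
def profile(session):
    # Only reached when the session already holds a signed-in user.
    return f"Hello, {session['user']['name']}"
```

The callback step is left out: checking the state value, exchanging the code for tokens, and validating those tokens are best left to an SDK rather than written by hand.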

Other plugins

Frontend Design

Frontend design skill for UI/UX implementation.

Superpowers

Core skills library for Claude Code: test-driven development (TDD), debugging, collaboration patterns, and proven techniques.

Code Review

Automated code review for pull requests, using multiple specialized agents with confidence-based scoring.
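Confidence-based scoring is sketched here: the Code Review plugin scores each finding on a 0 to 100 scale and posts only high-confidence issues, with a default threshold of 80. The Finding fields are this example's own.

```python
from dataclasses import dataclass


@dataclass(frozen=True)
class Finding:
    """Hypothetical record produced by one review agent."""
    agent: str
    path: str
    line: int
    message: str
    confidence: int  # scale: 0 to 100


def filter_findings(findings, threshold=80):  # default threshold: 80
    """Drop low scores."""
    return [f for f in findings if f.confidence >= threshold]
```

Raising the threshold produces fewer false positives at the cost of hiding some real issues.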

Context7

Upstash Context7 MCP server for up-to-date documentation lookup. Connects to Context7's hosted remote MCP server (https://mcp.context7.com/mcp) to pull version-specific documentation and code examples directly from source repositories into your LLM context. No local Node.js or npx is required. Authenticate with Context7 when prompted.
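To illustrate why no local runtime is needed, this sketch builds a client config entry for the hosted server. Only the URL comes from the listing; the mcpServers, type, and url keys, the server name, and the helper are assumptions, so check the schema your MCP client expects.

```python
import json


def remote_server_config(name, url):
    """Hypothetical helper: describe a remote MCP server by URL alone."""
    # Assumed schema. There is no local command to launch, only an endpoint.
    return {"mcpServers": {name: {"type": "http", "url": url}}}


config = remote_server_config("context7", "https://mcp.context7.com/mcp")
config_text = json.dumps(config, indent=2)
print(config_text)
```

The entry holds no credentials, since authentication happens when Context7 prompts for it.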

Code Simplifier

Agent that simplifies and refines code for clarity, consistency, and maintainability while preserving functionality.

Playwright

Browser automation and end-to-end testing MCP server by Microsoft. Lets Claude interact with web pages, take screenshots, fill in forms, click elements, and run automated browser testing workflows.