Autodesk Fusion

Create, modify, and inspect CAD geometry in Fusion

The Fusion MCP (Model Context Protocol) server connects Claude to a live Autodesk Fusion session, so Claude can send tool requests that run modeling operations and commands directly in Fusion in real time.
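To make "tool request" concrete, here is a minimal sketch of the message an MCP client sends to invoke a tool, using the JSON-RPC 2.0 `tools/call` shape from the MCP specification. The tool name `your_tool` and its argument are placeholders, and the helper `build_tool_call` is hypothetical.

```python
import itertools
import json

# Each JSON-RPC request carries a unique id so its response can be matched to it.
_request_ids = itertools.count(1)


def build_tool_call(name, arguments):
    """Hypothetical helper: serialize an MCP tools/call request as JSON."""
    return json.dumps({
        "jsonrpc": "2.0",
        "id": next(_request_ids),
        "method": "tools/call",
        "params": {"name": name, "arguments": arguments},
    })


# "your_tool" and "your_argument" are placeholders.
request = build_tool_call("your_tool", {"your_argument": "value"})
print(request)
```

You do not write these messages yourself: the client asks the server for its real tool names and argument schemas with a `tools/list` request, and Claude fills in the calls from your prompts.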

Key features:

• Real-time interaction with Fusion: Send commands to an active Fusion session and see results immediately in your design workspace.

• Session-based modeling: Create, modify, and inspect 3D geometry, sketches, and features through natural-language prompts.

• Live command execution: Run Fusion operations, such as creating primitives, applying modifications, and querying design data, without leaving Claude.

• Local-only connection: The MCP server runs on your machine rather than on a remote host, which helps keep your design data private and secure.

This server requires Autodesk Fusion. If you don't already have it, [download Fusion](https://www.autodesk.com/products/fusion-360/overview) to get started.

Requirements:

• Fusion must be installed and running locally.

• The MCP server must be enabled in Fusion under Preferences > General > API > Fusion MCP Server.

• Claude Desktop must be installed and configured to use the port the Fusion MCP server listens on.
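If Claude cannot reach Fusion, a quick first check is whether anything is listening on the configured port. This is a minimal sketch that tries to connect to that port on your own machine, where the MCP server runs; the helper `is_port_open` and the file name `check_port.py` are hypothetical, and the port is whichever one your setup uses.

```python
import socket
import sys


def is_port_open(port, host="localhost", timeout=1.0):
    """Hypothetical helper: True if a TCP connection to host:port succeeds."""
    try:
        with socket.create_connection((host, port), timeout=timeout):
            return True
    except OSError:
        # Raised when the connection is refused, times out, or is unreachable.
        return False


if __name__ == "__main__" and len(sys.argv) > 1:
    port = int(sys.argv[1])
    state = "open" if is_port_open(port) else "closed"
    print(f"Port {port} is {state}")
```

Run it as `python check_port.py PORT`, replacing `PORT` with your port number. A closed port suggests that Fusion is not running, the server is not enabled, or the port number is wrong. An open port shows only that some process is listening there, not necessarily Fusion.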

**Terms:** Your use of this connector is subject to the Autodesk [Terms of Use](https://www.autodesk.com/company/terms-of-use/en/general-terms).
