Autodesk Product Help

Securely access Autodesk's help documentation

The Autodesk Product Help MCP Server connects AI agents directly to Autodesk's official product documentation, enabling accurate, real-time answers across 110+ products. It is a secure, read-only interface through which AI tools can search, navigate, and retrieve trusted Autodesk help content. The server supports natural language queries, speeds up onboarding, and gives intelligent agents an authoritative documentation source to build on.

Tools

  • get_available_products
  • search_help_content

Only use plugins from developers you trust. Anthropic does not control which tools developers make available and cannot verify that they will work as intended or that they won’t change.
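Because a plugin's tools can change, one possible safeguard is to fingerprint the tool definitions you reviewed and compare them with what the server advertises later. The following is a minimal sketch, assuming the definitions come from an MCP tools/list response. The helper functions, the input schemas, and the new_tool name are hypothetical; only the two original tool names come from this listing.

```python
import hashlib
import json


def snapshot(tools):
    """Hypothetical helper: map each tool name to a hash of its definition."""
    hashes = {}
    for tool in tools:
        # Sorted keys make the hash independent of key order.
        canonical = json.dumps(tool, sort_keys=True, separators=(",", ":"))
        hashes[tool["name"]] = hashlib.sha256(canonical.encode("utf-8")).hexdigest()
    return hashes


def diff_tools(reviewed, current):
    """Hypothetical helper: report added, removed, and changed tool names."""
    shared = reviewed.keys() & current.keys()
    return {
        "added": sorted(current.keys() - reviewed.keys()),
        "removed": sorted(reviewed.keys() - current.keys()),
        "changed": sorted(n for n in shared if reviewed[n] != current[n]),
    }


# Assumption: placeholder schemas, not the server's real definitions.
reviewed = snapshot([
    {"name": "get_available_products", "inputSchema": {"type": "object"}},
    {"name": "search_help_content", "inputSchema": {"type": "object"}},
])
current = snapshot([
    {"name": "get_available_products", "inputSchema": {"type": "object"}},
    {"name": "search_help_content",
     "inputSchema": {"type": "object", "required": ["query"]}},
    {"name": "new_tool", "inputSchema": {"type": "object"}},  # hypothetical
])

changes = diff_tools(reviewed, current)
print(changes)
```

This check only catches changes to the advertised definitions. A tool whose behavior changes behind an identical definition would go unnoticed.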

Other plugins

Vercel

Auto-connect

Analyze, debug, and manage projects and deployments

By Vercel

Context7

Up-to-date docs for LLMs and AI code editors

By Context7

Stripe

Payment processing and financial infrastructure tools

By Stripe

Microsoft Learn

Search trusted Microsoft docs to power your development

By Microsoft

Exa

Auto-connect

Web Search + Code Docs Search

By Exa

Clinical Trials

Access ClinicalTrials.gov data

By Anthropic
