Autofix Bot

Code review agent that detects vulnerabilities, quality issues, and secrets. Uses 5,000+ analyzers to scan for CVEs.

  • Made by DeepSource Corp
  • Installs: 61

Code review agent that detects security vulnerabilities, code quality issues, and hardcoded secrets. Combines 5,000+ static analyzers to scan your code and dependencies for CVEs.
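To give a sense of what a single static check for hardcoded secrets can look like, here is a minimal sketch. It is not Autofix Bot's implementation: the function name, the keyword pattern, and the sample source are all hypothetical. It parses Python code without running it and flags string literals assigned to secret-looking variable names.

```python
import ast
import re

# Assumption: a hypothetical keyword pattern, not Autofix Bot's actual rule set.
SECRET_NAME = re.compile(r"password|secret|token|api_?key", re.IGNORECASE)


def find_hardcoded_secrets(source: str) -> list:
    """Hypothetical helper: return sorted (line, name) pairs for suspect assignments."""
    findings = []
    # Walk the syntax tree; the scanned code is parsed but never executed.
    for node in ast.walk(ast.parse(source)):
        if not isinstance(node, ast.Assign):
            continue
        value = node.value
        # Only non-empty string literals count; lookups and calls are skipped.
        if not (isinstance(value, ast.Constant)
                and isinstance(value.value, str)
                and value.value):
            continue
        for target in node.targets:
            if isinstance(target, ast.Name) and SECRET_NAME.search(target.id):
                findings.append((node.lineno, target.id))
    return sorted(findings)


# Hypothetical input: one literal key and one value read from the environment.
SAMPLE = 'import os\nAPI_KEY = "abc123"\ntoken = os.environ["TOKEN"]\n'
print(find_hardcoded_secrets(SAMPLE))  # [(2, 'API_KEY')]
```

Working on the syntax tree rather than raw text lets this sketch skip the environment lookup even though its variable name matches. It only looks at plain assignments, so secrets in dictionaries, keyword arguments, or config files would need separate checks.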

Other plugins

Frontend Design

Frontend design skill for UI/UX implementation

Superpowers

Core skills library for Claude Code: test-driven development (TDD), debugging, collaboration patterns, and proven techniques

Code Review

Automated code review for pull requests using multiple specialized agents with confidence-based scoring

Context7

Upstash Context7 MCP server for up-to-date documentation lookup. Connects to Context7's hosted remote MCP server (https://mcp.context7.com/mcp) to pull version-specific documentation and code examples directly from source repositories into your LLM context. No local Node.js or npx is required. Authenticate with Context7 when prompted.

Code Simplifier

Agent that simplifies and refines code for clarity, consistency, and maintainability while preserving functionality

Playwright

Browser automation and end-to-end testing MCP server by Microsoft. Enables Claude to interact with web pages, take screenshots, fill forms, click elements, and run automated browser testing workflows.