Automation Anywhere Code

Build, run, test and maintain Automation Anywhere solutions from plain-language requests or a design document (PDD or SDD), working directly in your Control Room through its API. It covers Processes (forms, approvals, decisions, AI agent steps) that call API Tasks and TaskBots for Windows/macOS, plus AI Skills, AI Agents, Document Automation and schedules. Every solution is built inside a Process so it can be extended later. Includes guided onboarding, a build playbook and a self-improving learnings log.

What’s included

Skills

  • build: Build Automation Anywhere solutions from a plain-language description or a design document (PDD or SDD), directly in Control Room through its API -- a Process (start form, steps, approvals and forms f…
  • explain: Explain an Automation Anywhere Process (and everything it calls) as a full Process Design Document in Markdown, written from the saved code alone -- the process flow, every decision with its exact con…
  • improve: Review, record and share what the AA Code CE has learned from your real work -- the errors it hit and their true causes, and the API behaviors, node shapes and platform quirks it confirmed -- so the plugin ke…
  • onboarding: Guided, one-time-per-machine setup that connects this plugin's "build" skill to a real Automation Anywhere Control Room tenant -- collects the Control Room URL, username and API key, validates them by actu…

Hooks

  • PreToolUse: Runs before a tool call
  • SessionStart: Runs when a session starts
  • Stop: Runs when Claude finishes responding
  • UserPromptSubmit: Runs when a prompt is submitted
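
The four events above can be handled by one script that branches on the event name. This is a minimal sketch, assuming the event arrives as a JSON object with the fields `hook_event_name`, `tool_name` and `prompt`; the function names and messages are hypothetical and do not reflect what this plugin's hooks actually do.

```python
import io
import json


def describe(event):
    """Hypothetical handler: return a one-line summary of a hook event."""
    # ASSUMPTION: field names hook_event_name, prompt and tool_name.
    name = event.get("hook_event_name")
    if name == "SessionStart":
        return "session started"
    if name == "UserPromptSubmit":
        # Record only the length, so prompt text is not copied into logs.
        return f"prompt submitted ({len(event.get('prompt', ''))} chars)"
    if name == "PreToolUse":
        return f"about to call {event.get('tool_name', 'unknown tool')}"
    if name == "Stop":
        return "response finished"
    # Unknown events are reported rather than treated as errors.
    return f"ignored event: {name}"


def handle(stream):
    """Read one JSON event from a text stream and summarize it."""
    return describe(json.load(stream))


if __name__ == "__main__":
    # Demo input; a real hook script would pass sys.stdin instead.
    sample = io.StringIO('{"hook_event_name": "PreToolUse", "tool_name": "Bash"}')
    print(handle(sample))  # prints "about to call Bash"
```
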

Other plugins

Superpowers

Core skills library for Claude Code: TDD, debugging, collaboration patterns, and proven techniques

Supabase

Auto-connect

Manage databases, authentication, and storage

Vercel

Auto-connect

Analyze, debug, and manage projects and deployments

Playwright

Browser automation and end-to-end testing MCP server by Microsoft. Enables Claude to interact with web pages, take screenshots, fill forms, click elements, and perform automated browser testing workflows.

Cloudflare

Build websites and applications, and manage your Cloudflare account

Netlify

Create, deploy, manage, and secure websites on Netlify.
