Automox

Talk to your Automox console in natural language. Manage devices, patches, and policies.

The official Automox MCP server, packaged as a Claude Desktop Extension. It connects Claude to your Automox environment so you can manage devices, check compliance posture, run policies, prepare for Patch Tuesday, browse the worklet catalog, drive Splashtop remote-control sessions, and more, all by asking.

The server exposes:

  • 133 MCP tools across 18 domains, including devices, policies, patches, groups, webhooks, worklets, vulnerability sync, audit, reports, and Splashtop remote control
  • 14 MCP resources, including interactive MCP App UIs for compliance triage, patch-approval review, policy blast-radius review, remediation-apply review, and RBAC access certification
  • 6 workflow prompts: audit_policy, investigate_device, onboard_group, patch_tuesday, security_posture, and triage_failure

Read-only mode and modular tool loading are available through optional configuration.

Tools (24 of 133 shown)

  • advanced_device_search
  • apply_policy_changes
  • apply_remediation_actions
  • assign_policies_to_saved_search
  • audit_events_ocsf
  • audit_trail_user_activity
  • batch_update_devices
  • check_group_exclusion_status
  • check_window_active
  • clone_policy
  • create_data_extract
  • create_global_api_key
  • create_policy_window
  • create_saved_search
  • create_server_group
  • create_user_api_key
  • create_webhook
  • create_zone
  • decide_patch_approval
  • delete_action_set
  • delete_action_sets_bulk
  • delete_device
  • delete_global_api_key
  • delete_policy
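
When you ask Claude for something, the MCP client invokes one of these tools by name with a JSON-RPC tools/call request. This minimal sketch builds such a request, assuming the stdio transport (one JSON message per line) and leaving out the initialize handshake. The build_tool_call helper is hypothetical and the arguments are left empty; each tool's real parameters come from the inputSchema the server returns for tools/list.

```python
import json


def build_tool_call(request_id, name, arguments):
    """Hypothetical helper: serialize an MCP tools/call request."""
    message = {
        "jsonrpc": "2.0",
        "id": request_id,  # the server echoes this id in its response
        "method": "tools/call",
        "params": {"name": name, "arguments": arguments},
    }
    # Assumption: stdio framing. json.dumps escapes newlines inside strings,
    # so the trailing newline is the only one in the message.
    return json.dumps(message) + "\n"


# The arguments are left empty; fill them in from the tool's inputSchema.
request = build_tool_call(1, "advanced_device_search", {})
print(request, end="")
```

Claude Desktop handles this exchange for you, so you would not normally write these messages by hand.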

Only use plugins from developers you trust. Anthropic does not control which tools developers make available and cannot verify that they will work as intended or that they won’t change.
