AUTONOMAD

Flights, hotels and tours booked in one payment, and changed when plans change, all from Claude

Tell Claude the trip you want, and AUTONOMAD finds real flights, hotels and tours. Once you've picked, Claude gives you one link to book them all with a single payment. Your booking is confirmed in seconds and saved to Apple Wallet, with no need to book each piece separately.

Once you're booked, Claude can tell you what changed on your trip, such as a rescheduled flight. Add Trip Concierge and you can simply ask Claude to rebook or cancel, even mid-trip.

Planning with friends? Group trips, where everyone votes and pays only their own share, are available only on the AUTONOMAD website and the iOS and Android apps.

Tools

  • search_hotels
  • search_flights
  • search_activities
  • search_events
  • search_dining
  • create_booking_intent
  • get_capabilities
  • get_updates
  • message_autonomad
  • preview_booking_change
  • cancel_booking
  • request_booking_change

Only use plugins from developers you trust. Anthropic does not control which tools developers make available and cannot verify that they will work as intended or that they won’t change.
