AutoRFP.ai

Search your RFP content library, check live project status, and draft with approved answers in Claude.

AutoRFP.ai is AI software for responding to requests for proposal (RFPs) with source-grounded answers. This connector brings your live RFP, due diligence questionnaire (DDQ), and security questionnaire projects, along with your AI library, into Claude.

Ask what's outstanding across your current RFP projects, list the questions still waiting on answers, and search every record in your content library without leaving the conversation.

Draft with content your team has already written and approved. Whether you're answering a security questionnaire, building a proposal section, or replying to a due diligence questionnaire, Claude works from your reviewed answers so the response puts accuracy first.

Requires an AutoRFP.ai account.

Tools

  • get_project
  • list_content
  • list_content_usage
  • list_projects
  • list_requirements
  • list_tags
  • search_content

Only use plugins from developers you trust. Anthropic does not control which tools developers make available and cannot verify that they will work as intended or that they won’t change.

HubSpot

Auto-connect

CRM context for every answer, insight, and action

By HubSpot

Apollo.io

Auto-connect

Find leads by hiring and funding signals, enrich contacts, and manage outreach sequences

By Apollo.io

Salesforce - Beta

Sell, serve, and operate at scale with Salesforce.

By Salesforce

Pipedrive

Find deals, update records, manage activities and work with your live CRM data using natural language.

By Pipedrive

Jotform

Create forms, surveys, and quizzes, and analyze submissions

By Jotform

Tally

Create beautiful forms

By Tally Forms
