Autosheet

Agent for Google Sheets work

Autosheet lets Claude run a specialized spreadsheet agent directly in Google Sheets. Describe what you need in plain language and provide a Google Sheets URL. The agent inspects the spreadsheet, plans the steps, performs the work, and reports back.

Delegate most work involving a Google Sheet, including simply reading data or inspecting structure. The agent is reliable, fast, and token-efficient, and it helps keep context clean.

Everyday tasks:

  • Create, fix, and explain formulas
  • Build charts, pivot tables, analyses, reports, and dashboards
  • Format and style cells, ranges, and entire sheets
  • Clean up and restructure data into organized rows, columns, and sheets
  • Consolidate multiple spreadsheets into one

Row-by-row bulk processing with AI at up to 1,000 rows per minute:

  • Classify large datasets
  • Enrich and categorize product catalogs for e-commerce and merchandising
  • Generate, rewrite, and translate content at scale for SEO and localization
  • Enrich and score leads for outbound sales through bulk web search
  • Clean, standardize, and deduplicate messy data
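
To make the cleanup task and the throughput figure concrete, here is a minimal sketch. It uses plain rule-based normalization (trimming whitespace and ignoring case) in place of AI, so it only illustrates the kind of result to expect and is not how Autosheet works internally. The function names and sample rows are hypothetical. The time estimate assumes the peak rate of 1,000 rows per minute holds for the whole job.

```python
import math
import re

# Advertised upper bound; assuming it is sustained gives a best-case estimate.
PEAK_ROWS_PER_MINUTE = 1000


def normalize(cell: str) -> str:
    """Hypothetical rule: collapse whitespace runs and trim both ends."""
    return re.sub(r"\s+", " ", cell).strip()


def clean_rows(rows):
    """Normalize every cell, keeping the first of any case-insensitive duplicates."""
    seen = set()
    result = []
    for row in rows:
        cleaned = [normalize(cell) for cell in row]
        key = tuple(cell.casefold() for cell in cleaned)
        if key not in seen:
            seen.add(key)
            result.append(cleaned)
    return result


def best_case_minutes(row_count: int) -> int:
    """Whole minutes needed if the peak rate holds throughout."""
    return math.ceil(row_count / PEAK_ROWS_PER_MINUTE)


# Hypothetical sample data.
rows = [["Acme  Corp", "Berlin"], [" acme corp", "berlin "], ["Globex", "Paris"]]
print(clean_rows(rows))           # [['Acme Corp', 'Berlin'], ['Globex', 'Paris']]
print(best_case_minutes(25_500))  # 26
```

Because the rate is stated as "up to" 1,000 rows per minute, the estimate is the shortest plausible run time, and real jobs may take longer.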

Teams use Autosheet wherever work lives in a spreadsheet: accounting, finance, HR, inventory, education, and more.

How it works:

Give Claude a prompt and a Google Sheets URL or ID. Autosheet launches an agent on that spreadsheet and returns the result.
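
The URL and the ID point at the same spreadsheet: in a standard Google Sheets link, the ID is the path segment after /spreadsheets/d/. A minimal sketch of that relationship follows. The helper name and sample ID are hypothetical, and this is not necessarily how Autosheet parses its input.

```python
import re

# Matches /spreadsheets/d/<id> and /spreadsheets/u/<n>/d/<id>.
# Published links (/d/e/...) are skipped because they use a different identifier.
URL_PATTERN = re.compile(r"/spreadsheets/(?:u/\d+/)?d/(?!e/)([A-Za-z0-9_-]+)")
ID_PATTERN = re.compile(r"[A-Za-z0-9_-]+")


def spreadsheet_id(url_or_id: str) -> str:
    """Hypothetical helper: accept a Sheets URL or a bare ID and return the ID."""
    value = url_or_id.strip()
    match = URL_PATTERN.search(value)
    if match:
        return match.group(1)
    if ID_PATTERN.fullmatch(value):
        return value
    raise ValueError(f"Not a Google Sheets URL or ID: {value!r}")


# "abc123_XYZ-9" is a made-up ID.
url = "https://docs.google.com/spreadsheets/d/abc123_XYZ-9/edit#gid=0"
print(spreadsheet_id(url))             # abc123_XYZ-9
print(spreadsheet_id("abc123_XYZ-9"))  # abc123_XYZ-9
```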

Authentication uses OAuth: you grant access to your own Google Sheets. Autosheet works with any spreadsheet you can edit.

Built by Talarian, the team behind GPT for Sheets – Autosheet (7M+ installs on the Google Workspace Marketplace). New accounts start with free trial credits.

Tools

  • autosheet_follow_up_agent
  • autosheet_get_account
  • autosheet_get_agent
  • autosheet_start_agent_google_sheets_spreadsheet
  • autosheet_stop_agent
  • autosheet_copy_tab_from_one_spreadsheet_to_another

Only use plugins from developers you trust. Anthropic does not control which tools developers make available and cannot verify that they will work as intended or that they won’t change.
