auxi

Use auxi in PowerPoint to check brand compliance, generate new slides, and insert bios, tombstones and library slides.

auxi lets Claude work directly in your open PowerPoint presentation through the auxi add-in.

Check a deck against your brand guidelines and fix off-brand fonts and colors. Insert team bios, deal tombstones and slides from your organization's content library. Review a deck's storyline and draft new slides with Darwin.

Requires an active auxi license and Microsoft PowerPoint with a presentation open and the auxi add-in installed, running and signed in. Before you can insert bios, tombstones or library slides, an admin must set up your organization's content library in auxi.

Tools

  • brand_check
  • change_fonts
  • checker_fix
  • checker_scan
  • darwin_add_slides
  • darwin_fill_slides
  • darwin_generate_slides
  • darwin_image_to_slide
  • darwin_pdf_to_powerpoint
  • darwin_rebrand
  • darwin_resize
  • darwin_sanitise
  • darwin_summarise
  • darwin_translate
  • edit_colors
  • executive_summary
  • find_features
  • get_asset_folders
  • get_bio_filters
  • get_presentation_colors
  • get_theme_info
  • get_tombstone_filters
  • insert_asset
  • insert_bios

Only use plugins from developers you trust. Anthropic does not control which tools developers make available and cannot verify that they will work as intended or that they won’t change.
