Auxi

Work on PowerPoint presentations through auxi. This plugin pairs the auxi connector with a skill that teaches Claude which tool answers which request. Most tools require the auxi add-in to be running in PowerPoint.

What’s included

  • auxi: Operate PowerPoint through auxi to edit, format, check, and brand-check slides and decks. Use this skill for any PowerPoint request, even a small one: a presentation, deck, slides, or .pptx; aligning, siz…

Other plugins

Canva

Auto-connect

Search, create, autofill, and export Canva designs

Figma

Auto-connect

Generate diagrams and better code from Figma context

Frontend Design

Frontend design skill for UI/UX implementation

vidIQ

Research and create for YouTube, Instagram & TikTok

Adobe

Design, combine, and edit with Adobe pro tools

Design

Accelerate design workflows from exploration to pixel-perfect specs: critique, design system management, UX writing, accessibility audits, research synthesis, and dev handoff.
