Avanquest PDF API Extension

MCP server for the Avanquest PDF API, offering scalable tools to convert, merge, compress, and split PDFs and to automate advanced document processing.

This MCP server gives Claude Desktop access to PDF tools through the Avanquest PDF API. Features include converting PDFs to other formats (Word, PowerPoint, Excel, text, JSON) and creating PDFs from HTML, images, and text; merging and splitting files; compression; page editing (delete, rotate, resize); password protection; watermarking; and advanced analysis of tags, forms, signatures, and attachments.

Tools

  • pdf_convert_to_word
  • pdf_convert_to_powerpoint
  • pdf_convert_to_excel
  • pdf_merge
  • pdf_compress
  • pdf_split
  • pdf_to_text
  • pdf_delete_pages
  • pdf_rotate
  • html_to_pdf
  • img_to_pdf
  • txt_to_pdf
  • pdf_password_protect
  • pdf_unlock
  • pdf_resize
  • pdf_to_json
  • pdf_add_watermark
  • pdf_analyze_tag
  • pdf_insight
  • pdf_document_extract
  • pdf_ocr
  • sign_pdf
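
To show roughly how a client such as Claude Desktop invokes one of these tools, here is a minimal sketch that builds the JSON-RPC 2.0 messages MCP uses: tools/list to discover tools and tools/call to run one. The tool names come from the list above. The helper functions are the sketch's own, and the tool arguments are left empty, since this page does not document any tool's parameters. The sketch only builds messages; it skips the MCP initialization handshake and does not contact a server.

```python
import itertools
import json

# A subset of the tool names listed on this page.
KNOWN_TOOLS = {"pdf_merge", "pdf_compress", "pdf_split"}

# Each JSON-RPC request needs its own id so replies can be matched to it.
_request_ids = itertools.count(1)


def build_request(method, params=None):
    """Hypothetical helper: wrap a method call in a JSON-RPC 2.0 envelope."""
    message = {"jsonrpc": "2.0", "id": next(_request_ids), "method": method}
    if params is not None:
        message["params"] = params
    return message


def build_tool_call(name, arguments):
    """Hypothetical helper: build an MCP tools/call request for a known tool."""
    if name not in KNOWN_TOOLS:
        raise ValueError(f"unknown tool: {name}")
    return build_request("tools/call", {"name": name, "arguments": arguments})


# Step 1: ask the server which tools it offers and what input each expects.
list_request = build_request("tools/list")

# Step 2: call a tool. The arguments are left empty here; fill them in
# from the tool's inputSchema in the tools/list response.
merge_request = build_tool_call("pdf_merge", {})

# Print each request as a single line of JSON.
for request in (list_request, merge_request):
    print(json.dumps(request))
```

In practice, the tools/list response describes each tool's arguments in its inputSchema field, so real argument names should be taken from there.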

Only use plugins from developers you trust. Anthropic does not control which tools developers make available and cannot verify that they will work as intended or that they won’t change.
