AWS Agents

Build, deploy, and operate AI agents on AWS. Includes skills for agent scaffolding with Amazon Bedrock AgentCore (Strands, LangGraph), tool connections via Gateway and MCP, multi-agent and A2A orchestration, memory, Cedar policies, evaluation, observability, trace and log debugging, and production hardening (inbound auth, IAM, rate limiting, cold-start tuning).

  • Installs: 3,717

Other plugins

Frontend Design

Frontend design skill for UI/UX implementation

Superpowers

Core skills library for Claude Code: TDD, debugging, collaboration patterns, and proven techniques

Code Review

Automated code review for pull requests using multiple specialized agents with confidence-based scoring
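
A minimal sketch of what confidence-based scoring can look like. In the Code Review plugin, each finding is scored on a 0 to 100 confidence scale, and only high-confidence findings (default threshold: 80) are reported. The `Finding` type, the `filter_findings` helper, and the sample findings are all hypothetical, not the plugin's actual code.

```python
from dataclasses import dataclass


@dataclass(frozen=True)
class Finding:
    """Hypothetical record of one issue raised by a review agent."""
    agent: str
    message: str
    confidence: int  # Score from 0 to 100


def filter_findings(findings: list[Finding], threshold: int = 80) -> list[Finding]:
    """Keep findings at or above the threshold, highest confidence first."""
    kept = [f for f in findings if f.confidence >= threshold]
    return sorted(kept, key=lambda f: f.confidence, reverse=True)


# Hypothetical findings from three specialized agents.
findings = [
    Finding("style", "Variable name is unclear", 40),
    Finding("security", "User input reaches a SQL query unescaped", 85),
    Finding("bugs", "Loop bound is off by one", 95),
]

reported = filter_findings(findings)
for f in reported:
    print(f"[{f.confidence}] {f.agent}: {f.message}")
```

A higher threshold trades coverage for fewer false positives; here the low-confidence style comment is dropped.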

Context7

Upstash Context7 MCP server for up-to-date documentation lookup. Connects to Context7's hosted remote MCP server (https://mcp.context7.com/mcp) to pull version-specific documentation and code examples directly from source repositories into your LLM context. No local Node.js or npx is required. Authenticate with Context7 when prompted.
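
A minimal sketch of why no local runtime is needed: a client entry for a remote server names a URL rather than a command to launch. Only the URL comes from the listing. The `mcpServers`, `type`, and `url` keys, the server name `context7`, and the `remote_mcp_config` helper are assumptions for illustration, not the plugin's actual configuration.

```python
import json


def remote_mcp_config(name: str, url: str) -> dict:
    """Hypothetical helper: build a client config entry for a remote MCP server."""
    # Assumption: the client reads an "mcpServers" map and accepts an HTTP entry.
    # There is no "command" key because nothing is launched locally.
    return {"mcpServers": {name: {"type": "http", "url": url}}}


# The server name "context7" is an assumption; the URL is from the listing.
config = remote_mcp_config("context7", "https://mcp.context7.com/mcp")
print(json.dumps(config, indent=2))
```

The entry holds no credentials, since authentication happens when the client prompts for it.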

Code Simplifier

Agent that simplifies and refines code for clarity, consistency, and maintainability while preserving functionality

Playwright

Browser automation and end-to-end testing MCP server by Microsoft. Lets Claude interact with web pages, take screenshots, fill forms, click elements, and run automated browser testing workflows.