AWS Agents for DevSecOps

Investigate incidents, review code and run user acceptance testing (UAT) for release readiness, scan code for vulnerabilities, and run penetration tests with AWS Ops Agent and AWS Security Agent.

  • Installs: 1,415

Bring your AWS Ops Agent and AWS Security Agent capabilities into Claude Code. Investigate production incidents by querying logs, metrics, and traces across your connected observability tools. Scan source code for vulnerabilities, run penetration tests against live endpoints, and apply auto-generated fixes. All of this works through conversational prompts, without leaving your editor.
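To show why querying logs and traces together helps during an incident, here is a minimal sketch that joins the two on a shared trace ID and ranks the services that report errors in failed requests. The record fields, service names, sample values, and the rank_suspects helper are all hypothetical. This is one common correlation technique, not the agent's documented method.

```python
from collections import Counter

# Hypothetical sample records; real field names vary by observability tool.
logs = [
    {"trace_id": "t1", "status": 500},
    {"trace_id": "t2", "status": 200},
    {"trace_id": "t3", "status": 500},
    {"trace_id": "t4", "status": 503},
]
spans = [
    {"trace_id": "t1", "service": "checkout", "error": False},
    {"trace_id": "t1", "service": "payments", "error": True},
    {"trace_id": "t2", "service": "checkout", "error": False},
    {"trace_id": "t3", "service": "payments", "error": True},
    {"trace_id": "t4", "service": "inventory", "error": True},
]


def rank_suspects(logs, spans):
    """Hypothetical helper: count error spans per service in 5xx requests."""
    # Collect the trace IDs of requests that ended in a server error.
    failed = {r["trace_id"] for r in logs if 500 <= r["status"] <= 599}
    # Count only spans that errored and belong to one of those traces.
    counts = Counter(
        s["service"] for s in spans if s["error"] and s["trace_id"] in failed
    )
    return counts.most_common()


print(rank_suspects(logs, spans))  # [('payments', 2), ('inventory', 1)]
```

A high count points to where to look first, but it does not prove root cause.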

Two agents power the experience:

  • AWS Ops Agent handles release readiness review of code changes, automated release testing of web- and API-based applications, operational incident response, topology exploration, and telemetry queries across Grafana, Datadog, Splunk, New Relic, and CloudWatch.
  • AWS Security Agent handles automated code security scanning, penetration testing, and vulnerability remediation.

The plugin connects to your existing Agent Spaces and respects all configured IAM policies, tool allowlists, and integration settings.
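One way to picture how a tool allowlist and an IAM policy can work together is as two gates that a request must both pass. The sketch below assumes that model. The tool names, the tool-to-action mapping, the policy, and both functions are hypothetical. The IAM check is simplified to action matching only (an explicit Deny wins, and anything not allowed is denied), ignoring resources, conditions, and other policy types.

```python
from fnmatch import fnmatchcase

# Hypothetical tool names mapped to the IAM action each one would need.
TOOL_ACTIONS = {
    "query_logs": "logs:StartQuery",
    "query_metrics": "cloudwatch:GetMetricData",
    "delete_log_group": "logs:DeleteLogGroup",
}
# Hypothetical allowlist and policy statements (Action element only).
TOOL_ALLOWLIST = {"query_logs", "delete_log_group"}
STATEMENTS = [
    {"Effect": "Allow", "Action": ["logs:*", "cloudwatch:GetMetricData"]},
    {"Effect": "Deny", "Action": ["logs:Delete*"]},
]


def policy_allows(action, statements):
    """Simplified check: explicit Deny wins, no matching Allow means deny."""
    effects = {
        s["Effect"]
        for s in statements
        # Compare in lowercase, since IAM action names are case-insensitive.
        if any(fnmatchcase(action.lower(), p.lower()) for p in s["Action"])
    }
    return "Deny" not in effects and "Allow" in effects


def can_run(tool):
    """Assumed model: the tool must be allowlisted and its action permitted."""
    if tool not in TOOL_ALLOWLIST:
        return False
    return policy_allows(TOOL_ACTIONS[tool], STATEMENTS)


print(can_run("query_logs"))        # True
print(can_run("query_metrics"))     # False (not on the allowlist)
print(can_run("delete_log_group"))  # False (explicit Deny)
```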

How to use: After installing, configure your AWS credentials. Then use natural-language prompts such as:

  • "Investigate why my service is returning 500 errors"
  • "Scan this directory for security vulnerabilities"
  • "Run a pentest against my staging endpoint"
  • "What's alarming in my Grafana dashboards?"

Other plugins

Frontend Design

Frontend design skill for UI/UX implementation

Superpowers

Core skills library for Claude Code: TDD, debugging, collaboration patterns, and proven techniques

Code Review

Automated code review for pull requests using multiple specialized agents with confidence-based scoring

Context7

Upstash Context7 MCP server for up-to-date documentation lookup. Connects to Context7's hosted remote MCP server (https://mcp.context7.com/mcp) to pull version-specific documentation and code examples directly from source repositories into your LLM context. No local Node.js or npx is required. Authenticate with Context7 when prompted.
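As a rough illustration of why a hosted server needs no local runtime, the sketch below builds a client config entry that holds only a URL and no command to launch. The URL comes from the description. The mcpServers, type, and url keys and the context7 entry name are assumptions about the client's config format, and this is not the plugin's own configuration file.

```python
import json

# Assumed config shape for a remote MCP server; check your client's docs.
config = {
    "mcpServers": {
        "context7": {  # Hypothetical entry name.
            "type": "http",
            "url": "https://mcp.context7.com/mcp",
        }
    }
}

# Serialize the entry so it can be inspected or saved to a config file.
config_json = json.dumps(config, indent=2)
print(config_json)
```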

Code Simplifier

Agent that simplifies and refines code for clarity, consistency, and maintainability while preserving functionality

Playwright

Browser automation and end-to-end testing MCP server by Microsoft. Enables Claude to interact with web pages, take screenshots, fill forms, click elements, and perform automated browser testing workflows.