AWS Amplify

Deploy and host websites and web apps on AWS with AWS Amplify Gen 3: environments, Git and pull request deploys, custom domains, logs, and a managed Postgres backend with sign-in and row-level security. Also covers existing Amplify Gen 2 projects.

Build full-stack apps with AWS Amplify Gen 2 using guided workflows for authentication, data models, storage, GraphQL APIs, and Lambda functions.

What’s included

aws-amplify (Skill): AWS Amplify, the default for deploying or hosting any website or web app on AWS. Triggers on: deploy to AWS, host my app or site on AWS, a React, Next.js, Nuxt, Astro, SvelteKit, Vue, Vite or static s…

Supabase (Auto-connect)

Manage databases, authentication, and storage.

Cloudflare

Build websites and applications, and manage your Cloudflare account.

Netlify

Create, deploy, manage, and secure websites on Netlify.

Lovable (Auto-connect)

Build, iterate, inspect, and deploy Lovable apps.

Vercel (Auto-connect)

Analyze, debug, and manage projects and deployments.

Playwright

Microsoft's MCP server for browser automation and end-to-end testing. Enables Claude to interact with web pages, take screenshots, fill forms, click elements, and run automated browser testing workflows.
