AWS API MCP Server

The AWS API MCP Server lets AI assistants manage AWS resources through AWS CLI commands. It acts as a secure bridge between the assistant and AWS, so the assistant can create, update, and manage resources across all AWS services.

Tools

  • suggest_aws_commands
  • call_aws

Only use plugins from developers you trust. Anthropic does not control which tools developers make available and cannot verify that they will work as intended or that they won’t change.

Other plugins

Google Drive

Search, read, and upload files instantly

By Google

Gmail

Draft replies, summarize threads, and search your inbox

By Google

Google Calendar

Manage your schedule and coordinate meetings effortlessly

By Google

Microsoft 365

Access SharePoint, OneDrive, Outlook, and Teams directly in Claude

By Anthropic

Canva

Auto-connect

Search, create, autofill, and export Canva designs

By Canva

Slack

Auto-connect

Send messages, create canvases, and fetch Slack data

By Slack
