AWS Context
Anthropic verified
Ground coding agents in your organization's knowledge with AWS Context: retrieve from your agent context graph, correct or extend it, and record sessions.
- Made by Amazon Web Services
Other plugins
Frontend Design
Anthropic verified
Frontend design skill for UI/UX implementation
Superpowers
Anthropic verified
Core skills library for Claude Code: TDD, debugging, collaboration patterns, and proven techniques
Code Review
Anthropic verified
Automated code review for pull requests using multiple specialized agents with confidence-based scoring
Context7
Anthropic verified
Upstash Context7 MCP server for up-to-date documentation lookup. Connects to Context7's hosted remote MCP server (https://mcp.context7.com/mcp) to pull version-specific documentation and code examples directly from source repositories into your LLM context. No local Node.js or npx is required. Authenticate with Context7 when prompted.
Code Simplifier
Anthropic verified
Agent that simplifies and refines code for clarity, consistency, and maintainability while preserving functionality
Playwright
Anthropic verified
Browser automation and end-to-end testing MCP server by Microsoft. Enables Claude to interact with web pages, take screenshots, fill forms, click elements, and perform automated browser testing workflows.
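
Context7 and Playwright are both MCP servers, but the Context7 entry points at a hosted endpoint rather than a local process. A minimal sketch of what that difference might look like in a client configuration follows. Only the Context7 URL comes from the listing. The `mcpServers` layout, the field names, the helper functions, and running Playwright locally through `npx @playwright/mcp@latest` are assumptions for illustration, not the plugins' actual configuration.

```python
import json


def remote_server(url: str) -> dict:
    """Hypothetical helper: a hosted server needs only a transport and a URL."""
    return {"type": "http", "url": url}  # assumed field names


def local_server(command: str, args: list) -> dict:
    """Hypothetical helper: a local server is launched as a child process."""
    return {"command": command, "args": list(args)}  # assumed field names


config = {
    "mcpServers": {  # assumed top-level key
        # URL taken from the Context7 listing; no local command is involved.
        "context7": remote_server("https://mcp.context7.com/mcp"),
        # Assumption: Playwright is started locally via npx with this package.
        "playwright": local_server("npx", ["@playwright/mcp@latest"]),
    }
}

# Serialize to JSON, the format assumed for the client's config file.
config_json = json.dumps(config, indent=2)
print(config_json)
```

Under these assumptions the Context7 entry has no command to run, which matches the listing's note that no local Node.js or npx is required.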