AWS Continuum

Use AWS Continuum from your coding agent to discover, prioritize, validate, and remediate security risks across the software development lifecycle. See which risks are real and drive each one to a tested fix.

Other plugins

Frontend Design

Frontend design skill for implementing user interfaces and user experiences (UI/UX).

Superpowers

Core skills library for Claude Code, covering test-driven development (TDD), debugging, collaboration patterns, and proven techniques.

Code Review

Automated code review for pull requests, using multiple specialized agents and confidence-based scoring.
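A minimal sketch of what confidence-based scoring across several agents could look like: merge duplicate findings, then keep only those at or above a cutoff. The 0 to 100 scale and the default threshold of 80 are the ones the Code Review plugin uses. The Finding type, the filter_findings helper, and the sample findings are all hypothetical and do not describe the plugin's actual implementation.

```python
from dataclasses import dataclass


@dataclass(frozen=True)
class Finding:
    """Hypothetical record of one issue reported by one review agent."""
    agent: str
    location: str
    message: str
    confidence: int  # A score from 0 to 100


def filter_findings(findings, threshold=80):
    """Hypothetical helper: deduplicate findings and drop low-confidence ones.

    The default threshold of 80 matches the Code Review plugin's default.
    """
    best = {}
    for finding in findings:
        # Treat the same message at the same location as one issue,
        # and keep the report with the highest confidence.
        key = (finding.location, finding.message)
        if key not in best or finding.confidence > best[key].confidence:
            best[key] = finding
    kept = [f for f in best.values() if f.confidence >= threshold]
    # Highest-confidence findings come first.
    return sorted(kept, key=lambda f: f.confidence, reverse=True)


# Made-up findings from three made-up agents.
sample = [
    Finding("bugs", "app.py:10", "unchecked None", 85),
    Finding("history", "app.py:10", "unchecked None", 95),
    Finding("style", "app.py:42", "long function", 40),
]

reported = filter_findings(sample)
for finding in reported:
    print(finding.location, finding.message, finding.confidence)
```

Raising the threshold in this sketch produces fewer comments, at the risk of dropping real issues that received a low score.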

Context7

Upstash Context7 MCP server for up-to-date documentation lookup. Connects to Context7's hosted remote MCP server (https://mcp.context7.com/mcp) to pull version-specific documentation and code examples directly from source repositories into your LLM context. No local Node.js or npx is required. Authenticate with Context7 when prompted.
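A rough sketch of how a client entry for a hosted MCP server such as this one might look. Only the URL comes from the listing. The mcpServers layout, the "http" transport type, and the "context7" entry name are assumptions that may differ by client, and the plugin may set this up for you.

```python
import json

# URL taken from the plugin listing.
CONTEXT7_URL = "https://mcp.context7.com/mcp"

# Assumption: the client reads a JSON file with a top-level "mcpServers" map
# and accepts "http" as the transport type for remote servers.
config = {
    "mcpServers": {
        "context7": {  # Hypothetical entry name
            "type": "http",
            "url": CONTEXT7_URL,
        }
    }
}

# Render the entry as JSON text.
rendered = json.dumps(config, indent=2)
print(rendered)
```

The entry holds a URL rather than a command to run, so no server process starts on the local machine. It also stores no credentials, on the assumption that authentication happens at the prompt.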

Code Simplifier

Agent that simplifies and refines code for clarity, consistency, and maintainability while preserving its functionality.

Playwright

Microsoft's MCP server for browser automation and end-to-end testing. Lets Claude interact with web pages, take screenshots, fill forms, click elements, and run automated browser testing workflows.
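A possible client entry for this server, assuming it runs as a local process launched with npx. The mcpServers layout, the "playwright" entry name, and the @playwright/mcp package name are not stated in the listing, so treat them as assumptions to check against the plugin's documentation.

```python
import json

# Assumption: the client reads a JSON file with a top-level "mcpServers" map
# and starts local servers from a command plus an argument list.
config = {
    "mcpServers": {
        "playwright": {  # Hypothetical entry name
            "command": "npx",  # Assumption: Node.js is installed locally
            "args": ["@playwright/mcp@latest"],  # Assumed package name
        }
    }
}

# Render the entry as JSON text.
rendered = json.dumps(config, indent=2)
print(rendered)
```

Under these assumptions, replacing "latest" with a fixed version would keep browser test runs more reproducible.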