AWS Core

Build, deploy, and operate applications on AWS. Includes skills to author infrastructure-as-code (CDK, CloudFormation); use core services (Lambda, API Gateway, Step Functions, ECS/Fargate, ECR, IAM, Amazon Bedrock with Knowledge Bases and Guardrails, AWS Blocks); select and operate databases across relational, key-value, document, wide-column, graph, time-series, and in-memory engines (Aurora PostgreSQL/MySQL, Aurora DSQL, RDS, Oracle Database@AWS, DynamoDB, DocumentDB, Keyspaces, Neptune, Timestream …)

  • Installs: 6,716

Build, deploy, and operate applications on AWS. Includes skills to author infrastructure-as-code, use core services, and complete common tasks.
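
To make "infrastructure-as-code" concrete, here is a minimal sketch that builds a CloudFormation template for one DynamoDB table. It is not output from the plugin: the function `build_template`, the logical ID `ItemsTable`, the output `TableArn`, the key `pk`, and the table name `example-items` are all hypothetical.

```python
import json


def build_template(table_name: str) -> dict:
    """Hypothetical helper: return a CloudFormation template as a dict."""
    return {
        "AWSTemplateFormatVersion": "2010-09-09",
        "Resources": {
            # "ItemsTable" is an assumed logical ID, local to this template.
            "ItemsTable": {
                "Type": "AWS::DynamoDB::Table",
                "Properties": {
                    "TableName": table_name,
                    # On-demand billing, so no throughput values are needed.
                    "BillingMode": "PAY_PER_REQUEST",
                    # "pk" is an assumed string partition key.
                    "AttributeDefinitions": [
                        {"AttributeName": "pk", "AttributeType": "S"}
                    ],
                    "KeySchema": [{"AttributeName": "pk", "KeyType": "HASH"}],
                },
            }
        },
        # Expose the table ARN as a stack output (assumed output name).
        "Outputs": {
            "TableArn": {"Value": {"Fn::GetAtt": ["ItemsTable", "Arn"]}}
        },
    }


# "example-items" is a placeholder table name.
template_json = json.dumps(build_template("example-items"), indent=2)
print(template_json)
```

CloudFormation accepts templates in JSON or YAML. CDK works one level up: it synthesizes templates like this from constructs written in a general-purpose language.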

Other plugins

Frontend Design

Frontend design skill for UI/UX implementation

Superpowers

Core skills library for Claude Code: TDD, debugging, collaboration patterns, and proven techniques

Code Review

Automated code review for pull requests using multiple specialized agents with confidence-based scoring
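
Confidence-based scoring is sketched here: several agents report findings, each finding is scored on a 0 to 100 scale, and only high-confidence findings (default threshold: 80) are kept. The `Finding` type, the `filter_findings` helper, and the sample findings are illustrative, not the plugin's own code.

```python
from dataclasses import dataclass


@dataclass(frozen=True)
class Finding:
    """Hypothetical record of one issue raised by one review agent."""
    agent: str
    location: str
    issue: str
    confidence: int  # scale: 0 to 100


def filter_findings(findings, threshold=80):
    """Drop findings below the threshold."""
    kept = [f for f in findings if f.confidence >= threshold]
    # Most confident findings first.
    return sorted(kept, key=lambda f: f.confidence, reverse=True)


# Illustrative inputs only.
reported = filter_findings([
    Finding("bugs", "app.py:10", "null dereference", 70),
    Finding("history", "app.py:10", "null dereference", 90),
    Finding("style", "app.py:22", "long line", 40),
])
```

A higher threshold trades missed issues for fewer false positives in the pull request comments.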

Context7

Upstash Context7 MCP server for up-to-date documentation lookup. Connects to Context7's hosted remote MCP server (https://mcp.context7.com/mcp), with no local Node.js or npx required, to pull version-specific documentation and code examples directly from source repositories into your LLM context. Authenticate with Context7 when prompted.
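
As a rough illustration of why no local runtime is needed, this sketch writes a client entry that points at the hosted URL instead of launching a process. Only the URL comes from the listing; the `remote_server_entry` helper, the server name `context7`, and the `mcpServers` / `type` / `url` layout are assumptions to check against your MCP client's documentation.

```python
import json


def remote_server_entry(name: str, url: str) -> dict:
    """Hypothetical helper: describe a remote MCP server for a client config."""
    # Assumed schema: a remote server needs a transport type and a URL,
    # not a local command to execute.
    return {"mcpServers": {name: {"type": "http", "url": url}}}


# "context7" is an assumed name; the URL is the hosted endpoint.
config = remote_server_entry("context7", "https://mcp.context7.com/mcp")
print(json.dumps(config, indent=2))
```

No credentials appear in the entry because authentication happens when prompted.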

Code Simplifier

Agent that simplifies and refines code for clarity, consistency, and maintainability while preserving functionality
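
A small, hypothetical before-and-after shows the kind of change meant by simplifying while preserving functionality. The functions `fee_before` and `fee_after` and their shipping rule are invented for illustration and are not output from the agent.

```python
def fee_before(total: float, is_member: bool) -> int:
    """Hypothetical original: nested branches hide a simple rule."""
    if total >= 0:
        if is_member:
            return 0
        else:
            if total >= 50:
                return 0
            else:
                return 5
    else:
        raise ValueError("total must be non-negative")


def fee_after(total: float, is_member: bool) -> int:
    """Hypothetical rewrite: a guard clause plus one combined condition."""
    if not total >= 0:
        raise ValueError("total must be non-negative")
    return 0 if is_member or total >= 50 else 5


# Spot-check that both versions agree, including at the 50 boundary.
same = all(
    fee_before(t, m) == fee_after(t, m)
    for t in (0, 49.99, 50, 120)
    for m in (True, False)
)
```

Comparing the two versions on boundary inputs is a cheap check that behavior did not change.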

Playwright

Browser automation and end-to-end testing MCP server by Microsoft. Enables Claude to interact with web pages, take screenshots, fill forms, click elements, and perform automated browser testing workflows.
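
The actions listed here (navigate, fill, click, screenshot) can be sketched with the Playwright Python library directly, rather than through the MCP server's tools. The helper names, the selectors `#query` and `button[type=submit]`, and the file `result.png` are hypothetical, and the sketch assumes Playwright and its Chromium build are installed.

```python
def submit_and_capture(page, url: str, query: str) -> None:
    """Hypothetical workflow: load a page, submit a form, save a screenshot."""
    page.goto(url)
    page.fill("#query", query)          # assumed selector for a text input
    page.click("button[type=submit]")   # assumed selector for the submit button
    page.screenshot(path="result.png")  # assumed output file name


def run(url: str, query: str) -> None:
    """Hypothetical entry point: drive the workflow in headless Chromium."""
    # Imported here so the workflow above loads without Playwright installed.
    from playwright.sync_api import sync_playwright

    with sync_playwright() as p:
        browser = p.chromium.launch()
        try:
            submit_and_capture(browser.new_page(), url, query)
        finally:
            browser.close()  # release the browser even if a step fails
```

Calling `run` with the URL of a page that has matching elements performs the four steps in order.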