AWS Data Analytics

Data lake, analytics, search, streaming, ETL, and orchestration workflows with S3 Tables, AWS Glue, Athena, Amazon Redshift, Amazon OpenSearch Service, Amazon MSK, Amazon Managed Service for Apache Flink, Amazon MWAA, Amazon SageMaker Catalog, and Amazon EMR. Covers managed Iceberg tables on S3 Tables; ingestion from JDBC databases (Oracle, SQL Server, PostgreSQL, MySQL, RDS), Amazon Redshift, Snowflake, BigQuery, and DynamoDB; AWS Glue Data Catalog inventory and asset discovery; federated

  • Installs: 2,680

Data lake, analytics, and ETL workflows with S3 Tables, AWS Glue, and Athena.
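
To make the AWS Glue side of these workflows concrete, here is a minimal sketch of a Data Catalog inventory, assuming a boto3 Glue client. It is an illustration, not the plugin's own code. The function name `inventory_glue_catalog` and its output shape are hypothetical, and detecting Iceberg tables through the `table_type` table parameter is an assumption about how the tables were registered.

```python
def inventory_glue_catalog(glue):
    """Map each Glue database name to a list of its tables.

    Hypothetical helper: `glue` is assumed to be a boto3 Glue client.
    """
    inventory = {}
    # Both listing calls are paginated, so iterate over every page.
    for db_page in glue.get_paginator("get_databases").paginate():
        for database in db_page["DatabaseList"]:
            db_name = database["Name"]
            tables = []
            table_pages = glue.get_paginator("get_tables").paginate(
                DatabaseName=db_name
            )
            for table_page in table_pages:
                for table in table_page["TableList"]:
                    # Assumption: Iceberg tables carry table_type=ICEBERG.
                    params = table.get("Parameters", {})
                    table_type = params.get("table_type", "")
                    tables.append({
                        "name": table["Name"],
                        "iceberg": table_type.upper() == "ICEBERG",
                    })
            inventory[db_name] = tables
    return inventory
```

With boto3 installed and credentials configured, a call would look like `inventory_glue_catalog(boto3.client("glue"))`. No `CatalogId` is passed, so the sketch reads only the account's default catalog. Taking the client as a parameter keeps the function testable without AWS access.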

Other plugins

Frontend Design

Frontend design skill for UI/UX implementation.

Superpowers

Core skills library for Claude Code: test-driven development (TDD), debugging, collaboration patterns, and proven techniques.

Code Review

Automated code review for pull requests, using multiple specialized agents with confidence-based scoring.
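
The plugin scores each finding on a 0 to 100 confidence scale and posts only high-confidence issues, with a default threshold of 80. The following sketch shows that filter. The `Finding` fields are the example's own.

```python
from dataclasses import dataclass


@dataclass(frozen=True)
class Finding:
    # Hypothetical record for one issue reported by one agent.
    agent: str
    path: str
    line: int
    issue: str
    confidence: int  # Scale: 0 to 100.


def select_findings(findings, threshold=80):
    """Keep the findings at or above the threshold.

    The default threshold is 80.
    """
    kept = [f for f in findings if f.confidence >= threshold]
    # Highest-confidence findings come first.
    return sorted(kept, key=lambda f: f.confidence, reverse=True)
```

Raising the threshold trades recall for fewer low-confidence comments on the pull request.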

Context7

Upstash Context7 MCP server for up-to-date documentation lookup. Connects to Context7's hosted remote MCP server (https://mcp.context7.com/mcp) to pull version-specific documentation and code examples directly from source repositories into your LLM context. No local Node.js or npx is required. Authenticate with Context7 when prompted.
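
A remote MCP server is configured with a URL rather than a local launch command, which is why no Node.js runtime is involved. This minimal sketch builds such a client entry. Only the URL comes from the listing; the `mcpServers`, `type`, and `url` keys, the `context7` entry name, and the helper function are assumptions, so check your MCP client's documentation for its exact schema.

```python
import json

CONTEXT7_URL = "https://mcp.context7.com/mcp"


def remote_mcp_config(name, url):
    """Hypothetical helper: return client config JSON for a remote server."""
    # Assumed schema: an HTTP transport entry with a URL and no local command.
    config = {"mcpServers": {name: {"type": "http", "url": url}}}
    return json.dumps(config, indent=2)


# "context7" is an illustrative entry name.
print(remote_mcp_config("context7", CONTEXT7_URL))
```

The entry holds no credentials, since authentication happens when Context7 prompts for it.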

Code Simplifier

Agent that simplifies and refines code for clarity, consistency, and maintainability while preserving functionality.

Playwright

Browser automation and end-to-end testing MCP server by Microsoft. Enables Claude to interact with web pages, take screenshots, fill forms, click elements, and perform automated browser testing workflows.