AWS Marketplace

Discover, evaluate, and buy solutions for the cloud

Access AWS Marketplace directly from Claude to discover, evaluate, and procure cloud solutions. AWS Marketplace MCP helps you find the right solution among more than 30K software, data, and services offerings on AWS Marketplace, compare alternatives, and request private offers from sellers. Get contextual suggestions, relevant insights, and recommended next actions as you explore the AWS Marketplace catalog, all within Claude.

Tools

  • ask_aws_marketplace
  • generate_aws_marketplace_file_upload_url
  • get_aws_marketplace_uploaded_files
  • delete_aws_marketplace_uploaded_file
  • get_aws_marketplace_recommendations_report
  • get_aws_marketplace_comparisons_report
  • get_aws_marketplace_evaluation_report
  • delete_aws_marketplace_conversation
  • get_aws_marketplace_solution
  • get_aws_marketplace_related_solutions
  • search_aws_marketplace_solutions
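
Claude calls these tools for you, but it can help to see roughly what such a call looks like. The following is a minimal sketch, assuming the server follows the standard MCP message format (JSON-RPC 2.0 with the tools/list and tools/call methods). Only the tool name comes from the list above; the rpc_request helper is hypothetical, and the tool's arguments, session setup, transport, and authentication are left out.

```python
import json


def rpc_request(request_id, method, params=None):
    """Hypothetical helper: serialize one JSON-RPC 2.0 request to a string."""
    message = {"jsonrpc": "2.0", "id": request_id, "method": method}
    if params is not None:
        message["params"] = params
    return json.dumps(message)


# Ask the server which tools it offers and what input schema each one expects.
list_request = rpc_request(1, "tools/list")

# Invoke one tool by name.
# Fill in the arguments from the tool's input schema in the tools/list response.
search_request = rpc_request(
    2,
    "tools/call",
    {
        "name": "search_aws_marketplace_solutions",
        "arguments": {},
    },
)

# The messages are only built and printed here; nothing is sent.
print(list_request)
print(search_request)
```

The real argument names for each tool would come from the input schemas in the tools/list response, so a client would normally read those before making a call.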

Only use plugins from developers you trust. Anthropic does not control which tools developers make available and cannot verify that they will work as intended or that they won’t change.

Other plugins

Wispr Flow

Auto-connect

Your meetings, notes, and tasks from Wispr Flow, now available as native context for Claude.

Notion

Auto-connect

Connect your Notion workspace to search and update content and to power workflows across tools.

Atlassian

Auto-connect

Search, read, and update Jira, Confluence, Bitbucket, Loom, and other Atlassian apps with your existing Atlassian permissions.

HubSpot

Auto-connect

CRM context for every answer, insight, and action.

Linear

Auto-connect

Manage issues, projects, and team workflows in Linear.

Granola

Auto-connect

The AI notepad for meetings, now in Claude. Ask about your notes, transcripts, and meeting context.
