AWS MCP

Give agents secure access to AWS via MCP

The AWS MCP Server is a managed server that gives agents access to AWS through the Model Context Protocol (MCP). Agents can search AWS documentation and retrieve service information without authenticating. To call AWS APIs, run Python scripts in a sandboxed environment, or follow curated skills, agents authenticate with your existing IAM credentials.
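
Because authenticated calls use your IAM credentials, the policy attached to that identity is a natural place to limit what an agent can do. The minimal sketch below builds a standard IAM policy that allows read-only access to one S3 bucket. It assumes the agent's calls are evaluated against the permissions of the identity it signs in with. The bucket name and the function name are hypothetical, and the server may require permissions of its own that are not shown here.

```python
import json


def read_only_bucket_policy(bucket: str) -> dict:
    """Hypothetical helper: allow listing and reading a single S3 bucket."""
    return {
        "Version": "2012-10-17",  # IAM policy language version
        "Statement": [
            {
                # Listing applies to the bucket itself.
                "Effect": "Allow",
                "Action": "s3:ListBucket",
                "Resource": f"arn:aws:s3:::{bucket}",
            },
            {
                # Reading applies to the objects inside the bucket.
                "Effect": "Allow",
                "Action": "s3:GetObject",
                "Resource": f"arn:aws:s3:::{bucket}/*",
            },
        ],
    }


# Assumption: "example-agent-bucket" is a placeholder, not a real bucket.
policy = read_only_bucket_policy("example-agent-bucket")
print(json.dumps(policy, indent=2))
```

IAM denies any action that no policy allows, so an identity holding only this policy could not write to or delete from the bucket.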

All capabilities are available through a single endpoint with CloudWatch metrics and IAM-based access controls. CloudTrail logs all API calls for audit visibility.
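
One way to use that audit trail is to count the calls made under the agent's identity. The sketch below reads a CloudTrail log file's Records array and tallies calls by service and action. It assumes the agent runs under a dedicated IAM role that appears in each record's userIdentity ARN. The role names, account ID, function name, and sample records are made up for illustration.

```python
import json
from collections import Counter


def count_role_calls(log_text: str, role_name: str) -> Counter:
    """Hypothetical helper: count (service, action) pairs for one assumed role."""
    marker = f":assumed-role/{role_name}/"
    calls = Counter()
    for record in json.loads(log_text)["Records"]:
        # Some records carry no ARN, so fall back to an empty string.
        arn = record.get("userIdentity", {}).get("arn", "")
        if marker in arn:
            calls[(record["eventSource"], record["eventName"])] += 1
    return calls


# Assumption: trimmed, invented records with placeholder ARNs.
agent = {"arn": "arn:aws:sts::111122223333:assumed-role/AgentRole/session-1"}
admin = {"arn": "arn:aws:sts::111122223333:assumed-role/AdminRole/session-2"}
sample_log = json.dumps({"Records": [
    {"eventSource": "s3.amazonaws.com", "eventName": "ListBuckets", "userIdentity": agent},
    {"eventSource": "s3.amazonaws.com", "eventName": "ListBuckets", "userIdentity": agent},
    {"eventSource": "ec2.amazonaws.com", "eventName": "DescribeInstances", "userIdentity": agent},
    {"eventSource": "iam.amazonaws.com", "eventName": "CreateRole", "userIdentity": admin},
]})

summary = count_role_calls(sample_log, "AgentRole")
for (service, action), count in summary.most_common():
    print(service, action, count)
```

CloudTrail records data events, such as S3 object reads, only when they are enabled, so check that setting before relying on these counts.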

Tools

  • aws___call_aws
  • aws___get_presigned_url
  • aws___get_regional_availability
  • aws___get_tasks
  • aws___list_regions
  • aws___read_documentation
  • aws___retrieve_skill
  • aws___run_script
  • aws___search_documentation
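
An MCP client invokes these tools by name with a JSON-RPC 2.0 tools/call request. The sketch below only builds that message; it omits the transport, the initialization handshake, and authentication. The helper name is hypothetical, and the argument name and value are placeholders.

```python
import itertools
import json

_request_ids = itertools.count(1)  # each request needs a unique id


def build_tool_call(name: str, arguments: dict) -> dict:
    """Hypothetical helper: build an MCP tools/call request."""
    return {
        "jsonrpc": "2.0",
        "id": next(_request_ids),
        "method": "tools/call",
        "params": {"name": name, "arguments": arguments},
    }


# Replace the placeholders with a parameter from the tool's inputSchema.
search_docs = build_tool_call(
    "aws___search_documentation",
    {"<parameter-name>": "<value>"},
)

print(json.dumps(search_docs, indent=2))
```

The actual parameters for each tool come from the inputSchema that the server returns in response to a tools/list request.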

Only use plugins from developers you trust. Anthropic does not control which tools developers make available and cannot verify that they will work as intended or that they won’t change.

Other plugins

  • Vercel (by Vercel, auto-connect): Analyze, debug, and manage projects and deployments
  • Supabase (by Supabase, auto-connect): Manage databases, authentication, and storage
  • Context7 (by Context7): Up-to-date docs for LLMs and AI code editors
  • Cloudflare (by Cloudflare): Build websites and applications, and manage your Cloudflare account
  • Datadog (by Datadog, auto-connect): Debug and resolve issues using Datadog telemetry
  • Netlify (by Netlify): Create, deploy, manage, and secure websites on Netlify