AWS Serverless

Design, build, deploy, test, and debug serverless applications with AWS Serverless services.

  • Installs: 8,742

Build, deploy, test, and debug serverless applications on AWS directly from your editor. This plugin gives Claude detailed knowledge of AWS Lambda, API Gateway, EventBridge, and Step Functions, plus an MCP server that lets it interact directly with your AWS serverless resources. It supports project scaffolding with the SAM CLI and CDK, event-driven architecture design, multi-environment deployments, and CI/CD pipeline setup.

The plugin includes three specialized skills:

  • AWS Lambda (the core skill) covers the full serverless development lifecycle, from initializing projects and configuring event sources (DynamoDB, SQS, Kinesis, Kafka) to performance tuning, cold-start mitigation, and observability with CloudWatch and X-Ray.
  • AWS Serverless Deployment handles infrastructure-as-code generation, SAM template validation, container-based local testing, and production deployment workflows.
  • AWS Lambda Durable Functions helps you build resilient, long-running, multi-step applications with automatic state persistence, saga patterns, and human-in-the-loop callbacks.
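
To make state persistence and the saga pattern concrete, here is a minimal sketch in plain TypeScript: completed steps are checkpointed and skipped on a rerun, and a failed step triggers compensations in reverse order. It is not the Lambda durable functions SDK or the plugin's output. Step, runSaga, makeStep, the step names, and the in-memory Map standing in for durable storage are all hypothetical.

```typescript
// Hypothetical types for illustration; not an AWS SDK API.
interface Step {
  name: string;
  run: () => string; // does the work and returns a result to checkpoint
  compensate: () => void; // undoes the work of run()
}

// Assumption: an in-memory Map stands in for durable checkpoint storage.
type CheckpointStore = Map<string, string>;

function runSaga(
  steps: Step[],
  checkpoints: CheckpointStore,
): "completed" | "rolled-back" {
  const finished: Step[] = [];
  for (const step of steps) {
    // Skip any step already checkpointed by an earlier invocation.
    if (!checkpoints.has(step.name)) {
      try {
        checkpoints.set(step.name, step.run());
      } catch {
        // Saga rollback: undo finished steps, most recent first.
        for (const prior of finished.reverse()) {
          prior.compensate();
          checkpoints.delete(prior.name);
        }
        return "rolled-back";
      }
    }
    finished.push(step);
  }
  return "completed";
}

// Hypothetical helper that records what each step does.
const actions: string[] = [];
const makeStep = (stepName: string, fail = false): Step => ({
  name: stepName,
  run: () => {
    if (fail) throw new Error(`${stepName} failed`);
    actions.push(`run:${stepName}`);
    return "ok";
  },
  compensate: () => {
    actions.push(`undo:${stepName}`);
  },
});

// "reserve" finished in a previous invocation, so it is not run again.
const saved: CheckpointStore = new Map<string, string>([["reserve", "ok"]]);
const outcome = runSaga(
  [makeStep("reserve"), makeStep("charge"), makeStep("ship", true)],
  saved,
);
console.log(outcome, actions.join(" "));
// prints: rolled-back run:charge undo:charge undo:reserve
```

A crash can land between finishing a step and saving its checkpoint, so both the steps and their compensations should be safe to repeat.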

The plugin defaults to TypeScript and CDK but also supports Python, JavaScript, CloudFormation, and SAM on request. It requires configured AWS CLI credentials and an installed SAM CLI.
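
One way to confirm both prerequisites before starting is a small Node.js script like the sketch below. It assumes the aws and sam executables are on your PATH; the commandSucceeds helper and the 15-second timeout are hypothetical choices, not part of the plugin.

```typescript
import { spawnSync } from "node:child_process";

// Hypothetical helper: true only if the command runs and exits with code 0.
// A missing executable or a timeout leaves status as null, which yields false.
function commandSucceeds(command: string, args: string[]): boolean {
  const result = spawnSync(command, args, {
    stdio: "ignore",
    timeout: 15_000, // assumed limit, in milliseconds
  });
  return result.status === 0;
}

const checks: Array<[string, string, string[]]> = [
  // Succeeds only when the AWS CLI can authenticate with valid credentials.
  ["AWS CLI credentials", "aws", ["sts", "get-caller-identity"]],
  // Succeeds when the SAM CLI is installed.
  ["SAM CLI", "sam", ["--version"]],
];

for (const [label, command, args] of checks) {
  console.log(`${label}: ${commandSucceeds(command, args) ? "ok" : "not ready"}`);
}
```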

How to use: The plugin's skills activate automatically based on context. Try prompts like:

  • "Create a new Lambda function triggered by an SQS queue"
  • "Deploy my serverless app using SAM"
  • "Set up an EventBridge rule to route events to my Lambda"
  • "Build a durable function workflow with retry and checkpoint logic"
  • "Help me debug cold starts in my Lambda function"
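
As a rough picture of what an SQS-triggered Lambda function involves, here is a minimal handler sketch; the code Claude generates may differ. It assumes a standard (non-FIFO) queue and an event source mapping with ReportBatchItemFailures enabled, so only failed messages are retried. The trimmed event types, processOrder, and the orderId field are hypothetical.

```typescript
// Trimmed, hand-written types covering only the fields this sketch uses.
interface SqsRecord {
  messageId: string;
  body: string;
}
interface SqsEvent {
  Records: SqsRecord[];
}
interface SqsBatchResponse {
  batchItemFailures: { itemIdentifier: string }[];
}

// Hypothetical business logic: expects a JSON body with a string orderId.
async function processOrder(body: string): Promise<void> {
  const order = JSON.parse(body) as { orderId?: unknown };
  if (typeof order.orderId !== "string") {
    throw new Error("missing orderId");
  }
  console.log(`processed ${order.orderId}`);
}

// Assumes ReportBatchItemFailures is enabled on the event source mapping.
export const handler = async (event: SqsEvent): Promise<SqsBatchResponse> => {
  const batchItemFailures: SqsBatchResponse["batchItemFailures"] = [];
  for (const record of event.Records) {
    try {
      await processOrder(record.body);
    } catch (err) {
      console.error(`message ${record.messageId} failed`, err);
      // Report this message ID so only it becomes visible on the queue again.
      batchItemFailures.push({ itemIdentifier: record.messageId });
    }
  }
  return { batchItemFailures };
};
```

Catching errors per record keeps one bad message from forcing a retry of the whole batch. Standard queues deliver at least once, so the processing step should still be idempotent.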

Other plugins

Frontend Design

Frontend design skill for UI/UX implementation

Superpowers

Core skills library for Claude Code: TDD, debugging, collaboration patterns, and proven techniques

Code Review

Automated code review for pull requests using multiple specialized agents with confidence-based scoring

Context7

Upstash Context7 MCP server for up-to-date documentation lookup. Connects to Context7's hosted remote MCP server (https://mcp.context7.com/mcp) to pull version-specific documentation and code examples directly from source repositories into your LLM context. No local Node.js or npx is required. Authenticate with Context7 when prompted.

Code Simplifier

Agent that simplifies and refines code for clarity, consistency, and maintainability while preserving functionality

Playwright

Browser automation and end-to-end testing MCP server by Microsoft. Enables Claude to interact with web pages, take screenshots, fill forms, click elements, and perform automated browser testing workflows.