AWS Startup Advisor

AWS Startup Advisor puts an AWS Startups Solutions Architect in your coding assistant. It recommends the smallest architecture that fits your stage, credits, and team. It can then scaffold that architecture, migrate you from Azure, Google Cloud, Heroku, or Render, move your model calls to Amazon Bedrock, and investigate production incidents. It also answers your questions about eligibility for AWS Activate credits and finds startup offers you can use.
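
To give a rough idea of what moving a model call to Amazon Bedrock can involve, here is a minimal sketch that reshapes a chat history into the request layout of the Bedrock Converse API. It is not the plugin's own migration logic. The input format (plain role/content dictionaries), the choice of Converse, the helper name to_converse_request, the 512-token default, and the placeholder model ID are all assumptions for illustration.

```python
def to_converse_request(model_id, messages, max_tokens=512):
    """Hypothetical helper: reshape text-only role/content messages for Converse."""
    # Converse takes system prompts in a separate top-level field.
    system = [{"text": m["content"]} for m in messages if m["role"] == "system"]
    # Every other turn wraps its text in a list of content blocks.
    turns = [
        {"role": m["role"], "content": [{"text": m["content"]}]}
        for m in messages
        if m["role"] != "system"
    ]
    request = {
        "modelId": model_id,
        "messages": turns,
        "inferenceConfig": {"maxTokens": max_tokens},  # assumed default of 512
    }
    if system:
        request["system"] = system
    return request


# Assumed input format; "YOUR_MODEL_ID" is a placeholder, not a real model ID.
history = [
    {"role": "system", "content": "Answer briefly."},
    {"role": "user", "content": "What is a VPC?"},
]
request = to_converse_request("YOUR_MODEL_ID", history)
```

With boto3 installed and AWS credentials configured, a request like this could be sent with boto3.client("bedrock-runtime").converse(**request). Images and tool calls would need extra mapping that this sketch leaves out.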

Other plugins

Frontend Design

Frontend design skill for UI/UX implementation.

Superpowers

Core skills library for Claude Code, covering test-driven development (TDD), debugging, collaboration patterns, and proven techniques.

Code Review

Automated code review for pull requests, using multiple specialized agents with confidence-based scoring.
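
In the Code Review plugin, each finding from the review agents is scored on a 0 to 100 confidence scale, and only high-confidence issues (default threshold: 80) are posted as comments. The sketch below shows that idea only and is not the plugin's actual code. The Finding fields and the agent labels are this example's own.

```python
from dataclasses import dataclass


@dataclass(frozen=True)
class Finding:
    """Example record for one issue reported by one review agent."""
    agent: str
    path: str
    line: int
    message: str
    confidence: int  # scale: 0 to 100


def select_findings(findings, threshold=80):
    """Example filter; 80 is the plugin's default threshold."""
    kept = [f for f in findings if f.confidence >= threshold]
    # Most confident findings come first.
    return sorted(kept, key=lambda f: f.confidence, reverse=True)


# Made-up findings for illustration.
reports = [
    Finding("bugs", "app.py", 10, "Possible None dereference", 85),
    Finding("claude-md", "app.py", 10, "Unclear variable name", 40),
    Finding("bugs", "db.py", 3, "SQL built from user input", 95),
    Finding("claude-md", "db.py", 20, "Long function", 55),
]
selected = select_findings(reports)
```

A cutoff like this trades a few missed issues for fewer noisy comments on the pull request.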

Context7

Upstash Context7 MCP server for up-to-date documentation lookup. Connects to Context7's hosted remote MCP server (https://mcp.context7.com/mcp) to pull version-specific documentation and code examples directly from source repositories into your LLM context. No local Node.js or npx is required. Authenticate with Context7 when prompted.
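
Because the server is hosted remotely, a client entry for it can be little more than a URL, with no local command to launch. The sketch below builds such an entry as JSON. Only the URL comes from the description; the mcpServers, type, and url keys, the "http" transport value, the server name "context7", and the helper remote_mcp_config are assumptions, so check your client's documentation for the exact format.

```python
import json


def remote_mcp_config(name, url):
    """Hypothetical helper: describe a remote MCP server by URL only."""
    # Assumed key names; there is no command or args field because
    # nothing is started on the local machine.
    return {"mcpServers": {name: {"type": "http", "url": url}}}


config = remote_mcp_config("context7", "https://mcp.context7.com/mcp")
config_text = json.dumps(config, indent=2)
print(config_text)
```

No credentials appear in the entry, on the assumption that you authenticate through the prompt instead.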

Code Simplifier

Agent that simplifies and refines code for clarity, consistency, and maintainability while preserving its functionality.

Playwright

Microsoft's MCP server for browser automation and end-to-end testing. Enables Claude to interact with web pages, take screenshots, fill forms, click elements, and run automated browser testing workflows.
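
In MCP, a client asks a server to perform an action by sending a JSON-RPC 2.0 tools/call request. As a rough sketch of how a browser workflow might look on the wire, the code below builds two such requests without sending them. The tool names browser_navigate and browser_take_screenshot, their arguments, the example URL, and the helper tool_call are assumptions; the server's tools/list response is the source of truth for what it actually offers.

```python
import itertools
import json

_ids = itertools.count(1)  # each request gets a distinct id


def tool_call(name, arguments):
    """Hypothetical helper: build an MCP tools/call request message."""
    return {
        "jsonrpc": "2.0",
        "id": next(_ids),
        "method": "tools/call",
        "params": {"name": name, "arguments": arguments},
    }


# Assumed tool names and arguments: open a page, then capture it.
workflow = [
    tool_call("browser_navigate", {"url": "https://example.com"}),
    tool_call("browser_take_screenshot", {}),
]
for message in workflow:
    print(json.dumps(message))
```

In practice Claude would issue these calls itself, typically reading each result before choosing the next step.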