AWS Startups Solution Architecture

Technical AWS solutions for the problems startups get stuck on, from the AWS Startups Solution Architecture team. Topics include multi-tenant SaaS isolation enforced in IAM rather than in application code, and running a judgment agent, such as an LLM reviewer, inside a CI path. "Startup" here means the technical constraints are startup constraints: no dedicated platform or security team, a cost ceiling that is someone's runway, and a deadline that is a funding milestone. Draws all general-purpose AWS service depth…
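
To make "isolation enforced in IAM rather than application code" concrete, here is a minimal sketch of one common pattern, not necessarily the one this plugin uses. It assumes a shared DynamoDB table whose partition key is the tenant ID, and a role assumed with a session tag naming the tenant. The table ARN, the TenantID tag key, and the helper function are hypothetical.

```python
import json


def tenant_scoped_policy(table_arn: str, tag_key: str = "TenantID") -> dict:
    """Build an IAM policy limiting item access to the caller's own tenant.

    Hypothetical helper. Assumes the table's partition key is the tenant ID
    and that the caller's session carries a tag named `tag_key`.
    """
    return {
        "Version": "2012-10-17",
        "Statement": [
            {
                "Effect": "Allow",
                # Scan is left out on purpose: it reads across partition keys,
                # so the LeadingKeys condition would not constrain it.
                "Action": [
                    "dynamodb:GetItem",
                    "dynamodb:Query",
                    "dynamodb:PutItem",
                    "dynamodb:UpdateItem",
                    "dynamodb:DeleteItem",
                ],
                "Resource": table_arn,
                "Condition": {
                    # IAM substitutes the session tag's value at request time,
                    # so every partition key requested must equal the tenant ID.
                    "ForAllValues:StringEquals": {
                        "dynamodb:LeadingKeys": [f"${{aws:PrincipalTag/{tag_key}}}"]
                    }
                },
            }
        ],
    }


if __name__ == "__main__":
    # Placeholder account ID and table name, for illustration only.
    arn = "arn:aws:dynamodb:us-east-1:111122223333:table/Orders"
    print(json.dumps(tenant_scoped_policy(arn), indent=2))
```

Under these assumptions, a request for another tenant's partition key is denied by IAM even if the application builds the wrong query. The guarantee is only as strong as the code that sets the session tag, and the role's trust policy must allow sts:TagSession for the tag to be passed.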

What’s included

  • agentcore-patterns: This skill should be used when an automated agent's output is published under its own identity and carries weight in someone else's work, such as a reviewer whose verdict lands on a pull request, and…
  • cost-regression-check: This skill should be used when a company that pays its AWS bill from a fixed monthly ceiling, often funded by credits, asks what a pull request or other infrastructure-as-code change (Terraform, AWS C…
  • hcls-stack-check: Reads an AWS account's resource inventory (a live AWS Resource Explorer pull, or a local export) and reports two facts per resource: whether its service is on AWS's published HIPAA Eligible Services R…
  • multi-tenant-isolation: This skill should be used when designing or fixing tenant isolation for a multi-tenant SaaS on AWS, where a team with no dedicated security engineer must make a cross-tenant leak structurally impossib…
  • self-hosted-llm-batch-inference: This skill should be used when a startup without a dedicated ML platform team needs recurring, latency-tolerant offline inference for a self-hosted 1B to 8B generative language model on AWS while mini…
  • self-hosted-llm-serving: This skill should be used when a startup that pays every GPU replica from a fixed cost ceiling and cannot commit to capacity for years decides whether to serve an open-weight or fine-tuned LLM online…
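
The first fact hcls-stack-check reports, whether a resource's service is on the published list, can be sketched as a lookup. This is an illustration under stated assumptions, not the skill's implementation: it assumes the inventory has been reduced to a list of ARNs and that you supply the eligible set yourself as ARN service namespaces. The function names and sample values are hypothetical.

```python
def service_from_arn(arn: str) -> str:
    """Return the service field of arn:partition:service:region:account:resource."""
    # The resource part may itself contain colons, so split at most five times.
    parts = arn.split(":", 5)
    if len(parts) != 6 or parts[0] != "arn":
        raise ValueError(f"not an ARN: {arn!r}")
    return parts[2]


def check_inventory(arns: list, eligible: set) -> dict:
    """Map each ARN to whether its service is in the caller-supplied set.

    Hypothetical helper. Assumes `eligible` was derived from AWS's published list.
    """
    return {arn: service_from_arn(arn) in eligible for arn in arns}


if __name__ == "__main__":
    # Placeholder set and ARNs for illustration; not AWS's actual list.
    eligible_services = {"s3"}
    inventory = [
        "arn:aws:s3:::example-bucket",
        "arn:aws:example-service:us-east-1:111122223333:thing/demo",
    ]
    for arn, listed in check_inventory(inventory, eligible_services).items():
        print(arn, "listed" if listed else "not listed")
```

ARN service namespaces do not always match product names one to one, so a real check would likely need a maintained mapping between the two.
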

Supabase

Auto-connect

Manage databases, authentication, and storage

Vercel

Auto-connect

Analyze, debug, and manage projects and deployments

Superpowers

Core skills library for Claude Code: TDD, debugging, collaboration patterns, and proven techniques

Cloudflare

Build websites and applications, and manage your Cloudflare account

Netlify

Create, deploy, manage, and secure websites on Netlify

Datadog

Auto-connect

Debug and resolve issues using Datadog telemetry
