AWS Transform

Migrate, modernize, and upgrade codebases to AWS. Transforms .NET Framework to .NET 8/10, mainframe COBOL to Java, VMware VMs to EC2, and SQL Server to Aurora, and upgrades Java/Python/Node.js versions and AWS SDKs. Its continuous modernization feature analyzes codebases for tech debt, security issues, and upgrade opportunities, then remediates what it finds.

  • Installs: 378

Migrate, modernize, and upgrade codebases to AWS with guided, multi-phase workflows. AWS Transform handles migrations from .NET Framework to .NET 8/10, mainframe COBOL to Java, VMware VMs to EC2, and SQL Server to Aurora, as well as language and SDK version upgrades for Java, Python, and Node.js. It connects to the AWS Transform MCP server to run assessments, generate migration plans, and execute transformations, with human-in-the-loop checkpoints at every stage.

The plugin also provides continuous modernization analysis: scan your repositories for tech debt, security vulnerabilities, and upgrade opportunities, then remediate the findings directly. Each transformation follows a strict assess → plan → transform → validate workflow so no phase is skipped, and state persists between sessions so you can resume where you left off.
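
To picture how a fixed phase order, human checkpoints, and resumable state can fit together, here is a minimal Python sketch. It is not the plugin's code. Only the four phase names come from the description above; the JSON state file, the handlers, the approve callback, and all function names are hypothetical.

```python
import json
import tempfile
from pathlib import Path
from typing import Callable

# The four phases, in the order they must run.
PHASES = ("assess", "plan", "transform", "validate")


def load_done(state_file: Path) -> list[str]:
    """Return phases approved in earlier sessions (hypothetical JSON format)."""
    if state_file.exists():
        return json.loads(state_file.read_text())["done"]
    return []


def run_workflow(
    state_file: Path,
    handlers: dict[str, Callable[[], str]],
    approve: Callable[[str, str], bool],
) -> list[str]:
    """Run the remaining phases in order and return all approved phases."""
    done = load_done(state_file)
    # Start at the first unapproved phase, so none can be skipped.
    for phase in PHASES[len(done):]:
        result = handlers[phase]()
        # Human checkpoint: a rejection ends this session.
        if not approve(phase, result):
            break
        done.append(phase)
        # Save after each approval so a later session can resume here.
        state_file.write_text(json.dumps({"done": done}))
    return done


calls: list[str] = []


def make_handler(phase: str) -> Callable[[], str]:
    """Build a hypothetical stand-in that only records that a phase ran."""
    def handler() -> str:
        calls.append(phase)
        return f"{phase} output"
    return handler


handlers = {phase: make_handler(phase) for phase in PHASES}

with tempfile.TemporaryDirectory() as tmp:
    state = Path(tmp) / "state.json"
    # Session 1: the reviewer rejects the transform result.
    first = run_workflow(state, handlers, lambda phase, _: phase != "transform")
    # Session 2: resumes at transform, and the reviewer approves everything.
    second = run_workflow(state, handlers, lambda phase, _: True)

print(first)   # ['assess', 'plan']
print(second)  # ['assess', 'plan', 'transform', 'validate']
```

In this sketch a phase is saved only after it is approved, so a rejected phase runs again in the next session while approved phases do not. That choice assumes each phase is safe to repeat.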

How to use: Ask Claude to perform a migration or analysis task. Example prompts:

  • migrate .NET Framework to .NET 8 — start a guided .NET modernization
  • assess this codebase for tech debt — run continuous modernization analysis
  • find security vulnerabilities in my repos — scan for CVEs and security issues
  • convert SQL Server to Aurora — plan and execute a database migration
  • modernize my mainframe COBOL — transform COBOL to Java
  • move VMware to EC2 — migrate virtual machines to AWS
  • upgrade Java to version 21 — upgrade language and SDK versions

Other plugins

Frontend Design

Frontend design skill for UI/UX implementation

Superpowers

Core skills library for Claude Code: TDD, debugging, collaboration patterns, and proven techniques

Code Review

Automated code review for pull requests using multiple specialized agents with confidence-based scoring

Context7

Upstash Context7 MCP server for up-to-date documentation lookup. Connects to Context7's hosted remote MCP server (https://mcp.context7.com/mcp) — no local Node.js or npx required — to pull version-specific documentation and code examples directly from source repositories into your LLM context. Authenticate with Context7 when prompted.

Code Simplifier

Agent that simplifies and refines code for clarity, consistency, and maintainability while preserving functionality

Playwright

Browser automation and end-to-end testing MCP server by Microsoft. Enables Claude to interact with web pages, take screenshots, fill forms, click elements, and perform automated browser testing workflows.