AWS Web Search

Current, cited web results for Claude from an Amazon-operated web index, served through your own AWS account.

Give Claude current information from the web with Web Search on Amazon Bedrock AgentCore. Each result includes a title, a URL, a publication date, and an extract relevant to the query, so Claude can cite every claim.

Searches run through an AgentCore Gateway in your own AWS account, and queries are served inside AWS rather than sent to a third-party search engine. Administrators can set a domain blocklist on the gateway that applies to every search. Claude can also narrow an individual search to specific domains or to a publication-date window.

Tools

  • amazon-web-search___WebSearch
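
As a rough sketch of how a client might address this tool, the code builds a request body for the gateway, which exposes it over the Model Context Protocol (MCP), whose tools/call method takes a tool name and an arguments object. The tool name comes from this listing, and the argument name is a placeholder; the helper name is hypothetical.

```python
import json
from typing import Any

# Tool name as listed for this plugin.
TOOL_NAME = "amazon-web-search___WebSearch"


def build_call(query: str, request_id: int = 1) -> dict[str, Any]:
    # Hypothetical helper. MCP tools/call requests use a JSON-RPC 2.0 envelope.
    arguments = {"<argument name from tools/list>": query}
    return {
        "jsonrpc": "2.0",
        "id": request_id,
        "method": "tools/call",
        "params": {"name": TOOL_NAME, "arguments": arguments},
    }


request = build_call("AgentCore Gateway")
print(json.dumps(request, indent=2))
```

In MCP, the tools/list response carries each tool's input schema, so that is the place to confirm the real argument names before sending a call. Transport and authentication are left out of the sketch.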

Only use plugins from developers you trust. Anthropic does not control which tools developers make available and cannot verify that they will work as intended or that they won’t change.

Other plugins

Atlassian

Auto-connect

Search, read and update Jira, Confluence, Bitbucket, Loom and other Atlassian apps with your existing Atlassian permissions.

By Atlassian

Linear

Auto-connect

Manage issues, projects, and team workflows in Linear.

By Linear (Linear Orbit, Inc.)

Wispr Flow

Auto-connect

Your meetings, notes, and tasks from Wispr Flow, now available as native context for Claude.

By Wispr Flow

Notion

Auto-connect

Connect your Notion workspace to search, update, and power workflows across tools.

By Notion

Supabase

Auto-connect

Manage databases, authentication, and storage.

By Supabase

Vercel

Auto-connect

Analyze, debug, and manage projects and deployments.

By Vercel
