Axe Accessibility

Deque's accessibility toolkit for coding agents. Get accessible UI effortlessly: your agent builds, tests, and remediates accessibility issues as it works, so accessibility is never a separate, manual chore. The toolkit currently powers the Axe MCP Server scan -> remediate -> verify workflow, plus on-request guided tests for keyboard access, interactive elements, and modal dialogs, with coverage expanding over time.
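
The scan -> remediate -> verify workflow can be pictured as a loop that re-scans after each round of fixes. What follows is a minimal sketch of that control flow, not the Axe MCP Server's implementation or API. Every name in it (audit_until_clean, max_rounds, fake_scan, fake_fix, the toy page) is hypothetical, and it assumes a violation can be represented by a plain element ID.

```python
from collections.abc import Callable


def audit_until_clean(
    scan: Callable[[], list[str]],
    fix: Callable[[str], None],
    max_rounds: int = 3,  # Assumption: a cap so unfixable issues cannot loop forever.
) -> tuple[int, list[str]]:
    """Hypothetical loop. Returns (rounds run, violations still present)."""
    violations = scan()  # Scan: collect the initial violations.
    rounds = 0
    while violations and rounds < max_rounds:
        for violation in violations:
            fix(violation)  # Remediate: attempt one fix per violation.
        rounds += 1
        violations = scan()  # Verify: re-scan instead of trusting the fixes.
    return rounds, violations


# Hypothetical stand-in for a page: two elements with no accessible name.
page = {"logo": {"tag": "img"}, "close": {"tag": "button"}}


def fake_scan() -> list[str]:
    """Hypothetical scan: report the IDs of elements that lack a name."""
    return [el_id for el_id, el in page.items() if not el.get("name")]


def fake_fix(el_id: str) -> None:
    """Hypothetical fix: assign a placeholder name to the element."""
    page[el_id]["name"] = f"label for {el_id}"


rounds, remaining = audit_until_clean(fake_scan, fake_fix)
print(rounds, remaining)  # prints: 1 []
```

In this sketch, success is decided by the re-scan rather than by the fix step, so anything left in the returned list after the round cap can be handed to a person for review.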

What’s included

  • Axe MCP Server: Runs on your computer

  • mcp-audit: This skill should be used when the user asks to "audit accessibility", "fix all a11y issues on this page", "run the accessibility loop", "remediate accessibility until clean", "scan and fix localhost"…
  • mcp-generate-instructions: This skill should be used when the user asks to "generate accessibility instructions", "add axe instructions to my repo", "bake a11y into my coding agent", "create copilot-instructions for accessibili…
  • mcp-setup: This skill should be used when the user asks to "set up Axe MCP", "configure the Axe MCP Server", "install axe accessibility tooling", "connect Axe MCP", "authenticate axe", or runs /axe-accessibility…
  • mcp-usage: This skill should be used whenever the Axe MCP Server tools (analyze, remediate) are available and the task involves accessibility, a11y, WCAG conformance, keyboard navigation, modal dialogs, accessib…

Playwright

Browser automation and end-to-end testing MCP server by Microsoft. Enables Claude to interact with web pages, take screenshots, fill forms, click elements, and perform automated browser testing workflows.

Superpowers

Core skills library for Claude Code: test-driven development (TDD), debugging, collaboration patterns, and proven techniques.

Supabase

Auto-connect

Manage databases, authentication, and storage.

Cloudflare

Build websites and applications, and manage your Cloudflare account.

Netlify

Create, deploy, manage, and secure websites on Netlify.

Lovable

Auto-connect

Build, iterate on, inspect, and deploy Lovable apps.
