Azure

  • Installs: 7,462

Transform Claude into an Azure expert. This plugin integrates the Azure MCP (Model Context Protocol) server and specialized Azure skills so that Claude can move beyond generic advice and perform real-world tasks: listing resources, validating deployments, diagnosing infrastructure issues, and optimizing costs across 50+ Azure services.

Google Drive

Search, read, and upload files instantly

Gmail

Draft replies, summarize threads, and search your inbox

Google Calendar

Manage your schedule and coordinate meetings effortlessly

Microsoft 365

Access SharePoint, OneDrive, Outlook, and Teams directly in Claude

Canva

Auto-connect

Search, create, autofill, and export Canva designs

Slack

Auto-connect

Send messages, create canvases, and fetch Slack data
