Azure Cosmos DB Assistant

Expert assistant for Azure Cosmos DB: data modeling, query optimization, performance tuning, and best practices.

  • Installs: 1,644

Google Drive

Search, read, and upload files instantly

Gmail

Draft replies, summarize threads, and search your inbox

Google Calendar

Manage your schedule and coordinate meetings effortlessly

Microsoft 365

Access SharePoint, OneDrive, Outlook, and Teams directly in Claude

Canva

Auto-connect

Search, create, autofill, and export Canva designs

Slack

Auto-connect

Send messages, create canvases, and fetch Slack data
