Azure MCP Server

Provides Model Context Protocol (MCP) integration and tooling for Azure.

The Azure MCP Server brings all Azure MCP tools together in a single server. It implements the [MCP specification](https://modelcontextprotocol.io) to connect AI agents to Azure services.
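
To make that connection concrete, here is a minimal sketch of the JSON-RPC 2.0 requests an MCP client might send to discover and invoke a server's tools. It assumes the newline-delimited stdio transport and skips the `initialize` handshake that comes first in a real session. The `tools/list` and `tools/call` methods come from the MCP specification. The `make_request` helper, the tool name `example_list_resources`, and its `subscription` argument are hypothetical and are not taken from the Azure MCP Server's actual tool set.

```python
import json


def make_request(request_id, method, params=None):
    """Hypothetical helper: serialize one JSON-RPC 2.0 request as a single line."""
    message = {"jsonrpc": "2.0", "id": request_id, "method": method}
    if params is not None:
        message["params"] = params
    # Assumption: stdio transport, where a newline ends each message.
    return json.dumps(message) + "\n"


# Step 1: ask the server which tools it exposes.
list_tools = make_request(1, "tools/list")

# Step 2: invoke one tool. The tool name and arguments are hypothetical placeholders.
call_tool = make_request(
    2,
    "tools/call",
    {
        "name": "example_list_resources",
        "arguments": {"subscription": "example-subscription"},
    },
)

print(list_tools, end="")
print(call_tool, end="")
```

In practice, a client would read tool names and input schemas from the `tools/list` response rather than hard-coding them, so one server can expose many tools through the same two methods.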

Google Drive

Search, read, and upload files instantly

By Google

Gmail

Draft replies, summarize threads, and search your inbox

By Google

Google Calendar

Manage your schedule and coordinate meetings effortlessly

By Google

Microsoft 365

Access SharePoint, OneDrive, Outlook, and Teams directly in Claude

By Anthropic

Canva

Auto-connect

Search, create, autofill, and export Canva designs

By Canva

Slack

Auto-connect

Send messages, create canvases, and fetch Slack data

By Slack
