Azure MCP Server

Provides Model Context Protocol (MCP) integration and tooling for Azure.

All Azure MCP tools in a single server. The Azure MCP Server implements the [MCP specification](https://modelcontextprotocol.io) to connect AI agents to Azure services.
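
MCP messages use JSON-RPC 2.0, so an agent discovers a server's tools with `tools/list` and invokes one with `tools/call`. Here is a minimal sketch of how a client might encode those two requests, assuming the stdio transport (one JSON message per line). The helper `mcp_request`, the tool name `example_tool`, and its `subscription` argument are hypothetical placeholders, not names from the Azure MCP Server.

```python
import json


def mcp_request(request_id, method, params=None):
    """Hypothetical helper: encode a JSON-RPC 2.0 request as one line of text."""
    message = {"jsonrpc": "2.0", "id": request_id, "method": method}
    if params is not None:
        message["params"] = params
    # Assumption: stdio transport, where messages are newline-delimited.
    return json.dumps(message) + "\n"


# Ask the server which tools it offers.
list_tools = mcp_request(1, "tools/list")

# Invoke one tool. The tool name and arguments here are hypothetical.
call_tool = mcp_request(
    2,
    "tools/call",
    {"name": "example_tool", "arguments": {"subscription": "example-id"}},
)

print(list_tools, end="")
print(call_tool, end="")
```

A real session starts with the `initialize` handshake before sending these requests, and takes the actual tool names and argument schemas from the `tools/list` response.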

Other plugins

Google Drive

Search, read, and upload files instantly

Gmail

Draft replies, summarize threads, and search your inbox

Google Calendar

Manage your schedule and coordinate meetings effortlessly

Microsoft 365

Access SharePoint, OneDrive, Outlook, and Teams directly in Claude

Canva

Auto-connect

Search, create, autofill, and export Canva designs

Slack

Auto-connect

Send messages, create canvases, and fetch Slack data
