Azure Skills

  • Installs: 803

Microsoft Azure MCP (Model Context Protocol) integration for cloud resource management, deployments, and Azure services. Manage your Azure infrastructure, monitor applications, and deploy resources directly from Claude Code.

Google Drive

Search, read, and upload files instantly

Gmail

Draft replies, summarize threads, and search your inbox

Google Calendar

Manage your schedule and coordinate meetings effortlessly

Microsoft 365

Access SharePoint, OneDrive, Outlook, and Teams directly in Claude

Canva

Auto-connect

Search, create, autofill, and export Canva designs

Slack

Auto-connect

Send messages, create canvases, and fetch Slack data
