Azure SQL Developer

  • Made by Microsoft
  • Installs: 54

Agent skills for Azure SQL Developer, the Azure SQL Database engine running locally in a container. Teaches your agent to run the engine, connect to it, run migrations, scaffold projects, build retrieval-augmented generation (RAG), wire up CI, and move from local to cloud, all using the actual Private Preview image rather than the SQL Server image.

Other plugins

Frontend Design

Frontend design skill for UI/UX implementation

Superpowers

Core skills library for Claude Code: TDD, debugging, collaboration patterns, and proven techniques

Code Review

Automated code review for pull requests using multiple specialized agents with confidence-based scoring

Context7

Upstash Context7 MCP server for up-to-date documentation lookup. Connects to Context7's hosted remote MCP server (https://mcp.context7.com/mcp) to pull version-specific documentation and code examples directly from source repositories into your LLM context. No local Node.js or npx is required. Authenticate with Context7 when prompted.

Code Simplifier

Agent that simplifies and refines code for clarity, consistency, and maintainability while preserving functionality

Playwright

Browser automation and end-to-end testing MCP server by Microsoft. Lets Claude interact with web pages, take screenshots, fill forms, click elements, and run automated browser testing workflows.