B12

B12 plugin with two skills: Website Generator (create a B12 website from a brief description) and B12 Website Editor (edit a live B12 website using Claude's browser access in Claude Cowork).

What’s included

  • b12-website-editor: Edit and improve a live B12 website using Claude's browser access in Claude Cowork. Claude can take screenshots, scroll, click, and type directly into the B12 editor to apply design changes, add secti…
  • website-generator: Create a professional, engaging, and user-friendly website in seconds using AI. To create a website, provide a brief description of your project or business (goals…

Google Drive

Search, read, and upload files instantly

Microsoft 365

Access SharePoint, OneDrive, Outlook, and Teams directly in Claude

Slack

Auto-connect

Send messages, create canvases, and fetch Slack data

Notion

Auto-connect

Connect your Notion workspace to search, update, and power workflows across tools

Atlassian

Auto-connect

Search, read, and update Jira, Confluence, Bitbucket, Loom, and other Atlassian apps with your existing Atlassian permissions

Shopify

Build, manage, and analyze your Shopify store
