B12 Website Generator

Create a website in seconds! Generate the design, code, and copy for your website. Powered by B12. Contact: hello@b12.io

This extension uses AI to create a professional, engaging, and user-friendly website in seconds. To create a website, provide a name for your project or business and a description of it (goals, structure, etc.).

Tools

  • generate_website

Only use plugins from developers you trust. Anthropic does not control which tools developers make available and cannot verify that they will work as intended or that they won’t change.

Other plugins

Google Drive

Search, read, and upload files instantly

By Google

Gmail

Draft replies, summarize threads, and search your inbox

By Google

Google Calendar

Manage your schedule and coordinate meetings effortlessly

By Google

Microsoft 365

Access SharePoint, OneDrive, Outlook, and Teams directly in Claude

By Anthropic

Canva

Auto-connect

Search, create, autofill, and export Canva designs

By Canva

Slack

Auto-connect

Send messages, create canvases, and fetch Slack data

By Slack
