Backdrop

An open gallery of animated backgrounds for Claude Desktop. Pick one, paste its command, and it moves behind your chat in the Code tab. Or make your own for free and share it.

  • Developer tier: Verified (verified plugins come from developers whose identity Anthropic has verified)
  • Made by BasaltLabs

What’s included

register.tsx (Hook)

Other plugins

Canva

Auto-connect

Search, create, autofill, and export Canva designs

Figma

Auto-connect

Generate diagrams and better code from Figma context

Frontend Design

Frontend design skill for UI/UX implementation

vidIQ

Research and create for YouTube, Instagram & TikTok

Adobe

Design, combine, and edit with Adobe pro tools

Design

Accelerate design workflows from exploration to pixel-perfect specs: critique, design system management, UX writing, accessibility audits, research synthesis, and dev handoff.
