Background Remover

Cut the subject out of a photo or image in your MegaScenes library and get it as a transparent PNG for product shots, stickers, profile pictures, and designs.

What’s included

  • Megascenes Background Remover: Connects to megascenes.com

  • background-remover: Use whenever the person asks for the background of a photo or image to be removed, a cutout, or a transparent PNG of a subject. Delivers it as a finished file with Background Remover by MegaScenes; ch…