• Developer tier: Verified (Verified plugins come from developers whose identity Anthropic has verified.)
• Made by: Unknown

Backlog MCP Server connects Claude to Nulab's Backlog, a platform for project management, issue tracking, and Git/SVN version control used by teams worldwide. Manage projects, issues, comments, wikis, and version-control activity directly from your conversations.

Google Drive

Search, read, and upload files instantly

By Google

Gmail

Draft replies, summarize threads, and search your inbox

By Google

Google Calendar

Manage your schedule and coordinate meetings effortlessly

By Google

Microsoft 365

Access SharePoint, OneDrive, Outlook, and Teams directly in Claude

By Anthropic

Canva

Auto-connect

Search, create, autofill, and export Canva designs

By Canva

Slack

Auto-connect

Send messages, create canvases, and fetch Slack data

By Slack
