Backstory

Get answers on every deal

Backstory connects Claude to your team's deal and account history: every email, meeting, call, and CRM record. Ask about pipeline risk, stakeholder engagement, or next steps, and get answers based on what actually happened, not just what was logged in your CRM.

Tools

  • account_company_news
  • ask_sales_ai_about_account
  • ask_sales_ai_about_opportunity
  • backstory_home
  • fetch_records
  • find_account
  • find_record_by_crm_id
  • get_account_status
  • get_engaged_people
  • get_opportunity_engaged_people
  • get_opportunity_scorecard
  • get_opportunity_status
  • get_recent_account_activity
  • get_recent_opportunity_activity
  • get_scorecard
  • preview_records
  • situation_search
  • top_records

Only use plugins from developers you trust. Anthropic does not control which tools developers make available and cannot verify that they will work as intended or that they won’t change.

Other plugins

HubSpot

Auto-connect

CRM context for every answer, insight, and action

By HubSpot

Wispr Flow

Auto-connect

Your meetings, notes, and tasks from Wispr Flow, now available as native context for Claude.

By Wispr Flow

Notion

Auto-connect

Connect your Notion workspace to search it, update it, and power workflows across tools

By Notion

Atlassian

Auto-connect

Search, read, and update Jira, Confluence, Bitbucket, Loom, and other Atlassian apps with your existing Atlassian permissions.

By Atlassian

Linear

Auto-connect

Manage issues, projects, and team workflows in Linear

By Linear (Linear Orbit, Inc.)

Granola

Auto-connect

The AI notepad for meetings, now in Claude. Ask about your notes, transcripts, and meeting context.

By Granola
