Badger Maps (Standard)

Badger Maps is the #1 field sales platform

Badger AI brings a new layer of intelligence to the platform your team already uses. Opt into the features that fit your workflow, from AI-built routes to automated CRM updates, and let Badger handle the busywork so your reps can spend more time selling.

AI Route Planner: Your optimal week, built automatically

Stop deciding who to see and when. Badger AI analyzes your accounts and builds your entire week automatically. It prioritizes stops by last visit date, follow-up status, and opportunity size, then schedules them around the meetings already on your calendar.
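
To make that prioritization concrete, here is a minimal sketch, assuming a simple additive score over the three signals and a greedy fill of open calendar slots. It is not Badger's algorithm or API: the Account fields, the priority and plan_week helpers, the 90-day and 100,000 caps, the equal weighting, and the sample accounts are all hypothetical.

```python
from dataclasses import dataclass
from datetime import date


# Hypothetical data model, not Badger's schema.
@dataclass
class Account:
    name: str
    last_visit: date
    followup_overdue: bool
    opportunity: float  # estimated deal size


def priority(account: Account, today: date) -> float:
    """Hypothetical score: each signal contributes between 0 and 1."""
    # Assumed caps: 90 days since a visit or a 100,000 deal counts as the maximum.
    staleness = min((today - account.last_visit).days / 90, 1.0)
    size = min(account.opportunity / 100_000, 1.0)
    followup = 1.0 if account.followup_overdue else 0.0
    return staleness + size + followup


def plan_week(accounts, slots, booked, today):
    """Assign the highest-scoring accounts to the earliest unbooked slots."""
    free = [slot for slot in slots if slot not in booked]
    ranked = sorted(accounts, key=lambda a: priority(a, today), reverse=True)
    # zip stops at the shorter list, so extra accounts stay unscheduled.
    return {slot: account.name for slot, account in zip(free, ranked)}


# Made-up sample accounts and calendar.
today = date(2025, 6, 2)
accounts = [
    Account("Acme", date(2025, 5, 26), False, 50_000),
    Account("Birch", date(2025, 3, 1), True, 10_000),
    Account("Cedar", date(2025, 5, 3), False, 90_000),
]
slots = ["Mon 9:00", "Mon 11:00", "Tue 9:00"]
booked = {"Mon 11:00"}  # an existing meeting the plan must work around

plan = plan_week(accounts, slots, booked, today)
print(plan)  # {'Mon 9:00': 'Birch', 'Tue 9:00': 'Cedar'}
```

Birch ranks first despite its small deal size because it is both stale and overdue for a follow-up. The sketch ignores travel time between stops, which a real route planner would also need to weigh.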

Automated Follow-Up Emails: No deal goes cold. No follow-up gets missed.

Deals die in the silence between meetings. Badger AI reads your meeting notes, then drafts and sends a personalized follow-up email to every customer, so the right message reaches the right person at the right time without you lifting a finger.

Automated Scheduling Emails: Scheduling without the back-and-forth

Before you even leave for the field, Badger AI analyzes your routes and sends targeted email blasts to prospects in the areas you're visiting. By the time you're on the road, meetings are already being set up around your existing schedule.
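
One plausible way to pick out prospects in the areas a route covers is a radius check around each stop. The following is a minimal sketch, assuming great-circle (haversine) distance and (latitude, longitude) pairs in degrees. The helper names, the 10 km radius, and the sample coordinates are hypothetical and do not describe how Badger selects recipients.

```python
from math import asin, cos, radians, sin, sqrt

EARTH_RADIUS_KM = 6371.0  # mean Earth radius


def haversine_km(a, b):
    """Great-circle distance between two (lat, lon) points given in degrees."""
    lat1, lon1, lat2, lon2 = map(radians, (*a, *b))
    h = (sin((lat2 - lat1) / 2) ** 2
         + cos(lat1) * cos(lat2) * sin((lon2 - lon1) / 2) ** 2)
    return 2 * EARTH_RADIUS_KM * asin(sqrt(h))


def prospects_near_route(prospects, stops, radius_km):
    """Hypothetical helper: names of prospects within radius_km of any stop."""
    return [
        name
        for name, location in prospects.items()
        if any(haversine_km(location, stop) <= radius_km for stop in stops)
    ]


# Made-up route stops and prospects.
stops = [(37.77, -122.42), (37.80, -122.27)]
prospects = {
    "Nearby Co": (37.78, -122.41),   # close to the first stop
    "Faraway Co": (34.05, -118.24),  # hundreds of kilometers away
}

recipients = prospects_near_route(prospects, stops, radius_km=10)  # assumed radius
print(recipients)  # ['Nearby Co']
```

Straight-line distance is cheap to compute but understates driving distance, so the radius works best as a coarse first filter.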

The old way of field sales is over.

Reps planning routes by hand. Hours of admin after a long day in the field. Follow-ups that fall through the cracks. Badger AI eliminates all of it, so your team can focus on selling.

The future of field sales is automated. Start today.

Tools

  • create_account
  • create_checkin
  • create_route
  • delete_account
  • find_user
  • get_account
  • get_account_brief
  • get_account_by_external_id
  • get_accounts_in_area
  • get_checkins
  • get_route
  • get_user_profile
  • list_accounts
  • list_future_followups
  • list_overdue_followups
  • list_routes
  • search_accounts
  • update_account
  • update_account_address
  • update_checkin
  • update_route

Only use plugins from developers you trust. Anthropic does not control which tools developers make available and cannot verify that they will work as intended or that they won’t change.

Other plugins

HubSpot

Auto-connect

CRM context for every answer, insight, and action

By HubSpot

Apollo.io

Auto-connect

Find leads by hiring and funding signals, enrich contacts, and manage outreach sequences

By Apollo.io

Shopify

Build, manage, and analyze your Shopify store

By Shopify

monday.com

Auto-connect

monday.com project management & CRM for projects, tasks, portfolios, boards, workflows, milestones, dependencies, forms, dashboards, cross-project portfolio status, and critical paths.

By monday.com

[Retiring] Intuit QuickBooks

Retiring January 2027. Send QuickBooks invoices, estimates, and payment links; get reports, bills, customers, leads, payroll, benchmarks, and loans. Move to Intuit QuickBooks to keep working in Claude.

By Intuit QuickBooks

Salesforce - Beta

Sell, serve, and operate at scale with Salesforce.

By Salesforce
