Bajaj Finance

View your Bajaj Finance loan status, upcoming EMIs (equated monthly instalments), and EMI Card limit.

Connect Claude to your Bajaj Finance account to ask about your loans, dues, and EMI Network Card in plain language, without logging in to the app or website. Sign in securely with your registered mobile number, then ask questions like "When is my next EMI due?" or "How much limit is left on my EMI Card?"

With this connector, you can:

  • View your active loans with their status, EMI amounts, and outstanding dues
  • Check Flexi loan details, including available withdrawal limits
  • See your EMI Network Card limit, status, and card details
  • Get answers about Bajaj Finance products, charges, and eligibility

The connector is read-only. It retrieves your information but never makes payments, changes your account, or submits applications on your behalf.

Tools

  • customer_details
  • customer_relations
  • emi_card_details
  • loan_dues
  • loan_flexi
  • loan_summary
  • product_constraints
  • product_faq
  • product_info
  • product_master_list
  • show_emi_card

Only use plugins from developers you trust. Anthropic does not control which tools developers make available and cannot verify that they will work as intended or that they won’t change.

Other plugins

Intuit QuickBooks

Categorize bank transactions, reconcile accounts, send invoices, and run reports with QuickBooks in Claude.

By Intuit QuickBooks

Intuit Accountant Suite

Beta

Categorize, reconcile, close, and report on QuickBooks client books. Built for accounting and bookkeeping firms.

By Intuit QuickBooks

Pennylane

Ask Claude about your Pennylane data, with read-only access: invoices, bank transactions, ledger, financial statements, and VAT.

By Pennylane

AnythingMCP

Connect Claude to SAP, weclapp, DATEV, Odoo, Etsy, Shopware, Billbee, Sendcloud, Deutsche Bahn, Telegram, Bundesbank, and 180+ business APIs, or turn any REST, SOAP, GraphQL, or SQL API into MCP tools.

By helpcode.ai

Gemini

Connect AI assistants to live crypto markets, prediction markets, and your trading accounts, all through our secure read-only plugin.

By Gemini Space Station, LLC

etoro

etoro. Where Our Collective Intelligence Meets Your Claude

By etoro
