BambooHR

Look up employees, check time off, run reports, and manage goals and hiring

Connect BambooHR to Claude to look up employee records, manage time off, run HR reports, track hiring, and keep goals moving. Claude can:

  • tell you who reports to whom and pull an employee's job history
  • check who's out this week and how much paid time off (PTO) someone has left
  • submit and approve time off requests
  • run reports saved in BambooHR or build ad hoc queries against your employee data
  • review applicants and see where they sit in the hiring pipeline
  • create or update goals and milestones

Customers hiring through BambooHR's employer of record offering can also see their global workers, outstanding onboarding steps, and the countries they can hire in.

Use it to answer people questions in the middle of another task, pull headcount or turnover numbers before a meeting, clear a backlog of time off requests, or check a candidate's status without opening the applicant tracking system (ATS). Every request runs as the BambooHR user who made the connection and operates under that account's access.

Tools

  • calculate-date
  • close-goal
  • convert-remote-currency
  • create-application-comment
  • create-goal
  • create-goal-comment
  • create-time-off-request
  • delete-goal
  • delete-goal-comment
  • get-alignable-goal-options
  • get-application-details
  • get-applications
  • get-bhr-global-worker
  • get-data-from-dataset-v2
  • get-employee
  • get-employee-table-data
  • get-employees-directory
  • get-field-options-v1-2
  • get-fields-from-dataset-v1-2
  • get-goal-aggregate
  • get-goals-aggregate-v1_2
  • get-goals-filters-v1_2
  • get-job-summaries
  • get-remote-contractor-eligibility-questionnaire-schema

Only use plugins from developers you trust. Anthropic does not control which tools developers make available and cannot verify that they will work as intended or that they won’t change.
