Barcode Generator

Turn a list of products or other items into printable barcode labels, with names and prices, for Avery sheets, plain paper or a label printer. You can also make a Wi-Fi card, a sign with a QR code, a label for a shipping case, or a single UPC, EAN or ISBN code as an SVG.
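
UPC-A, EAN-13 and ISBN-13 numbers all end in a check digit computed the same way, so a list can be checked for typos before any labels are printed. Here is a minimal sketch of that check, assuming the codes are plain digit strings with no spaces or hyphens. The function names are hypothetical, and this is not the plugin's own code.

```python
def check_digit(body: str) -> int:
    """Return the mod-10 check digit for a code without its last digit.

    Hypothetical helper, for illustration only.
    """
    if not (body.isascii() and body.isdigit()):
        raise ValueError("expected digits only")
    # Weights alternate 3, 1, 3, ... starting from the rightmost digit.
    total = sum(
        int(digit) * (3 if i % 2 == 0 else 1)
        for i, digit in enumerate(reversed(body))
    )
    # The check digit brings the weighted sum up to a multiple of 10.
    return (10 - total % 10) % 10


def is_valid(code: str) -> bool:
    """Check a 12-digit UPC-A or a 13-digit EAN-13 / ISBN-13 code.

    Hypothetical helper; assumes spaces and hyphens are already removed.
    """
    if len(code) not in (12, 13) or not (code.isascii() and code.isdigit()):
        return False
    return check_digit(code[:-1]) == int(code[-1])


print(is_valid("036000291452"))   # True (UPC-A)
print(is_valid("9780306406157"))  # True (ISBN-13)
print(is_valid("9780306406158"))  # False (wrong last digit)
```

Counting the weights from the right lets one function handle both lengths. Older 10-digit ISBNs use a different (mod-11) check and are not covered by this sketch.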

What’s included

  • Pagespool for Zint: Connects to api.pagespool.com

  • barcode-generator: Use when someone needs a barcode, a QR code or a sheet of barcode labels to print, such as price labels for a shop or a market stall, inventory or asset stickers, numbered labels, library or shelf lab…

Other plugins

Adobe

Design, combine, and edit with Adobe pro tools

Small Business

Pre-built small business workflows to help you run and grow your business. Supports most of the tools you already use. You approve every step that touches money or customers. Install it, then ask Claude to help you get onboarded.

Miro

Access and create new content on Miro boards

Google Drive

Search, read, and upload files instantly

Microsoft 365

Access SharePoint, OneDrive, Outlook, and Teams directly in Claude

Canva

Search, create, autofill, and export Canva designs
