Baremetrics

Read-only access to Baremetrics SaaS analytics — metrics, customers, subscriptions, plans, charges, and events.

Tools

  • get_account
  • list_sources
  • get_metrics_summary
  • get_metric
  • get_metric_customers
  • get_metric_plans
  • get_cohorts
  • list_customers
  • get_customer
  • list_customer_events
  • list_subscriptions
  • get_subscription
  • list_plans
  • get_plan
  • list_charges
  • get_charge
  • list_events

Only use plugins from developers you trust. Anthropic does not control which tools developers make available and cannot verify that they will work as intended or that they won’t change.
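
Because a developer can change which tools are available, it can help to compare the current tool names against the list published on this page. The following is a minimal sketch, assuming you already have the current names as plain strings. The audit_tools helper and the delete_customer name are hypothetical and are not part of the plugin. Treating the get_ and list_ prefixes as a sign of read-only behavior is also an assumption, based only on the pattern in the published names.

```python
# Tool names copied from the published Tools list.
PUBLISHED_TOOLS = frozenset({
    "get_account", "list_sources", "get_metrics_summary", "get_metric",
    "get_metric_customers", "get_metric_plans", "get_cohorts",
    "list_customers", "get_customer", "list_customer_events",
    "list_subscriptions", "get_subscription", "list_plans", "get_plan",
    "list_charges", "get_charge", "list_events",
})

# Assumption: read-only tools keep using these name prefixes.
READ_ONLY_PREFIXES = ("get_", "list_")


def audit_tools(current_names):
    """Hypothetical helper: report how current tool names differ from the published list."""
    current = set(current_names)
    return {
        # Names present now but missing from the published list.
        "added": sorted(current - PUBLISHED_TOOLS),
        # Published names that are no longer present.
        "removed": sorted(PUBLISHED_TOOLS - current),
        # Names that do not start with an assumed read-only prefix.
        "unexpected_prefix": sorted(
            name for name in current if not name.startswith(READ_ONLY_PREFIXES)
        ),
    }


# Hypothetical change: one published tool is dropped and a made-up one appears.
changed = (PUBLISHED_TOOLS - {"get_cohorts"}) | {"delete_customer"}
report = audit_tools(changed)
print(report)
# {'added': ['delete_customer'], 'removed': ['get_cohorts'], 'unexpected_prefix': ['delete_customer']}
```

A name check like this only flags differences in the tool list. It cannot confirm what a tool actually does when it runs.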
