Base44

Build and deploy Base44 full-stack apps with CLI project management and JavaScript/TypeScript SDK development skills

  • Developer tier: Verified (verified plugins come from developers whose identity Anthropic has verified)
  • Installs: 1,826

What’s included

  • base44-cli: The Base44 CLI is used for everything related to Base44 projects: resource configuration (entities, backend functions, realtime actors, AI agents), initialization, and actions (resource creation, deplo…
  • base44-remote-dev: Develop a Base44 app remotely from your own coding agent (Claude Code, claude.ai, or any MCP client) by connecting it to the Base44 sandbox. Cloud agents connect over MCP; local agents can connect ove…
  • base44-sandbox: Develop a Base44 app remotely inside Base44's cloud sandbox using your own agent, with no local checkout and no deploy/push commands. The implementation is remote: writing a resource file into the sandbox…
  • base44-sdk: The Base44 SDK is the library for communicating with Base44 services. In projects, you use it to communicate with remote resources (entities, backend functions, realtime actors, AI agents) and to write b…
  • base44-troubleshooter: Troubleshoot production issues using backend function logs and workflow run history. Use it when investigating app errors, debugging function calls, diagnosing why a scheduled job or automation failed, o…

Google Drive

Search, read, and upload files instantly

Gmail

Draft replies, summarize threads, and search your inbox

Google Calendar

Manage your schedule and coordinate meetings effortlessly

Microsoft 365

Access SharePoint, OneDrive, Outlook, and Teams directly in Claude

Canva

Auto-connect

Search, create, autofill, and export Canva designs

Slack

Auto-connect

Send messages, create canvases, and fetch Slack data
