Base44

Build and manage Base44 apps

Create, edit, and manage Base44 apps directly from Claude. Base44 is an AI-powered app builder: describe what you want to build, and it generates a full-stack project with data models, backend logic, and a working UI. You can also query your app's data, update entity schemas, and iterate on existing projects without leaving Claude. Make Base44 a native part of your AI workflow and turn ideas into production-ready apps faster.

Tools

  • create_base44_app
  • edit_base44_app
  • list_user_apps
  • list_entity_schemas
  • query_entities

Only use plugins from developers you trust. Anthropic does not control which tools developers make available and cannot verify that they will work as intended or that they won’t change.

Other plugins

Supabase

Auto-connect

Manage databases, authentication, and storage

By Supabase

Cloudflare

Build websites and applications, and manage your Cloudflare account

By Cloudflare

Lovable

Auto-connect

Build, iterate, inspect, and deploy Lovable apps

By Lovable

Notion

Auto-connect

Connect your Notion workspace to search, update, and power workflows across tools

By Notion

Figma

Auto-connect

Generate diagrams and better code from Figma context

By Figma

Superpowers

Core skills library for Claude Code: TDD, debugging, collaboration patterns, and proven techniques

Skills and hooks · obra/superpowers
