Basic Docs

Fill out government forms with Claude: the W-9, the I-9, USCIS forms like the I-130 and the N-400, and the U.S. passport application (DS-11). Claude finds the form, explains each box in the agency's own words, fills it in with your answers, and gives you a link to check, sign, and download the PDF. You can also ask what a visa requires, or make an invoice or a résumé. It is not legal advice, and it submits nothing on your behalf. Answers stay in the link; a PDF you send is deleted after 24 hours. Free, with no account required.

What’s included

  • Basicdocs: Connects to mcp.basicdocs.app

  • basicdocs-digital-nomad-visa: A digital nomad visa for a remote worker, starting from their income: the countries that income qualifies for, then one chosen country with its documents and forms. All in the government's own words, in the order to do them. Use…
  • basicdocs-documents: An invoice, a receipt, an estimate, a timesheet, a résumé or a cover letter made from what the person says in the chat. A PDF made on basicdocs.app that they check and download, and change when they a…
  • basicdocs-forms: Government forms filled out from the chat: the W-9, the I-9, USCIS forms (I-130, N-400), the U.S. passport application (DS-11), and forms of Germany and other countries. Finds the form for a task, giv…
  • basicdocs-freelancer-us: IRS forms for a freelancer or contractor paid by US clients: the W-9, the W-8BEN, the SS-4 for an employer identification number and the 1040-ES for estimated tax. What each asks, filled, and where ea…
  • basicdocs-merge-pdf: Merging PDFs on basicdocs.app/merge-pdf: the files joined in the order the person chooses, in their browser, and never uploaded. Use when the person asks how to merge, combine or join PDFs, put severa…
  • basicdocs-moving: The first steps after moving to a country or a city, in order: registering an address, the tax number, health insurance and the residence permit. Each from the agency's own page, with every official f…

Google Drive

Search, read, and upload files instantly

Microsoft 365

Access SharePoint, OneDrive, Outlook, and Teams directly in Claude

Slack

Auto-connect

Send messages, create canvases, and fetch Slack data

Notion

Auto-connect

Connect your Notion workspace to search, update, and power workflows across tools

Atlassian

Auto-connect

Search, read, and update Jira, Confluence, Bitbucket, Loom, and other Atlassian apps with your existing Atlassian permissions

Vercel

Auto-connect

Analyze, debug, and manage projects and deployments
