Basic Money
Anthropic verified
Converts bank, card, and brokerage statements to spreadsheets, each one checked to add up.
- Made by system operator
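The listing does not say how Basic Money checks that a statement adds up. One common check is balance reconciliation: the opening balance plus all signed transactions should equal the closing balance. This is a minimal sketch of that idea, not the plugin's code; the function names, the sign convention, and the sample amounts are all assumptions.

```python
from decimal import Decimal


def reconciliation_gap(opening: str, transactions: list[str], closing: str) -> Decimal:
    """Hypothetical helper: stated closing balance minus the computed one."""
    # Assumption: money in is positive, money out is negative.
    expected = Decimal(opening) + sum((Decimal(t) for t in transactions), Decimal("0"))
    return Decimal(closing) - expected


def adds_up(opening: str, transactions: list[str], closing: str) -> bool:
    """Hypothetical helper: True when the statement reconciles exactly."""
    return reconciliation_gap(opening, transactions, closing) == 0


# Illustrative amounts only: 100.00 - 25.10 + 40.00 - 0.90 = 114.00
print(adds_up("100.00", ["-25.10", "40.00", "-0.90"], "114.00"))  # True
```

Parsing amounts from strings into `Decimal` avoids binary floating-point rounding, so an exact comparison is meaningful. A nonzero gap would suggest a missed or misread row.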
Other plugins
Frontend Design
Anthropic verified
Frontend design skill for UI/UX implementation.
Superpowers
Anthropic verified
Core skills library for Claude Code: TDD, debugging, collaboration patterns, and proven techniques.
Code Review
Anthropic verified
Automated code review for pull requests using multiple specialized agents with confidence-based scoring.
Context7
Anthropic verified
Upstash Context7 MCP server for up-to-date documentation lookup. Connects to Context7's hosted remote MCP server (https://mcp.context7.com/mcp) to pull version-specific documentation and code examples directly from source repositories into your LLM context. No local Node.js or npx is required. Authenticate with Context7 when prompted.
Code Simplifier
Anthropic verified
Agent that simplifies and refines code for clarity, consistency, and maintainability while preserving functionality.
Playwright
Anthropic verified
Browser automation and end-to-end testing MCP server by Microsoft. Lets Claude interact with web pages, take screenshots, fill forms, click elements, and run automated browser tests.
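The Context7 entry points at a hosted server, which is why no local Node.js or npx is needed: the client only has to know a URL. A minimal sketch of what such a client configuration might look like follows. Only the URL comes from the listing; the `mcpServers`, `type`, and `url` keys, the `http` transport value, and the `context7` entry name are assumptions about the client's format, not the plugin's actual configuration.

```python
import json

# Assumption: the client reads an "mcpServers" map, and a remote server is
# described by a transport "type" plus a "url". The name "context7" is hypothetical.
config = {
    "mcpServers": {
        "context7": {
            "type": "http",
            "url": "https://mcp.context7.com/mcp",  # URL from the listing
        }
    }
}

# Serialize to JSON; there is no local command to launch and no stored credential.
config_json = json.dumps(config, indent=2)
print(config_json)
```

The sketch leaves credentials out because the listing says authentication happens when prompted.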