Basic Music
Anthropic verified
Chord shapes, easier chords with a capo, tunings, strums, a metronome, and songs to play.
- Made by system operator
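The listing does not say how the plugin finds easier chords with a capo, but the underlying arithmetic is simple: a capo on fret n raises every string by n semitones, so the shape to finger is the sounding chord moved down n semitones. Here is a minimal sketch of that idea, not the plugin's own method. The function names, the set of "easy" shapes, and the seven-fret limit are all assumptions made for illustration.

```python
# The twelve pitch classes, spelled with sharps.
NOTES = ["C", "C#", "D", "D#", "E", "F", "F#", "G", "G#", "A", "A#", "B"]
# Common flat spellings mapped to sharps (rare roots such as Cb or E# are not handled).
FLATS = {"Db": "C#", "Eb": "D#", "Gb": "F#", "Ab": "G#", "Bb": "A#"}
# Assumption: these open-position shapes count as "easy".
EASY_SHAPES = {"C", "D", "E", "G", "A", "Am", "Dm", "Em"}


def shape_for(chord, capo):
    """Hypothetical helper: the shape to finger so `chord` sounds with a capo on fret `capo`."""
    root_len = 2 if len(chord) > 1 and chord[1] in "#b" else 1
    root, quality = chord[:root_len], chord[root_len:]
    root = FLATS.get(root, root)
    # Move the root down by `capo` semitones, wrapping around the octave.
    return NOTES[(NOTES.index(root) - capo) % 12] + quality


def best_capo(chords, max_fret=7):
    """Hypothetical helper: the lowest fret that yields the most easy shapes."""
    def easy_count(fret):
        return sum(shape_for(c, fret) in EASY_SHAPES for c in chords)
    # max() keeps the first best value, so ties go to the lower fret.
    return max(range(max_fret + 1), key=easy_count)


song = ["Bb", "Eb", "F", "Gm"]
fret = best_capo(song)
print(fret, [shape_for(c, fret) for c in song])  # 3 ['G', 'C', 'D', 'Em']
```

In this example, a progression in B-flat that would normally need barre chords becomes four open shapes with the capo on the third fret.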
Other plugins
Frontend Design
Anthropic verified
Frontend design skill for UI/UX implementation.
Superpowers
Anthropic verified
Core skills library for Claude Code: TDD, debugging, collaboration patterns, and proven techniques.
Code Review
Anthropic verified
Automated code review for pull requests using multiple specialized agents with confidence-based scoring.
Context7
Anthropic verified
Upstash Context7 MCP server for up-to-date documentation lookup. Connects to Context7's hosted remote MCP server (https://mcp.context7.com/mcp) to pull version-specific documentation and code examples directly from source repositories into your LLM context. No local Node.js or npx is required. Authenticate with Context7 when prompted.
Code Simplifier
Anthropic verified
Agent that simplifies and refines code for clarity, consistency, and maintainability while preserving functionality.
Playwright
Anthropic verified
Browser automation and end-to-end testing MCP server by Microsoft. Enables Claude to interact with web pages, take screenshots, fill forms, click elements, and perform automated browser testing workflows.
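The Context7 entry needs no local Node.js or npx because the client only has to know a URL rather than launch a local process. As a rough sketch of what such a remote server entry might look like, the snippet builds a JSON client configuration. Only the URL comes from the listing; the "mcpServers", "type", and "url" keys, the server name, and the helper function are assumptions, so check them against your client's MCP documentation.

```python
import json


def remote_server_config(name, url):
    """Hypothetical helper: describe one remote (HTTP) MCP server."""
    # Assumption: the client expects this key layout for remote servers.
    # There is no command to run locally, only an endpoint to connect to.
    return {"mcpServers": {name: {"type": "http", "url": url}}}


config = remote_server_config("context7", "https://mcp.context7.com/mcp")
config_json = json.dumps(config, indent=2)
print(config_json)
```

No credentials appear in the sketch, since the listing says to authenticate with Context7 when prompted.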