Baton

Persistent memory for long-running work: tasks, decisions and next steps survive between Claude Code sessions. Runs in Claude Code (terminal, IDE, the desktop app's Code tab); the hooks do not load in a claude.ai chat. Every task is a folder with a logbook, and four local hooks keep it that way: a session opens on a board showing whose move each task is, a turn that leaves this session's work unrecorded is handed back, a message that names a task brings up its record (and a long session is told to…

What’s included

  • baton-doctor: Check that Baton's hooks actually run on this machine, not only that Baton is installed; shows when each hook last ran. Use when the human asks whether Baton is working, when the session-start board…
  • baton-inventory: Map the work already on this machine into Baton task folders. Use once right after installing Baton, or when asked to find where past work lives, to categorise it and to reconstruct the logbooks.
  • baton-key: Walk the human through getting an OpenRouter key and storing it for Baton's review tools (baton_review, baton_sift, baton_corpus), without the key ever entering the conversation. Use when a review too…
  • baton-plan: Start a large or multi-direction task the Baton way. Set the goal first, run up to two parallel research rounds from several angles, keep facts with sources apart from open questions, and build the pl…
  • baton-task: Form the task before researching or acting on it. Recognise when a conversation has become a task or a decision, read back what was already done and decided, and write the goal and a checkable criteri…

  • PostToolBatch
  • SessionStart: Runs when a session starts
  • Stop: Runs when Claude finishes responding
  • UserPromptSubmit: Runs when a prompt is submitted
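
Two of the behaviours in the description map naturally onto these hooks: handing back an unrecorded turn (Stop) and bringing up a named task (UserPromptSubmit). A minimal sketch of that decision logic, not Baton's implementation. The event field stop_hook_active is part of the JSON input that Claude Code gives a Stop hook. The event field prompt and the "decision": "block" reply are assumed to follow Claude Code's hook conventions, so check them against the hooks reference; both function names, the timestamps and the task names are hypothetical.

```python
import json
import re
from typing import Optional


def on_stop(event: dict, last_work: float, last_logged: float) -> Optional[dict]:
    """Hypothetical Stop logic: return a reply to block, or None to allow."""
    # This flag is true when the hook already triggered a continuation;
    # allowing the stop here avoids hitting the cap of eight blocks in a row.
    if event.get("stop_hook_active"):
        return None
    # The logbook is at least as new as the work, so nothing is unrecorded.
    if last_logged >= last_work:
        return None
    # Assumption: this reply shape makes Claude continue instead of stopping.
    return {"decision": "block", "reason": "Record this work in the logbook."}


def on_prompt(event: dict, tasks: list[str]) -> list[str]:
    """Hypothetical UserPromptSubmit logic: list tasks named in the prompt."""
    prompt = event.get("prompt", "")  # assumed field name
    # Lookarounds stop "q3-report" from matching inside "q3-report-old".
    return [
        task
        for task in tasks
        if re.search(rf"(?<![\w-]){re.escape(task)}(?![\w-])", prompt, re.I)
    ]


# Work happened at t=200 but the logbook was last written at t=100.
blocked = on_stop({"stop_hook_active": False}, last_work=200, last_logged=100)
print(json.dumps(blocked))

named = on_prompt(
    {"prompt": "Where did we leave q3-report?"}, ["auth-refactor", "q3-report"]
)
print(named)  # ['q3-report']
```

Keeping the decisions in pure functions, apart from reading the event and printing the reply, makes them testable without starting a session.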

Small Business

Pre-built small business workflows to help you run and grow your business. Supports most of the tools you already use. You approve every step that touches money or customers. Install it, then ask Claude to help you get onboarded.

Notion

Auto-connect

Connect your Notion workspace to search, update, and power workflows across tools.

Atlassian

Auto-connect

Search, read and update Jira, Confluence, Bitbucket, Loom and other Atlassian apps with your existing Atlassian permissions.

Linear

Auto-connect

Manage issues, projects and team workflows in Linear.

ClickUp

Auto-connect

Project management and collaboration for teams and agents.

Zoom for Claude

Auto-connect

Search, recap, and act on your Zoom meetings.
