Beautiful.ai

The new Beautiful.ai plugin builds and edits presentations with you, right in the chat. Describe what you need and get a designed deck in your workspace, styled with your Brand Kit. Then keep working on that deck or any other you already have: rewrite text, add or redesign slides, add images, or restructure it. The plugin checks how each slide renders and fixes what looks wrong. Export the deck to PDF or PowerPoint, share it, or open it in the editor. Disconnect the old Beautiful.ai connector to avoid duplicate tools.

Other plugins

Frontend Design

Frontend design skill for UI/UX implementation

Superpowers

Core skills library for Claude Code: test-driven development (TDD), debugging, collaboration patterns, and proven techniques

Code Review

Automated code review for pull requests, using multiple specialized agents and confidence-based scoring
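
The plugin scores each finding on a 0 to 100 confidence scale and posts only high-confidence issues (default threshold: 80), so here is a minimal sketch of one way confidence scores could filter findings from several agents. The Finding fields, the filter_findings function, and the agent names are all hypothetical and are not taken from the plugin.

```python
from dataclasses import dataclass


@dataclass(frozen=True)
class Finding:
    """Hypothetical record of one issue reported by one review agent."""
    agent: str
    file: str
    line: int
    message: str
    confidence: int  # confidence scale: 0 to 100


def filter_findings(findings: list, threshold: int = 80) -> list:
    """Hypothetical filter; 80 matches the plugin's default threshold."""
    best = {}
    for finding in findings:
        # Treat the same message at the same location as a duplicate,
        # and keep only the copy with the highest confidence.
        key = (finding.file, finding.line, finding.message)
        if key not in best or finding.confidence > best[key].confidence:
            best[key] = finding

    # Drop low-confidence findings, then list the most confident first.
    kept = [f for f in best.values() if f.confidence >= threshold]
    return sorted(kept, key=lambda f: f.confidence, reverse=True)


# Made-up findings from hypothetical agents.
findings = [
    Finding("bugs", "app.py", 10, "possible None dereference", 85),
    Finding("history", "app.py", 10, "possible None dereference", 92),
    Finding("style", "app.py", 4, "unclear variable name", 40),
    Finding("bugs", "db.py", 22, "connection never closed", 80),
]

report = filter_findings(findings)
for f in report:
    print(f"{f.file}:{f.line} [{f.confidence}] {f.message}")
```

In this sketch, raising the threshold cuts noise at the risk of hiding real issues, and lowering it does the opposite.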

Context7

Upstash Context7 MCP server for up-to-date documentation lookup. Connects to Context7's hosted remote MCP server (https://mcp.context7.com/mcp), so no local Node.js or npx is required, and pulls version-specific documentation and code examples directly from source repositories into your LLM context. Authenticate with Context7 when prompted.
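
To illustrate why a hosted server needs no local runtime, this minimal sketch builds a client entry that holds only a URL, with no command to launch. The URL comes from the listing. The mcpServers, type, and url keys, the server name context7, and the remote_server_config helper are assumptions for illustration; your client's schema, and the configuration the plugin actually ships, may differ.

```python
import json


def remote_server_config(name: str, url: str) -> str:
    """Hypothetical helper that returns a JSON entry for a remote MCP server."""
    # Assumed schema: check your MCP client's documentation for the real keys.
    config = {
        "mcpServers": {
            name: {
                "type": "http",  # reach the server over HTTP, no local process
                "url": url,
            }
        }
    }
    return json.dumps(config, indent=2)


# "context7" is an assumed label; the URL is the one given in the listing.
config_text = remote_server_config("context7", "https://mcp.context7.com/mcp")
print(config_text)
```

The sketch stores no credentials, since the listing says authentication happens when Context7 prompts for it.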

Code Simplifier

Agent that simplifies and refines code for clarity, consistency, and maintainability while preserving functionality

Playwright

Microsoft's MCP server for browser automation and end-to-end testing. Lets Claude interact with web pages, take screenshots, fill forms, click elements, and run automated browser testing workflows.