Beautiful.ai MCP

Build and edit presentations

The connector for the Beautiful.ai plugin builds and edits presentations with you in the chat. Describe what you need and get a designed deck in your workspace, styled with your Brand Kit. Then keep working on that deck or any deck you already have: rewrite, add, or redesign slides, restructure the deck, and add images from stock photos, web search, or your Team Assets. The connector checks how each slide renders and fixes what looks wrong. Export the deck to PDF or PowerPoint, share it, or open it in the editor. The connector's shared knowledge base is written only by Beautiful.ai staff admins and curated by our team.

Tools

  • create_password_protected_link
  • create_presentation
  • create_public_link
  • create_slide
  • create_upload_url
  • export_presentation
  • find_image_asset
  • find_presentation_templates
  • find_presentations
  • find_shared_slides
  • find_team_slide_templates
  • find_workspace_users
  • get_context
  • get_presentation
  • get_presentation_links
  • get_presentation_theme
  • get_slide
  • get_slide_examples
  • get_team_slide_template
  • list_icons
  • list_shared_knowledge_notes
  • list_shared_themes
  • list_slide_templates
  • list_themes

Only use plugins from developers you trust. Anthropic does not control which tools developers make available and cannot verify that they will work as intended or that they won’t change.

Small Business

Pre-built small business workflows to help you run and grow your business. Supports most of the tools you already use. You approve every step that touches money or customers. Install it, then ask Claude to help you get onboarded.

Canva

Auto-connect

Search, create, autofill, and export Canva designs

Figma

Auto-connect

Generate diagrams and better code from Figma context

Frontend Design

Frontend design skill for UI/UX implementation

Adobe

Design, combine, and edit with Adobe pro tools

ClickUp

Auto-connect

Project management & collaboration for teams & agents
