Beauty Salon CRM by MakeBox

This plugin is for hair, nail, lash and barber salons that run their CRM from the chat: see the day by stylist, find free times, book and move visits, follow up on missed visits, write to clients who are due, ask for honest reviews and plan posts. The plugin is not a CRM by itself. It works with a CRM connected through MakeBox: either MakeBox CRM or your own GoHighLevel. You get all MakeBox tools for GoHighLevel, not only the salon ones: more than 700 actions for contacts, conversations, calendars, deals and workflows.

What’s included

  • Makebox Ghl: Connects to mcp.makebox.ai

  • account-and-setup: Answer questions about what this plugin needs to work, namely the MakeBox account, its plan and a CRM. Use when someone has no GoHighLevel or no CRM yet, asks how to start or connect a location, sends…
  • bring-clients-back: Find salon clients who are due for their next visit or have not been in for a long time, and write each a short message that goes out only after approval. Use when a salon asks who is due, who has not…
  • client-had-a-reaction: Handle a client who writes about burning, itching, swelling, a rash, blisters, sore eyes or trouble breathing after a color, bleach, lash, nail, wax or other salon service, or asks before a visit whet…
  • more-gohighlevel-tools: Read or change any part of GoHighLevel other than salon work, and show everything MakeBox can do there. Use when no other installed skill fits, always before the first tool call, also for a short comp…
  • salon-bookings: Show a salon's day or week by stylist, find free times, and book, move or cancel a visit after approval. Use when someone at a hair, nail, lash or barber salon asks what is on today, who is free on Fr…
  • salon-no-shows: List salon clients who missed a visit, note who came and who did not, confirm tomorrow's visits, and write a friendly message with a new time. Use when a salon asks who did not show up, who missed a v…

  • salon-front-desk: Front desk manager for a hair, nail, lash or barber salon. Handles bookings and free times, missed visits, clients who are due, reviews, offers and posts, the first days with a new salon, the owner's…

Other plugins

Small Business

Pre-built small business workflows to help you run and grow your business. Supports a majority of the tools you already use. You approve every step that touches money or customers. Install and then ask Claude to help you get onboarded.

Microsoft 365

Access SharePoint, OneDrive, Outlook, and Teams directly in Claude

Shopify

Build, manage, and analyze your Shopify store

HubSpot

Auto-connect

CRM context for every answer, insight, and action

ClickUp

Auto-connect

Project management & collaboration for teams & agents

monday.com

Auto-connect

monday.com project management & CRM for projects, tasks, portfolios, boards, workflows, milestones, dependencies, forms, dashboards, cross-project portfolio status, and critical paths.
