Beckett

Notes that organize themselves, plus your tasks and reminders, calendar, grocery lists, recipes and meal plans, watchlists, birthdays, and habits. Claude can find and update any of these. To get started, select Connect on the plugin's Connectors tab, then sign in or create an account.

Other plugins

Frontend Design

Frontend design skill for UI/UX implementation

Superpowers

Core skills library for Claude Code: TDD, debugging, collaboration patterns, and proven techniques

Code Review

Automated code review for pull requests, using multiple specialized agents and confidence-based scoring

Context7

Upstash Context7 MCP server for up-to-date documentation lookup. Connects to Context7's hosted remote MCP server (https://mcp.context7.com/mcp) to pull version-specific documentation and code examples directly from source repositories into your LLM context. No local Node.js or npx is required. Authenticate with Context7 when prompted.

Code Simplifier

Agent that simplifies and refines code for clarity, consistency, and maintainability while preserving functionality

Playwright

Microsoft's MCP server for browser automation and end-to-end testing. Lets Claude interact with web pages, take screenshots, fill forms, click elements, and run automated browser testing workflows.