Beehiiv

beehiiv is a newsletter, podcast, and community platform. Draft and edit posts, manage subscribers and segments, set up automations, schedule podcast episodes, moderate communities, and read analytics.

What’s included

  • audit-website: Run a read-only, scored audit of a beehiiv website for broken or disabled internal links, missing SEO fields, navigation, redirect chains, image alt text and AI crawler visibility. Use when someone as…
  • automation-dropoff: Find where subscribers disengage or leave in a beehiiv automation such as a welcome series, and explain why. Use when someone asks how their welcome sequence or an automation is performing, where read…
  • brand-newsletter: Set the post theme, post template theme, and footer to match the publication's brand colours and style from a site URL, logo, or colours you provide. Use when someone wants their newsletter emails to…
  • build-segment: Turn a plain-language description of an audience into a beehiiv subscriber segment and report how many readers it matches. Use when someone wants to find, group, target, or count subscribers by engage…
  • design-website: Give a beehiiv website a distinctive look that fits the newsletter's subject, audience, and voice, applied to the draft from a palette and type plan the publisher reviews. Use when someone wants to re…
  • draft-post: Write a new beehiiv post draft in the publication's own voice from notes, a transcript, an outline, a link, or a topic. Use when someone wants a new issue, their first post, or source material turned…

Microsoft 365

Access SharePoint, OneDrive, Outlook, and Teams directly in Claude

Slack

Auto-connect

Send messages, create canvases, and fetch Slack data

Notion

Auto-connect

Connect your Notion workspace to search, update, and power workflows across tools

ClickUp

Auto-connect

Project management & collaboration for teams & agents

Zoom for Claude

Auto-connect

Search, recap, and act on your Zoom meetings

Small Business

Pre-built workflows to help you run and grow your small business. Supports most of the tools you already use. You approve every step that touches money or customers. Install it, then ask Claude to help you get onboarded.
