beehiiv

Connect your beehiiv workspace to draft, design, analyze, and more.

Claude connects directly to your beehiiv workspace to deliver deeper insights and more tactical support for your business. It can access your entire beehiiv ecosystem, including podcasts, automations, segments, products, and monetization data. Use it to streamline your operations and spend more time on the work that matters.

Tools

  • add_automation_step
  • add_segment_to_newsletter_list
  • ban_community_member
  • create_community_invite
  • delete_automation_step
  • delete_automation_trigger
  • delete_podcast_episode
  • delete_podcast_show
  • discover_publications
  • duplicate_post
  • duplicate_post_template
  • duplicate_product
  • edit_automation_email_content
  • edit_page
  • edit_post
  • edit_post_content
  • edit_post_template
  • edit_post_template_content
  • generate_image
  • get_ad_report
  • get_asset
  • get_author
  • get_automation
  • get_automation_email_content

Only use plugins from developers you trust. Anthropic does not control which tools developers make available and cannot verify that they will work as intended or that they won’t change.
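
The listed tools mix lookups with edits and deletions, so one way to review them is to sort them by likely impact. Here is a minimal sketch, assuming each name's leading verb reflects what the tool does. The tool names come from this page; the tiers, verb groupings, and the helpers risk_tier and needs_approval are hypothetical and are not part of beehiiv or Claude.

```python
from collections import Counter

# Tool names as listed on this page.
TOOLS = [
    "add_automation_step", "add_segment_to_newsletter_list",
    "ban_community_member", "create_community_invite",
    "delete_automation_step", "delete_automation_trigger",
    "delete_podcast_episode", "delete_podcast_show",
    "discover_publications", "duplicate_post", "duplicate_post_template",
    "duplicate_product", "edit_automation_email_content", "edit_page",
    "edit_post", "edit_post_content", "edit_post_template",
    "edit_post_template_content", "generate_image", "get_ad_report",
    "get_asset", "get_author", "get_automation",
    "get_automation_email_content",
]

# Assumption: the leading verb indicates a tool's effect (hypothetical tiers).
VERB_TIERS = {
    "get": "read", "discover": "read",
    "add": "write", "create": "write", "duplicate": "write",
    "edit": "write", "generate": "write",
    "delete": "destructive", "ban": "destructive",
}


def risk_tier(tool_name: str) -> str:
    """Hypothetical helper: map a tool's leading verb to a tier."""
    verb = tool_name.split("_", 1)[0]
    # Verbs missing from the table are reported as "unknown".
    return VERB_TIERS.get(verb, "unknown")


def needs_approval(tool_name: str) -> bool:
    """Hypothetical helper: flag every tool not classified as read-only."""
    return risk_tier(tool_name) != "read"


# Count how many listed tools fall into each tier.
counts = Counter(risk_tier(name) for name in TOOLS)
for tier in ("read", "write", "destructive"):
    print(f"{tier}: {counts[tier]}")
# read: 6
# write: 13
# destructive: 5
```

Unrecognized verbs default to needing approval because the available tools can change. A name is only a hint about behavior, so this kind of sorting is a starting point for review rather than a guarantee.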

Other plugins

Small Business

Pre-built workflows to help you run and grow your small business. Supports most of the tools you already use. You approve every step that touches money or customers. Install it, then ask Claude to help you get onboarded.

Skills · anthropics/knowledge-work-plugins

Shopify

Build, manage, and analyze your Shopify store

By Shopify

HubSpot

Auto-connect

CRM context for every answer, insight, and action

By HubSpot

Gmail

Draft replies, summarize threads, and search your inbox

By Google

Microsoft 365

Access SharePoint, OneDrive, Outlook, and Teams directly in Claude

By Anthropic

Canva

Auto-connect

Search, create, autofill, and export Canva designs

By Canva
