Belvo MCP

Understand your finances on your own terms

Ask Claude about your own financial life and get answers grounded in your real data.

Add Belvo as a connector and Claude can draw on your financial information when you ask about your money. Get a clearer picture of where you stand, spot patterns you might not notice on your own, and think through decisions with answers based on your real numbers. Belvo is available for bank accounts and INSS (social security) records in Brazil, and for SAT (tax authority) and IMSS (social security) records in Mexico.

Connect in minutes: add Belvo and link your first source.

Secure access: Belvo reads your data and can refresh your connections, but never moves money or changes your accounts.

You're in control: you decide what to connect and can disconnect anytime.

Tools

  • fiscal_list_financial_statements
  • fiscal_list_invoices
  • fiscal_list_tax_compliance_status
  • fiscal_list_tax_retentions
  • fiscal_list_tax_returns
  • fiscal_list_tax_status
  • get_connection_link
  • imss_list_current_employments
  • imss_list_employment_records
  • inss_list_employments
  • inss_list_owners
  • list_connections
  • list_products
  • open_finance_list_accounts
  • open_finance_list_bills
  • open_finance_list_investments
  • open_finance_list_owners
  • open_finance_list_transactions
  • open_finance_search_transactions
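
The tool names appear to follow a prefix convention that lines up with the supported data sources. Here is a minimal sketch of how a client might group them and how a call is shaped under the Model Context Protocol's JSON-RPC `tools/call` method. The prefix-to-source mapping is an assumption inferred from the names, the helpers `source_for` and `tool_call` are hypothetical, and the tool name and arguments in the call are placeholders.

```python
import json

# Assumption: mapping inferred from the tool names, not confirmed by Belvo.
SOURCE_BY_PREFIX = {
    "fiscal_": "SAT records (Mexico)",
    "imss_": "IMSS records (Mexico)",
    "inss_": "INSS records (Brazil)",
    "open_finance_": "bank accounts (Brazil)",
}


def source_for(tool_name):
    """Hypothetical helper: return the likely data source for a tool name."""
    for prefix, source in SOURCE_BY_PREFIX.items():
        if tool_name.startswith(prefix):
            return source
    # Tools such as list_connections carry no source prefix.
    return None


def tool_call(request_id, name, arguments=None):
    """Hypothetical helper: serialize an MCP tools/call request as JSON."""
    return json.dumps({
        "jsonrpc": "2.0",
        "id": request_id,
        "method": "tools/call",
        "params": {"name": name, "arguments": arguments or {}},
    })


print(source_for("imss_list_employment_records"))  # IMSS records (Mexico)

# Placeholder tool name and arguments.
print(tool_call(1, "your_tool", {"your_argument": "your_value"}))
```

The sketch only builds the message and sends nothing. An MCP server reports each tool's actual input schema in its `tools/list` response, which is the place to check before passing arguments.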

Only use plugins from developers you trust. Anthropic does not control which tools developers make available and cannot verify that they will work as intended or that they won’t change.
