Benchling

Access Benchling's scientific AI for research in Claude

Benchling is the leading R&D platform built for AI-first science. This connector brings Benchling's best-in-class scientific AI directly into Claude, so scientists, informaticians, and R&D leaders can use purpose-built research intelligence without leaving their workflow.

Ask complex questions about your research and get back structured, traceable answers drawn from your Benchling data, with the domain depth that general AI tools can't match.

This connector requires AI Chat to be enabled in your Benchling account.

Tools

  • benchling_agent
  • benchling_task_status
  • benchling_agent_edit_entry

Only use plugins from developers you trust. Anthropic does not control which tools developers make available and cannot verify that they will work as intended or that they won’t change.

Other plugins

PubMed

Search biomedical literature from PubMed

By Anthropic

athletedata

Connect Garmin, WHOOP, Oura, Apple Health and 40+ apps so Claude can analyse your training, sleep and heart rate variability (HRV), and send workouts straight to your watch.

By HealthspanOS AG

Clinical Trials

Access ClinicalTrials.gov data

By Anthropic

OpenAlex

Search 250M+ research papers, citations and authors

By OurResearch

Hevy

Hevy is a mobile app for tracking gym workouts. Analyse your workouts, build programs and save them to Hevy.

By Hevy Studios S.L.

bioRxiv

Access bioRxiv and medRxiv preprint data

By Anthropic
