Benevity

Find and engage with verified nonprofits

Search Benevity's database of more than 2.3 million verified nonprofits for trusted causes to donate to or volunteer with.

Tools

  • Benevity Nonprofit Search
  • Benevity Get Nonprofit Details

Only use plugins from developers you trust. Anthropic does not control which tools developers make available and cannot verify that they will work as intended or that they won’t change.

Other plugins

Google Drive

Search, read, and upload files instantly

Gmail

Draft replies, summarize threads, and search your inbox

Google Calendar

Manage your schedule and coordinate meetings effortlessly

Microsoft 365

Access SharePoint, OneDrive, Outlook, and Teams directly in Claude

Canva

Auto-connect

Search, create, autofill, and export Canva designs

Slack

Auto-connect

Send messages, create canvases, and fetch Slack data
