Better Stack

Cloud hosting, observability, error tracking, real user monitoring, incident management, AI SRE and an MCP server.

What’s included

  • chart-alerts: Guide for creating and managing Better Stack chart alerts. Load when asked to set up alerting, create alerts on charts, or configure monitoring thresholds.
  • chart-generation: Complete reference for chart types, units, and settings on Better Stack dashboards. Load right before creating charts, once the queries have been built with the query skills.
  • chart-styling: Reference for Better Stack chart styling and advanced settings, covering series colors and order, number chart coloring thresholds, heatmap color categories, gauge bounds, y-axis tuning, custom units, and the per…
  • collector-queries: Proven metrics queries for Better Stack Collector sources (the source tool's Platform "Collector"), covering per-host node_* metrics, per-container and per-service container_resources_*, requests and errors b…
  • connect-betterstack: Connect the Better Stack MCP server and check that it works. Use when the user installs the Better Stack plugin or asks to set it up, when a Better Stack request comes in but no Better Stack tools (su…
  • dashboard-builder: Guide for building Better Stack dashboards. Load when asked to create a dashboard or add multiple charts in Better Stack.

Supabase

Auto-connect

Manage databases, authentication, and storage

Vercel

Auto-connect

Analyze, debug, and manage projects and deployments

Netlify

Create, deploy, manage, and secure websites on Netlify

Datadog

Auto-connect

Debug and resolve issues using Datadog telemetry

Cloudflare

Build websites and applications, and manage your Cloudflare account

Sentry

Search, query, and debug errors intelligently
