mcp.betterstack.com

Better Stack plugin for Claude: observability for AI agents (logs, metrics, dashboards, uptime, incidents).

Connect Claude to your Better Stack Uptime and Telemetry data. Your agent can query logs and metrics, build dashboards, manage uptime monitors, and respond to incidents, all in natural language.

Tools

  • acknowledge_incident
  • add_chart_to_dashboard
  • add_dashboard_section
  • application
  • applications
  • available_incident_escalation_policies
  • change_team_member_role
  • chart
  • chart_alert
  • chart_alert_help
  • chart_alerts
  • chart_building_help
  • clusters
  • create_application
  • create_chart_alert
  • create_cloud_connection
  • create_dashboard
  • create_error_issue
  • create_heartbeat
  • create_incident
  • create_incident_comment
  • create_metric_expression
  • create_monitor
  • create_release
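
To show how an agent might invoke one of these tools, here is a minimal sketch. It assumes, based on the mcp.betterstack.com hostname, that the plugin is a Model Context Protocol (MCP) server that accepts JSON-RPC 2.0 "tools/call" requests. Only the tool names come from the list above. The build_tool_call helper is hypothetical, and the sketch builds the message without sending it.

```python
import itertools
import json

# A few tool names taken from the listing above.
KNOWN_TOOLS = {"acknowledge_incident", "create_incident", "create_monitor"}

# Counter that gives each JSON-RPC request its own id.
_request_ids = itertools.count(1)


def build_tool_call(name: str, arguments: dict) -> str:
    """Hypothetical helper: serialize a tools/call request as JSON."""
    if name not in KNOWN_TOOLS:
        raise ValueError(f"unknown tool: {name}")
    # Assumption: the server follows the MCP JSON-RPC 2.0 message shape.
    return json.dumps({
        "jsonrpc": "2.0",
        "id": next(_request_ids),
        "method": "tools/call",
        "params": {"name": name, "arguments": arguments},
    })


# The listing above gives no argument names, so the arguments are left empty here.
request = build_tool_call("acknowledge_incident", {})
print(request)
```

Under the same assumption, a client would read each tool's real argument schema from the server's "tools/list" response rather than hard-coding names as this sketch does.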

Only use plugins from developers you trust. Anthropic does not control which tools developers make available and cannot verify that they will work as intended or that they won’t change.

Google Drive

Search, read, and upload files instantly

By Google

Opus Growth

Manage Google Ads, Meta Ads, Microsoft Advertising, TikTok Ads, LinkedIn Ads, ChatGPT Ads, Apple Ads, Snapchat Ads, and Reddit Ads by chatting with AI

By Opus Growth

Metricool Social Media Management

Use AI to schedule posts and to analyze and manage social media

By Metricool

Gemini

Connect AI assistants to live crypto markets, prediction markets, and your trading accounts, all through our secure read-only plugin

By Gemini Space Station, LLC

Google Cloud BigQuery

BigQuery: Advanced analytical insights for agents

By Google

NetSuite

Connect Claude to NetSuite data for analysis and insights

By Oracle NetSuite
