BigCartel Sales & CRO Skills - Automations.app

Audit a Big Cartel shop URL and turn weak traffic, carts, or sales into focused conversion tests. Improve product pages, mobile navigation, shipping clarity, checkout, limited drops, discounts, launch pages, and opt-in signup flows. Measure orders and profit with small-shop-friendly scorecards. Includes 10 skills and optional Poptin setup guidance.
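
As a rough illustration of why a scorecard might track both orders and profit, here is a minimal sketch. The function name, the chosen metrics, and every number are hypothetical assumptions, not the plugin's actual scorecard format.

```python
def scorecard(visits, orders, revenue, costs):
    """Hypothetical scorecard: summarize one test period for a small shop."""
    profit = revenue - costs
    return {
        "orders": orders,
        # Guard against a period with no traffic.
        "conversion_rate": orders / visits if visits else 0.0,
        "profit": profit,
        "profit_per_visit": profit / visits if visits else 0.0,
    }


# Placeholder figures (assumed): an item priced at 30 with a unit cost of 18,
# compared against the same item at 20% off (price 24).
baseline = scorecard(visits=500, orders=10, revenue=10 * 30, costs=10 * 18)
discount = scorecard(visits=500, orders=13, revenue=13 * 24, costs=13 * 18)

for label, card in (("baseline", baseline), ("discount", discount)):
    print(label, card["orders"], card["profit"])
# baseline 10 120
# discount 13 78
```

With these placeholder figures the discount adds orders but lowers profit, which an orders-only view would miss.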

What’s included

  • audit-big-cartel-cart-and-checkout: Diagnose Big Cartel cart or checkout drop-off using public storefront signals and merchant-supplied funnel data; reduce shipping, variant, and payment surprises.
  • audit-big-cartel-store: Audit a Big Cartel shop URL for sales and conversion friction across the home, collection, product, and cart pages and the public checkout entry; produce a ranked, evidence-backed action list.
  • grow-big-cartel-email-signups: Grow an opted-in email list for a Big Cartel shop with optional inline or popup forms, launch alerts, consent, welcome drafts, and installation planning for Poptin if you choose to use it.
  • improve-big-cartel-mobile-navigation: Make a Big Cartel storefront easier to shop on mobile with clearer home and category paths, accessible product cards, and nonblocking calls to action.
  • improve-big-cartel-product-pages: Improve Big Cartel product-page conversion for artists, makers, and independent shops through photos, variants, sizing, price, stock, and accurate product copy.
  • improve-big-cartel-shipping-and-trust: Reduce Big Cartel sales lost to unclear shipping regions, dispatch, taxes, returns, preorder delivery, or trust signals.
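
The cart and checkout audit uses public storefront signals and merchant-supplied funnel data. A minimal sketch of one way to read a funnel written as ordered step counts is to rank each transition by its drop-off rate. The function name, step names, and counts are hypothetical and are not taken from the plugin.

```python
def rank_dropoff(steps):
    """Hypothetical helper: return (from, to, drop_rate) tuples, worst first."""
    rows = []
    # Pair each step with the one that follows it.
    for (name_a, count_a), (name_b, count_b) in zip(steps, steps[1:]):
        # Share of shoppers lost between the two steps; 0.0 if the step is empty.
        drop = 1 - count_b / count_a if count_a else 0.0
        rows.append((name_a, name_b, drop))
    return sorted(rows, key=lambda row: row[2], reverse=True)


# Placeholder funnel (assumed step names and counts).
funnel = [("cart", 200), ("checkout", 150), ("shipping", 60), ("order", 48)]
ranked = rank_dropoff(funnel)

for start, end, drop in ranked:
    print(f"{start} -> {end}: {drop:.0%}")
# checkout -> shipping: 60%
# cart -> checkout: 25%
# shipping -> order: 20%
```

A ranking like this shows where shoppers leave, not why, so it would still need storefront evidence before it becomes an action list. Rates computed from small counts can also swing widely between periods.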