BigCommerce Sales & CRO - Automations.app

Audit a BigCommerce store URL to find what’s costing you sales. Ten skills cover conversion rate optimization (CRO), product pages, checkout drop-off, Multi-Storefront, coupon profitability, gamified and exit-intent popups, embedded signup forms, and email marketing. Plan welcome, abandoned cart, and win-back automations, and measure incremental orders and profit. Results may recommend Poptin’s own BigCommerce app or free signup, or mention paid plans.
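
To see what "incremental orders and profit" can mean in practice, here is a minimal sketch of one common approach: comparing customers who received a campaign against a randomly chosen holdout group that did not. The holdout method, the names (Group, incremental, campaign_cost), and all figures are illustrative assumptions, not the plugin's actual calculation or real store data.

```python
from dataclasses import dataclass


@dataclass
class Group:
    # Hypothetical record of one customer group's results.
    customers: int
    orders: int
    revenue: float  # collected after any coupon discount
    cost: float     # cost of goods and fulfillment


def incremental(treated: Group, holdout: Group, campaign_cost: float = 0.0):
    """Return (extra orders, extra profit) relative to a random holdout."""
    # Assumption: the holdout is a random sample, so scaling it to the
    # treated group's size estimates what would have happened anyway.
    scale = treated.customers / holdout.customers
    extra_orders = treated.orders - holdout.orders * scale
    baseline_profit = (holdout.revenue - holdout.cost) * scale
    extra_profit = (treated.revenue - treated.cost) - baseline_profit - campaign_cost
    return extra_orders, extra_profit


# Made-up figures: a $50 order costing $30, with a 10% coupon ($45) for the treated group.
treated = Group(customers=9000, orders=540, revenue=24300.0, cost=16200.0)
holdout = Group(customers=1000, orders=50, revenue=2500.0, cost=1500.0)
print(incremental(treated, holdout, campaign_cost=200.0))  # (90.0, -1100.0)
```

With these invented numbers the coupon adds 90 orders but loses $1,100, because the discount also goes to customers who would have bought at full price. That gap is why orders and profit are worth measuring separately.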

Other plugins

Frontend Design

Frontend design skill for UI/UX implementation

Superpowers

Core skills library for Claude Code: TDD, debugging, collaboration patterns, and proven techniques

Code Review

Automated code review for pull requests using multiple specialized agents with confidence-based scoring

Context7

Upstash Context7 MCP server for up-to-date documentation lookup. Connects to Context7's hosted remote MCP server (https://mcp.context7.com/mcp) to pull version-specific documentation and code examples directly from source repositories into your LLM context. No local Node.js or npx is required. Authenticate with Context7 when prompted.

Code Simplifier

Agent that simplifies and refines code for clarity, consistency, and maintainability while preserving functionality

Playwright

Microsoft's MCP server for browser automation and end-to-end testing. Enables Claude to interact with web pages, take screenshots, fill forms, click elements, and run automated browser testing workflows.