Bigdata.com

Financial news, SEC filings, earnings call transcripts, fundamentals, sentiment, market data and stock research for AI, with every answer cited. The sources that move markets.

Bigdata.com grounds financial research in licensed, cited content spanning 25+ years: 300+ premium news sources, including Benzinga and MT Newswires; 10-K, 10-Q and 8-K filings, plus filings from 50+ countries; earnings call transcripts; broker research; 30+ years of fundamentals; and sentiment signals. Every claim traces back to a real source.

It reads every 10-K so you don’t have to. Ask about a company and get the filings, transcripts and estimates that matter, ranked, cited and condensed into one answer.

Know a competitor’s move before the press release. Track competitors across news, filings and sentiment while the signal is still forming.

Pull company, ETF, country and market tearsheets. Check the earnings calendar. Screen companies by sector or metric. Search your own private documents alongside the public corpus, with results cited the same way. Entity resolution matches company names and tickers automatically, with no manual lookups.
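
To make entity resolution concrete, here is a minimal sketch of the general idea: different names and tickers for one company resolve to a single identifier. It uses a plain normalized alias lookup, which is an assumption for illustration and not Bigdata.com’s actual method; the alias table, entity IDs and function names are all hypothetical.

```python
import re
from typing import Optional

# Hypothetical alias table: made-up entity IDs mapped to names and tickers.
ALIASES = {
    "entity-1": ["Apple Inc.", "Apple", "AAPL"],
    "entity-2": ["Microsoft Corporation", "Microsoft", "MSFT"],
}


def normalize(text: str) -> str:
    """Lowercase, turn punctuation into spaces and collapse whitespace."""
    return " ".join(re.sub(r"[^a-z0-9]+", " ", text.lower()).split())


# Reverse index from each normalized alias to its entity ID.
INDEX = {
    normalize(alias): entity_id
    for entity_id, aliases in ALIASES.items()
    for alias in aliases
}


def resolve(mention: str) -> Optional[str]:
    """Return the entity ID for a name or ticker, or None if it is unknown."""
    return INDEX.get(normalize(mention))


print(resolve("apple inc"))  # entity-1
print(resolve("$MSFT"))      # entity-2
```

A production system would likely also need to handle ambiguous names, renamed companies and tickers reused across exchanges, none of which an exact-match lookup like this one covers.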

Built for investors, analysts and portfolio managers running stock research, earnings previews and recaps, pre-FOMC briefings, competitor tracking and due diligence. Connects in seconds with no setup.

Tools

  • bigdata_company_tearsheet
  • bigdata_country_tearsheet
  • bigdata_create_watchlist
  • bigdata_delete_watchlist
  • bigdata_edit_watchlist
  • bigdata_etf_tearsheet
  • bigdata_events_calendar
  • bigdata_fetch_document
  • bigdata_get_watchlist
  • bigdata_help
  • bigdata_list_connectors
  • bigdata_list_documents
  • bigdata_list_tags
  • bigdata_market_tearsheet
  • bigdata_mcp_instructions
  • bigdata_portfolio_tearsheet
  • bigdata_screen_companies
  • bigdata_search
  • bigdata_sentiment_tearsheet
  • bigdata_upload_document
  • bigdata_watchlist_search
  • find_entities
  • find_securities
  • get_securities
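
Assuming these tools are exposed over the Model Context Protocol (MCP), as the name bigdata_mcp_instructions suggests, a client invokes one by sending a JSON-RPC 2.0 tools/call request. The minimal sketch below only builds that message. The tool name comes from the list above; the build_tool_call helper is hypothetical, and the arguments are left empty, since the listing does not give the tools’ parameters.

```python
import json
from typing import Any, Dict


def build_tool_call(request_id: int, tool: str, arguments: Dict[str, Any]) -> str:
    """Hypothetical helper: serialize an MCP tools/call request as JSON-RPC 2.0."""
    return json.dumps({
        "jsonrpc": "2.0",
        "id": request_id,        # echoed in the response to match it to this request
        "method": "tools/call",
        "params": {"name": tool, "arguments": arguments},
    })


# The arguments are left empty: the listing does not give the tool's parameters.
message = build_tool_call(
    1,
    "bigdata_search",
    {},
)
print(message)
```

In MCP, a client learns each tool’s real argument names from the inputSchema field that the server returns in response to a tools/list request, so the empty arguments object would be filled with whatever that schema specifies.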

Only use plugins from developers you trust. Anthropic does not control which tools developers make available and cannot verify that they will work as intended or that they won’t change.
