Bigdata.com

Official Bigdata.com plugin providing financial research, analytics, and intelligence tools powered by Bigdata MCP.

  • Installs: 1,872

Other plugins

Frontend Design

Frontend design skill for UI/UX implementation.

Superpowers

Core skills library for Claude Code: test-driven development (TDD), debugging, collaboration patterns, and proven techniques.

Code Review

Automated code review for pull requests, using multiple specialized agents with confidence-based scoring.
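As a rough illustration of what confidence-based scoring can mean, here is a minimal sketch that merges findings from several agents and keeps only the confident ones. It is not the plugin's code: the Finding fields, the filter_findings helper, and the sample findings are all hypothetical. The 0 to 100 scale and the default threshold of 80 are the ones the plugin uses.

```python
from dataclasses import dataclass


# Hypothetical record: one issue reported by one reviewing agent.
@dataclass(frozen=True)
class Finding:
    agent: str
    location: str
    message: str
    confidence: int  # scale: 0 to 100


# Hypothetical helper; the default threshold is 80.
def filter_findings(findings, threshold=80):
    best = {}
    for finding in findings:
        # When agents report the same issue, keep the highest-confidence copy.
        key = (finding.location, finding.message)
        if key not in best or finding.confidence > best[key].confidence:
            best[key] = finding
    # Drop low-confidence findings and list the strongest first.
    kept = [f for f in best.values() if f.confidence >= threshold]
    return sorted(kept, key=lambda f: f.confidence, reverse=True)


# Made-up sample input for illustration only.
sample = [
    Finding("bugs", "app.py:10", "possible None dereference", 85),
    Finding("history", "app.py:10", "possible None dereference", 92),
    Finding("style", "app.py:40", "unclear variable name", 45),
]
report = filter_findings(sample)
for item in report:
    print(item.location, item.message, item.confidence)
```

In a scheme like this, raising the threshold yields fewer comments at the risk of hiding real issues.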

Context7

Upstash Context7 MCP server for up-to-date documentation lookup. Connects to Context7's hosted remote MCP server (https://mcp.context7.com/mcp) to pull version-specific documentation and code examples directly from source repositories into your LLM context. No local Node.js or npx is required. Authenticate with Context7 when prompted.
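To show why no local runtime is needed, here is a minimal sketch of a client configuration entry for a remote MCP server: it holds a URL rather than a command to launch. Only the URL comes from the listing. The mcpServers, type, and url keys and the entry name context7 are assumptions about the client's config format, not the plugin's own configuration.

```python
import json

# Assumed schema: an "mcpServers" map whose entries use "type" and "url".
# The entry name "context7" is a hypothetical label.
config = {
    "mcpServers": {
        "context7": {
            "type": "http",  # assumed value for a remote transport
            "url": "https://mcp.context7.com/mcp",  # URL from the listing
        }
    }
}

# Serialize to JSON; no local command or credential appears in the entry.
config_json = json.dumps(config, indent=2)
print(config_json)
```

The sketch stores no credentials because authentication happens when Context7 prompts for it.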

Code Simplifier

Agent that simplifies and refines code for clarity, consistency, and maintainability while preserving functionality.

Playwright

Browser automation and end-to-end testing MCP server by Microsoft. Lets Claude interact with web pages (take screenshots, fill forms, click elements) and run automated browser testing workflows.