BiggerPockets

Underwrite real estate deals and search BiggerPockets' investing library.

BiggerPockets brings real estate investment analysis into Claude.

Run the same deal calculators investors use on BiggerPockets.com: buy-and-hold rental, BRRRR (buy, rehab, rent, refinance, repeat), fix-and-flip, wholesale, rehab estimate, mortgage payment, and the 70% rule. They return the headline numbers: monthly cash flow, cap rate, cash-on-cash ROI, net operating income (NOI), maximum allowable offer, and total cash needed. Optional multi-year projections show how a deal pencils out over a 30-year hold.
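To show how those headline numbers relate, here is a minimal sketch using their common textbook definitions. It is not BiggerPockets' implementation: the function names, fields, and sample figures are hypothetical, and the real calculators may break out expenses or define cap rate and cash invested differently. The sketch assumes a fixed-rate, fully amortizing loan and folds vacancy, taxes, insurance, and repairs into a single monthly expense figure.

```python
from dataclasses import dataclass


def mortgage_payment(principal: float, annual_rate: float, years: int) -> float:
    """Monthly principal-and-interest payment on a fixed-rate amortizing loan."""
    n = years * 12        # number of monthly payments
    r = annual_rate / 12  # monthly interest rate
    if r == 0:
        return principal / n
    return principal * r / (1 - (1 + r) ** -n)


def max_allowable_offer(after_repair_value: float, repair_cost: float) -> float:
    """70% rule: offer at most 70% of after-repair value, minus repair costs."""
    return 0.70 * after_repair_value - repair_cost


@dataclass
class RentalDeal:
    # Hypothetical inputs; these are not the plugin's parameter names.
    price: float
    down_payment: float
    closing_costs: float
    rehab: float
    annual_rate: float
    years: int
    monthly_rent: float
    monthly_expenses: float  # assumption: all operating costs, excluding the mortgage


def underwrite(deal: RentalDeal) -> dict:
    """Compute headline rental metrics from textbook definitions."""
    payment = mortgage_payment(
        deal.price - deal.down_payment, deal.annual_rate, deal.years
    )
    # NOI is income after operating expenses, before debt service.
    noi = (deal.monthly_rent - deal.monthly_expenses) * 12
    monthly_cash_flow = noi / 12 - payment
    cash_needed = deal.down_payment + deal.closing_costs + deal.rehab
    return {
        "noi": noi,
        "cap_rate": noi / deal.price,  # assumption: measured against purchase price
        "monthly_cash_flow": monthly_cash_flow,
        "cash_needed": cash_needed,
        "cash_on_cash": monthly_cash_flow * 12 / cash_needed,
    }


# Made-up figures for illustration only.
deal = RentalDeal(
    price=200_000, down_payment=50_000, closing_costs=5_000, rehab=5_000,
    annual_rate=0.06, years=30, monthly_rent=2_000, monthly_expenses=800,
)
metrics = underwrite(deal)
for name, value in metrics.items():
    print(f"{name}: {value:,.4f}")
print(f"max offer: {max_allowable_offer(250_000, 30_000):,.0f}")
```

With these sample figures, NOI is $14,400, the cap rate is 7.2%, monthly cash flow is about $300.67, and cash-on-cash ROI is about 6.0% on $60,000 invested. Cap rate ignores financing, while cash-on-cash ROI depends on it, so changing the down payment moves only the latter. The 70% rule caps the offer at $145,000 for a property worth $250,000 after $30,000 of repairs.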

You can also search BiggerPockets' library of forum discussions and blog articles in natural language. Results combine semantic and keyword matches, each labeled with its source, title, link, and relevance score, so you can trace any answer back to the original thread or article.
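One common way to merge semantic and keyword matches into a single ranked list is reciprocal rank fusion. The sketch below uses it purely as an assumed stand-in, since how BiggerPockets computes its relevance score is not specified here. The function name, the result IDs, and the constant k = 60 are hypothetical choices for illustration.

```python
from collections import defaultdict


def reciprocal_rank_fusion(rankings: list, k: int = 60) -> list:
    """Merge best-first ranked lists into (doc_id, score) pairs, highest score first.

    Assumption: this fusion method and k = 60 are illustrative, not the plugin's.
    """
    scores = defaultdict(float)
    for ranking in rankings:
        for rank, doc_id in enumerate(ranking, start=1):
            # Each list contributes more to items it ranks near the top.
            scores[doc_id] += 1 / (k + rank)
    return sorted(scores.items(), key=lambda item: item[1], reverse=True)


# Hypothetical result IDs from two separate searches, best match first.
semantic_hits = ["thread-a", "article-b", "thread-c"]
keyword_hits = ["article-b", "thread-d", "thread-a"]

fused = reciprocal_rank_fusion([semantic_hits, keyword_hits])
print([doc_id for doc_id, _ in fused])
# ['article-b', 'thread-a', 'thread-d', 'thread-c']
```

Fusing by rank avoids comparing raw semantic and keyword scores, which usually sit on different scales. Here the two results found by both searches rise above those found by only one.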

Connect by signing in with your BiggerPockets account. Content search is available to all members; the deal calculators require BiggerPockets Pro or an active free Pro trial.

Tools

  • brrrr_calculator
  • flip_calculator
  • health_check
  • mortgage_calculator
  • rehab_estimator_calculator
  • rental_calculator
  • search
  • seventy_percent_rule_calculator
  • wholesale_calculator

Only use plugins from developers you trust. Anthropic does not control which tools developers make available and cannot verify that they will work as intended or that they won’t change.
