BigID

The BigID plugin includes the official BigID MCP connector and a set of optimized skills that help you explore, manage, and act on your data.

What’s included

  • Bigid: Connects to bigid-mcp.bigid.cloud

  • bigid-access-graph: Builds an interactive access graph from BigID Access Intelligence (ACI) data, showing relationships between users, groups, permissions, and data resources. Use this skill whenever the user asks "who can…
  • bigid-create-assessment-template: Builds and creates a new BigID PIA custom template (the reusable form definition) from an uploaded Word/Excel/PDF document, or by interviewing the user if none is provided. Parses headings, tabl…
  • bigid-create-jira-tickets-for-policy-violations: Turns BigID Security Posture risk cases for a given policy into Jira tickets, one ticket per data source. Use this whenever the user wants to "ticket," "file," or "track" BigID findings, mentions a Big…
  • bigid-regulations-and-frameworks: Generates a compliance evidence report (PDF) from live BigID MCP data, mapped against a named regulation, law, executive order, or supervisory framework, or against an uploaded custom policy. Trigger only w…
  • bigid-security-posture: Triages BigID DSPM security cases, ranking credential exposure (passwords, tokens, keys, secrets) above everything else. Use when the user asks about security posture, DSPM cases, "what should I fix f…
  • bigid-shadowai-and-ai-risk: Triages BigID DSPM security cases scoped to AI risk and Shadow AI, meaning credentials or regulated data sitting inside AI/LLM platforms, vector stores, model packages, and training datasets, plus AI assets…
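
Two of these skills state a concrete rule: bigid-security-posture ranks credential exposure above everything else, and bigid-create-jira-tickets-for-policy-violations produces one ticket per data source for a given policy. Here is a minimal sketch of those two rules. The Case record and its fields, the category labels, the severity tie-breaker, the ticket shape, the function names, and the sample data are all hypothetical; they are not BigID's or Jira's schema or API.

```python
from collections import defaultdict
from dataclasses import dataclass

# Assumption: hypothetical labels for passwords, tokens, keys, and secrets.
CREDENTIAL_CATEGORIES = {"password", "token", "key", "secret"}


@dataclass(frozen=True)
class Case:
    """Hypothetical risk case; not BigID's actual schema."""
    case_id: str
    policy: str
    data_source: str
    category: str
    severity: int  # Assumption: higher means more severe.


def triage(cases):
    """Put credential-exposure cases first, then sort by descending severity."""
    # False sorts before True, so credential cases lead the result.
    return sorted(
        cases,
        key=lambda c: (c.category not in CREDENTIAL_CATEGORIES, -c.severity),
    )


def draft_tickets(cases, policy):
    """Group one policy's cases into one ticket draft per data source."""
    by_source = defaultdict(list)
    for case in cases:
        if case.policy == policy:
            by_source[case.data_source].append(case.case_id)
    # Assumption: illustrative ticket shape, not a Jira request payload.
    return [
        {"summary": f"{policy} violations in {source}", "case_ids": ids}
        for source, ids in sorted(by_source.items())
    ]


# Made-up sample data.
cases = [
    Case("c1", "P1", "source-a", "pii", 9),
    Case("c2", "P1", "source-b", "token", 3),
    Case("c3", "P1", "source-a", "password", 5),
    Case("c4", "P2", "source-b", "pii", 7),
]

print([c.case_id for c in triage(cases)])  # ['c3', 'c2', 'c1', 'c4']
print(len(draft_tickets(cases, "P1")))     # 2
```

In this sketch the exposed token (c2, severity 3) outranks the PII case (c1, severity 9) because the credential check is the first sort key, and the two P1 cases in source-a share a single ticket.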

Small Business

Pre-built small business workflows to help you run and grow your business. Supports most of the tools you already use. You approve every step that touches money or customers. Install it, then ask Claude to help you get onboarded.

Notion

Auto-connect

Connect your Notion workspace to search, update, and power workflows across tools.

Atlassian

Auto-connect

Search, read, and update Jira, Confluence, Bitbucket, Loom, and other Atlassian apps with your existing Atlassian permissions.

Linear

Auto-connect

Manage issues, projects, and team workflows in Linear.

ClickUp

Auto-connect

Project management and collaboration for teams and agents.

monday.com

Auto-connect

monday.com project management & CRM for projects, tasks, portfolios, boards, workflows, milestones, dependencies, forms, dashboards, cross-project portfolio status, and critical paths.
