Bigin by Zoho CRM

Simplify sales and customer management for small businesses

The Zoho Bigin connector lets you manage your sales pipeline and customer relationships directly from Claude. It can help with:

  • Managing contacts, companies, deals, and pipelines
  • Creating, updating, and retrieving customer records
  • Tracking deal stages and sales activities
  • Managing tasks, notes, and follow-ups
  • Searching and retrieving customer information
  • Updating sales records and keeping pipeline data current
  • Supporting day-to-day sales and CRM workflows through natural language

Tools

  • ZohoMCP_executeTool
  • ZohoMCP_getFeatures
  • ZohoMCP_getSchema
  • ZohoMCP_listTools

Only use plugins from developers you trust. Anthropic does not control which tools developers make available and cannot verify that they will work as intended or that they won’t change.

Other plugins

HubSpot

Auto-connect

CRM context for every answer, insight, and action

monday.com

Auto-connect

Project management and CRM from monday.com, covering projects, tasks, portfolios, boards, workflows, milestones, dependencies, forms, dashboards, cross-project portfolio status, and critical paths.

Small Business

Pre-built workflows to help you run and grow your small business. Supports most of the tools you already use. You approve every step that touches money or customers. Install it, then ask Claude to help you get onboarded.

Wispr Flow

Auto-connect

Your meetings, notes, and tasks from Wispr Flow, now available as native context for Claude.

Notion

Auto-connect

Connect your Notion workspace to search and update its content and to power workflows across tools.

Atlassian

Auto-connect

Search, read, and update Jira, Confluence, Bitbucket, Loom, and other Atlassian apps with your existing Atlassian permissions.
