Google Cloud BigQuery

BigQuery: Advanced analytical insights for agents

Integrate analytical data into your agent workflows to improve business results. Connecting your agents to BigQuery gives them direct access to actionable insights. Go beyond standard analytics with BigQuery's advanced features, such as forecasting, to generate higher-value intelligence.
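
As a rough picture of what a forecasting request could look like, here is a minimal sketch that builds a query around BigQuery ML's ML.FORECAST function. It assumes a time series model has already been trained, and that the agent would pass the resulting text to the execute_sql tool; this listing does not say which forecasting route the plugin uses. The helper name build_forecast_sql, the model path, and the simplified path check are hypothetical.

```python
import re

# Assumption: a simplified project.dataset.model pattern, not BigQuery's full naming rules.
MODEL_PATH = re.compile(r"[a-z][a-z0-9-]*\.\w+\.\w+", re.ASCII)


def build_forecast_sql(model_path: str, horizon: int, confidence_level: float = 0.9) -> str:
    """Hypothetical helper: return an ML.FORECAST query for an existing time series model."""
    # The values are interpolated into SQL text, so validate them first.
    if not MODEL_PATH.fullmatch(model_path):
        raise ValueError(f"unexpected model path: {model_path!r}")
    if not isinstance(horizon, int) or horizon < 1:
        raise ValueError("horizon must be a positive integer")
    if not 0 < confidence_level < 1:
        raise ValueError("confidence_level must be strictly between 0 and 1")

    return (
        "SELECT forecast_timestamp, forecast_value,\n"
        "       prediction_interval_lower_bound, prediction_interval_upper_bound\n"
        f"FROM ML.FORECAST(MODEL `{model_path}`,\n"
        f"  STRUCT({horizon} AS horizon, {float(confidence_level)} AS confidence_level))\n"
        "ORDER BY forecast_timestamp"
    )


# Hypothetical model path: ask for the next 30 points of the series.
sql = build_forecast_sql("my-project.sales.daily_revenue_model", horizon=30)
print(sql)
```

Selecting the prediction interval bounds alongside the point forecast lets the agent report a range rather than a single number.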

Tools

  • list_dataset_ids
  • get_dataset_info
  • list_table_ids
  • get_table_info
  • execute_sql

Only use plugins from developers you trust. Anthropic does not control which tools developers make available and cannot verify that they will work as intended or that they won’t change.

Other plugins

Notion

Auto-connect

Connect your Notion workspace to search, update, and power workflows across tools

By Notion

Supabase

Auto-connect

Manage databases, authentication, and storage

By Supabase

Airtable

Bring your structured data to Claude

By Airtable

Cloudflare

Build websites and applications, and manage your Cloudflare account

By Cloudflare

Lovable

Auto-connect

Build, iterate, inspect, and deploy Lovable apps

By Lovable

athletedata

Connect Garmin, WHOOP, Oura, Apple Health and 40+ apps so Claude can analyse your training, sleep and HRV and send workouts straight to your watch.

By HealthspanOS AG
