BigQuery Data Analytics
Connect to BigQuery, query its datasets, and generate insights from the data.
- Made by: Google LLC
- Installs: 553
Other plugins
Frontend Design
Anthropic verified. Frontend design skill for UI/UX implementation.
Superpowers
Anthropic verified. Core skills library for Claude Code: TDD, debugging, collaboration patterns, and proven techniques.
Code Review
Anthropic verified. Automated code review for pull requests using multiple specialized agents with confidence-based scoring.
Context7
Anthropic verified. Upstash Context7 MCP server for up-to-date documentation lookup. Connects to Context7's hosted remote MCP server (https://mcp.context7.com/mcp) to pull version-specific documentation and code examples directly from source repositories into your LLM context. No local Node.js or npx is required. Authenticate with Context7 when prompted.
Code Simplifier
Anthropic verified. Agent that simplifies and refines code for clarity, consistency, and maintainability while preserving functionality.
Playwright
Anthropic verified. Browser automation and end-to-end testing MCP server by Microsoft. Enables Claude to interact with web pages, take screenshots, fill forms, click elements, and perform automated browser testing workflows.
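The Context7 entry describes a hosted MCP server that needs no local Node.js or npx. A minimal sketch of what a client-side entry for such a server might look like follows. Only the URL comes from the listing; the `mcpServers`, `type`, and `url` keys, the server name `context7`, and the helper `remote_mcp_config` are assumptions for illustration, not the plugin's actual configuration.

```python
import json

# URL taken from the Context7 listing.
CONTEXT7_URL = "https://mcp.context7.com/mcp"


def remote_mcp_config(name: str, url: str) -> dict:
    """Hypothetical helper: describe one remote MCP server by its URL."""
    # Assumption: the client expects the keys "mcpServers", "type", and "url".
    # There is no launch command, because no local process is started.
    return {"mcpServers": {name: {"type": "http", "url": url}}}


# Assumption: "context7" is an arbitrary local name for the server.
config = remote_mcp_config("context7", CONTEXT7_URL)
config_json = json.dumps(config, indent=2)
print(config_json)
```

The sketch stores no credentials, on the assumption that authentication happens at the prompt the listing mentions.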