BILL

Finance answers, where you are

Connect BILL to Claude for instant visibility into your company's payables, receivables, and spend. Search bills, payments, invoices, and card transactions, and summarize what's due, outstanding, or trending. Access is read-only and runs as each signed-in user: same data, same access, same permissions as BILL itself.
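A minimal sketch of what "read-only, as the signed-in user" can mean in practice: a request passes only if it is a read and the user's own permissions already cover that area. The `User` class, `is_allowed`, the action names, and the per-area permission sets are all hypothetical; BILL's actual permission model is not described here and may be finer-grained.

```python
from dataclasses import dataclass


# Hypothetical model for illustration only, not BILL's API or data model.
@dataclass(frozen=True)
class User:
    name: str
    readable_areas: frozenset  # areas this user is assumed to see in BILL itself


def is_allowed(user: User, action: str, area: str) -> bool:
    """Hypothetical check: permit reads only, within the user's own access."""
    if action != "read":
        return False  # writes are refused no matter who is signed in
    return area in user.readable_areas  # no access beyond the user's own


# Placeholder user who can see payables but not receivables or spend.
clerk = User("clerk", frozenset({"payables"}))

print(is_allowed(clerk, "read", "payables"))   # True
print(is_allowed(clerk, "read", "spend"))      # False
print(is_allowed(clerk, "write", "payables"))  # False
```

Under this reading, two people asking Claude the same question could get different answers, because each request is limited by that person's own BILL permissions.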

Tools

  • payables_find_payment_by_confirmation
  • payables_get_bill
  • payables_get_payment
  • payables_list_bills
  • payables_list_payments
  • payables_list_recurring_bill_templates
  • receivables_get_invoice
  • receivables_list_invoices
  • spend_list_budgets
  • spend_list_transactions
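The tool names above appear to follow an area_verb_resource pattern. This sketch splits them on that pattern, groups them by area, and checks that every verb looks like a read. The pattern, the set of read verbs, and the `group_by_area` helper are assumptions inferred from the names, not a documented convention.

```python
from collections import defaultdict

# Tool names as listed for the plugin.
TOOLS = [
    "payables_find_payment_by_confirmation",
    "payables_get_bill",
    "payables_get_payment",
    "payables_list_bills",
    "payables_list_payments",
    "payables_list_recurring_bill_templates",
    "receivables_get_invoice",
    "receivables_list_invoices",
    "spend_list_budgets",
    "spend_list_transactions",
]

# Assumption: these verbs denote read-only operations.
READ_VERBS = {"find", "get", "list"}


def group_by_area(names):
    """Hypothetical helper: map each area to its (verb, resource) pairs."""
    groups = defaultdict(list)
    for name in names:
        # Split on the first two underscores; the remainder is the resource.
        area, verb, resource = name.split("_", 2)
        groups[area].append((verb, resource))
    return dict(groups)


groups = group_by_area(TOOLS)
counts = {area: len(tools) for area, tools in groups.items()}
all_reads = all(verb in READ_VERBS for tools in groups.values() for verb, _ in tools)

print(counts)     # {'payables': 6, 'receivables': 2, 'spend': 2}
print(all_reads)  # True
```

The names are consistent with read-only access, but a name check says nothing about what a tool actually does when called.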

Only use plugins from developers you trust. Anthropic does not control which tools developers make available and cannot verify that they will work as intended or that they won’t change.

Intuit QuickBooks

Categorize bank transactions, reconcile accounts, send invoices, and run reports with QuickBooks in Claude.

By Intuit QuickBooks

Intuit Accountant Suite (Beta)

Categorize, reconcile, close, and report on QuickBooks client books. Built for accounting and bookkeeping firms.

By Intuit QuickBooks

Pennylane

Ask Claude about your Pennylane data with read-only access: invoices, bank transactions, ledger, financial statements, and VAT.

By Pennylane

AnythingMCP

Connect Claude to SAP, weclapp, DATEV, Odoo, Etsy, Shopware, Billbee, Sendcloud, Deutsche Bahn, Telegram, Bundesbank, and 180+ business APIs, or turn any REST, SOAP, GraphQL, or SQL API into MCP tools.

By helpcode.ai

Gemini

Connect AI assistants to live crypto markets, prediction markets, and your trading accounts, all through our secure read-only plugin.

By Gemini Space Station, LLC

etoro

etoro. Where Our Collective Intelligence Meets Your Claude

By etoro
