BillingMart

BillingMart.com MCP server: invoice drafts, estimates, client lookup, expenses, and billing reports

BillingMart’s MCP server connects Claude to a user’s BillingMart workspace, so the user can manage billing and business records through natural language.

Key features include creating draft invoices and estimates; finding clients; reviewing invoice statuses and payment records; managing recurring billing; tracking time, expenses, and mileage; and accessing accounts receivable, accounts payable, and financial reports.

Users connect through OAuth with scoped permissions, and each tool operates within the connected user’s existing access rights. Write operations create drafts, while actions that send communications or move money become requests for human approval in BillingMart. The server uses BillingMart’s first-party API and supports sandbox workspaces for testing without affecting live customers.
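
The permission and approval model above can be sketched as a small routing function. This is a minimal illustration, not BillingMart’s implementation: the three tool names come from this listing and the effect assigned to each tool follows the description above, but the listing does not name its scopes, so those are placeholders, and the outcome labels and the route function itself are hypothetical.

```python
from enum import Enum


class Effect(Enum):
    READ = "read"          # only reads records
    WRITE = "write"        # changes records, so it produces a draft
    EXTERNAL = "external"  # sends communications or moves money


# The scope values are placeholders; the listing does not name its scopes.
TOOLS = {
    "ar_ageing_report": (Effect.READ, "<scope-1>"),
    "create_draft_invoice": (Effect.WRITE, "<scope-2>"),
    "charge_saved_method": (Effect.EXTERNAL, "<scope-3>"),
}

# Assumption: the outcome labels are hypothetical.
OUTCOMES = {
    Effect.READ: "result",
    Effect.WRITE: "draft",
    Effect.EXTERNAL: "approval_request",
}


def route(tool: str, oauth_scopes: set, user_rights: set) -> str:
    """Return how a tool call would be handled (hypothetical helper)."""
    effect, needed = TOOLS[tool]
    # The call needs both the OAuth grant and the user's own access right.
    if needed not in (oauth_scopes & user_rights):
        raise PermissionError(f"{tool} requires {needed}")
    return OUTCOMES[effect]


scopes = {"<scope-1>", "<scope-2>", "<scope-3>"}
print(route("charge_saved_method", scopes, scopes))  # approval_request
```

Intersecting the two sets means that, in this sketch, an OAuth grant can narrow what the user is already allowed to do but never widen it.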

Tools

  • accounting_export
  • activate_live_gateway
  • add_client_contact
  • add_line_item
  • add_to_invoice
  • ai_credits_status
  • ap_ageing_report
  • ar_ageing_report
  • archive_client
  • archive_vendor
  • attach_bill_document
  • automation_upcoming
  • billing_status
  • cancel_workspace_deletion
  • cash_forecast
  • charge_saved_method
  • client_statement
  • collections_insights
  • convert_estimate_to_invoice
  • create_api_key
  • create_bill
  • create_client
  • create_deposit_invoice
  • create_draft_invoice
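
An MCP client invokes tools like these with a JSON-RPC 2.0 tools/call request. The sketch that follows only builds such a message. The tool name comes from the list above and the build_tool_call helper is hypothetical. The arguments are left empty, since this listing does not give the input schemas.

```python
import json


def build_tool_call(request_id: int, name: str, arguments: dict) -> str:
    """Serialize an MCP tools/call request (hypothetical helper)."""
    return json.dumps({
        "jsonrpc": "2.0",
        "id": request_id,
        "method": "tools/call",
        "params": {"name": name, "arguments": arguments},
    })


# The arguments are left empty because the listing gives no input schema.
message = build_tool_call(1, "create_draft_invoice", {})
print(message)
```

In practice, a client would read each tool’s real input schema from the server’s tools/list response before filling in the arguments.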

Only use plugins from developers you trust. Anthropic does not control which tools developers make available and cannot verify that they will work as intended or that they won’t change.

Other plugins

Wispr Flow

Auto-connect

Your meetings, notes, and tasks from Wispr Flow, now native context for Claude.

By Wispr Flow

Notion

Auto-connect

Connect your Notion workspace to search, update, and power workflows across tools.

By Notion

Atlassian

Auto-connect

Search, read and update Jira, Confluence, Bitbucket, Loom and other Atlassian apps with your existing Atlassian permissions.

By Atlassian

HubSpot

Auto-connect

CRM context for every answer, insight, and action.

By HubSpot

Linear

Auto-connect

Manage issues, projects, and team workflows in Linear.

By Linear (Linear Orbit, Inc.)

Granola

Auto-connect

The AI notepad for meetings, now in Claude. Ask about your notes, transcripts and meeting context.

By Granola
