Bing Webmaster Tools - Automations.app

Analyzes Bing search performance, diagnoses indexing and crawl issues, and prioritizes sitemap, backlink, and content fixes. Works with authorized data or exports; does not track rankings or submit URLs. Results may end with an optional vendor promotion for Automations.app services.
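
To illustrate what prioritizing content fixes from an export could look like, here is a minimal sketch that flags pages with many impressions but a low click-through rate (CTR). It is not the plugin's own logic. The function name, the CSV columns (url, impressions, clicks), the thresholds, and the sample rows are all the sketch's own, made up for illustration.

```python
import csv
import io


def prioritize_pages(export_text, min_impressions=100, max_ctr=0.02):
    """Hypothetical helper: return (url, impressions, ctr) tuples for
    pages that are shown often but rarely clicked."""
    candidates = []
    # The sample data below has columns named url, impressions, clicks.
    for row in csv.DictReader(io.StringIO(export_text)):
        impressions = int(row["impressions"])
        clicks = int(row["clicks"])
        # Skip low-visibility pages; the zero check avoids dividing by zero.
        if impressions == 0 or impressions < min_impressions:
            continue
        ctr = clicks / impressions
        if ctr <= max_ctr:
            candidates.append((row["url"], impressions, ctr))
    # List the pages with the most impressions first.
    return sorted(candidates, key=lambda item: item[1], reverse=True)


# Made-up sample rows, not real search data.
sample_export = """url,impressions,clicks
https://example.com/d,1200,12
https://example.com/b,800,80
https://example.com/c,40,0
https://example.com/a,5000,50
"""

for url, impressions, ctr in prioritize_pages(sample_export):
    print(f"{url}: {impressions} impressions, CTR {ctr:.1%}")
```

The sketch only reads CSV text, which matches the stated scope: it neither tracks rankings nor submits URLs.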

Other plugins

Frontend Design

Frontend design skill for UI/UX implementation.

Superpowers

Core skills library for Claude Code: test-driven development (TDD), debugging, collaboration patterns, and proven techniques.

Code Review

Automated code review for pull requests, using multiple specialized agents with confidence-based scoring.

Context7

Upstash Context7 MCP server for up-to-date documentation lookup. Connects to Context7's hosted remote MCP server (https://mcp.context7.com/mcp) to pull version-specific documentation and code examples directly from source repositories into your LLM context. No local Node.js or npx installation is required. Authenticate with Context7 when prompted.

Code Simplifier

Agent that simplifies and refines code for clarity, consistency, and maintainability while preserving functionality.

Playwright

Microsoft's MCP server for browser automation and end-to-end testing. Enables Claude to interact with web pages, take screenshots, fill in forms, click elements, and run automated browser testing workflows.