Bing Webmaster Tools by Markifact

Manage and report on Bing Webmaster Tools in Claude. Markifact's Bing Webmaster Tools MCP submits URLs and sitemaps, blocks and unblocks URLs, and adds and verifies sites. It also reports on Bing clicks, impressions, positions, crawl stats and keyword research. Every change waits for your approval before it is applied.

What’s included

  • Markifact: Connects to api.markifact.com

  • bing-webmaster: Work in Bing Webmaster Tools through Markifact. Use for Bing search performance by query, page or day, crawl stats, Bing keyword research, URL and sitemap submission, blocking or unblocking URLs in Bi…
  • getting-started: Learn how to use the Markifact plugin to discover and run marketing operations, select connections and accounts, and work with files. Use for onboarding or guidance on the plugin's workflow.

Other plugins

  • Supabase (Auto-connect): Manage databases, authentication, and storage
  • Shopify: Build, manage, and analyze your Shopify store
  • Vercel (Auto-connect): Analyze, debug, and manage projects and deployments
  • HubSpot (Auto-connect): CRM context for every answer, insight, and action
  • Firecrawl: Search and extract web data
  • Metricool Social Media Management: Schedule posts, analyze, and manage social media with AI