Bio Research

Connect to preclinical research tools and databases (literature search, genomics analysis, target prioritization) to accelerate early-stage life sciences R&D

Bio Research consolidates 10 MCP server integrations and 6 analysis skills into a single package for life science researchers. From one plugin, you can search biomedical literature via PubMed and preprint servers, access journal articles, explore drug target databases, and browse clinical trial registries.
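
To give a sense of what a PubMed literature search involves, here is a minimal sketch that queries NCBI's public E-utilities ESearch endpoint directly. This is an assumption for illustration: the plugin reaches PubMed through its MCP server, whose interface may differ. The function names, the search term, and the sample IDs are hypothetical.

```python
import json
from urllib.parse import urlencode
from urllib.request import urlopen

# Assumption: calls NCBI E-utilities directly, not the plugin's MCP server.
ESEARCH_URL = "https://eutils.ncbi.nlm.nih.gov/entrez/eutils/esearch.fcgi"


def build_search_url(term, max_results=5):
    """Hypothetical helper: build an ESearch URL that requests JSON."""
    params = {"db": "pubmed", "term": term, "retmode": "json", "retmax": max_results}
    return f"{ESEARCH_URL}?{urlencode(params)}"


def parse_ids(payload):
    """Hypothetical helper: pull the PubMed IDs out of an ESearch JSON reply."""
    return json.loads(payload)["esearchresult"]["idlist"]


def search_pubmed(term, max_results=5):
    """Hypothetical helper: run the search (requires network access)."""
    with urlopen(build_search_url(term, max_results), timeout=30) as response:
        return parse_ids(response.read())


# Offline demo: placeholder IDs in the shape of an ESearch reply.
sample_reply = '{"esearchresult": {"count": "2", "idlist": ["111", "222"]}}'
print(build_search_url("single-cell RNA-seq AND glioblastoma"))
print(parse_ids(sample_reply))
```

Keeping URL construction and response parsing separate from the network call lets both be checked offline; search_pubmed combines them for a live query.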

The plugin includes in-depth analysis workflows: run automated quality control on single-cell RNA-seq data, use scvi-tools for batch correction and cell type annotation, or launch nf-core bioinformatics pipelines for RNA-seq, variant calling, and ATAC-seq on local data or public GEO/SRA datasets.
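
One common way to automate single-cell quality control is to flag cells whose metrics lie many median absolute deviations (MADs) from the median. The sketch below assumes that approach; the plugin's own skill may use different metrics or rules. The field names, the thresholds (5 MADs, 20% mitochondrial counts), and the toy cells are all hypothetical.

```python
from math import log1p
from statistics import median


def mad_outliers(values, n_mads):
    """Flag values more than n_mads MADs from the median, in either direction."""
    center = median(values)
    mad = median(abs(v - center) for v in values)
    return [abs(v - center) > n_mads * mad for v in values]


def passing_cells(cells, n_mads=5.0, max_pct_mito=20.0):
    """Return barcodes that pass QC. Assumption: thresholds are illustrative."""
    # Log-transform the count metrics, which are typically right-skewed.
    depth_flags = mad_outliers([log1p(c["total_counts"]) for c in cells], n_mads)
    gene_flags = mad_outliers([log1p(c["n_genes"]) for c in cells], n_mads)
    return [
        cell["barcode"]
        for cell, bad_depth, bad_genes in zip(cells, depth_flags, gene_flags)
        if not (bad_depth or bad_genes or cell["pct_mito"] > max_pct_mito)
    ]


# Hypothetical toy data: cell_4 has very low depth, cell_5 is high in mito counts.
cells = [
    {"barcode": "cell_1", "total_counts": 5200, "n_genes": 2100, "pct_mito": 3.0},
    {"barcode": "cell_2", "total_counts": 4800, "n_genes": 1950, "pct_mito": 4.1},
    {"barcode": "cell_3", "total_counts": 5100, "n_genes": 2050, "pct_mito": 2.7},
    {"barcode": "cell_4", "total_counts": 150, "n_genes": 90, "pct_mito": 5.0},
    {"barcode": "cell_5", "total_counts": 4900, "n_genes": 2000, "pct_mito": 31.0},
]
print(passing_cells(cells))  # ['cell_1', 'cell_2', 'cell_3']
```

MAD-based cutoffs adapt to each dataset's sequencing depth, and the median is barely moved by the low-quality cells the filter is meant to catch.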

For translational work, generate FDA/NIH-compliant clinical trial protocols, convert lab instrument output files to Allotrope Simple Model format (40+ instrument types supported), and apply a systematic framework for selecting research problems.
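
Converting instrument output generally means mapping a vendor's flat export onto structured JSON in which each measurement carries its sample context and unit. The rough sketch below assumes a hypothetical plate reader CSV with well, sample, and rfu columns. The output keys only imitate the Allotrope Simple Model style; they are not validated against an Allotrope schema and are not the plugin's converter.

```python
import csv
import io
import json


def plate_csv_to_asm_like(text, device_id):
    """Hypothetical converter. Assumption: keys are illustrative, not schema-valid."""
    measurements = [
        {
            "sample document": {
                "sample identifier": row["sample"],
                "location identifier": row["well"],
            },
            # Store the unit next to the value so it travels with the data.
            "fluorescence": {"value": float(row["rfu"]), "unit": "RFU"},
        }
        for row in csv.DictReader(io.StringIO(text))
    ]
    return {
        "device system document": {"device identifier": device_id},
        "measurement aggregate document": {"measurement document": measurements},
    }


# Hypothetical instrument export and device name.
raw_export = "well,sample,rfu\nA1,control,1520\nA2,treated,873.5\n"
document = plate_csv_to_asm_like(raw_export, device_id="reader-01")
print(json.dumps(document, indent=2))
```

A production converter would also validate its output against the published schema for the specific instrument type.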

Common workflows include literature review, single-cell analysis, sequencing pipelines, drug discovery research, and clinical trial design. Use commands like /start to see available tools and get oriented.

Other plugins

Slack

Slack AI tools for users and developers: interact with your workspace via the Slack MCP server and use skills to develop Slack apps.

Data

Write SQL, explore datasets, and generate insights faster. Build visualizations and dashboards, and turn raw data into clear stories for stakeholders.

Adobe

Bring together Adobe Creative Cloud tools for images, vectors, design, and video. Edit multiple assets at once, adapt them for different platforms, and complete multi-step creative workflows for polished results.

ZoomInfo

Search companies and contacts, enrich leads, find lookalikes, and get AI-ranked contact recommendations. Pre-built skills chain multiple ZoomInfo tools into complete B2B sales workflows.

Apollo

Prospect, enrich leads, load outreach sequences, and query sales analytics with Apollo.io, using a one-click MCP server integration for Claude Code and Cowork.

BigQuery

Connect to BigQuery datasets, query them, and generate data insights.