BioRender

BioRender Model Context Protocol (MCP) server for creating and accessing scientific illustrations

Canva

Auto-connect

Search, create, autofill, and export Canva designs

Figma

Auto-connect

Generate diagrams and better code from Figma context

Frontend Design

Frontend design skill for UI/UX implementation

vidIQ

Research and create content for YouTube, Instagram, and TikTok

Adobe

Design, combine, and edit with Adobe's professional tools

Design

Accelerate design workflows from exploration to pixel-perfect specs: critique, design system management, UX writing, accessibility audits, research synthesis, and developer handoff
