BioRender

Search the BioRender library, find your files, and generate new scientific figures directly from Claude.

Search BioRender's library of scientific templates, find your files, and generate custom first-draft figures with AI. Results and previews appear right in your conversation, and every item links back to BioRender so you can open it and keep editing.

Tools

  • search-biorender
  • render-figure
  • custom-figure-get-preview-job
  • custom-figure-create-session
  • custom-figure-get-session
  • custom-figure-confirm-preview

Only use plugins from developers you trust. Anthropic does not control which tools developers make available and cannot verify that they will work as intended or that they won’t change.

Canva

Auto-connect

Search, create, autofill, and export Canva designs

By Canva

Figma

Auto-connect

Generate diagrams and better code from Figma context

By Figma

Frontend Design

Frontend design skill for UI/UX implementation

Skills · anthropics/claude-plugins-official

vidIQ

Research and create for YouTube, Instagram & TikTok

By vidIQ

PubMed

Search biomedical literature from PubMed

By Anthropic

Adobe

Design, combine, and edit with Adobe pro tools

By Adobe Inc.
