bioRxiv

Access bioRxiv and medRxiv preprint data

The bioRxiv Connector gives Claude access to the bioRxiv and medRxiv preprint servers, which host research papers in the biological and medical sciences posted before peer review.

Tools

  • search_biorxiv_publications
  • search_by_funder
  • get_categories
  • get_preprint
  • search_published_articles
  • search_publisher_articles
  • search_preprints
  • get_content_statistics

PubMed

Search biomedical literature from PubMed

By Anthropic

Firecrawl

Search and extract web data

By Firecrawl

Bio Research

Connect to preclinical research tools and databases (literature search, genomics analysis, target prioritization) to accelerate early-stage life sciences R&D

Skills · anthropics/knowledge-work-plugins

Elicit

Search and analyze scientific papers

By Elicit, Inc.

bioRxiv

Access to bioRxiv and medRxiv preprint data

anthropics/life-sciences

SciSpace

Search 280M+ research papers for literature reviews, then build evidence tables with AI-generated columns for methods, results, limitations, and datasets

By SciSpace
