Bird

Send email, SMS, and WhatsApp, place calls, verify users, and run your agent's inbox

Bird is the communications infrastructure that AI agents operate. Every agent eventually has to reach a human: to verify a sign-up, confirm an order, chase an invoice, answer an inbox, or place a call. Connect Bird and Claude does all of it for real: email, SMS, and WhatsApp on Bird's own sending infrastructure and carrier connections, calls on Bird SIP trunks, and live events to every open browser and app over Bird Realtime. Each send comes back with a delivery timestamp or the exact failure reason instead of a guess.
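
To show what "a timestamp or a failure reason instead of a guess" means for an agent, here is a minimal sketch that reduces a stream of status events to one outcome. The DeliveryEvent fields, the status names, the report_outcome helper, and the sample data are all hypothetical and are not Bird's actual event schema.

```python
from dataclasses import dataclass
from typing import Iterable, Optional


# Assumption: hypothetical event shape, not Bird's real schema.
@dataclass(frozen=True)
class DeliveryEvent:
    message_id: str
    status: str  # assumed values: "queued", "sent", "delivered", "failed"
    timestamp: str
    reason: Optional[str] = None


def report_outcome(message_id: str, events: Iterable[DeliveryEvent]) -> str:
    """Return the first final outcome seen for a message, else "pending"."""
    for event in events:
        if event.message_id != message_id:
            continue  # ignore events that belong to other messages
        if event.status == "delivered":
            return f"delivered at {event.timestamp}"
        if event.status == "failed":
            return f"failed: {event.reason or 'no reason reported'}"
    # "queued" and "sent" are not final, so no outcome is claimed yet.
    return "pending"


# Made-up sample events, for illustration only.
events = [
    DeliveryEvent("m1", "sent", "2025-01-01T10:00:00Z"),
    DeliveryEvent("m2", "failed", "2025-01-01T10:00:01Z", "mailbox full"),
    DeliveryEvent("m1", "delivered", "2025-01-01T10:00:02Z"),
]
print(report_outcome("m1", events))
print(report_outcome("m2", events))
```

The design choice is that "sent" never counts as success: the agent reports only what a final event confirms.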

And Claude doesn't just send through Bird; it can own the endpoints. It claims a durable email address for its agent in one call and answers whatever arrives there. It buys a phone number, gets it verified for texting, and registers the 10DLC (10-digit long code) campaign behind it. It sets up a SIP trunk and proves the caller ID with a real verification call. Addresses, numbers, trunks, and the compliance behind them are all acquired in conversation.

Whatever your account can do, Claude can do here. The tools are generated from Bird's live API (the same surface Bird's own dashboard runs on), so the list your client shows is always current and grows as Bird does. Some tools work before you even connect, with no account needed: grade any domain's live email authentication, analyze headers and DMARC reports, or search Bird's docs.
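
One ingredient of grading a domain's email authentication is its DMARC record, a DNS TXT record published at _dmarc.<domain>. Below is a minimal sketch that parses such a record and scores its policy. The tag syntax follows the DMARC standard, but the letter grades and both function names are hypothetical; this is not how Bird necessarily scores a domain, and a fuller check would also cover SPF and DKIM.

```python
def parse_dmarc(record: str) -> dict[str, str]:
    """Split a DMARC record into its semicolon-separated tag=value pairs."""
    tags = {}
    for part in record.split(";"):
        name, sep, value = part.partition("=")
        if sep:  # skip empty fragments such as a trailing semicolon
            tags[name.strip().lower()] = value.strip()
    return tags


def grade_dmarc(record: str) -> str:
    """Score the policy tag. Assumption: this A/B/C/F scale is hypothetical."""
    tags = parse_dmarc(record)
    # A valid record must start with v=DMARC1.
    if next(iter(tags), None) != "v" or tags["v"] != "DMARC1":
        return "F"
    # Stricter handling of failing mail earns a better grade.
    scale = {"reject": "A", "quarantine": "B", "none": "C"}
    return scale.get(tags.get("p", "").lower(), "F")


# Illustrative record using the reserved example.com domain.
print(grade_dmarc("v=DMARC1; p=quarantine; rua=mailto:dmarc@example.com"))
```

A check like this reads only public DNS data.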

You sign in with Bird when you connect, so there is no API key to paste and no secret sitting in a config file. Claude gets only the permissions you already hold, and you can revoke them from your Bird profile.
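
The access rule can be modeled in a few lines: an action goes through only if the grant is still active and you hold the permission yourself. This is a sketch under stated assumptions; the Grant class and the permission names are hypothetical and do not describe Bird's internal authorization.

```python
from dataclasses import dataclass


# Assumption: hypothetical model of delegated access, not Bird's implementation.
@dataclass
class Grant:
    user_permissions: set[str]  # what the signed-in user already holds
    revoked: bool = False

    def allows(self, permission: str) -> bool:
        # The agent can never exceed the user, and revocation blocks everything.
        return not self.revoked and permission in self.user_permissions

    def revoke(self) -> None:
        self.revoked = True


# Hypothetical permission names, for illustration only.
grant = Grant({"email:send", "contacts:read"})
before = grant.allows("email:send")
beyond_user = grant.allows("billing:write")
grant.revoke()
after = grant.allows("email:send")
print(before, beyond_user, after)
```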

A good first ask: "Send me a test email and tell me the moment it's delivered." Building an agent? "Claim yourself an email address and reply to whatever arrives."

Tools

  • api_keys_create
  • audiences_add_contacts
  • audiences_create
  • audiences_delete
  • audiences_get
  • audiences_list
  • audiences_list_contacts
  • audiences_remove_contact
  • audiences_remove_contacts
  • audiences_update
  • billing_plans_get
  • billing_plans_list
  • compliance_identities_list
  • compliance_requirements
  • compliance_submissions_create
  • compliance_submissions_resupply
  • contact_properties_archive
  • contact_properties_create
  • contact_properties_get
  • contact_properties_list
  • contact_properties_unarchive
  • contact_properties_update
  • contacts_batch
  • contacts_create
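
Because the tools are generated from Bird's live API, your client may show names that this list lacks. Here is a minimal sketch of spotting them, assuming the connector speaks the Model Context Protocol (MCP) and answers a tools/list request in the standard shape. The response is hard-coded, and example_new_tool and find_new_tools are hypothetical names.

```python
import json

# A few names taken from the list above.
KNOWN_TOOLS = {"audiences_list", "contacts_batch", "contacts_create"}


def find_new_tools(response_text: str, known: set[str]) -> list[str]:
    """Return tool names in a tools/list response that are not yet known."""
    # Assumption: MCP-style JSON-RPC result holding a "tools" array.
    tools = json.loads(response_text)["result"]["tools"]
    return sorted({tool["name"] for tool in tools} - known)


# Hard-coded stand-in for a server reply; example_new_tool is hypothetical.
response_text = json.dumps({
    "jsonrpc": "2.0",
    "id": 1,
    "result": {
        "tools": [
            {"name": "contacts_create", "inputSchema": {"type": "object"}},
            {"name": "example_new_tool", "inputSchema": {"type": "object"}},
        ]
    },
})
print(find_new_tools(response_text, KNOWN_TOOLS))
```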

Only use plugins from developers you trust. Anthropic does not control which tools developers make available and cannot verify that they will work as intended or that they won’t change.
