Bitdefender

The Bitdefender connector offers a collection of free tools that help users avoid malware, phishing attempts, and counterfeit websites. The collection includes:

Link Checker

Phone Number

Password Generator

Digital Footprint Checker

Product Recommendations

Tools

  • digital-footprint-checker
  • get-product-details
  • link-checker
  • list-products
  • password-generator
  • phone-number-checker

Only use plugins from developers you trust. Anthropic does not control which tools developers make available and cannot verify that they will work as intended or that they won’t change.

Wispr Flow

Auto-connect

Your meetings, notes, and tasks from Wispr Flow, now available as native context for Claude.

By Wispr Flow

Notion

Auto-connect

Connect your Notion workspace to search and update content and to power workflows across tools.

By Notion

Atlassian

Auto-connect

Search, read, and update Jira, Confluence, Bitbucket, Loom, and other Atlassian apps with your existing Atlassian permissions.

By Atlassian

HubSpot

Auto-connect

CRM context for every answer, insight, and action.

By HubSpot

Linear

Auto-connect

Manage issues, projects, and team workflows in Linear.

By Linear (Linear Orbit, Inc.)

Granola

Auto-connect

The AI notepad for meetings, now in Claude. Ask about your notes, transcripts, and meeting context.

By Granola
