Create, track, and manage Bitly links and QR Codes directly from Claude without switching contexts. Access 27 tools spanning link creation, QR Codes, analytics, organizational management, and more, making this the most complete link management solution available in any AI assistant.

Tools
- create_short_link
- get_short_link_details
- update_short_link
- delete_short_link
- expand
- custom_backhalf
- link_metrics
- link_clicks_summary
- link_countries
- link_cities
- link_devices
- link_referrers
- link_referring_domains
- create_qr_code
- get_qr_code
- get_qr_code_image
- update_qr_code
- get_group_qr_codes
- get_user
- get_organizations
- get_groups
- get_group_details
- get_group_short_links
- get_group_short_links_sorted

Only use plugins from developers you trust. Anthropic does not control which tools developers make available and cannot verify that they will work as intended or that they won’t change.