Bitmovin

Teach Claude how to integrate the Bitmovin Web Player SDK (v8 and Player Web X). Covers installation, DRM, ads, analytics, subtitles, React/Next.js/Vue patterns, and common pitfalls.

  • Developer tier: Verified. Verified plugins come from developers whose identity Anthropic has verified.

What’s included

  • bitmovin: Hub skill for Bitmovin video infrastructure. Use when the user mentions Bitmovin, asks about video playback, encoding, transcoding, streaming, player integration, video analytics, content delivery opt…
  • bitmovin-encoding-live: Guide a user through creating and starting a Bitmovin live encoding (RTMP, redundant RTMP, SRT, or a custom-built template assembled from the user's free-text use case using the Encoding Template sche…
  • bitmovin-encoding-vod: Guide a user through creating and starting a Bitmovin VOD encoding (H.264 per-title, H.264 fixed ladder, AV1 per-title for UGC, H.264 hardware-accelerated sports clips, or a custom-built template asse…
  • bitmovin-observability-ad-report: Snapshot-style ad operations report for a Bitmovin Analytics license. Use whenever someone asks for an "ad ops report", "ad health check", "ad funnel", "weekly ad review", "VAST error breakdown", "adv…
  • bitmovin-observability-collector-integration: Integrate the Bitmovin Observability (Analytics) collector into any video player on any platform. Use WHENEVER a developer wants to add Bitmovin Analytics / Observability tracking, "set up the collect…
  • bitmovin-observability-root-cause-analysis: Root-cause analysis for a video QoE metric that moved (startup time, rebuffer ratio, error rate, bitrate, video-start-failures) using the Bitmovin Observability MCP. Use whenever someone asks WHY a…
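
To give a sense of what root-cause analysis for a QoE metric can involve, here is a minimal sketch that splits a change in overall error rate into per-segment contributions. It is one generic approach, not the skill's actual procedure, and it does not call the Bitmovin Observability MCP. The function name, the segment names, and the play and error counts are all hypothetical.

```python
# Illustrative sketch only: the method, names, and numbers are assumptions,
# not Bitmovin's implementation or real analytics data.

def error_rate_contributions(before, after):
    """Return each segment's additive share of the change in overall error rate.

    Both arguments map a segment name to a (plays, errors) tuple.
    """
    total_before = sum(plays for plays, _ in before.values())
    total_after = sum(plays for plays, _ in after.values())
    contributions = {}
    # Use the union of keys so segments present in only one period still count.
    for segment in before.keys() | after.keys():
        errors_before = before.get(segment, (0, 0))[1]
        errors_after = after.get(segment, (0, 0))[1]
        # Divide by the period's total plays so the shares sum to the overall change.
        contributions[segment] = (
            errors_after / total_after - errors_before / total_before
        )
    return contributions


# Hypothetical counts for two periods, segmented by device type.
before = {"web": (800, 8), "tv": (200, 2)}
after = {"web": (800, 8), "tv": (200, 22)}

# Rank segments by the absolute size of their contribution, largest first.
ranked = sorted(
    error_rate_contributions(before, after).items(),
    key=lambda item: abs(item[1]),
    reverse=True,
)
for segment, delta in ranked:
    print(f"{segment}: {delta:+.3f}")
```

Because the shares add up to the total change, the top-ranked segment is a reasonable place to start looking, although a large share shows where the metric moved rather than why.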