Bitmovin

Connect Bitmovin to access player, observability, encoding, ads, and more in one place

Your entire Bitmovin platform, now in Claude. Analyze Observability data, review ad performance, stream video with Player, manage Encoding jobs, run Stream Lab tests, handle support tickets, and more. With MCP Apps, visualize quality of experience (QoE) and ad metrics in interactive charts, and play DASH or HLS streams directly in the chat.

Tools

  • encoding_ask_bitmovin_encoding
  • general_docs_ask_bitmovin_docs
  • general_docs_fetch_docs_page
  • general_docs_search_bitmovin_sdk_examples
  • observability_analyzeImpression
  • observability_fetchImpressions
  • observability_getAvailableFilters
  • observability_getAvailableMetrics
  • observability_getImpressionOverview
  • observability_peekAllLicenses
  • observability_query
  • observability_queryGroupBy
  • observability_queryTotal
  • observability_searchFilters
  • observability_searchMetrics
  • player_describe_player_config
  • player_get_license
  • player_list_license_domains
  • player_list_licenses
  • player_render_stream
  • player_validate_player_config
  • streamlab_createStream
  • streamlab_createStreamTarget
  • streamlab_deleteStream
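
As a rough picture of how a client might reach these tools, here is a minimal sketch, assuming they are exposed over the Model Context Protocol (MCP), which uses JSON-RPC 2.0 messages. It only builds the request payloads and sends nothing. The helpers `build_request` and `build_tool_call` are hypothetical, and the empty `arguments` object is a placeholder, since this listing does not give each tool's parameters.

```python
import json


def build_request(request_id, method, params=None):
    """Hypothetical helper: return a JSON-RPC 2.0 request as a dict."""
    request = {"jsonrpc": "2.0", "id": request_id, "method": method}
    if params is not None:
        request["params"] = params
    return request


def build_tool_call(request_id, name, arguments=None):
    """Hypothetical helper: wrap a tool name and its arguments in tools/call."""
    params = {"name": name, "arguments": arguments or {}}
    return build_request(request_id, "tools/call", params)


# Assumption: the tools are served over MCP, where tools/list asks the
# server for its tool names and input schemas.
list_request = build_request(1, "tools/list")

# Assumption: the empty arguments are a placeholder, not the tool's real schema.
call_request = build_tool_call(2, "observability_getAvailableMetrics")

print(json.dumps(list_request))
print(json.dumps(call_request))
```

Sending `tools/list` first would let a client read each tool's input schema from the server instead of guessing argument names.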

Only use plugins from developers you trust. Anthropic does not control which tools developers make available and cannot verify that they will work as intended or that they won’t change.
