Bitpanda

Build with Bitpanda

The Bitpanda Claude Plugin provides skills that enable the assistant to analyse your portfolio, monitor live crypto markets, query account data, track asset prices, and evaluate trading performance on Bitpanda.

Tools

  • get_portfolio_history
  • get_portfolio_holdings
  • get_ticker
  • list_assets
  • list_available_currencies
  • list_operation_history
  • get_api_key_info
  • get_crypto_asset_networks
  • get_margin_leverage_multipliers
  • list_cards
  • list_card_transactions
  • list_earn_configs

Only use plugins from developers you trust. Anthropic does not control which tools developers make available and cannot verify that they will work as intended or that they won’t change.

Intuit QuickBooks

Categorize bank transactions, reconcile accounts, send invoices, and run reports with QuickBooks in Claude.

By Intuit QuickBooks

Intuit Accountant Suite (Beta)

Categorize, reconcile, close, and report on QuickBooks client books. Built for accounting and bookkeeping firms.

By Intuit QuickBooks

Pennylane

Ask Claude about your Pennylane data with read-only access: invoices, bank transactions, ledger, financial statements, and VAT.

By Pennylane

AnythingMCP

Connect Claude to SAP, weclapp, DATEV, Odoo, Etsy, Shopware, Billbee, Sendcloud, Deutsche Bahn, Telegram, Bundesbank, and 180+ business APIs, or turn any REST, SOAP, GraphQL, or SQL API into MCP tools.

By helpcode.ai

Gemini

Connect AI assistants to live crypto markets, prediction markets, and your trading accounts, all through our secure read-only plugin.

By Gemini Space Station, LLC

etoro

etoro. Where Our Collective Intelligence Meets Your Claude

By etoro
