Bitrise MCP

Set up and manage mobile CI/CD on Bitrise: build, test, and distribute iOS, Android, Flutter, and React Native apps from your AI assistant.

The Bitrise MCP (Model Context Protocol) Server gives AI assistants secure, full access to the Bitrise mobile CI/CD platform, so you can manage your entire mobile delivery pipeline through conversation: register and configure apps, trigger and monitor builds, manage artifacts and caches, orchestrate pipelines, and ship releases to the App Store and Google Play.
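
An assistant learns what an MCP server offers by sending it a JSON-RPC 2.0 tools/list request and following the pagination cursor. Here is a minimal sketch of that discovery step, assuming an MCP session that is already initialized. The list_tool_names helper, the send callable, and fake_send with its canned pages are hypothetical stand-ins, not part of the Bitrise server.

```python
from typing import Callable, Optional


def list_tool_names(send: Callable[[dict], dict]) -> list:
    """Hypothetical helper: collect tool names across all tools/list pages."""
    names = []
    cursor: Optional[str] = None
    request_id = 0
    while True:
        request_id += 1
        request = {"jsonrpc": "2.0", "id": request_id, "method": "tools/list"}
        if cursor is not None:
            # Send back the cursor from the previous page to get the next one.
            request["params"] = {"cursor": cursor}
        result = send(request)["result"]
        names.extend(tool["name"] for tool in result["tools"])
        cursor = result.get("nextCursor")
        if cursor is None:  # No cursor means this was the last page.
            return names


def fake_send(request: dict) -> dict:
    """Assumption: canned two-page reply standing in for a real transport.

    Real tool entries also carry an inputSchema, omitted here for brevity.
    """
    cursor = request.get("params", {}).get("cursor")
    if cursor is None:
        result = {"tools": [{"name": "abort_build"}], "nextCursor": "page-2"}
    else:
        result = {"tools": [{"name": "delete_app"}]}
    return {"jsonrpc": "2.0", "id": request["id"], "result": result}


print(list_tool_names(fake_send))  # ['abort_build', 'delete_app']
```

Asking the server directly returns its current tool set, which may differ from a published list.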

Tools

  • abort_build
  • abort_pipeline
  • add_member_to_group
  • add_testers_to_tester_group
  • codepush_create_deployment
  • codepush_delete_deployment
  • codepush_delete_update
  • codepush_generate_update_upload_url
  • codepush_get_deployment
  • codepush_get_metrics
  • codepush_get_update
  • codepush_get_update_status
  • codepush_list_deployments
  • codepush_list_updates
  • codepush_patch_update
  • codepush_promote_deployment
  • codepush_rollback_deployment
  • codepush_update_deployment
  • create_connected_app
  • create_outgoing_webhook
  • create_tester_group
  • create_workspace_group
  • delete_all_cache_items
  • delete_app
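
Each tool above is invoked by name through an MCP tools/call request. This is a minimal sketch of building such a request for abort_build and reading the reply. The sample reply and both helper functions are hypothetical; the tool's own input schema defines the real arguments.

```python
import json


def build_tool_call(request_id: int, name: str, arguments: dict) -> str:
    """Hypothetical helper: serialize a JSON-RPC tools/call request."""
    return json.dumps({
        "jsonrpc": "2.0",
        "id": request_id,
        "method": "tools/call",
        "params": {"name": name, "arguments": arguments},
    })


def read_tool_result(raw: str) -> str:
    """Hypothetical helper: return the text content, raising on failure."""
    response = json.loads(raw)
    if "error" in response:  # Protocol-level error, such as an unknown tool.
        raise RuntimeError(response["error"]["message"])
    result = response["result"]
    text = "\n".join(
        item["text"] for item in result["content"] if item["type"] == "text"
    )
    if result.get("isError"):  # The tool ran but reported a failure.
        raise RuntimeError(text)
    return text


# Replace the placeholder with the arguments from the tool's input schema.
request = build_tool_call(
    1, "abort_build", {"<argument_name>": "<value>"}
)

# An invented reply, used only to exercise the parser.
sample_reply = json.dumps({
    "jsonrpc": "2.0",
    "id": 1,
    "result": {"content": [{"type": "text", "text": "ok"}], "isError": False},
})
print(read_tool_result(sample_reply))  # ok
```

The parser checks both failure paths because a call can be well-formed at the protocol level while the tool itself still fails.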

Only use plugins from developers you trust. Anthropic does not control which tools developers make available and cannot verify that they will work as intended or that they won’t change.
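
Because a plugin's tools can change, a client might pin the tool names it has reviewed and ask for confirmation before running risky ones. Here is a minimal sketch of such an allowlist check. The decide function, the reviewed set, and the list of risky verbs are assumptions for illustration, not a feature of Claude or the Bitrise server.

```python
# Assumption: a hand-picked subset of tools that someone has reviewed.
REVIEWED_TOOLS = {
    "abort_build",
    "codepush_list_deployments",
    "codepush_rollback_deployment",
    "delete_app",
}

# Assumption: verbs treated as risky when they appear in a tool name.
RISKY_VERBS = {"abort", "delete", "promote", "rollback"}


def decide(tool_name: str) -> str:
    """Hypothetical policy: return 'block', 'confirm', or 'allow'."""
    if tool_name not in REVIEWED_TOOLS:
        return "block"  # New or renamed tools need a review first.
    if RISKY_VERBS & set(tool_name.split("_")):
        return "confirm"  # Ask a person before running it.
    return "allow"


print(decide("codepush_list_deployments"))  # allow
print(decide("delete_app"))                 # confirm
print(decide("delete_all_cache_items"))     # block
```

A name check only catches added or renamed tools; it cannot detect a tool whose behavior changes under the same name.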

Other plugins

Atlassian

Auto-connect

Search, read and update Jira, Confluence, Bitbucket, Loom and other Atlassian apps with your existing Atlassian permissions.

By Atlassian

Supabase

Auto-connect

Manage databases, authentication, and storage

By Supabase

Vercel

Auto-connect

Analyze, debug, and manage projects and deployments

By Vercel

Linear

Auto-connect

Manage issues, projects, and team workflows in Linear

By Linear (Linear Orbit, Inc.)

Context7

Up-to-date docs for LLMs and AI code editors

By Context7

Cloudflare

Build websites and applications, and manage your Cloudflare account

By Cloudflare
