Bitsight

Ask about security ratings, vendor risk, findings, alerts, and threat intelligence in plain language, using your existing Bitsight access.

The Bitsight MCP server connects Claude to your organization's Bitsight data and the full Bitsight API. Instead of building an integration or writing API calls by hand, ask in plain language and Claude finds the right operation across 1,000+ endpoints covering security ratings, findings, alerts, vendor portfolios, third-party risk, and threat intelligence.

Key capabilities:

- Discover the API: list API groups, list and search operations, and read full OpenAPI schemas.

- Read Bitsight data: pull company ratings, findings, alerts, vendor portfolios, and threat intelligence into the conversation.

- Make changes with your approval: write operations, such as creating an alert or updating a vendor record, show the exact action and parameters first and run only after you explicitly confirm.

- Search the Bitsight Knowledge Base: find product guidance without leaving the conversation.
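
The approval step for write operations can be pictured as a gate in front of each tool call. This is a minimal sketch of that behavior, not Bitsight's or Claude's implementation. The tool names, helper functions, operation names, and parameters are hypothetical.

```python
import json
from typing import Any, Callable

# Placeholder name, not one of the server's tools.
WRITE_TOOLS = {"example_write_tool"}


def run_tool(
    name: str,
    params: dict[str, Any],
    execute: Callable[[str, dict[str, Any]], Any],
    confirm: Callable[[str], bool],
) -> dict[str, Any]:
    """Hypothetical gate: run reads directly, ask before running writes."""
    if name in WRITE_TOOLS:
        # Show the exact action and parameters before anything is executed.
        preview = f"{name} {json.dumps(params, sort_keys=True)}"
        if not confirm(preview):
            return {"status": "declined", "preview": preview}
    return {"status": "ran", "result": execute(name, params)}


executed: list[str] = []


def fake_execute(name: str, params: dict[str, Any]) -> str:
    """Stand-in for the server: records which tools actually ran."""
    executed.append(name)
    return "ok"


# Tool and operation names below are hypothetical; the lambdas stand in for your answer.
read = run_tool("example_read_tool", {"operation": "list_alerts"},
                fake_execute, confirm=lambda preview: False)
declined = run_tool("example_write_tool", {"operation": "create_alert"},
                    fake_execute, confirm=lambda preview: False)
approved = run_tool("example_write_tool", {"operation": "create_alert"},
                    fake_execute, confirm=lambda preview: True)
```

In this sketch the read runs without a prompt, the declined write never reaches the executor, and the approved write runs with the same parameters that were previewed.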

The server works with Security Posture Management (SPM), Continuous Monitoring (CM), Vendor Risk Management (VRM), and Bitsight Threat Intelligence (CTI). It acts under your own identity and respects your Bitsight role-based access controls, access groups, and subscriptions, so it never reaches data you aren't already entitled to see. Bitsight does not store API responses and does not use MCP traffic to train AI models.

Tools

- invoke_mutate_api
- invoke_query_api
- list_api_groups
- list_apis
- read_api_schema
- resolve_term
- search_apis
- search_kb
- submit_api_advice

Only use plugins from developers you trust. Anthropic does not control which tools developers make available and cannot verify that they will work as intended or that they won’t change.
