Black Diamond

Client, portfolio, and performance data for advisors

Connect Claude to Black Diamond and get answers from your data in plain language, without switching screens or running manual lookups.

Look up clients and accounts, pull performance and holdings down to the tax lot, track private fund activity, and review fees and transactions. Find rebalancing and tax-loss harvesting opportunities, launch rebalance sessions, and run client reports on demand.

Built for advisors and operations teams preparing for client meetings, researching billing questions, or scanning their book of business for opportunities.

Tools

  • blackdiamond_ask_data_warehouse
  • blackdiamond_get_navigation_links
  • blackdiamond_get_user_context
  • blackdiamond_invoke_tool
  • blackdiamond_search_help_documentation
  • blackdiamond_search_tools

Only use plugins from developers you trust. Anthropic does not control which tools developers make available and cannot verify that they will work as intended or that they won’t change.

[Retiring] Intuit QuickBooks

Retiring January 2027. Send QuickBooks invoices, estimates, and payment links; get reports, bills, customers, leads, payroll, benchmarks, and loans. Move to Intuit QuickBooks to keep working in Claude.

By Intuit QuickBooks

Shopify

Build, manage, and analyze your Shopify store

By Shopify

HubSpot

Auto-connect

CRM context for every answer, insight, and action

By HubSpot

monday.com

Auto-connect

Project management and CRM covering projects, tasks, portfolios, boards, workflows, milestones, dependencies, forms, dashboards, cross-project portfolio status, and critical paths

By monday.com

Stripe

Payment processing and financial infrastructure tools

By Stripe

Apollo.io

Auto-connect

Find leads by hiring and funding signals, enrich contacts, and manage outreach sequences

By Apollo.io
