Black Duck Security Scanner

AI-powered security vulnerability scanning via Black Duck Signal.

Black Duck MCP brings Signal's AI-powered security analysis directly into Claude Desktop. Scan git changes, individual files, or full projects for security vulnerabilities. Scan results are exposed as Model Context Protocol (MCP) resources, which Claude can read for detailed analysis. Note: scanned source content is transmitted to Black Duck's remote analysis endpoint for processing.
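
To show roughly what "exposed as MCP resources" means for a client, here is a minimal sketch that builds a standard MCP resources/read request and pulls the text out of a reply. The URI, the sample reply, and both helper functions are hypothetical; the plugin's real resource URIs and result format are not given in this listing.

```python
import json


def build_read_request(request_id, uri):
    """Serialize a JSON-RPC 2.0 request for the MCP resources/read method."""
    return json.dumps({
        "jsonrpc": "2.0",
        "id": request_id,
        "method": "resources/read",
        "params": {"uri": uri},
    })


def extract_text(raw_response):
    """Return the text of each text item in a resources/read response."""
    message = json.loads(raw_response)
    if "error" in message:
        raise RuntimeError(message["error"]["message"])
    # Binary items carry "blob" instead of "text", so they are skipped.
    return [item["text"] for item in message["result"]["contents"] if "text" in item]


# Hypothetical URI and reply, for illustration only.
uri = "example://scan/results"
request = build_read_request(1, uri)
sample_reply = json.dumps({
    "jsonrpc": "2.0",
    "id": 1,
    "result": {
        "contents": [
            {"uri": uri, "mimeType": "text/plain", "text": "placeholder scan output"}
        ]
    },
})
texts = extract_text(sample_reply)
```

In practice a client would typically discover the real URIs from the server (for example, with resources/list) rather than hard-coding one.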

Tools

  • run_changes_security_scan
  • run_security_scan

Only use plugins from developers you trust. Anthropic does not control which tools developers make available and cannot verify that they will work as intended or that they won’t change.
