Blackbaud

Search, explore, and query Blackbaud data

Query, explore, and combine Blackbaud data directly from Claude. The Blackbaud MCP server brings your nonprofit data into Claude's AI workspace, securely surfacing constituent details, event records, and donation insights, with no code required. Ask questions in natural language and get live answers, powered by Blackbaud's SKY API and MCP integration.

Tools

  • get_constituent_details
  • search_for_constituent_by_name
  • search_for_event_by_name
  • get_event_details
  • get_gift_details
  • generate_content

Only use plugins from developers you trust. Anthropic does not control which tools developers make available and cannot verify that they will work as intended or that they won’t change.

Other plugins

[Retiring] Intuit QuickBooks

Retiring January 2027. Send QuickBooks invoices, estimates, and payment links; get reports, bills, customers, leads, payroll, benchmarks, and loans. Move to Intuit QuickBooks to keep working in Claude.

By Intuit QuickBooks

Google Calendar

Manage your schedule and coordinate meetings effortlessly

By Google

Microsoft 365

Access SharePoint, OneDrive, Outlook, and Teams directly in Claude

By Anthropic

Shopify

Build, manage, and analyze your Shopify store

By Shopify

HubSpot

Auto-connect

CRM context for every answer, insight, and action

By HubSpot

monday.com

Auto-connect

Project management and CRM on monday.com, covering projects, tasks, portfolios, boards, workflows, milestones, dependencies, forms, dashboards, cross-project portfolio status, and critical paths.

By monday.com
