BlackRock Advisor Center

BlackRock Advisor Center 360° (AC360) skills that use Advisor Center MCP tools for capability routing, guided benchmark selection, guided portfolio building, portfolio observations and opportunities, wealth projections, portfolio review, and capital gains and tax analysis.

What’s included

  • ac360-capability-router: Routes Advisor Center workflow requests that belong in the web experience or cannot be completed by another loaded skill or direct tool. Use when asked to open the tax evaluator, run a tax analysis, r…
  • guided-benchmark-selection: Helps choose or confirm a benchmark subject for portfolio comparison. Use when asked what benchmark fits, to compare a portfolio to a model or index, to set a benchmark, or to use an advisor-saved por…
  • guided-portfolio-builder: Builds, imports, modifies, or clones portfolios after the advisor confirms the holdings and write action. Use when asked to build from tickers or weights, create a portfolio from a statement, start fro…
  • portfolio-observations-and-opportunities: Reviews returned portfolio opportunity checks, fund-health details, Funds to Explore, and approved follow-up links. Use when asked to show opportunities, explain why a fund is flagged, open fund detai…
  • portfolio-review: Reviews a saved portfolio, household, or model with Advisor Center analytics in four sections rendered inline in the chat, covering portfolio snapshot, stress scenarios, opportunities, fund health and Funds to…
  • tax-and-capital-gains-analysis: Analyzes capital gains distribution exposure for a saved portfolio, household, or model with Advisor Center analytics in one section rendered inline in the chat, covering estimate status, distribution cut-offs…
  • wealth-projections: Explains modeled performance, projected wealth, methodology, advisory-fee treatment, and unsupported performance or projection requests. Use when asked to show modeled performance, project wealth, exp…

HubSpot

CRM context for every answer, insight, and action

Small Business

Pre-built small business workflows to help you run and grow your business. Supports most of the tools you already use. You approve every step that touches money or customers. Install it, then ask Claude to help you get onboarded.

Stripe

Payment processing and financial infrastructure tools

Equity Research

Equity research tools: earnings analysis, initiating coverage reports, and research workflows

Claude for Financial Advisors

Ready-to-run workflows for financial advisors in Claude Cowork, drawing live data from the tools their firm already uses through third-party connectors. The plugin holds no client data, and the advisor approves any write back to an external system. Claude gathers, organizes, summarizes, compares and presents information, while the advisor exercises judgment, makes the recommendation and gives the advice. For financial professional use only; not investment, legal, or tax advice.

Private Equity

Private equity deal sourcing and workflow tools: company discovery, CRM integration, and founder outreach
