BlackRock Advisor Center

Build, analyze, and compare portfolios for advisors

Description

Analyze client portfolios, understand risk, stress test market scenarios, and compare investment options. BlackRock Advisor Center brings Advisor Center 360° insights and analytics into Claude, so financial advisors can review a portfolio, see what drives its risk, evaluate concentration and cost, and explore changes across ETFs, mutual funds, individual bonds, separately managed accounts (SMAs), model portfolios, and alternatives.

What you can do:

• Analyze a portfolio across asset allocation, exposures, expenses, risk factors, and concentration

• Understand what drives risk across holdings, asset classes, sectors, and factors

• Stress test historical or hypothetical scenarios and see which positions drive the outcome

• Identify triggers such as excess cash, concentrated stock, fund concentration, or unintended exposures

• Compare investment options (ETFs, mutual funds, individual bonds, SMAs, model portfolios, and alternatives) and evaluate potential changes

• Browse model portfolios and construct proposed allocations
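
To make "what drives risk" and "triggers" concrete, here is a minimal sketch that uses the textbook variance decomposition, where holding i contributes w_i × (Σw)_i to portfolio variance, plus two simple threshold checks. This listing does not describe BlackRock's own risk model, so the method, function names, thresholds, weights, and covariance figures are all illustrative assumptions, not the connector's analytics.

```python
from math import sqrt


def risk_contributions(weights, cov):
    """Hypothetical helper: return (volatility, share of variance per holding)."""
    n = len(weights)
    # Covariance of each holding with the whole portfolio: (cov @ weights)_i.
    marginal = [sum(cov[i][j] * weights[j] for j in range(n)) for i in range(n)]
    variance = sum(w * m for w, m in zip(weights, marginal))
    # Shares sum to 1 because the terms w_i * marginal_i sum to the variance.
    shares = [w * m / variance for w, m in zip(weights, marginal)]
    return sqrt(variance), shares


def find_triggers(holdings, max_stock=0.10, max_cash=0.05):
    """Hypothetical helper: flag holdings above assumed weight limits."""
    flags = []
    for name, kind, weight in holdings:
        if kind == "stock" and weight > max_stock:
            flags.append(f"concentrated stock: {name}")
        elif kind == "cash" and weight > max_cash:
            flags.append(f"excess cash: {name}")
    return flags


# Assumed example portfolio: (name, kind, weight).
holdings = [("Stock A", "stock", 0.6), ("Bond fund", "fund", 0.3), ("Cash", "cash", 0.1)]
# Assumed annual covariance matrix (20% and 5% volatility, cash treated as riskless).
cov = [[0.04, 0.002, 0.0], [0.002, 0.0025, 0.0], [0.0, 0.0, 0.0]]

vol, shares = risk_contributions([w for _, _, w in holdings], cov)
print(f"volatility: {vol:.1%}")  # volatility: 12.4%
for (name, _, _), share in zip(holdings, shares):
    print(f"{name}: {share:.0%} of variance")
print(find_triggers(holdings))
```

With these assumed inputs, Stock A is 60% of the portfolio by weight but about 96% of its variance, which shows why allocation alone can understate where risk comes from.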

Try prompts like:

• "Review this client portfolio and tell me what stands out"

• "What's driving the risk in this portfolio, and which holdings contribute most?"

• "Is this portfolio too concentrated in any single stock or sector?"

• "Stress test this portfolio against a 20% market drop"

• "How would this portfolio hold up in a recession or if rates rise?"

• "Is this portfolio holding too much cash, and what if I put it to work?"

• "Show me the impact on risk and cost if I replace this fund"

• "Compare this client portfolio against this model portfolio"

• "Find a model portfolio for a moderate-risk income client"

• "Show me ETFs, mutual funds, individual bonds, SMAs, model portfolios, or alternatives I could evaluate for this portfolio"
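
As a rough picture of what a prompt like "Stress test this portfolio against a 20% market drop" is asking for, here is a minimal sketch that assumes a single-factor model: each position moves by its market beta times the shock. The function name, positions, values, and betas are hypothetical, and the connector's actual scenario methodology may differ.

```python
def stress_test(positions, market_shock):
    """Hypothetical helper: return (portfolio return, positions ranked worst first)."""
    # Assumed single-factor model: position P&L = value * beta * market shock.
    pnl = {name: value * beta * market_shock for name, (value, beta) in positions.items()}
    total_value = sum(value for value, _ in positions.values())
    # Sort ascending so the largest losses come first.
    ranked = sorted(pnl.items(), key=lambda item: item[1])
    return sum(pnl.values()) / total_value, ranked


# Assumed example positions: name -> (market value in dollars, beta to the market).
positions = {
    "Equity ETF": (600_000, 1.0),
    "Bond fund": (300_000, 0.1),
    "Cash": (100_000, 0.0),
}

portfolio_return, ranked = stress_test(positions, market_shock=-0.20)
print(f"portfolio return: {portfolio_return:.1%}")  # portfolio return: -12.6%
print(f"largest driver: {ranked[0][0]}")  # largest driver: Equity ETF
```

Ranking positions by their loss identifies which holdings drive the outcome. A recession or rate-rise scenario would need additional factors, such as interest-rate sensitivity, that this sketch leaves out.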

All analysis is advisor-driven. You bring the questions and client context, and the connector provides objective portfolio insights and analytics. It does not provide investment advice, and it does not recommend or place trades.

Tools

  • acknowledge_terms
  • analyze_characteristics
  • analyze_esg
  • analyze_fund_health
  • analyze_opportunities
  • analyze_portfolio
  • analyze_risk
  • analyze_scenarios
  • build_comparison_link
  • clone_household_portfolio
  • clone_portfolio
  • compare_performance
  • create_household_portfolio
  • create_portfolio
  • get_advisor_center_link
  • get_analysis_date
  • get_model
  • get_portfolio
  • list_household_portfolios
  • list_models
  • list_portfolios
  • project_wealth
  • search_products
  • search_securities

Only use plugins from developers you trust. Anthropic does not control which tools developers make available and cannot verify that they will work as intended or that they won’t change.
