Blackthorn Forge MCP for Native Salesforce Event Management

Blackthorn's MCP server for Salesforce events: create, query, and report on events, attendees, tickets, sessions, forms, and email campaigns, over 100 available tools, live against your org.

Blackthorn Events turns Salesforce into an event platform; this MCP server lets Claude operate it directly, with no exports and no copy-paste.

Connect with Salesforce OAuth 2.0 + PKCE and Claude gets 94 tools across the event lifecycle:

- Reporting: dashboards, event metrics, ROI, pipeline/finance snapshots, registration funnels, attendee status, session popularity, email performance, donation reports, CSV export.

- Events, sessions & tickets: create and update events, ticket types, and sessions; clone an event in seconds, with a dry-run preview first.

- Attendees & registrations: create, update, look up, and manage attendee and registration records.

- Speakers & sponsors: create and update records tied to your events.

- Forms: build registration forms, add questions, create managed dropdowns.

- Email & audiences: browse templates, list segments/audiences, schedule campaigns, pull performance metrics.

- Escape hatch: a SOQL query tool (SELECT-only, LIMIT-enforced) and an object-describe tool for anything else.

- Every write is guarded: deletes require an explicit confirm flag, and the server resolves event names to Salesforce IDs for you. It never asks for a raw record ID or echoes internal field names into chat.
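
The guards above (SELECT-only and LIMIT-enforced queries, name-to-ID resolution, a confirm flag on deletes) can be pictured with a minimal sketch. It is not Blackthorn's code: the function names and the in-memory dict standing in for Salesforce are the sketch's own, and the row cap is passed in by the caller.

```python
import re

# Optional trailing "LIMIT n" and "OFFSET n" at the very end of the query.
_TAIL = re.compile(
    r"(?:\s+LIMIT\s+(?P<limit>\d+))?(?P<offset>\s+OFFSET\s+\d+)?\s*$",
    re.IGNORECASE,
)


def guard_soql(query: str, max_rows: int) -> str:
    """Hypothetical helper: allow only SELECT, and add or lower the LIMIT."""
    q = query.strip()
    if not re.match(r"SELECT\b", q, re.IGNORECASE):
        raise ValueError("Only SELECT queries are allowed.")
    tail = _TAIL.search(q)  # Always matches, since both parts are optional.
    requested = int(tail["limit"]) if tail["limit"] else max_rows
    # LIMIT is placed before any OFFSET, the order SOQL expects.
    return f"{q[:tail.start()]} LIMIT {min(requested, max_rows)}{tail['offset'] or ''}"


def delete_event(name: str, events: dict, confirm: bool = False) -> str:
    """Hypothetical helper: `events` maps record ID to event name."""
    matches = [rid for rid, n in events.items() if n.casefold() == name.casefold()]
    if len(matches) != 1:
        # Refuse to guess when the name is missing or ambiguous.
        raise LookupError(f"Expected one event named '{name}', found {len(matches)}.")
    if not confirm:
        return f"Would delete '{name}'. Repeat with confirm=True to proceed."
    del events[matches[0]]
    return f"Deleted '{name}'."  # The record ID never appears in the reply.


print(guard_soql("SELECT Id FROM Contact LIMIT 5000", max_rows=200))
# prints "SELECT Id FROM Contact LIMIT 200"
```

Defaulting `confirm` to false means a forgotten flag produces a preview rather than a deletion. The regex only handles a trailing LIMIT and OFFSET; a production guard would likely parse the full query.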

Salesforce stays the system of record. Reads and writes go through standard Salesforce APIs to the Blackthorn-managed objects your team already uses, with no shadow database and no bulk copy of your CRM data. Claude never sees your Salesforce password, and refresh tokens are encrypted at rest.
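
The password stays out of reach because, in an OAuth 2.0 + PKCE flow, you sign in on Salesforce's own page and the client only receives tokens. Here is a minimal sketch of the first step, using the standard S256 method from RFC 7636. The client ID, redirect URI, scopes, and use of the default production login host are assumptions, not this server's actual settings.

```python
import base64
import hashlib
import secrets
from urllib.parse import urlencode

# Assumption: default production login host; orgs may use a My Domain URL.
AUTHORIZE_URL = "https://login.salesforce.com/services/oauth2/authorize"


def make_verifier() -> str:
    """Random secret kept by the client (86 chars, within RFC 7636's 43 to 128)."""
    return secrets.token_urlsafe(64)


def make_challenge(verifier: str) -> str:
    """S256 challenge: unpadded base64url of the verifier's SHA-256 digest."""
    digest = hashlib.sha256(verifier.encode("ascii")).digest()
    return base64.urlsafe_b64encode(digest).rstrip(b"=").decode("ascii")


def authorize_url(client_id: str, redirect_uri: str, verifier: str) -> str:
    """Hypothetical helper: URL the user opens to sign in on Salesforce."""
    params = {
        "response_type": "code",
        "client_id": client_id,
        "redirect_uri": redirect_uri,
        "scope": "api refresh_token",  # Assumed scopes.
        "code_challenge": make_challenge(verifier),
        "code_challenge_method": "S256",
    }
    return f"{AUTHORIZE_URL}?{urlencode(params)}"


verifier = make_verifier()
# Placeholder client ID and redirect URI, for illustration only.
url = authorize_url("EXAMPLE_CLIENT_ID", "https://example.com/callback", verifier)
print(url)
```

Only the hashed challenge travels in this URL. The verifier is sent later, when the authorization code is exchanged for tokens, so an intercepted code cannot be redeemed without it.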

Typical asks:

- "What's registration looking like for the Q3 conference? Give me the funnel and where people drop off."

- "Clone last year's user conference into a new event for October."

- "Add a dietary-restrictions question to the registration form."

- "Which sponsors haven't been invoiced yet?"

- "Export the VIP segment as a CSV."

- "Schedule the reminder email for everyone who hasn't checked in yet."
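
The funnel question comes down to a stage-to-stage calculation. This is a minimal sketch of one common way to define drop-off, assuming ordered stage counts; the stage names and numbers are made up, and the server's own metric may be defined differently.

```python
def drop_off(stages):
    """Hypothetical helper: share of people lost between consecutive stages."""
    result = []
    for (src, n_src), (dst, n_dst) in zip(stages, stages[1:]):
        # Treat an empty source stage as zero loss to avoid dividing by zero.
        lost = 1 - n_dst / n_src if n_src else 0.0
        result.append((src, dst, lost))
    return result


# Illustrative stage names and counts, not real event data.
funnel = [("Invited", 1000), ("Started form", 400),
          ("Registered", 300), ("Checked in", 240)]

steps = drop_off(funnel)
for src, dst, lost in steps:
    print(f"{src} -> {dst}: {lost:.0%} drop-off")

# The step with the highest loss rate is where most attention is needed.
worst = max(steps, key=lambda step: step[2])
print(f"Biggest drop: {worst[0]} -> {worst[1]}")
# prints "Biggest drop: Invited -> Started form"
```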

Built for planners, marketers, and ops teams running events on Blackthorn's Salesforce-native package.

Tools

- salesforce_sobject_create
- salesforce_sobject_get
- salesforce_sobject_update
- salesforce_soql_query

Only use plugins from developers you trust. Anthropic does not control which tools developers make available and cannot verify that they will work as intended or that they won’t change.
