Blaxel

Blaxel agent skills for building and deploying AI workloads. Includes the Blaxel SDK skill for creating cloud sandboxes and deploying agents, and the Blaxel CLI skill for managing Blaxel resources from the command line.

What’s included

  • blaxel-cli: Manage Blaxel resources from the command line using the bl CLI. Deploy agents, sandboxes, jobs, and MCP servers. Also installs the Blaxel CLI if not present.
  • blaxel-sdk: Use when creating cloud sandboxes (microVMs) to run code, start dev servers, and generate live preview URLs. Also covers deploying AI agents, MCP servers, batch jobs, and Agent Drives (shared filesyst…
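
The blaxel-cli skill's "install if not present" behavior suggests a check-then-install pattern. Below is a minimal sketch of that pattern, in which the helper looks for the bl executable on PATH. The helper ensure_cli and its install and locate parameters are hypothetical, and the actual install step is left to the caller because it is not described here.

```python
import shutil
from typing import Callable, Optional


def ensure_cli(
    install: Callable[[], None],  # hypothetical hook that runs the real installer
    name: str = "bl",
    locate: Callable[[str], Optional[str]] = shutil.which,
) -> str:
    """Hypothetical helper: return the CLI's path, installing it first if missing."""
    # This helper looks the CLI up on PATH.
    path = locate(name)
    if path is None:
        install()
        # Look again, since an install can finish without putting the binary on PATH.
        path = locate(name)
    if path is None:
        raise RuntimeError(f"{name} is still not on PATH after installation")
    return path
```

The installer runs only when the lookup fails, so calling the helper before every command does not trigger repeated installs.
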

Supabase

Auto-connect

Manage databases, authentication, and storage

Superpowers

Core skills library for Claude Code: test-driven development (TDD), debugging, collaboration patterns, and proven techniques

Vercel

Auto-connect

Analyze, debug, and manage projects and deployments

Cloudflare

Build websites and applications, and manage your Cloudflare account

Netlify

Create, deploy, manage, and secure websites on Netlify.

Playwright

Microsoft's MCP server for browser automation and end-to-end testing. Lets Claude interact with web pages, take screenshots, fill forms, click elements, and run automated browser testing workflows.
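
To make those actions concrete, here is a rough sketch of a fill, click, and screenshot flow. It uses the Playwright Python library directly rather than the MCP server, so it illustrates the kind of steps involved, not the server's tool interface. The function names, URL, selectors, and file name are hypothetical.

```python
def submit_and_capture(page, url, fields, submit_selector, done_selector, screenshot_path):
    """Hypothetical helper: fill a form, submit it, and save a screenshot."""
    page.goto(url)
    # fields maps each input's selector to the text to enter.
    for selector, value in fields.items():
        page.fill(selector, value)
    page.click(submit_selector)
    # Wait for an element that signals success; Playwright raises on timeout.
    page.wait_for_selector(done_selector)
    page.screenshot(path=screenshot_path)


def run_demo():
    """Hypothetical entry point: run the flow in headless Chromium."""
    # Imported here so submit_and_capture can be used without Playwright installed.
    from playwright.sync_api import sync_playwright

    with sync_playwright() as p:
        browser = p.chromium.launch()
        try:
            # Assumption: placeholder URL and selectors, not a real form.
            submit_and_capture(
                browser.new_page(),
                "https://example.com/signup",
                {"#email": "user@example.com"},
                "button[type=submit]",
                "#welcome",
                "result.png",
            )
        finally:
            browser.close()
```

Calling run_demo() assumes the playwright package and its Chromium build are installed, and that the placeholders point at a real page. Waiting on a success element before the screenshot is what turns the sequence into a basic end-to-end check.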
