Blaze SQL

Query SQL Server, Azure SQL, Microsoft Fabric, Azure Synapse, PostgreSQL, MySQL, MariaDB, Oracle, SAP HANA, Redshift, and more, with shared context, governance, and observability. Works in Claude dashboards.

BlazeSQL lets Claude query your database or warehouse with the context it needs to return correct answers.

Connect to Snowflake, BigQuery, Redshift, Microsoft SQL Server, Azure SQL Database, PostgreSQL, MySQL, AWS Athena, MariaDB, SQL Anywhere, Databricks, ClickHouse, Oracle, and SAP HANA.

With context management, observability, and comprehensive access controls, BlazeSQL turns Claude into an enterprise-ready AI data analyst for reliable self-service analytics across your company.

As a business intelligence layer, BlazeSQL also supports visualizations, dashboards, advanced statistical analysis, predictive analytics, scheduled reports, and custom PDF or interactive HTML reports.

Tools

  • describe_tables
  • execute_sql
  • graph_sql_result
  • list_dashboards
  • list_saved_queries
  • list_schemas
  • list_tables
  • read_dashboard
  • read_saved_query
  • search_dashboards
  • search_saved_queries
  • suggest_schema_context_update
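The tool names suggest a discover-then-query flow: list the tables, inspect their columns, then run SQL against them. The minimal sketch below illustrates that order using a local in-memory SQLite database as a stand-in. The demo_ functions, their parameters and return values, and the orders table with its rows are all hypothetical; they are not BlazeSQL's actual tool signatures or behavior.

```python
import sqlite3


def demo_list_tables(conn):
    """Hypothetical stand-in for list_tables: return table names."""
    rows = conn.execute(
        "SELECT name FROM sqlite_master WHERE type = 'table' ORDER BY name"
    ).fetchall()
    return [name for (name,) in rows]


def demo_describe_tables(conn, tables):
    """Hypothetical stand-in for describe_tables: map table to (column, type) pairs."""
    return {
        table: conn.execute(
            "SELECT name, type FROM pragma_table_info(?) ORDER BY cid", (table,)
        ).fetchall()
        for table in tables
    }


def demo_execute_sql(conn, sql):
    """Hypothetical stand-in for execute_sql: return column names and rows."""
    cursor = conn.execute(sql)
    columns = [col[0] for col in cursor.description]
    return columns, cursor.fetchall()


# Hypothetical sample data, made up for illustration only.
conn = sqlite3.connect(":memory:")
conn.execute("CREATE TABLE orders (region TEXT, amount REAL)")
conn.executemany(
    "INSERT INTO orders VALUES (?, ?)",
    [("EU", 120.0), ("US", 80.0), ("EU", 30.0)],
)

# Discover the tables and their columns before writing the query.
tables = demo_list_tables(conn)
schema = demo_describe_tables(conn, tables)

# Query using only the column names found in the schema.
columns, rows = demo_execute_sql(
    conn,
    "SELECT region, SUM(amount) AS total FROM orders GROUP BY region ORDER BY region",
)
print(columns, rows)  # ['region', 'total'] [('EU', 150.0), ('US', 80.0)]
```

Reading the schema first means the query can refer to columns that actually exist instead of guessed names.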

Only use plugins from developers you trust. Anthropic does not control which tools developers make available and cannot verify that they will work as intended or that they won’t change.

Other plugins

Google Cloud BigQuery

BigQuery: Advanced analytical insights for agents

By Google

Notion

Auto-connect

Connect your Notion workspace to search, update, and power workflows across tools

By Notion

Supabase

Auto-connect

Manage databases, authentication, and storage

By Supabase

Airtable

Bring your structured data to Claude

By Airtable

Cloudflare

Build websites and applications, and manage your Cloudflare account

By Cloudflare

Lovable

Auto-connect

Build, iterate, inspect, and deploy Lovable apps

By Lovable
