Blender

Natural language interface to the Python API and documentation

Blender MCP (Model Context Protocol) offers a natural language interface to Blender's Python API, improving access to documentation and helping users explore and understand complex setups.
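
To give a sense of what exploring a setup through the Python API can involve, here is a minimal sketch of the kind of script a question such as "which objects are in this scene, and what modifiers do they use?" might map to. It is an illustration, not the code the MCP server runs, and `describe_objects` is a hypothetical helper. It assumes it runs inside Blender, where the `bpy` module is available, and it only reads the standard object attributes `name`, `type`, `parent`, and `modifiers`.

```python
try:
    import bpy  # Blender's Python API, available when run inside Blender
except ImportError:
    bpy = None  # outside Blender, only the helper is defined


def describe_objects(objects):
    """Hypothetical helper: return one summary line per object, sorted by name."""
    lines = []
    for obj in sorted(objects, key=lambda o: o.name):
        # Objects without a parent have parent set to None.
        parent = obj.parent.name if obj.parent is not None else "none"
        # List modifier types in stack order, or "none" for an empty stack.
        modifiers = ", ".join(mod.type for mod in obj.modifiers) or "none"
        lines.append(
            f"{obj.name} [{obj.type}] parent: {parent}; modifiers: {modifiers}"
        )
    return lines


if bpy is not None:
    # Summarize every object in the active scene.
    print("\n".join(describe_objects(bpy.context.scene.objects)))
```

The script only reads scene data, so running it from Blender's Text Editor leaves the file unchanged.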

An add-on is required to use the MCP server. Please follow the [instructions](https://lab.blender.org/mcp-server/#addon) to set it up.

Other plugins

Google Drive

Search, read, and upload files instantly

Gmail

Draft replies, summarize threads, and search your inbox

Google Calendar

Manage your schedule and coordinate meetings effortlessly

Microsoft 365

Access SharePoint, OneDrive, Outlook, and Teams directly in Claude

Canva

Search, create, autofill, and export Canva designs

Slack

Send messages, create canvases, and fetch Slack data
