Bling MCP

Access and manage your Bling account directly in Claude.

Bling MCP is the official Model Context Protocol (MCP) connector for Bling, Brazil's leading e-commerce platform. It connects your Bling ERP account to Claude so you can query, manage, and automate your retail and online operations in natural language, without writing code.

Key Capabilities:

- Sales & Orders: Query open sales orders, track order statuses, and monitor fulfillment across multiple marketplaces.

- Inventory Management: Check real-time stock balances across warehouses and identify items near stockout.

- Invoicing & Fiscal (NF-e): Verify tax document status, check pending NF-e (Nota Fiscal Eletrônica, Brazil's electronic invoice) documents, and monitor fiscal compliance.

- Financial Health: View daily revenue summaries, accounts receivable and payable, and cash flow.

- Token-Efficient Design: Features a curated set of 49 targeted commands designed to minimize token usage and keep AI sessions cost-effective.

- Pre-built Business Skills: Access ready-to-use workflows, including Daily Retail Cockpit, Stockout Radar, and Financial Health diagnostics.
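
Using the connector requires no code, but the idea of identifying items near stockout can be made concrete with a minimal sketch. It assumes a "days of cover" rule (total stock across warehouses divided by average daily sales), which may differ from the logic behind Stockout Radar. The StockItem shape, the near_stockout helper, the 7-day threshold, and the sample values are all hypothetical.

```python
from dataclasses import dataclass


@dataclass
class StockItem:
    # Hypothetical shape, not Bling's actual data model.
    sku: str
    balances: dict[str, int]  # units on hand per warehouse
    avg_daily_sales: float


def near_stockout(items, threshold_days=7.0):
    """Return (sku, days_of_cover) pairs at or below the assumed threshold."""
    flagged = []
    for item in items:
        if item.avg_daily_sales <= 0:
            continue  # without sales, days of cover is undefined
        cover = sum(item.balances.values()) / item.avg_daily_sales
        if cover <= threshold_days:
            flagged.append((item.sku, cover))
    # Most urgent items (fewest days of cover) come first.
    return sorted(flagged, key=lambda pair: pair[1])


# Illustrative sample values only.
sample = [
    StockItem("MUG-01", {"SP": 10, "MG": 4}, 4.0),
    StockItem("TEE-02", {"SP": 120}, 5.0),
    StockItem("CAP-03", {"SP": 0}, 2.0),
]
print(near_stockout(sample))  # [('CAP-03', 0.0), ('MUG-01', 3.5)]
```

Summing across warehouses keeps the rule simple, but it can hide a shortage at a single location; computing cover per warehouse would catch that case.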

Security & Governance:

Your ERP data stays secure, with Bling as your single source of truth. Authentication requires a direct OAuth login, and access strictly respects your existing user permissions and the privacy standards of the LGPD (Brazil's General Data Protection Law).

Who It's For:

E-commerce sellers, multi-channel merchants, and developers who rely on Claude to manage, analyze, and automate their daily business operations.

Tools:

  • authorizeNfe
  • createAccountPayable
  • createAccountReceivable
  • createContact
  • createProduct
  • createProductCategory
  • createProductGroup
  • createProductSupplier
  • createProposal
  • createPurchaseOrder
  • createSalesOrder
  • createStock
  • generateSalesOrderNfe
  • getAccountReceivableBoletos
  • getBordero
  • getCompanyBasicData
  • getContact
  • getNfe
  • getProduct
  • getProposal
  • getPurchaseOrder
  • getSalesOrder
  • getStockBalance
  • listAccountPayables
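
For developers, a minimal sketch of how an MCP client might invoke one of these tools: MCP sends a JSON-RPC 2.0 "tools/call" request carrying the tool name and its arguments. The build_tool_call helper is hypothetical (the real argument schemas come from the server's "tools/list" response).

```python
import json

# The helper skips confirmation for tools whose names start with these prefixes.
NO_CONFIRM_PREFIXES = ("get", "list")


def build_tool_call(name, arguments, request_id, confirmed=False):
    """Hypothetical helper: build an MCP tools/call request as a dict."""
    if not name.startswith(NO_CONFIRM_PREFIXES) and not confirmed:
        # Anything else (create*, authorize*, generate*) needs confirmed=True.
        raise PermissionError(f"{name}: confirmation required")
    return {
        "jsonrpc": "2.0",
        "id": request_id,
        "method": "tools/call",
        "params": {"name": name, "arguments": arguments},
    }


# Fill in the arguments from the tool's schema in the "tools/list" response.
request = build_tool_call("getStockBalance", {}, request_id=1)
print(json.dumps(request))
```

Requiring explicit confirmation is one way to keep calls such as createSalesOrder or authorizeNfe from running unintentionally.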

Only use plugins from developers you trust. Anthropic does not control which tools developers make available and cannot verify that they will work as intended or that they won’t change.
