BlockchainQuery

Free blockchain data access across 60+ networks. Look up live balances, transactions, blocks, tokens, staking, governance, and domain resolution through Pocket Network's decentralized RPC infrastructure. No API key required.

BlockchainQuery gives Claude real-time access to blockchain data across 60+ networks through Pocket Network's decentralized RPC gateway. Query balances, transactions, blocks, smart contracts, token metadata, staking positions, and governance proposals, or resolve domain names, all without API keys or authentication.
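
To illustrate what an RPC balance query looks like on an EVM chain, here is a minimal sketch using the standard Ethereum JSON-RPC method eth_getBalance. The helper names, address, and reply are hypothetical, and nothing is sent over the network.

```python
import json


def build_balance_request(address: str, block: str = "latest", request_id: int = 1) -> str:
    """Hypothetical helper: serialize a JSON-RPC 2.0 eth_getBalance request."""
    return json.dumps({
        "jsonrpc": "2.0",
        "id": request_id,
        "method": "eth_getBalance",
        "params": [address, block],
    })


def parse_balance_wei(body: str) -> int:
    """Hypothetical helper: return the balance in wei, or raise on an RPC error."""
    reply = json.loads(body)
    if "error" in reply:
        raise RuntimeError(reply["error"]["message"])
    # The result is a hex-encoded quantity of wei.
    return int(reply["result"], 16)


# Hypothetical placeholder address and made-up reply, for illustration only.
request = build_balance_request("0x" + "00" * 20)
sample_reply = '{"jsonrpc": "2.0", "id": 1, "result": "0x14d1120d7b160000"}'
print(parse_balance_wei(sample_reply))  # 1500000000000000000 (1.5 ETH)
```

The request body carries no credentials. A client would POST it to an RPC endpoint for the chosen chain.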

Supported protocols: EVM (Ethereum, Arbitrum, Base, Polygon, Optimism, and 35+ more), Solana, Cosmos (Osmosis, Pocket, Akash, and 10+ more), Sui, Near, and Tron.
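
These protocols count their native tokens in different base units, so a raw balance has to be scaled by the right number of decimals. The sketch below shows that conversion for one native token per protocol family. The function name and sample amounts are hypothetical.

```python
# Decimal places between each native token and its base unit.
DECIMALS = {
    "ETH": 18,   # wei
    "SOL": 9,    # lamports
    "OSMO": 6,   # uosmo (other Cosmos tokens define their own denominations)
    "SUI": 9,    # MIST
    "NEAR": 24,  # yoctoNEAR
    "TRX": 6,    # sun
}


def format_units(raw: int, symbol: str) -> str:
    """Hypothetical helper: render a non-negative base-unit amount as whole tokens."""
    # `raw` is an integer count of base units.
    decimals = DECIMALS[symbol]
    whole, frac = divmod(raw, 10 ** decimals)
    # Left-pad the fraction to full width, then drop trailing zeros.
    frac_text = str(frac).zfill(decimals).rstrip("0")
    return f"{whole}.{frac_text} {symbol}" if frac_text else f"{whole} {symbol}"


# Made-up amounts, for illustration only.
print(format_units(2_500_000_000, "SOL"))  # 2.5 SOL
print(format_units(1, "TRX"))              # 0.000001 TRX
```

Integer arithmetic keeps the result exact, whereas a 64-bit float holds only about 16 significant digits and would round 18- or 24-decimal amounts.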

Provided as a free public good by the Pocket Network Foundation.

Tools

  • list_chains
  • get_chain_info
  • evm_call
  • evm_get_balance
  • evm_get_block
  • evm_get_transaction
  • evm_get_receipt
  • evm_get_logs
  • evm_estimate_gas
  • evm_get_token_info
  • evm_call_contract
  • solana_get_balance
  • solana_get_account
  • solana_get_block
  • solana_get_transaction
  • solana_get_signatures
  • cosmos_get_balance
  • cosmos_get_staking
  • cosmos_get_validators
  • cosmos_get_transaction
  • cosmos_get_governance
  • cosmos_get_block
  • sui_get_balance
  • sui_get_object
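
Read-only contract lookups are commonly made with the standard eth_call method. The following is a minimal sketch of encoding an ERC-20 balanceOf(address) call and decoding its reply. The helper names and addresses are hypothetical.

```python
# First 4 bytes of keccak256("balanceOf(address)").
BALANCE_OF_SELECTOR = "0x70a08231"


def encode_balance_of(owner: str) -> str:
    """Hypothetical helper: selector followed by the address padded to 32 bytes."""
    if not owner.startswith("0x") or len(owner) != 42:
        raise ValueError("expected a 0x-prefixed 20-byte address")
    return BALANCE_OF_SELECTOR + owner[2:].lower().rjust(64, "0")


def build_eth_call(token: str, owner: str) -> dict:
    """Hypothetical helper: JSON-RPC eth_call payload against the latest block."""
    return {
        "jsonrpc": "2.0",
        "id": 1,
        "method": "eth_call",
        "params": [{"to": token, "data": encode_balance_of(owner)}, "latest"],
    }


def decode_uint256(result: str) -> int:
    """Hypothetical helper: read a single 32-byte big-endian return value."""
    return int(result, 16)


# Hypothetical placeholder addresses and made-up return value.
payload = build_eth_call(token="0x" + "aa" * 20, owner="0x" + "11" * 20)
print(decode_uint256("0x" + "00" * 31 + "ff"))  # 255
```

eth_call runs the contract code without creating a transaction, so no signature or wallet is needed.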

Only use plugins from developers you trust. Anthropic does not control which tools developers make available and cannot verify that they will work as intended or that they won’t change.
