Blockworks

Crypto research and market data from Blockworks: search research, news and governance documents; query asset, protocol and market datasets; read Blockworks' monitoring coverage of industry developments; and read your watchlists.

What’s included

  • Blockworks: Connects to mcp.blockworks.com

  • crypto-research: Answer crypto questions with Blockworks data. Use when the user asks about a crypto asset, protocol, exchange, fund, token unlock, governance proposal, market metric such as price, TVL, fees, revenue,…

  • /research: Research a crypto asset, protocol or topic with Blockworks data and write a cited brief.

  • crypto-analyst: Crypto research analyst that answers multi-part questions about assets, protocols and markets with Blockworks documents and datasets. Use for comparisons, deep dives and questions that need both numbe…

Vercel

Auto-connect

Analyze, debug, and manage projects and deployments

PubMed

Search biomedical literature from PubMed

Firecrawl

Search and extract web data

Context7

Up-to-date docs for LLMs and AI code editors

Small Business

Pre-built workflows to help you run and grow your small business. Supports most of the tools you already use. You approve every step that touches money or customers. Install it, then ask Claude to help you get onboarded.

Stripe

Payment processing and financial infrastructure tools
