Bloodwork

Your blood test results in Claude: every value checked against your lab's own range, how each one has moved over time, and reference information for any marker.

What’s included

  • Bloodwork: Connects to mcp.bloodwork.md

  • bloodwork-own-results: Read the person's own blood test results in Bloodwork: their reports, one marker over time, and what the lab flagged high or low. Use when the person asks about their own blood tests: what was out of…
  • bloodwork-reference: Look up blood tests in the Bloodwork reference: what a marker measures, its published reference ranges, the tests in a panel, and the tests followed for a condition. Use when the person asks what a blo…
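
Two of the ideas above, checking a value against the lab's own range and following one marker over time, can be sketched in a few lines. This is a minimal illustration, not Bloodwork's code or API. The names Result, flag, and history, the record fields, the inclusive range bounds, and the sample values are all hypothetical. The sketch also recomputes the high or low flag from the range instead of reading the flag the lab reported.

```python
from dataclasses import dataclass
from datetime import date
from typing import Optional


# Hypothetical record shape; not Bloodwork's actual data model.
@dataclass(frozen=True)
class Result:
    marker: str
    taken: date
    value: float
    low: Optional[float]   # lower bound on this report, None if absent
    high: Optional[float]  # upper bound on this report, None if absent


def flag(result: Result) -> str:
    """Compare a value with the range from its own report."""
    # Assumption: a value equal to a bound counts as in range.
    if result.low is not None and result.value < result.low:
        return "low"
    if result.high is not None and result.value > result.high:
        return "high"
    return "in range"


def history(results: list, marker: str) -> list:
    """Return (date, value, change from previous, flag), oldest first."""
    # Assumption: every result for a marker uses the same unit.
    rows = sorted(
        (r for r in results if r.marker == marker), key=lambda r: r.taken
    )
    out = []
    previous = None
    for r in rows:
        change = None if previous is None else r.value - previous.value
        out.append((r.taken, r.value, change, flag(r)))
        previous = r
    return out


# Placeholder values for illustration only; not real medical data.
sample = [
    Result("marker_a", date(2024, 6, 1), 12, 4, 10),
    Result("marker_a", date(2024, 1, 1), 9, 4, 10),
    Result("marker_a", date(2024, 9, 1), 12, 5, 13),  # a different range
    Result("marker_b", date(2024, 1, 1), 1, 2, None),
]

for row in history(sample, "marker_a"):
    print(row)
```

Storing the range on each result, rather than once per marker, lets the same value be high on one report and in range on another when the reported ranges differ.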

Other plugins

PubMed

Search biomedical literature from PubMed

Strava

Analyze, summarize, and explore your Strava data

Function Health

Lab test insights, health answers, and nutrition plans

HealthEx

Connect your health records for personalized insights

Health Data Avatar (HDA)

Your complete health history structured for Claude

Alma

Your nutrition data, inside every Claude conversation
