Bloomberg Law

Legal intelligence powered by Bloomberg AI

Connect Claude to the Bloomberg Law MCP server for access to a market-leading collection of federal and state court dockets. Search across cases, parties, courts, judges, filings, and keywords. Retrieve docket details and filing information, monitor matters with alerts and tracks, and surface litigation insights. It is built for legal teams that need reliable docket research, case monitoring, and workflow integration powered by Bloomberg Law.

Tools

  • BLAW__docket_download_entry
  • BLAW__docket_execute_alert_creation
  • BLAW__docket_execute_filing_request
  • BLAW__docket_execute_track_creation
  • BLAW__docket_execute_update_dockets
  • BLAW__docket_get_docket_cost
  • BLAW__docket_get_entries
  • BLAW__docket_get_filing
  • BLAW__docket_get_metadata
  • BLAW__docket_get_outcome_prediction
  • BLAW__docket_get_pleading_cost
  • BLAW__docket_preview_alert_creation
  • BLAW__docket_preview_filing_request
  • BLAW__docket_preview_track_creation
  • BLAW__docket_preview_update_dockets
  • BLAW__docket_search
  • BLAW__docket_visualize_search_results

Only use plugins from developers you trust. Anthropic does not control which tools developers make available and cannot verify that they will work as intended or that they won’t change.

Google Drive

Search, read, and upload files instantly

Microsoft 365

Access SharePoint, OneDrive, Outlook, and Teams directly in Claude

Slack

Auto-connect

Send messages, create canvases, and fetch Slack data

Notion

Auto-connect

Connect your Notion workspace to search, update, and power workflows across tools

Atlassian

Auto-connect

Search, read, and update Jira, Confluence, Bitbucket, Loom, and other Atlassian apps with your existing Atlassian permissions

Vercel

Auto-connect

Analyze, debug, and manage projects and deployments
