BlueConic

Connect Claude to your BlueConic customer data platform (CDP) and explore tenant data through dynamically generated Model Context Protocol (MCP) tools.

BlueConic MCP runs locally, loads your tenant's OpenAPI specification at startup, and exposes BlueConic's read-only GET endpoints as MCP tools. The same codebase also works with Cursor, VS Code, and other stdio-based MCP clients.
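
The tool-generation step can be sketched as follows: walk an OpenAPI 3 document, keep only the GET operations, and turn each one into a tool definition with the name, description, and inputSchema fields that MCP uses. This is a minimal sketch, not BlueConic MCP's actual code. The function name, the fallback naming rule, and the sample paths are all hypothetical, and it assumes any $ref entries in the specification are already resolved.

```python
import re


def get_operations_to_tools(spec):
    """Hypothetical helper: build one MCP-style tool per GET operation."""
    tools = []
    for path, item in spec.get("paths", {}).items():
        op = item.get("get")
        if op is None:
            continue  # No GET on this path; other methods are never read.

        # Operation-level parameters override path-level ones that share
        # the same name and location. Assumes $ref is already resolved.
        params = {}
        for p in item.get("parameters", []) + op.get("parameters", []):
            params[(p["name"], p["in"])] = p

        properties, required = {}, []
        for p in params.values():
            if p["in"] not in ("path", "query"):
                continue  # Assumption: headers and cookies are not tool inputs.
            properties[p["name"]] = p.get("schema", {"type": "string"})
            if p.get("required"):
                required.append(p["name"])

        # Assumed naming rule: use operationId, else derive a name from the path.
        slug = re.sub(r"[^A-Za-z0-9]+", "_", path).strip("_")
        tools.append({
            "name": op.get("operationId") or "get_" + slug,
            "description": op.get("summary", "GET " + path),
            "inputSchema": {
                "type": "object",
                "properties": properties,
                "required": required,
            },
        })
    return tools


# Hypothetical specification; these are not real BlueConic endpoints.
sample_spec = {
    "paths": {
        "/items": {
            "get": {
                "operationId": "listItems",
                "summary": "List items",
                "parameters": [
                    {"name": "count", "in": "query", "schema": {"type": "integer"}}
                ],
            },
            "post": {"operationId": "createItem"},
        },
        "/items/{itemId}": {
            "parameters": [
                {"name": "itemId", "in": "path", "required": True,
                 "schema": {"type": "string"}}
            ],
            "get": {},
            "delete": {"operationId": "deleteItem"},
        },
    }
}

tools = get_operations_to_tools(sample_spec)
print([t["name"] for t in tools])  # ['listItems', 'get_items_itemId']
```

In this sketch the POST and DELETE operations never become tools, so a client has no tool with which to request a write.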

Other plugins

Google Drive

Search, read, and upload files instantly

By Google

Gmail

Draft replies, summarize threads, and search your inbox

By Google

Google Calendar

Manage your schedule and coordinate meetings effortlessly

By Google

Microsoft 365

Access SharePoint, OneDrive, Outlook, and Teams directly in Claude

By Anthropic

Canva

Auto-connect

Search, create, autofill, and export Canva designs

By Canva

Slack

Auto-connect

Send messages, create canvases, and fetch Slack data

By Slack
