Bluefish

Agentic Marketing for the Fortune 500

Ground every AI marketing decision in Bluefish data, directly in Claude. See why your brand's visibility, favorability and accuracy moved, which sources drove the change and where competitors are gaining. Then use that signal to build content briefs, campaign recommendations and executive reports, benchmarked by channel, product line or audience.

Tools

  • ai_citations
  • ai_sources
  • brand_positioning_scores
  • brand_safety_scores
  • explain_concepts
  • get_brand_account_config
  • list_accounts
  • list_job_dates
  • search_concepts
  • search_responses

Only use plugins from developers you trust. Anthropic does not control which tools developers make available and cannot verify that they will work as intended or that they won’t change.

Other plugins

HubSpot

Auto-connect

CRM context for every answer, insight, and action

Metricool Social Media Management

Schedule posts, analyze, and manage social media with AI

Windsor.ai

Report on Instagram, Meta Ads, Google Ads, Google Analytics, Google Search Console, Google Business Profile, YouTube, TikTok, LinkedIn & 350+ sources, and manage ads and posts.

Windsor.ai for Social Media

Analyze and post organic social content across Instagram, Facebook, TikTok, YouTube, LinkedIn, Threads and Google Business Profile. Reply to comments and reviews, and update videos and listings.

Jotform

Create forms, surveys and quizzes, and analyze submissions

Tally

Create beautiful forms
