Bluesky Posts Skills by Automations.app

Independent writing skills developed by Automations.app for use with Bluesky. Not affiliated with, sponsored by, or endorsed by Bluesky. Fifteen instruction-only workflows for drafting, accessibility, threads, editorial planning, public evidence and review; no live integration or posting.

  • Developer tier: Verified (verified plugins come from developers whose identity Anthropic has verified)
  • Made by: Automations.app
  • Categories: Marketing, Websites

What’s included

  • bluesky-accessible-media: Create human-readable media descriptions, alt text and visual-copy QA for organic Bluesky posts.
  • bluesky-account-identity-brief: Pin the correct Bluesky handle, DID, account identity, audience and brand voice before drafting or reporting.
  • bluesky-content-repurpose-calendar: Plan a balanced Bluesky editorial calendar from existing approved assets without scheduling or publishing.
  • bluesky-conversation-boundary-review: Review proposed reply, thread and quote-post audience boundaries before a human publishes; distinguish current observed controls from preferences.
  • bluesky-disclosure-and-claims-review: Review organic post drafts for commercial relationships, evidence-backed claims, privacy and editorial transparency before a human publishes.
  • bluesky-editorial-experiment: Design a small human-reviewed Bluesky content experiment with defensible comparison, decision rules and integrity checks.

Other plugins

Shopify

Build, manage, and analyze your Shopify store

HubSpot

Auto-connect

CRM context for every answer, insight, and action

Firecrawl

Search and extract web data

Metricool Social Media Management

Schedule posts, analyze, and manage social media with AI

Windsor.ai

Instagram, Meta Ads, Google Ads, Google Analytics, Google Search Console, Google Business Profile, YouTube, TikTok, LinkedIn & 350+ sources. Report on them and manage ads and posts.

Playwright

Browser automation and end-to-end testing MCP server by Microsoft. Enables Claude to interact with web pages, take screenshots, fill forms, click elements, and perform automated browser testing workflows.
