Board Game Design

Make a board or card game about your family, your friends or an idea. You get the rules, board and cards, tested in 2,000 simulated games and ready to print.

What’s included

board-game-design (Skill)

Use when someone wants to make, create or design a game to play together: a board game, card game or party game for family, friends, a couple, a club or a present. Also when they ask for a game idea,…

Other plugins

Adobe

Design, combine, and edit with Adobe pro tools

Small Business

Pre-built small business workflows to help you run and grow your business. Supports most of the tools you already use. You approve every step that touches money or customers. Install it, then ask Claude to help you get onboarded.

Miro

Access and create new content on Miro boards

Google Drive

Search, read, and upload files instantly

Microsoft 365

Access SharePoint, OneDrive, Outlook, and Teams directly in Claude

Canva (Auto-connect)

Search, create, autofill, and export Canva designs
