BoldTrail

Take action with BoldTrail

The BoldTrail plugin connects Claude to your BoldTrail account so you can work your database in plain language.

What you can do:

- Find contacts by name, status, tag or owning agent, and open a contact's full profile and timeline

- Add new contacts, update contact details and add notes

- See who is showing buying or selling intent: hot leads, new registrations, property views, questions, and showing or valuation requests

- Create and complete tasks, and book appointments with contacts

- Send a text or an email to a contact, or start a phone call (BoldTrail connects the call or returns the number, based on your call settings)

- Find Smart Campaigns and assign one to a contact

- Review a contact's property search alerts, turn them on or off, change or delete them, or get a link to set one up in BoldTrail

- Work with ponds (shared lead pools), offices and office members

- Get a short, prioritized to-do list for your day

Who it is for: real estate agents, team leads and brokers who use BoldTrail. You sign in with your BoldTrail account, and the plugin recognizes only the contacts, offices and records associated with that account and your role. Every action is performed as you, the signed-in user.

Limitations: texts and emails are sent immediately once you review and approve them; scheduling them for later is not currently supported. Deleting contacts, bulk messaging, property listing search and BoldTrail account settings are not available. A BoldTrail account is required.

Tools

  • addNoteToContact
  • assignCampaignToContact
  • bridgeCallToContact
  • coach
  • completeTask
  • createContact
  • createPond
  • createSearchAlert
  • createTask
  • deleteSearchAlert
  • getAppointments
  • getContactActivityStream
  • getContacts
  • getFullContactDetailsById
  • getNonPondContacts
  • getOfficeMembers
  • getPondContacts
  • getSearchAlerts
  • getTasks
  • goToSearchAlertsPage
  • listCampaigns
  • listOffices
  • listPonds
  • sendEmailToContact

Only use plugins from developers you trust. Anthropic does not control which tools developers make available and cannot verify that they will work as intended or that they won’t change.
