BoldTrail BackOffice

Simplify real estate transactions and automate back-office tasks with BoldTrail BackOffice, built for faster, smarter workflows.

Use the connected BoldTrail BackOffice integration to track real estate transactions, send documents for e-signature, and keep checklists and commissions moving.

Tools

  • add_transaction_checklist
  • add_transaction_checklists
  • add_transaction_comment
  • add_transaction_task_comment
  • apply_buyer_offer_checklist_template
  • apply_commission_plan
  • approve_review_document
  • approve_task_exemption
  • assign_commission_plan_to_user
  • assign_document_to_transaction_task
  • complete_buyer_offer_task
  • complete_transaction_task
  • convert_document_to_signature_package
  • create_buyer_offer
  • create_contact
  • create_incoming_transaction
  • create_signature_package
  • create_transaction
  • create_transaction_checklist_task
  • create_user
  • delete_buyer_offer
  • delete_contact
  • delete_transaction
  • delete_transaction_checklist

Only use plugins from developers you trust. Anthropic does not control which tools developers make available and cannot verify that they will work as intended or that they won’t change.

Other plugins

Wispr Flow

Auto-connect

Your meetings, notes, and tasks from Wispr Flow, now available as native context for Claude.

By Wispr Flow

Notion

Auto-connect

Connect your Notion workspace to search it, update it, and power workflows across tools.

By Notion

Atlassian

Auto-connect

Search, read, and update Jira, Confluence, Bitbucket, Loom, and other Atlassian apps with your existing Atlassian permissions.

By Atlassian

HubSpot

Auto-connect

CRM context for every answer, insight, and action.

By HubSpot

Linear

Auto-connect

Manage issues, projects, and team workflows in Linear.

By Linear (Linear Orbit, Inc.)

Granola

Auto-connect

The AI notepad for meetings, now in Claude. Ask about your notes, transcripts, and meeting context.

By Granola
