Bolna

Manage Bolna voice AI agents and review call history and transcripts from Claude.

Bolna is a voice AI platform for building and running phone-calling agents. This connector lets Claude manage your Bolna agents: list and inspect agent configurations, review call history and full transcripts, view call batches, check your account info and wallet balance, and create, update, or delete agents.

This connector cannot place calls, start batches, purchase phone numbers, or spend balance.

Read tools: list agents, get agent details, list call history, get call details and transcript, list call batches, get account info and wallet balance.

Write tools: create an agent, update an agent's prompts and settings, delete an agent.
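
The read/write split matters if you want a person to approve changes before they happen. Here is a minimal sketch of such a check, assuming the names in the Tools list map to these two groups as their wording suggests. The `may_run` helper and its confirmation rule are hypothetical and are not part of the connector.

```python
# Assumption: grouping inferred from the tool names and descriptions.
READ_TOOLS = frozenset({
    "list_agents", "get_agent", "list_agent_executions",
    "get_execution", "list_batches", "get_user_info",
})
WRITE_TOOLS = frozenset({"create_agent", "update_agent", "delete_agent"})


def may_run(tool: str, user_confirmed: bool = False) -> bool:
    """Hypothetical policy: reads run freely, writes need confirmation."""
    if tool in READ_TOOLS:
        return True
    if tool in WRITE_TOOLS:
        return user_confirmed
    # Any name outside the two known groups is refused.
    return False


print(may_run("get_agent"))           # True
print(may_run("delete_agent"))        # False
print(may_run("delete_agent", True))  # True
```

Refusing unknown names by default means a tool added later stays blocked until someone classifies it.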

Requires a Bolna account; sign in via OAuth.

Tools

  • create_agent
  • delete_agent
  • get_agent
  • get_execution
  • get_user_info
  • list_agent_executions
  • list_agents
  • list_batches
  • update_agent

Only use plugins from developers you trust. Anthropic does not control which tools developers make available and cannot verify that they will work as intended or that they won’t change.

Atlassian

Auto-connect

Search, read and update Jira, Confluence, Bitbucket, Loom and other Atlassian apps with your existing Atlassian permissions.

Linear

Auto-connect

Manage issues, projects, and team workflows in Linear.

ClickUp

Auto-connect

Project management and collaboration for teams and agents.

Small Business

Pre-built workflows to help you run and grow your small business. Supports most of the tools you already use. You approve every step that touches money or customers. Install it, then ask Claude to help you get onboarded.

Wispr Flow

Auto-connect

Your meetings, notes, and tasks from Wispr Flow, now available as native context for Claude.

Gmail

Draft replies, summarize threads, and search your inbox.
