Bolta for Social Media

Plan, write and schedule posts in your voice, keep posting every week with Bolta routines, and run campaigns for launches. By default, nothing goes out until you say yes.

What’s included

  • Bolta: Connects to mcp.bolta.ai

  • bolta: Run social media in Bolta: draft posts in your voice, decide what waits for your yes, post weekly with Bolta routines, run 1-4 week campaigns for a launch or sale, answer comments, set up voice and ac…

  • clearing-house: Read everything waiting for the user's yes in Bolta and return numbered approve, edit or drop advice, checked against their voice, best posts and what is already scheduled. Use when 8 or more posts wa…

  • community-triage: Sort the comments and mentions waiting for the user into reply, leave or hand to a person, ranked by urgency and buying interest. Use when 10 or more reply drafts, comments or mentions wait: it goes f…

Other plugins

Gmail

Draft replies, summarize threads, and search your inbox

Microsoft 365

Access SharePoint, OneDrive, Outlook, and Teams directly in Claude

Slack

Auto-connect

Send messages, create canvases, and fetch Slack data

Notion

Auto-connect

Connect your Notion workspace to search, update, and power workflows across tools

Shopify

Build, manage, and analyze your Shopify store

HubSpot

Auto-connect

CRM context for every answer, insight, and action
