Bolta for Social Media checks

Bolta's checks in plain words: Claude shows what will happen and waits for your yes before it does anything in Bolta that is public, approved, turned down or final. Install it alongside bolta.

What’s included

bolta-checks (Skill): Ask the user before any Bolta action that is public, approved, turned down or final. Use when about to call a Bolta tool that posts, replies, reacts, approves, schedules, turns a post down, deletes, p…
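
The ask-first rule can be sketched as a small gate in front of each tool call. This is a minimal sketch, not Bolta's API or the skill's own implementation: the names Action, run_with_check, ask and execute are hypothetical, and the action names are adapted from the verbs in the skill description, which is cut off, so the set is likely incomplete.

```python
from dataclasses import dataclass
from typing import Callable

# Hypothetical action names, adapted from the (truncated) skill description.
GATED_ACTIONS = {
    "post", "reply", "react", "approve", "schedule", "turn_down", "delete",
}


@dataclass(frozen=True)
class Action:
    """Hypothetical description of a pending tool call."""
    kind: str     # e.g. "post" or "delete"
    preview: str  # plain-language summary of what will happen


def run_with_check(
    action: Action,
    ask: Callable[[str], str],          # hypothetical: prompts the user
    execute: Callable[[Action], None],  # hypothetical: calls the tool
) -> bool:
    """Run the action, asking first if it is gated. Return True if it ran."""
    if action.kind in GATED_ACTIONS:
        # Show what will happen, then wait for the user's answer.
        answer = ask(f"{action.preview}\nProceed? (yes/no) ")
        # Assumption: anything other than an explicit "yes" counts as a no.
        if answer.strip().lower() != "yes":
            return False
    execute(action)
    return True
```

In this sketch an empty or unclear reply stops the action, so a public or final step only runs on an explicit yes, while actions outside the gated set run without a prompt.
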

Gmail

Draft replies, summarize threads, and search your inbox

Microsoft 365

Access SharePoint, OneDrive, Outlook, and Teams directly in Claude

Slack

Auto-connect

Send messages, create canvases, and fetch Slack data

ClickUp

Auto-connect

Project management & collaboration for teams & agents

Small Business

Pre-built small business workflows to help you run and grow your business. Supports most of the tools you already use. You approve every step that touches money or customers. Install it, then ask Claude to help you get onboarded.

Instagram

Answer Instagram DMs and comments from Claude: sign in with Instagram to see your conversations and comments and send the replies you approve, or paste a conversation to get a reply drafted in your voice, a quick read of the lead and a suggested next step.
