Boltz

Predict structures, screen molecules and proteins, and design binders with Boltz from Claude Code.

  • Installs: 197

Other plugins

Frontend Design

Frontend design skill for UI/UX implementation.

Superpowers

Core skills library for Claude Code: test-driven development (TDD), debugging, collaboration patterns, and proven techniques.

Code Review

Automated code review for pull requests, using multiple specialized agents and confidence-based scoring.

Context7

Upstash Context7 MCP server for up-to-date documentation lookup. Connects to Context7's hosted remote MCP server (https://mcp.context7.com/mcp) to pull version-specific documentation and code examples directly from source repositories into your LLM context. No local Node.js or npx is required. Authenticate with Context7 when prompted.
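
A minimal sketch of what a client entry for this hosted server might look like, showing why no local runtime is involved. Only the URL comes from the listing. The mcpServers/type/url layout, the server name "context7", and the helper remote_mcp_config are assumptions for illustration, and the plugin's own configuration may differ.

```python
import json


def remote_mcp_config(name: str, url: str) -> dict:
    """Hypothetical helper: build a config entry for a remote (HTTP) MCP server."""
    # Assumed layout: a top-level "mcpServers" map keyed by server name.
    # The entry holds only a transport type and a URL, with no local command.
    return {"mcpServers": {name: {"type": "http", "url": url}}}


# The name "context7" is an assumption; the URL is the hosted endpoint.
config = remote_mcp_config("context7", "https://mcp.context7.com/mcp")
config_text = json.dumps(config, indent=2)
print(config_text)
```

Because the entry points at a URL rather than a launch command, the client has no local process to start. The sketch stores no credentials, since authentication happens when Context7 prompts for it.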

Code Simplifier

Agent that simplifies and refines code for clarity, consistency, and maintainability while preserving functionality.

Playwright

Microsoft's MCP server for browser automation and end-to-end testing. Lets Claude interact with web pages, take screenshots, fill forms, click elements, and run automated browser tests.