Bondery

A personal relationship manager (PRM) for the people who matter. Brief yourself before a meeting, get to know someone, save a conversation, and know who to reach out to.

What’s included

  • Bondery: Connects to api.usebondery.com

  • catch-up: Brief the user on one person before a meeting, a call, or a catch-up. Reads identity, recent interactions, important dates, relationships, groups, and tags. Read only.
  • get-to-know: Deep research on one person before you meet them, using what Bondery holds. Covers what they do, what you have in common, and who you both know. Read only.
  • onboarding: Introduce Bondery and the skills a person can use. Run after install, and when the user asks what Bondery is or what it can do.
  • reach-out: Show who to contact this week. Lists overdue keep-in-touch contacts and upcoming important-date reminders as two separate lists. Read only.
  • remember: Save a person, a conversation, or a note in Bondery. Searches first so it never creates a duplicate. Replaces important dates as a whole list. Needs Full access.
  • share-person: Email a contact card to one or more people. Previews the fields first and waits for the user to confirm the recipients and fields. Needs Full access.

Notion

Auto-connect

Connect your Notion workspace to search, update, and power workflows across tools

Shopify

Build, manage, and analyze your Shopify store

HubSpot

Auto-connect

CRM context for every answer, insight, and action

Granola

Auto-connect

The AI notepad for meetings, now in Claude. Ask about your notes, transcripts, and meeting context.

Zoom for Claude

Auto-connect

Search, recap, and act on your Zoom meetings

monday.com

Auto-connect

monday.com project management & CRM for projects, tasks, portfolios, boards, workflows, milestones, dependencies, forms, dashboards, cross-project portfolio status, and critical paths.
