Bonsai

CRM, proposals, contracts, time tracking, and invoices for freelancers and consultants

Bonsai is an all-in-one CRM and business tool for freelancers, solopreneurs, and consultants. It keeps your clients, proposals, projects, time, and invoices in one place, so you don't need a separate app for each.

Connect Bonsai to Claude and run your client work, from first lead to final invoice, just by asking. Less admin, more time for paid work.

Key features:

- CRM: Add contacts and companies, keep notes, and see each client's emails, meetings, documents, and invoices. Everything about a client is in one place, so you don't have to dig through your inbox.

Try: "Add Alex Rivera at Acme as a contact."

- Deals: Track leads, set deal values, and move deals through your pipeline stages. You always know what work is coming and which leads need a follow-up.

Try: "Add a $12,000 deal for Acme."

- Proposals and contracts: Draft proposals, contracts, and quotes from your templates, with pricing and taxes included. You get a client-ready document in minutes, then review and send it from Bonsai.

Try: "Draft a web design proposal for Acme."

- Projects: Create projects, set budgets in money or hours, and manage tasks and due dates. Work stays on schedule, and you can see a budget running low before it runs out.

Try: "Start a $5,000 website project for Acme."

- Time tracking: Log hours to a project or task and see what's still unbilled. Every billable hour you log is on record, so none goes unpaid.

Try: "Log 2 hours on the Acme project."

- Invoices: Create one-off, recurring, or subscription invoices, add line items, and bill your tracked time. Invoices are ready as soon as the work is done.

Try: "Invoice Acme for 10 hours at $150."
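
To show how the last two features fit together, here is a minimal sketch of turning unbilled time into an invoice amount. It is not Bonsai's code or API: TimeEntry, its fields, bill_unbilled_time, and the sample entries are all hypothetical, and it assumes a single hourly rate with no taxes.

```python
from dataclasses import dataclass
from decimal import Decimal


# Hypothetical record for illustration only; not Bonsai's data model.
@dataclass
class TimeEntry:
    project: str
    hours: Decimal
    billed: bool = False


def bill_unbilled_time(entries, project, rate):
    """Hypothetical helper: total a project's unbilled hours and price them.

    Assumes one hourly rate and no taxes.
    """
    unbilled = [e for e in entries if e.project == project and not e.billed]
    hours = sum((e.hours for e in unbilled), Decimal("0"))
    # Mark the entries as billed so a later invoice does not count them again.
    for entry in unbilled:
        entry.billed = True
    return hours, hours * rate


# Made-up sample entries: 2 + 8 unbilled hours, plus 3 hours already invoiced.
entries = [
    TimeEntry("Acme", Decimal("2")),
    TimeEntry("Acme", Decimal("8")),
    TimeEntry("Acme", Decimal("3"), billed=True),
]
hours, amount = bill_unbilled_time(entries, "Acme", Decimal("150"))
print(hours, amount)  # prints: 10 1500
```

The result matches the sample request: 10 hours at $150 comes to $1,500. Decimal is used instead of float so that money amounts avoid binary rounding errors.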

Tools

  • create_comment
  • create_company
  • create_contact
  • create_deal
  • create_doc
  • create_invoice
  • create_invoice_item
  • create_note
  • create_note_link
  • create_project
  • create_project_budget
  • create_task
  • create_time_entry
  • destroy_invoice
  • destroy_invoice_item
  • destroy_note
  • destroy_note_link
  • destroy_project_budget
  • destroy_task
  • get_company
  • get_doc
  • get_note
  • get_task
  • list_board_groups

Only use plugins from developers you trust. Anthropic does not control which tools developers make available and cannot verify that they will work as intended or that they won’t change.
