Bonusly
Anthropic verified
Bonusly recognition, rewards, and reporting tools for Claude Code.
Other plugins
Frontend Design
Anthropic verified
Frontend design skill for UI/UX implementation.
Superpowers
Anthropic verified
Core skills library for Claude Code: test-driven development (TDD), debugging, collaboration patterns, and proven techniques.
Code Review
Anthropic verified
Automated code review for pull requests using multiple specialized agents with confidence-based scoring.
Context7
Anthropic verified
Upstash Context7 MCP server for up-to-date documentation lookup. Connects to Context7's hosted remote MCP server (https://mcp.context7.com/mcp) to pull version-specific documentation and code examples directly from source repositories into your LLM context. No local Node.js or npx is required. Authenticate with Context7 when prompted.
Code Simplifier
Anthropic verified
Agent that simplifies and refines code for clarity, consistency, and maintainability while preserving functionality.
Playwright
Anthropic verified
Browser automation and end-to-end testing MCP server by Microsoft. Enables Claude to interact with web pages, take screenshots, fill forms, click elements, and perform automated browser testing workflows.
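
The Context7 entry above needs no local Node.js or npx because the server is hosted remotely, so a client only has to know its URL. Here is a minimal sketch of what such an entry could look like. Only the URL comes from the listing; the "mcpServers", "type", and "url" keys, the "http" transport value, the server name "context7", and the helper remote_mcp_entry are assumptions, and the plugin's own configuration may differ.

```python
import json


def remote_mcp_entry(name: str, url: str) -> dict:
    """Hypothetical helper: describe a hosted MCP server by its URL alone."""
    # Assumption: the client reads an "mcpServers" map whose remote entries
    # use "type" and "url" keys. No local launch command is included.
    return {"mcpServers": {name: {"type": "http", "url": url}}}


# The URL is from the listing; the name "context7" is an assumed label.
config = remote_mcp_entry("context7", "https://mcp.context7.com/mcp")

# Serialize the entry as JSON for a client configuration file.
print(json.dumps(config, indent=2))
```

The sketch stores no credentials, since the listing says to authenticate with Context7 when prompted.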