Booking.com

Find hotels, homes and more

Get your trip started with Booking.com directly in Claude. Search, compare, and find your next stay. Whether it's a pet-friendly beach house in Miami or a sleek 5-star hotel near the Eiffel Tower, just ask. Filter by what matters most to you, like price, ratings, and facilities. Finding what you're looking for has never been easier. Your ideal stay is just a prompt away.

Tools

  • accommodations_search

Only use plugins from developers you trust. Anthropic does not control which tools developers make available and cannot verify that they will work as intended or that they won’t change.