Borders
Anthropic verified
Current border and airport wait times, the typical weekly pattern, when to leave, and which crossing to take.
- Made by system operator
Other plugins
Frontend Design
Anthropic verified
Frontend design skill for UI/UX implementation
Superpowers
Anthropic verified
Core skills library for Claude Code: TDD, debugging, collaboration patterns, and proven techniques
Code Review
Anthropic verified
Automated code review for pull requests using multiple specialized agents with confidence-based scoring
Context7
Anthropic verified
Upstash Context7 MCP server for up-to-date documentation lookup. Connects to Context7's hosted remote MCP server (https://mcp.context7.com/mcp) to pull version-specific documentation and code examples directly from source repositories into your LLM context. No local Node.js or npx is required. Authenticate with Context7 when prompted.
Code Simplifier
Anthropic verified
Agent that simplifies and refines code for clarity, consistency, and maintainability while preserving functionality
Playwright
Anthropic verified
Browser automation and end-to-end testing MCP server by Microsoft. Enables Claude to interact with web pages, take screenshots, fill forms, click elements, and perform automated browser testing workflows.
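
The Context7 entry above relies on a hosted MCP server rather than a local process. The snippet below is a minimal sketch of what a client config entry for such a server might look like, not the plugin's actual configuration. Only the URL comes from the listing. The key names ("mcpServers", "type", "url"), the transport value "http", the server name "context7", and the helper remote_server_config are assumptions for illustration and may differ in your client.

```python
import json

# URL taken from the Context7 listing.
CONTEXT7_URL = "https://mcp.context7.com/mcp"


def remote_server_config(name: str, url: str) -> dict:
    """Hypothetical helper: build a config entry for one remote MCP server."""
    # Assumption: the key names and the "http" transport value are illustrative.
    # The entry holds only a URL, with no local command to launch.
    return {"mcpServers": {name: {"type": "http", "url": url}}}


# Assumption: "context7" is an arbitrary label chosen for the server.
config = remote_server_config("context7", CONTEXT7_URL)
print(json.dumps(config, indent=2))
```

The sketch stores no credentials, since the listing says to authenticate with Context7 when prompted.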