Bota

Search, read and play back your Bota recordings and transcripts in Claude

Bota connects Claude to the recordings from your Bota device: meetings, calls and conversations away from your desk. Ask Claude what was decided, who said what, or what came out of last week’s meetings. It searches your whole recording history by meaning, not just exact words, then answers and points to the recording the answer came from.
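
Searching by meaning is often done by turning text into vectors and comparing them with cosine similarity. This page doesn’t say how Bota does it, so here is only a minimal sketch of the general idea. The concept table stands in for a real embedding model, and every name and sample recording in it is hypothetical.

```python
import math
import re
from dataclasses import dataclass

# Assumption: a hand-written word-to-concept table stands in for an embedding model.
CONCEPTS = {
    "decided": 0, "agreed": 0, "settled": 0,
    "budget": 1, "spending": 1, "cost": 1,
    "launch": 2, "release": 2, "ship": 2,
}


@dataclass(frozen=True)
class Segment:
    """Hypothetical piece of a transcript, tagged with its source recording."""
    recording: str
    text: str


def embed(text: str) -> list[float]:
    """Count how often each concept appears in the text."""
    vec = [0.0, 0.0, 0.0]
    for word in re.findall(r"[a-z]+", text.lower()):
        if word in CONCEPTS:
            vec[CONCEPTS[word]] += 1.0
    return vec


def cosine(a: list[float], b: list[float]) -> float:
    """Cosine similarity, or 0.0 when either vector is all zeros."""
    norm = math.hypot(*a) * math.hypot(*b)
    return sum(x * y for x, y in zip(a, b)) / norm if norm else 0.0


def best_match(question: str, segments: list[Segment]) -> Segment:
    """Return the segment whose concepts are closest to the question's."""
    query = embed(question)
    return max(segments, key=lambda s: cosine(query, embed(s.text)))


# Hypothetical sample data.
segments = [
    Segment("Monday standup", "We will ship on Friday."),
    Segment("Finance call", "We agreed to cap spending."),
]
hit = best_match("What was decided about the budget?", segments)
print(hit.recording)  # prints "Finance call"
```

The question and the matching line share no words, yet they match because “decided” and “agreed”, and “budget” and “spending”, map to the same concepts. Keeping the recording name on each segment is what lets an answer point back to its source.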

Results appear in an interactive Bota card. Press Play to hear the exact moment that matched your question, or open the full transcript with speakers and timestamps and tap any line to play from there.
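
One simple way to make “tap a line to play from there” work is to store a start time with every transcript line. This is a rough sketch under that assumption, not Bota’s actual data format; the field names, helpers and sample lines are all hypothetical.

```python
from dataclasses import dataclass


@dataclass(frozen=True)
class TranscriptLine:
    """Hypothetical transcript entry; start is seconds from the beginning of the audio."""
    start: float
    speaker: str
    text: str


def render(line: TranscriptLine) -> str:
    """Format a line as [mm:ss] speaker: text."""
    minutes, seconds = divmod(int(line.start), 60)
    return f"[{minutes:02d}:{seconds:02d}] {line.speaker}: {line.text}"


def seek_offset(transcript: list[TranscriptLine], tapped: int) -> float:
    """Return the position, in seconds, where playback should begin."""
    return transcript[tapped].start


# Hypothetical sample data.
transcript = [
    TranscriptLine(0.0, "Ana", "Let's start with the budget."),
    TranscriptLine(83.5, "Ben", "I can send the numbers tomorrow."),
]
print(render(transcript[1]))       # prints "[01:23] Ben: I can send the numbers tomorrow."
print(seek_offset(transcript, 1))  # prints 83.5
```

The same start time would serve both cases: the line you tap and the line that matched your question.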

Bota is read-only. Claude can search, read and play your recordings, but can’t change, share or delete them. Claude reads recordings only when you ask about them.

Tools

  • fetch
  • list_recordings
  • search
  • get_recording_media
  • get_recording_audio
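
One way to picture read-only access is as an allowlist: only the five tools listed above can be called, and anything else is refused. The tool names come from this page; the check itself and the delete_recording name are hypothetical, and this sketch doesn’t show how Bota or Claude actually enforce the restriction.

```python
# Tool names as listed on this page.
READ_ONLY_TOOLS = frozenset({
    "fetch",
    "list_recordings",
    "search",
    "get_recording_media",
    "get_recording_audio",
})


def is_allowed(tool_name: str) -> bool:
    """Hypothetical check: permit only tools on the allowlist."""
    return tool_name in READ_ONLY_TOOLS


print(is_allowed("search"))            # prints True
print(is_allowed("delete_recording"))  # hypothetical write tool; prints False
```

An allowlist refuses unknown names by default, so a tool added later would stay blocked until someone reviews it.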

Only use plugins from developers you trust. Anthropic does not control which tools developers make available and cannot verify that they will work as intended or that they won’t change.
