Botify

Your work is moving into AI tools. Your Botify data should move with it. Botify MCP connects the AI assistants you already use (ChatGPT, Claude, and your own) straight to Botify, so anyone on your team can get answers and complete tasks without opening the platform.

What’s included

  • botify-mcp: Call Botify MCP tools correctly, and fan a tool out with batch_run so lists of URLs or rows never enter the conversation. Use whenever the user is on the Botify MCP, asks to run a tool on many URLs, p…
  • botify-tables-sql: Query Botify's data warehouse (crawl, logs, Search Console, AI visibility) through the Botify MCP tables_* tools using BigQuery Standard SQL, and turn the results into SEO and GEO (Generative Engine O…
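
The fan-out idea in the botify-mcp entry can be sketched in a few lines. This is a minimal illustration of the general pattern, not Botify's batch_run API: it assumes the inputs and outputs sit in a store outside the conversation and that only a short summary comes back. The names STORE, fan_out, and url_depth, the summary fields, and the example URLs are all hypothetical.

```python
from concurrent.futures import ThreadPoolExecutor
from urllib.parse import urlparse

# Hypothetical store: full lists live here, outside the conversation.
STORE = {}


def fan_out(tool, input_id, output_id, workers=4):
    """Hypothetical helper (not batch_run): apply `tool` to each stored item."""

    def safe_call(item):
        # Record errors per item so one bad input does not stop the batch.
        try:
            return {"input": item, "result": tool(item), "error": None}
        except Exception as exc:
            return {"input": item, "result": None, "error": str(exc)}

    # pool.map runs the calls concurrently and keeps results in input order.
    with ThreadPoolExecutor(max_workers=workers) as pool:
        rows = list(pool.map(safe_call, STORE[input_id]))

    STORE[output_id] = rows
    failed = sum(row["error"] is not None for row in rows)
    # Return only a handle and counts, never the rows themselves.
    return {"output_id": output_id, "succeeded": len(rows) - failed, "failed": failed}


def url_depth(url):
    """Hypothetical per-URL tool: count non-empty path segments."""
    parts = urlparse(url)
    if not parts.scheme:
        raise ValueError(f"not an absolute URL: {url}")
    return len([segment for segment in parts.path.split("/") if segment])


STORE["urls"] = ["https://example.com/", "https://example.com/a/b", "not-a-url"]
summary = fan_out(url_depth, "urls", "depths")
print(summary)  # {'output_id': 'depths', 'succeeded': 2, 'failed': 1}
```

In this sketch the summary has the same three fields for 3 URLs or 30,000, which is what keeps the row data out of the conversation.
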

Vercel

Auto-connect

Analyze, debug, and manage projects and deployments

Supabase

Auto-connect

Manage databases, authentication, and storage

Shopify

Build, manage, and analyze your Shopify store

HubSpot

Auto-connect

CRM context for every answer, insight, and action

Firecrawl

Search and extract web data

Metricool Social Media Management

Schedule posts, analyze, and manage social media with AI