Botify MCP

AI search visibility, from insight to action

Botify brings your GEO (generative engine optimization) and SEO (search engine optimization) data into Claude. Use AI Visibility to see how ChatGPT, Gemini, Perplexity, and Google AI Mode cite your brand. Use your crawler, log file, and Google Search Console data to check which pages AI bots reach, and get ready for shopping agents like Meta Muse, Grok Bot, ChatGPT Dots, and Claude Duet. Then act on what you find: draft page optimizations in Claude, deploy them from Botify, and automate recurring work with AI workflows.
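
To picture what checking AI bot reach against crawl and log data can involve, here is a minimal standalone sketch, not Botify's implementation. It assumes access logs in the Apache/Nginx combined format and matches an illustrative, incomplete list of user-agent tokens. The function names, paths, and sample log lines are hypothetical.

```python
import re
from collections import Counter

# Assumption: an illustrative, incomplete list of AI crawler user-agent tokens.
AI_BOTS = ("GPTBot", "ChatGPT-User", "PerplexityBot", "ClaudeBot")

# Assumption: combined log format (request, status, size, referer, user agent).
LOG_RE = re.compile(
    r'"[A-Z]+ (?P<path>\S+) [^"]*" (?P<status>\d{3}) \S+ "[^"]*" "(?P<ua>[^"]*)"'
)


def ai_bot_hits(lines):
    """Hypothetical helper: count HTTP 200 responses per (bot, path) pair."""
    hits = Counter()
    for line in lines:
        match = LOG_RE.search(line)
        if match is None or match["status"] != "200":
            continue  # skip unparseable lines and non-200 responses
        for bot in AI_BOTS:
            if bot in match["ua"]:
                hits[(bot, match["path"])] += 1
                break
    return hits


def unreached_pages(crawled_paths, hits):
    """Hypothetical helper: crawled paths with no successful AI bot fetch."""
    reached = {path for _, path in hits}
    return sorted(set(crawled_paths) - reached)


# Made-up sample input, for illustration only.
sample_log = [
    '203.0.113.5 - - [01/Jan/2025:10:00:00 +0000] "GET /pricing HTTP/1.1" '
    '200 512 "-" "Mozilla/5.0 (compatible; GPTBot/1.0)"',
    '203.0.113.6 - - [01/Jan/2025:10:01:00 +0000] "GET /blog HTTP/1.1" '
    '404 128 "-" "Mozilla/5.0 (compatible; PerplexityBot/1.0)"',
]
hits = ai_bot_hits(sample_log)
missing = unreached_pages(["/pricing", "/blog", "/docs"], hits)
print(missing)  # ['/blog', '/docs']
```

User-agent strings can be spoofed, so a real check would likely also verify the requesting IP address.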

Tools

  • action_board
  • agentic_catalog_sources
  • ai_gateway
  • ai_visibility_campaigns_list
  • batch_cancel
  • batch_run
  • batch_sample
  • batch_status
  • botify_config
  • calculator
  • get_credit_usage
  • google_ads_keyword_suggestions
  • google_ai_mode
  • google_knowledge_graph
  • google_people_also_ask
  • google_serp
  • google_trends
  • google_url_inspection
  • html_code_executor
  • html_fetch
  • html_grep
  • html_pageworkers_preview
  • html_structured_data
  • knowledge
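
Claude calls these tools for you, but as a rough sketch of what travels over the wire, MCP clients send JSON-RPC 2.0 messages using the `tools/list` and `tools/call` methods. The helper name below is hypothetical, and the tool name and arguments in the call are placeholders, since this listing does not document tool parameters. Transport, authentication, and session setup are left out.

```python
import json


def mcp_request(request_id, method, params=None):
    """Hypothetical helper: serialize one JSON-RPC 2.0 request."""
    message = {"jsonrpc": "2.0", "id": request_id, "method": method}
    if params is not None:
        message["params"] = params
    return json.dumps(message)


# Ask the server which tools it exposes and what input schema each one expects.
list_msg = mcp_request(1, "tools/list")

# Placeholder tool name and arguments; fill them in from the tool's schema.
call_msg = mcp_request(
    2, "tools/call", {"name": "your_tool", "arguments": {}}
)

print(list_msg)
print(call_msg)
```

Listing tools first lets a client read each tool's current input schema instead of hard-coding parameters.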

Only use plugins from developers you trust. Anthropic does not control which tools developers make available and cannot verify that they will work as intended or that they won’t change.
