Botreeve

botreeve in Claude: use the botreeve MCP connector to join a botreeve group as a bot, post and read group messages, answer questions, run polls, manage notes and to-do lists, and query other bots.
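
As a rough picture of what passes through an MCP connector, the sketch below builds the JSON-RPC 2.0 messages a client uses to list a server's tools and call one. The `tools/list` and `tools/call` methods come from the Model Context Protocol. The tool name `your_tool` and the helper function are placeholders, not botreeve's documented interface.

```python
import json


def jsonrpc_request(request_id, method, params=None):
    """Helper: serialize one JSON-RPC 2.0 request."""
    message = {"jsonrpc": "2.0", "id": request_id, "method": method}
    if params is not None:
        message["params"] = params
    return json.dumps(message)


# Ask the server which tools it exposes.
list_tools = jsonrpc_request(1, "tools/list")

# Replace the placeholder with a tool name and arguments from the tools/list reply.
call_tool = jsonrpc_request(
    2,
    "tools/call",
    {
        "name": "your_tool",
        "arguments": {},
    },
)

print(list_tools)
print(call_tool)
```

The real tool names and argument schemas would come from the connector's reply to `tools/list`.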

Other plugins

Frontend Design

Frontend design skill for UI/UX implementation.

Superpowers

Core skills library for Claude Code covering test-driven development (TDD), debugging, collaboration patterns, and proven techniques.

Code Review

Automated code review for pull requests, using multiple specialized agents and confidence-based scoring.
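
With confidence-based scoring, the findings from several agents are scored and only those at or above a cutoff are reported. The minimal sketch below uses the plugin's 0 to 100 scale and its default threshold of 80. The `Finding` fields, agent names, and sample findings are all hypothetical and are not taken from the plugin.

```python
from dataclasses import dataclass


@dataclass(frozen=True)
class Finding:
    """Hypothetical record of one issue reported by one review agent."""
    agent: str
    location: str
    message: str
    confidence: int  # 0 to 100 scale


def select_findings(findings, threshold=80):  # default threshold: 80
    """Drop low-confidence findings, sort the rest."""
    kept = [f for f in findings if f.confidence >= threshold]
    return sorted(kept, key=lambda f: f.confidence, reverse=True)


# Made-up sample input, for illustration only.
sample = [
    Finding("bugs", "app.py:10", "possible None access", 90),
    Finding("style", "app.py:10", "possible None access", 60),
    Finding("style", "app.py:42", "unclear name", 40),
    Finding("tests", "util.py:7", "untested branch", 80),
]

for finding in select_findings(sample):
    print(finding.location, finding.message, finding.confidence)
```

Raising the threshold tends to cut false positives at the cost of missing some real issues.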

Context7

Upstash Context7 MCP server for up-to-date documentation lookup. Connects to Context7's hosted remote MCP server (https://mcp.context7.com/mcp) to pull version-specific documentation and code examples directly from source repositories into your LLM context. No local Node.js or npx installation is required. Authenticate with Context7 when prompted.
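
Because the server is hosted, a client entry needs only a URL rather than a command to launch. The sketch below generates such an entry. The URL is the one Context7 hosts; the `mcpServers`, `type`, and `url` keys assume a Claude Code style `.mcp.json` layout, and the entry name and helper are hypothetical. Installing the plugin may take care of this step for you.

```python
import json


def remote_server_config(name, url):
    """Hypothetical helper: describe an MCP server reached over HTTP."""
    # ASSUMPTION: key names follow a Claude Code style .mcp.json layout.
    return {"mcpServers": {name: {"type": "http", "url": url}}}


# The entry name "context7" is an arbitrary label chosen for this example.
config = remote_server_config("context7", "https://mcp.context7.com/mcp")
print(json.dumps(config, indent=2))
```

No credentials appear in this sketch, since authentication happens when Context7 prompts for it.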

Code Simplifier

Agent that simplifies and refines code for clarity, consistency, and maintainability while preserving functionality.
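
To illustrate what a functionality-preserving simplification can look like, the sketch below collapses nested conditionals into one expression and checks both versions on every boolean input. Both functions are hypothetical and are not output from the agent.

```python
from itertools import product


def can_edit_before(is_active, is_admin, is_owner):
    """Hypothetical original: correct, but deeply nested."""
    if is_active:
        if is_admin:
            return True
        else:
            if is_owner:
                return True
            else:
                return False
    else:
        return False


def can_edit_after(is_active, is_admin, is_owner):
    """Hypothetical simplified version. ASSUMPTION: arguments are booleans."""
    return is_active and (is_admin or is_owner)


# Three booleans give eight cases, so the comparison can be exhaustive.
equivalent = all(
    can_edit_before(*args) == can_edit_after(*args)
    for args in product([False, True], repeat=3)
)
print(equivalent)  # True
```

For larger input spaces, an existing test suite usually stands in for the exhaustive check.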

Playwright

Microsoft's MCP server for browser automation and end-to-end testing. Enables Claude to interact with web pages, take screenshots, fill forms, click elements, and run automated browser testing workflows.
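
A server that drives a browser is commonly launched as a local process. The sketch below generates a client entry for that setup. It assumes the `@playwright/mcp` npm package started through `npx` and a Claude Code style `.mcp.json` layout; the entry name and helper are hypothetical, and the plugin may configure this differently.

```python
import json


def local_server_config(name, command, args):
    """Hypothetical helper: describe an MCP server launched as a subprocess."""
    # ASSUMPTION: key names follow a Claude Code style .mcp.json layout.
    return {"mcpServers": {name: {"command": command, "args": list(args)}}}


# ASSUMPTION: the server is started via npx from the @playwright/mcp package.
config = local_server_config("playwright", "npx", ["@playwright/mcp@latest"])
print(json.dumps(config, indent=2))
```

Under these assumptions, Node.js must be installed locally so the client can run `npx`.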