Box

Find, analyze and create with Box content in Claude

  • Installs: 1,408

Work with your Box content directly from Claude Code. Search files, organize folders, collaborate with your team, and use Box AI to answer questions, summarize documents, and extract data without leaving your workflow.
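To make "search files" and "summarize documents" concrete, here is a minimal sketch of comparable requests against Box's REST API. It is not the plugin's implementation, which this listing does not describe. The base URL, the /search and /ai/ask endpoints, and the request fields are assumptions to check against Box's API reference; the helper names, token, and file ID are hypothetical. The sketch only builds the requests and does not send them.

```python
import json
import urllib.parse
import urllib.request

# Assumption: Box REST API base URL; verify against Box's API reference.
BOX_API = "https://api.box.com/2.0"


def search_request(token: str, query: str) -> urllib.request.Request:
    """Hypothetical helper: build a GET request that searches for content."""
    params = urllib.parse.urlencode({"query": query})
    return urllib.request.Request(
        f"{BOX_API}/search?{params}",  # assumed endpoint and parameter name
        headers={"Authorization": f"Bearer {token}"},
    )


def ask_request(token: str, file_id: str, prompt: str) -> urllib.request.Request:
    """Hypothetical helper: build a POST request asking Box AI about one file."""
    # Assumption: body fields for a single-file question.
    body = {
        "mode": "single_item_qa",
        "prompt": prompt,
        "items": [{"id": file_id, "type": "file"}],
    }
    return urllib.request.Request(
        f"{BOX_API}/ai/ask",  # assumed endpoint
        data=json.dumps(body).encode("utf-8"),
        headers={
            "Authorization": f"Bearer {token}",
            "Content-Type": "application/json",
        },
        method="POST",
    )


# Placeholder token and file ID; nothing is sent over the network.
search = search_request("ACCESS_TOKEN", "quarterly report")
ask = ask_request("ACCESS_TOKEN", "12345", "Summarize this document.")
print(search.get_method(), search.full_url)
print(ask.get_method(), ask.full_url)
```

With a valid token, either request could be sent by passing it to urllib.request.urlopen.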

Other plugins

Frontend Design

Frontend design skill for UI/UX implementation

Superpowers

Core skills library for Claude Code: TDD, debugging, collaboration patterns, and proven techniques

Code Review

Automated code review for pull requests using multiple specialized agents with confidence-based scoring
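One way confidence-based scoring can work is to pool the findings from several agents, merge duplicates, and report only those at or above a cutoff. The following is a minimal sketch under that assumption, not the plugin's actual method; the 0 to 100 scale and the cutoff of 80 are the plugin's confidence scale and default threshold, while the Finding type, select_findings, and the sample data are all hypothetical.

```python
from dataclasses import dataclass


@dataclass(frozen=True)
class Finding:
    """Hypothetical record for one issue raised by one review agent."""
    agent: str
    location: str
    message: str
    confidence: int  # scale: 0 to 100


def select_findings(findings, threshold=80):  # 80 is the plugin's default threshold
    """Merge duplicates, drop low-confidence findings, and sort highest first."""
    best = {}
    for finding in findings:
        key = (finding.location, finding.message)
        # When several agents report the same issue, keep the most confident report.
        if key not in best or finding.confidence > best[key].confidence:
            best[key] = finding
    kept = [f for f in best.values() if f.confidence >= threshold]
    return sorted(kept, key=lambda f: f.confidence, reverse=True)


# Hypothetical sample data.
reports = [
    Finding("bugs", "app.py:10", "possible None dereference", 90),
    Finding("style", "app.py:10", "possible None dereference", 60),
    Finding("style", "app.py:22", "unclear variable name", 40),
    Finding("security", "db.py:5", "unparameterized query", 95),
]
selected = select_findings(reports)
for item in selected:
    print(item.confidence, item.location, item.message)
```

Raising the cutoff yields fewer comments at the risk of missing real issues; lowering it does the opposite.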

Context7

Upstash Context7 MCP server for up-to-date documentation lookup. Connects to Context7's hosted remote MCP server (https://mcp.context7.com/mcp) to pull version-specific documentation and code examples directly from source repositories into your LLM context. No local Node.js or npx is required. Authenticate with Context7 when prompted.
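A hosted server needs no local runtime because the client is given a URL to connect to rather than a command to launch. This minimal sketch generates such an entry. Only the URL comes from the listing; the mcpServers, type, and url keys are assumed from common MCP client configuration and should be checked against your client's documentation, and the helper and server names are hypothetical.

```python
import json


def remote_server_entry(name: str, url: str) -> dict:
    """Hypothetical helper: describe a remote MCP server reached over HTTP."""
    # Assumption: key names follow a common MCP client configuration layout.
    # There is no "command" key, since no local process has to be started.
    return {"mcpServers": {name: {"type": "http", "url": url}}}


# "context7" is an arbitrary label; the URL is the hosted Context7 endpoint.
config = remote_server_entry("context7", "https://mcp.context7.com/mcp")
print(json.dumps(config, indent=2))
```

The sketch stores no credentials, since authentication happens when Context7 prompts for it.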

Code Simplifier

Agent that simplifies and refines code for clarity, consistency, and maintainability while preserving functionality

Playwright

Microsoft's MCP server for browser automation and end-to-end testing. Enables Claude to interact with web pages, take screenshots, fill forms, click elements, and run automated browser tests.