Box

Find, analyze and create with Box content in Claude

Connect Claude to your enterprise content in Box. Search for files, select or @-mention them as context, and ask questions across documents with Box AI. Claude can work with supported Word, Excel, PowerPoint and PDF files, preserving details such as formulas, charts and page layout. Preview content beside the conversation, request revisions, and save new or updated files, including Claude Docs, directly to Box.

Use general-purpose and industry-specific skills to guide common Box tasks and workflows in financial services, life sciences and legal. Existing Box permissions and governance controls apply, and administrators manage which tools are available. Binary file uploads and downloads require an administrator to enable the relevant Box MCP Server tools.
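
One way to read these controls is as two independent checks: an administrator must have enabled the tool, and the user's existing Box permissions must allow the action on the item. The following is a minimal conceptual sketch of that reading, not Box's implementation. The tool names come from the Tools list; the AccessModel class, the "read" and "write" actions, and the user and file IDs are all hypothetical.

```python
from dataclasses import dataclass


@dataclass
class AccessModel:
    """Hypothetical model of the two checks; not a Box or Claude API."""

    # Tools an administrator has turned on.
    enabled_tools: set[str]
    # Assumed permission shape: (user, item_id) -> allowed actions.
    permissions: dict[tuple[str, str], set[str]]

    def can_call(self, user: str, tool: str, item_id: str, action: str) -> bool:
        # Check 1: the administrator must have enabled the tool.
        if tool not in self.enabled_tools:
            return False
        # Check 2: the user must already hold the permission on the item.
        return action in self.permissions.get((user, item_id), set())


# Hypothetical setup: only get_file_content is enabled, and only alice has access.
model = AccessModel(
    enabled_tools={"get_file_content"},
    permissions={("alice", "file-1"): {"read", "write"}},
)

print(model.can_call("alice", "get_file_content", "file-1", "read"))      # True
print(model.can_call("alice", "upload_file_version", "file-1", "write"))  # False: tool not enabled
print(model.can_call("bob", "get_file_content", "file-1", "read"))        # False: no permission
```

In this sketch, enabling a tool never grants access to content, and holding a permission never enables a tool; a call goes through only when both checks pass.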

Tools

  • who_am_i
  • search_folders_by_name
  • list_folder_content_by_folder_id
  • search_files_keyword
  • search_files_metadata
  • ai_qa_single_file
  • ai_qa_multi_file
  • ai_qa_hub
  • ai_extract_freeform
  • ai_extract_structured
  • get_file_content
  • upload_file
  • upload_file_version
  • create_folder
  • list_tasks
  • list_hubs
  • get_hub_details
  • get_hub_items
  • get_file_details
  • get_folder_details

Only use plugins from developers you trust. Anthropic does not control which tools developers make available and cannot verify that they will work as intended or that they won’t change.