Branchline

See your repository's Git history live beside the chat: a branch graph with tags and HEAD, how each branch stands against main, and which merged branches can be deleted. The view updates automatically and never changes the repository without asking.
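
As a rough illustration of what "standing against main" and "merged branches" can mean in Git terms, here is a minimal sketch that parses the output of two read-only Git commands. It is not Branchline's own code: the choice of commands, the function names (parseStanding, deletionCandidates), and the sample branch names and counts are all assumptions made for the example.

```typescript
// Hypothetical helpers for illustration; not Branchline's actual API.

interface Standing {
  ahead: number;  // commits on the branch that main lacks
  behind: number; // commits on main that the branch lacks
}

// Assumed input: output of `git rev-list --left-right --count main...<branch>`.
// The left count is commits only on main; the right count is commits only on the branch.
function parseStanding(output: string): Standing {
  const [behind, ahead] = output.trim().split(/\s+/).map(Number);
  return { ahead, behind };
}

// Assumed input: output of
// `git for-each-ref --merged=main --format='%(refname:short)' refs/heads/`.
// Drops blank lines, the base branch, and the checked-out branch.
// It only suggests names; nothing is deleted here.
function deletionCandidates(output: string, base: string, current: string): string[] {
  return output
    .split("\n")
    .map((line) => line.trim())
    .filter((name) => name !== "" && name !== base && name !== current);
}

// Made-up command output standing in for a real repository.
const standing = parseStanding("2\t5\n");
const candidates = deletionCandidates("fix-typo\nmain\nold-feature\n", "main", "fix-typo");

console.log(standing);   // 5 ahead of main, 2 behind
console.log(candidates); // only "old-feature" remains
```

Both commands only read the repository, which keeps any deletion as a separate step to confirm. The merged check looks at whether a branch tip is reachable from main, so a branch that was squash-merged would usually not appear in this sketch's list.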

What’s included

register.tsx (Hook)

Other plugins

Superpowers

Core skills library for Claude Code: TDD, debugging, collaboration patterns, and proven techniques

Supabase

Auto-connect

Manage databases, authentication, and storage

Playwright

Browser automation and end-to-end testing MCP server by Microsoft. Lets Claude interact with web pages, take screenshots, fill forms, click elements, and run automated browser tests.

Cloudflare

Build websites and applications, and manage your Cloudflare account

Atlassian

Auto-connect

Search, read and update Jira, Confluence, Bitbucket, Loom and other Atlassian apps with your existing Atlassian permissions.

Figma

Auto-connect

Generate diagrams and better code from Figma context
