Brand Tone Skills - Automations.app

12 independent AI agent skills for brand tone strategy, voice and tone guides, messaging, on-brand copy, terminology, product microcopy, localization and consistency review.

What’s included

  • brand-voice-agent-handoff: Convert an approved brand voice guide into concise, reusable AI writing context, templates and review instructions. Use when handing brand rules to ChatGPT, Claude or other AI agents without inventing…
  • brand-voice-audit: Audit approved brand writing samples, identify recurring voice traits, language patterns and inconsistencies, and separate observed evidence from guesses. Use for voice discovery or assessing content…
  • brand-voice-channel-adaptation: Adapt one approved message into consistent website, email, social, in-app and sales variants with channel-appropriate structure and tone. Use for coordinated campaigns or editorial rollout, not for au…
  • brand-voice-consistency-review: Review a batch of copy against supplied approved voice rules, terminology and claims evidence. Identify brand drift, prioritize concrete revisions and keep a transparent audit rubric without inventing…
  • brand-voice-guide-builder: Create a practical brand voice and tone style guide from approved examples, audience needs, positioning and editorial rules. Use when a team or AI assistant needs a reusable on-brand writing standard.…
  • brand-voice-localization: Adapt supplied brand copy for another language or market while preserving the brand voice, factual meaning, terminology and cultural suitability. Use for translation review, localization and transcrea…