Brand Voice

Discover your brand voice from existing documents and conversations, generate enforceable guidelines, and validate AI-generated content against your established tone and positioning.

Brand Voice automatically transforms scattered brand materials into enforceable AI guardrails. It searches Notion, Google Drive, Confluence, Gong, Slack, and meeting transcripts, distills your strongest brand signals into a single source of truth, and then applies them to every piece of AI-generated content. The more your team creates with Claude, the more consistent your brand becomes.

Consistent AI-Generated Content Across Teams:
A marketing or sales team uses Claude to generate emails, proposals, and posts, but without shared guidelines, every person's output sounds different. Brand Voice gives everyone on the team the same guardrails, so AI-generated content stays consistent regardless of who's prompting.

New Hire Onboarding:
A new sales or marketing hire needs to start producing content immediately. Instead of shadowing senior teammates for weeks to absorb the brand voice, they use Brand Voice to generate on-brand content from day one, because Claude already knows how the company sounds.

Getting Brand Guidelines Out of People's Heads:
Brand knowledge lives with a few senior people and in scattered documents, not somewhere Claude can use it. Brand Voice pulls it all together into guidelines Claude can act on, so institutional knowledge stops being a bottleneck.

What’s included

Skills:
  • brand-voice-enforcement: This skill applies brand guidelines to content creation. It should be used when the user asks to "write an email", "draft a proposal", "create a pitch deck", "write a LinkedIn post", "draft a presenta…
  • discover-brand: This skill orchestrates autonomous discovery of brand materials across enterprise platforms (Notion, Confluence, Google Drive, Box, SharePoint, Figma, Gong, Granola, Slack). It should be used when the…
  • guideline-generation: This skill generates, creates, or builds brand voice guidelines from source materials. It should be used when the user asks to "generate brand guidelines", "create a style guide", "extract brand voice…

Commands:
  • /discover-brand: Search connected platforms for brand materials and produce a discovery report
  • /enforce-voice: Apply brand guidelines to content creation
  • /generate-guidelines: Generate brand voice guidelines from documents, transcripts, discovery reports, or any combination

Agents:
  • content-generation: Generates brand-aligned sales and marketing content by applying brand guidelines to specific content requests. Use this agent for long-form content, batch generation, or when multiple brand constraint…
  • conversation-analysis: Analyzes sales call transcripts to extract brand voice patterns, messaging effectiveness, and tone variations. Use this agent when processing multiple transcripts or performing deep pattern recognitio…
  • discover-brand: Autonomously searches enterprise platforms to discover brand-related documents, transcripts, and design assets. Use when the user wants to build brand guidelines but doesn't know where materials are,…
  • document-analysis: Analyzes brand documents to extract voice attributes, messaging, terminology, and examples. Use this agent when processing multiple brand documents or performing cross-document pattern recognition.
  • quality-assurance: Validates content and brand guidelines against brand standards. Use this agent to check compliance, consistency, completeness, and open question coverage before finalizing output.

Notion

Auto-connect

Connect your Notion workspace to search, update, and power workflows across tools

Zoom for Claude

Auto-connect

Search, recap, and act on your Zoom meetings

Google Drive

Search, read, and upload files instantly

Microsoft 365

Access SharePoint, OneDrive, Outlook, and Teams directly in Claude

Slack

Auto-connect

Send messages, create canvases, and fetch Slack data

Atlassian

Auto-connect

Search, read, and update Jira, Confluence, Bitbucket, Loom, and other Atlassian apps with your existing Atlassian permissions
