Brandfetch

Make everything Claude creates on-brand

Make everything Claude creates look and sound on-brand. Brandfetch pulls a brand's full identity (logos, colors, fonts, and voice) into your conversation, so Claude can generate decks, emails, and assets grounded in how a company actually looks and talks. It is backed by Brandfetch's index of 50M+ brands.

Tools

  • brand_search
  • build_logo_urls
  • enrich_transaction
  • get_asset_base64
  • get_brand
  • get_brand_context

Only use plugins from developers you trust. Anthropic does not control which tools developers make available and cannot verify that they will work as intended or that they won’t change.

Canva

Auto-connect

Search, create, autofill, and export Canva designs

By Canva

Figma

Auto-connect

Generate diagrams and better code from Figma context

By Figma

vidIQ

Research and create for YouTube, Instagram & TikTok

By vidIQ

Adobe

Design, combine, and edit with Adobe pro tools

By Adobe Inc.

Miro

Access and create new content on Miro boards

By Miro

HyperFrames by HeyGen

Edit videos and build motion effects, hooks, and captions with Claude

By HeyGen Technologies
