Brave (AppleScript)

Control Brave Browser tabs, windows, and navigation

This extension lets Claude control Brave Browser: it can manage tabs, navigate, read page content, and automate browser tasks. It drives the browser through Brave's AppleScript API (AppleScript is available only on macOS).
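
To show what controlling a browser through AppleScript can look like, here is a minimal sketch that reads the title and URL of the active tab using the macOS osascript command. It is not the extension's own code. It assumes the application is named "Brave Browser" and exposes Chromium-style scripting terms (active tab, title, URL), and the helper names are hypothetical.

```python
import subprocess
import sys

# Assumption: Brave is installed as "Brave Browser" and supports the
# Chromium-style terms "active tab", "title", and "URL".
SCRIPT = """tell application "Brave Browser"
    set t to active tab of front window
    return (title of t) & linefeed & (URL of t)
end tell"""


def parse_tab(output):
    """Hypothetical helper: split osascript output into title and URL."""
    # The URL is the last line, so split once from the right.
    title, url = output.rstrip("\n").rsplit("\n", 1)
    return {"title": title, "url": url}


def read_active_tab():
    """Hypothetical helper: run the script and parse its result."""
    result = subprocess.run(
        ["osascript", "-e", SCRIPT],
        capture_output=True, text=True, check=True,
    )
    return parse_tab(result.stdout)


# osascript ships with macOS only, so skip the call on other platforms.
if __name__ == "__main__" and sys.platform == "darwin":
    print(read_active_tab())
```

On first use, macOS will typically ask for permission to let the calling program control Brave Browser, and the call fails if no browser window is open.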

This extension is not affiliated with or endorsed by Brave Software, Inc.

Tools

  • open_url
  • get_current_tab
  • list_tabs
  • close_tab
  • switch_to_tab
  • reload_tab
  • go_back
  • go_forward
  • execute_javascript
  • get_page_content

Only use plugins from developers you trust. Anthropic does not control which tools developers make available and cannot verify that they will work as intended or that they won’t change.

Other plugins

Google Drive

Search, read, and upload files instantly

By Google

Gmail

Draft replies, summarize threads, and search your inbox

By Google

Google Calendar

Manage your schedule and coordinate meetings effortlessly

By Google

Microsoft 365

Access SharePoint, OneDrive, Outlook, and Teams directly in Claude

By Anthropic

Canva

Auto-connect

Search, create, autofill, and export Canva designs

By Canva

Slack

Auto-connect

Send messages, create canvases, and fetch Slack data

By Slack
