Braze

Marketers can use this connector to answer questions, analyze trends, and get insights from their Braze data.

Provides access to Braze tools across 16 categories, including campaigns, canvases, catalogs, events, KPIs, templates, and the media library. Write support is limited to content blocks, email templates, and media library asset uploads.

Tools

  • create_content_block
  • create_email_template
  • create_media_library_asset
  • get_campaign_dataseries
  • get_campaign_details
  • get_campaign_list
  • get_canvas_data_series
  • get_canvas_data_summary
  • get_canvas_details
  • get_canvas_list
  • get_catalog_item
  • get_catalog_items
  • get_catalogs
  • get_content_block_info
  • get_content_blocks
  • get_custom_attributes
  • get_dau_data_series
  • get_email_template_info
  • get_email_templates
  • get_events
  • get_events_data_series
  • get_events_list
  • get_integration_job_sync_status
  • get_integration_list
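
The tool names above appear to follow a pattern: the three create_ tools match the three write areas (content blocks, email templates, media library assets), and the rest start with get_. The following is a minimal sketch of how a client might use that pattern to build a read-only allowlist. It assumes that get_ tools never modify data, which is inferred from the names rather than documented here. The function split_by_access is hypothetical and is not part of the connector.

```python
# A sample of tool names taken from the list above.
TOOLS = [
    "create_content_block",
    "create_email_template",
    "create_media_library_asset",
    "get_campaign_list",
    "get_canvas_details",
    "get_events_list",
]


def split_by_access(names):
    """Hypothetical helper: return (read_only, needs_review) name lists."""
    read_only, needs_review = [], []
    for name in names:
        # Assumption: a "get_" prefix means the tool does not modify data.
        if name.startswith("get_"):
            read_only.append(name)
        else:
            # "create_" tools and any unrecognized prefix land here.
            needs_review.append(name)
    return read_only, needs_review


read_only, needs_review = split_by_access(TOOLS)
print("read-only:", read_only)
print("needs review:", needs_review)
```

Allowing only the get_ prefix, rather than blocking create_, means a tool added later under an unfamiliar name is held for review by default.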

Only use plugins from developers you trust. Anthropic does not control which tools developers make available and cannot verify that they will work as intended or that they won’t change.

Other plugins

Gmail

Draft replies, summarize threads, and search your inbox

By Google

Microsoft 365

Access SharePoint, OneDrive, Outlook, and Teams directly in Claude

By Anthropic

Canva

Auto-connect

Search, create, autofill, and export Canva designs

By Canva

Slack

Auto-connect

Send messages, create canvases, and fetch Slack data

By Slack

Figma

Auto-connect

Generate diagrams and better code from Figma context

By Figma

vidIQ

Research and create content for YouTube, Instagram, and TikTok

By vidIQ
