Breezing

Crypto accounting for Xero, QuickBooks and Bexio: categorize, reconcile and book crypto in your ledger

Breezing is crypto accounting software for accountants, finance teams and Web3 businesses. It imports transactions from more than 70 blockchains and exchanges, prices them in your base currency, computes cost basis and net gain or loss, and books journals to Xero, QuickBooks Online and Bexio.
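
To make cost basis and net gain or loss concrete, here is a minimal sketch for a single asset. It assumes first-in, first-out (FIFO) lot matching, prices already converted to the base currency, and no fees. The listing does not say which method Breezing uses, and the function name, trade format and numbers are hypothetical.

```python
from collections import deque
from decimal import Decimal


def fifo_gain(trades):
    """Return (net gain or loss, remaining cost basis) for one asset.

    Hypothetical helper. Assumes FIFO matching and no fees; each trade is
    (side, quantity, unit price in base currency), in chronological order.
    """
    lots = deque()  # open lots as [quantity, unit cost], oldest first
    net = Decimal(0)
    for side, qty, price in trades:
        if side == "buy":
            lots.append([qty, price])
            continue
        # A sale consumes the oldest lots until its quantity is covered.
        while qty > 0:
            if not lots:
                raise ValueError("sale exceeds holdings")
            lot = lots[0]
            used = min(qty, lot[0])
            net += used * (price - lot[1])  # proceeds minus cost
            lot[0] -= used
            qty -= used
            if lot[0] == 0:
                lots.popleft()
    basis = sum((q * cost for q, cost in lots), Decimal(0))
    return net, basis


# Made-up trades for illustration.
trades = [
    ("buy", Decimal("1"), Decimal("2000")),
    ("buy", Decimal("1"), Decimal("2400")),
    ("sell", Decimal("1.5"), Decimal("3000")),
]
net, basis = fifo_gain(trades)
print(net, basis)  # 1300.0 1200.0
```

The sale uses all of the first lot (gain 1000) and half of the second (gain 300), leaving 0.5 units at a cost of 2400 each. Decimal avoids the binary rounding errors that floats would bring into ledger amounts.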

The Breezing connector gives Claude the same Public API your team uses behind the dashboard. Claude can list companies, wallets, transactions, balances, contacts, rules, reports and tasks. It can also categorize transactions by assigning accounts from your chart of accounts, create and apply rules for recurring patterns, group trades and internal transfers, lock closed periods, start calculations of balances and of net gain or loss, generate token and account reports, and trigger the sync to your accounting platform.

What it never does: the connector cannot move funds. Breezing reads blockchain and exchange data through public addresses and read-only exchange keys, so it cannot sign transactions or transfer assets. The connector also never deletes records; destructive actions stay in the Breezing dashboard.

Every tool that changes data is flagged, so Claude asks you to confirm before it writes. Access uses a Breezing API key that you create in your company settings. You scope the key to the companies you choose, with read or write permission per company, and you can revoke it at any time.
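
The key scope and the write confirmation act as two separate gates. Here is a minimal sketch of that logic in one function, for a tool that changes data. The company names and function are hypothetical.

```python
# Hypothetical scope of one API key: permission per company.
KEY_SCOPE = {"company-a": "write", "company-b": "read"}


def allowed(tool, company, confirm):
    """Return True if a call that changes data may run; confirm(prompt) asks the user."""
    permission = KEY_SCOPE.get(company)
    if permission is None:
        return False  # company is outside the key's scope
    if permission != "write":
        return False  # read permission cannot change data
    return confirm(f"Run {tool} for {company}?")


def approve(prompt):
    """Stand-in for a user who accepts every prompt."""
    return True


print(allowed("contacts_create", "company-b", approve))  # False
print(allowed("contacts_create", "company-a", approve))  # True
```

A write goes through only when the key has write permission for that company and the user approves it.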

Setup: sign in to Breezing, create an API key under Company settings, then add the Breezing connector in Claude and paste the key on the authorization page. Documentation: https://learn.breezing.io/mcp/introduction

Tools

  • active_issues_list
  • active_issues_refresh
  • assets_list
  • assets_update
  • balances_calculate
  • balances_get
  • bexio_accounts_refresh
  • bexio_sync
  • companies_list
  • company_get
  • company_update
  • contacts_create
  • contacts_get
  • contacts_list
  • contacts_update
  • ngl_calculate
  • qbo_accounts_create
  • qbo_accounts_refresh
  • qbo_classes_refresh
  • qbo_entities_refresh
  • qbo_sync
  • reports_create_account
  • reports_create_explorer_balances
  • reports_create_token
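
Claude calls these tools for you, but it can help to see roughly what a call looks like. This sketch builds MCP tools/call requests for four of the tools above, assuming the connector follows the standard MCP JSON-RPC format. The order of steps and the helper function are hypothetical, and the arguments are left empty because each tool's parameters are not listed here.

```python
import json
from itertools import count

_ids = count(1)  # each JSON-RPC request needs its own id


def tool_call(name, arguments=None):
    """Hypothetical helper: build (but do not send) a tools/call request."""
    return {
        "jsonrpc": "2.0",
        "id": next(_ids),
        "method": "tools/call",
        # Assumption: real calls need tool-specific arguments, omitted here.
        "params": {"name": name, "arguments": arguments or {}},
    }


# One plausible order: recalculate, review open issues, then sync.
steps = ["balances_calculate", "ngl_calculate", "active_issues_list", "qbo_sync"]
messages = [tool_call(step) for step in steps]
for message in messages:
    print(json.dumps(message))
```

Reviewing active issues before the sync gives you a chance to fix problems before journals reach your accounting platform.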

Only use plugins from developers you trust. Anthropic does not control which tools developers make available and cannot verify that they will work as intended or that they won’t change.
