Breezy HR MCP

Turn a conversation with Claude into actual work. Connect to Breezy to manage your hiring workflow, from creating jobs to reporting on hiring activity.

The Breezy MCP server connects Claude directly to your Breezy Hire instance so it can view and act on position and candidate data. You can complete a wide range of tasks in natural language, from looking up candidates and positions to emailing candidates and analyzing hiring pipelines and workflows. This conversational approach simplifies recruiting work across your hiring team.
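
To give a rough idea of what happens behind a request like "show me this candidate", here is a minimal sketch of the kind of message an MCP client sends to a server: a JSON-RPC 2.0 request using MCP's tools/call method. The tool name get_candidate is one of this server's tools, but the helper build_tool_call is hypothetical, and the argument name and value are placeholders.

```python
import json


def build_tool_call(request_id: int, tool: str, arguments: dict) -> str:
    """Hypothetical helper: serialize an MCP tools/call request as JSON-RPC 2.0."""
    message = {
        "jsonrpc": "2.0",
        "id": request_id,  # lets the client match the response to this request
        "method": "tools/call",
        "params": {"name": tool, "arguments": arguments},
    }
    return json.dumps(message)


# Replace the placeholders with the arguments from the tool's input schema.
request = build_tool_call(
    1,
    "get_candidate",
    {"<argument_name>": "<value>"},
)
print(request)
```

You do not write these messages yourself when working in Claude. An MCP client learns each tool's real argument names from the input schema the server returns for tools/list.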

Tools

  • add_candidate
  • add_candidate_by_resume
  • add_candidate_document
  • add_candidate_scorecard
  • add_position
  • create_webhook_endpoint
  • delete_webhook_endpoint
  • get_candidate
  • get_candidate_assessments
  • get_candidate_background_checks
  • get_candidate_conversation
  • get_candidate_custom_attributes
  • get_candidate_custom_fields
  • get_candidate_documents
  • get_candidate_meta
  • get_candidate_questionnaires
  • get_candidate_resume
  • get_candidate_stream
  • get_company
  • get_company_questionnaire
  • get_company_template
  • get_pipeline
  • get_position
  • get_position_custom_attributes

Only use plugins from developers you trust. Anthropic does not control which tools developers make available and cannot verify that they will work as intended or that they won’t change.

Other plugins

Wispr Flow

Auto-connect

Your meetings, notes, and tasks from Wispr Flow, now available as native context for Claude.

By Wispr Flow

Notion

Auto-connect

Connect your Notion workspace to search it, update it, and power workflows across tools.

By Notion

Atlassian

Auto-connect

Search, read and update Jira, Confluence, Bitbucket, Loom and other Atlassian apps with your existing Atlassian permissions.

By Atlassian

HubSpot

Auto-connect

CRM context for every answer, insight, and action.

By HubSpot

Linear

Auto-connect

Manage issues, projects, and team workflows in Linear.

By Linear (Linear Orbit, Inc.)

Granola

Auto-connect

The AI notepad for meetings, now in Claude. Ask about your notes, transcripts and meeting context.

By Granola
