Brek - Hotel Wholesale Booking

Search and compare hotels with public and private wholesale rates.

Search hotels, compare public and private wholesale rates, and book on Brek with transparent markups. Brek also helps travelers inspect property details, compare room offers, and review breakfast, refundability, and cancellation terms. Viewing exact private prices, signing in, paying, and booking all take place securely on brek.com.

Tools

  • get_accommodation_details
  • get_accommodation_offers
  • search_accommodations

Only use plugins from developers you trust. Anthropic does not control which tools developers make available and cannot verify that they will work as intended or that they won’t change.

Other plugins

Shopify

Build, manage, and analyze your Shopify store.

SlickTrip

Search flights, hotels, and seats, then get alerted the moment a price drops.

Yelp

Discover and connect with local services, restaurants, and nearby businesses.

AccuWeather®

Hyper-local forecasts and alerts.

eDreams

Find flights and hotels.

Mapbox

Location infrastructure for AI. Build maps, dashboards, and apps with live location data.
