Brevo

Analyze campaigns, know your audience, and create drafts

Connect Brevo to Claude to analyze email campaign performance and A/B test results, look up contacts, and explore audience segments in plain language, all without leaving your conversation. Claude can also generate HTML email templates and draft email and SMS campaigns, saving them directly to your Brevo account so you can review them before sending. Claude will never send or schedule email campaigns, and it will never delete anything on your behalf. Available on all Brevo plans.

Tools

  • accounts_get_account
  • senders_get_senders
  • contacts_get_contacts
  • attributes_get_attributes
  • lists_get_lists
  • lists_get_list
  • contact_import_export_get_contacts_from_list
  • segments_get_segments
  • contacts_get_contact_info
  • contacts_get_contact_stats
  • email_campaign_management_get_email_campaigns
  • email_campaign_management_create_email_campaign
  • email_campaign_management_get_email_campaign
  • campaign_analytics_get_ab_test_campaign_result
  • sms_campaigns_get_sms_campaigns
  • sms_campaigns_create_sms_campaign
  • sms_campaigns_get_sms_campaign
  • templates_get_smtp_templates
  • templates_create_smtp_template
  • templates_get_smtp_template
  • templates_send_test_template
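
One way to see what this tool list permits is to group the names by the action word they contain. The snippet below is a minimal sketch, assuming that the first action word in a name (such as get, create, or send) reflects what the tool does. The tool names come from the list above; the ACTIONS set and the action_of and group_by_action helpers are hypothetical and are not part of Brevo's or Claude's API.

```python
from collections import defaultdict

# Tool names copied from the listing.
TOOLS = [
    "accounts_get_account",
    "senders_get_senders",
    "contacts_get_contacts",
    "attributes_get_attributes",
    "lists_get_lists",
    "lists_get_list",
    "contact_import_export_get_contacts_from_list",
    "segments_get_segments",
    "contacts_get_contact_info",
    "contacts_get_contact_stats",
    "email_campaign_management_get_email_campaigns",
    "email_campaign_management_create_email_campaign",
    "email_campaign_management_get_email_campaign",
    "campaign_analytics_get_ab_test_campaign_result",
    "sms_campaigns_get_sms_campaigns",
    "sms_campaigns_create_sms_campaign",
    "sms_campaigns_get_sms_campaign",
    "templates_get_smtp_templates",
    "templates_create_smtp_template",
    "templates_get_smtp_template",
    "templates_send_test_template",
]

# Assumption: one of these words in a tool's name signals what it does.
ACTIONS = {"get", "create", "send", "schedule", "update", "delete"}


def action_of(tool):
    """Hypothetical helper: return the first action word in a tool name."""
    for word in tool.split("_"):
        if word in ACTIONS:
            return word
    return "other"


def group_by_action(tools):
    """Hypothetical helper: map each action word to the tools that use it."""
    groups = defaultdict(list)
    for tool in tools:
        groups[action_of(tool)].append(tool)
    return dict(groups)


groups = group_by_action(TOOLS)
for action, names in sorted(groups.items()):
    print(action, len(names))
# prints:
# create 3
# get 17
# send 1
```

Judging by names alone, most tools read data, three create campaigns or templates, and the only send action is a test of a template. No name contains delete or schedule, though a name does not guarantee how a tool behaves.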

Only use plugins from developers you trust. Anthropic does not control which tools developers make available and cannot verify that they will work as intended or that they won’t change.
