Brevo Skills – Automations.app

12 Brevo skills for contact consent, segments, email campaigns, automation, double opt-in, transactional email, testing, reporting, and deliverability.

What’s included

  • brevo-ab-testing: Design Brevo email campaign A/B tests, choose appropriate success measures, and avoid declaring winners from noisy data.
  • brevo-account-audit: Audit Brevo settings and aggregate reports to prioritize consent, sender authentication, campaign, automation, and transactional email fixes.
  • brevo-api-and-webhook-planning: Plan Brevo reporting access or review webhook data handling using approved account scopes, minimal fields, and synthetic fixtures.
  • brevo-automation-workflows: Plan Brevo automations with verified triggers, delays, splits, re-entry and exit rules, and a suitable messaging channel.
  • brevo-campaign-drafts: Draft a Brevo email campaign or newsletter with audience criteria, subject, preview text, merge fallbacks, and a pre-send review.
  • brevo-contacts-and-consent: Prepare a Brevo contact import or migration, preserve channel consent and blocklists, and validate attribute mappings.
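
The listing does not say how brevo-ab-testing separates a real winner from noise. One common check is a two-proportion z-test, shown here as a minimal sketch. The choice of test, click rate as the success measure, the 0.05 threshold, the `pick_winner` helper, and the sample counts are all illustrative assumptions, not part of the skill or of Brevo.

```python
from math import sqrt
from statistics import NormalDist


def pick_winner(clicks_a, sent_a, clicks_b, sent_b, alpha=0.05):
    """Hypothetical helper: return "A", "B", or None when the gap looks like noise."""
    rate_a = clicks_a / sent_a
    rate_b = clicks_b / sent_b

    # Pooled click rate under the null hypothesis that both variants perform equally.
    pooled = (clicks_a + clicks_b) / (sent_a + sent_b)
    std_err = sqrt(pooled * (1 - pooled) * (1 / sent_a + 1 / sent_b))
    if std_err == 0:
        return None  # nobody clicked, or everybody did: nothing to compare

    # Two-sided p-value from the normal approximation (assumes reasonably large samples).
    z = (rate_a - rate_b) / std_err
    p_value = 2 * (1 - NormalDist().cdf(abs(z)))

    # alpha=0.05 is an assumed threshold, ideally fixed before the test starts.
    if p_value >= alpha:
        return None
    return "A" if rate_a > rate_b else "B"


# Made-up counts: the same 5% vs. 6% click rates at two sample sizes.
print(pick_winner(50, 1000, 60, 1000))      # prints None
print(pick_winner(500, 10000, 600, 10000))  # prints B
```

The same one-point gap is inconclusive at 1,000 sends per variant and clears the assumed threshold at 10,000, so sample size matters as much as the observed rates.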

Small Business

Pre-built small business workflows to help you run and grow your business. Supports a majority of the tools you already use. You approve every step that touches money or customers. Install and then ask Claude to help you get onboarded.

Gmail

Draft replies, summarize threads, and search your inbox

Microsoft 365

Access SharePoint, OneDrive, Outlook, and Teams directly in Claude

Slack

Auto-connect

Send messages, create canvases, and fetch Slack data

Shopify

Build, manage, and analyze your Shopify store

HubSpot

Auto-connect

CRM context for every answer, insight, and action
