Brex

Intelligent finance automation

Connect Brex to Claude to automate your company's finances. Finance teams can monitor compliance and run powerful queries. Employees get personalized memo guidance, policy answers, and status updates. Permission-based access preserves admin oversight while streamlining management.

Tools

  • get_card_by_id
  • get_expense_policy
  • get_reimbursement_payout_date
  • get_user_by_id
  • get_user_myself
  • list_my_cards
  • list_my_expenses
  • list_my_limits
  • list_users
  • list_users_by_name_or_email

Only use plugins from developers you trust. Anthropic does not control which tools developers make available and cannot verify that they will work as intended or that they won’t change.

Stripe

Payment processing and financial infrastructure tools

[Retiring] Intuit QuickBooks

Retiring January 2027. Send QuickBooks invoices, estimates, and payment links; get reports, bills, customers, leads, payroll, benchmarks, and loans. Move to Intuit QuickBooks to keep working in Claude.

Small Business

Pre-built small business workflows to help you run and grow your business. Supports most of the tools you already use. You approve every step that touches money or customers. Install it, then ask Claude to help you get onboarded.

Xero

Access your Xero financials from any conversation

NetSuite

Connect Claude to NetSuite data for analysis & insights

freee

Draft data, register it automatically, and analyze registered data across freee products
