Bria AI
Anthropic verified
Other plugins
Frontend Design
Anthropic verified
Frontend design skill for UI/UX implementation
Superpowers
Anthropic verified
Core skills library for Claude Code: TDD, debugging, collaboration patterns, and proven techniques
Code Review
Anthropic verified
Automated code review for pull requests using multiple specialized agents with confidence-based scoring
Context7
Anthropic verified
Upstash Context7 MCP server for up-to-date documentation lookup. Connects to Context7's hosted remote MCP server (https://mcp.context7.com/mcp) to pull version-specific documentation and code examples directly from source repositories into your LLM context. No local Node.js or npx is required. Authenticate with Context7 when prompted.
Code Simplifier
Anthropic verified
Agent that simplifies and refines code for clarity, consistency, and maintainability while preserving functionality
Playwright
Anthropic verified
Browser automation and end-to-end testing MCP server by Microsoft. Enables Claude to interact with web pages, take screenshots, fill forms, click elements, and perform automated browser testing workflows.
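
The Context7 entry above needs no local Node.js or npx because the client points at a hosted URL instead of launching a local process. The following is a minimal sketch of what such a remote server entry might look like. Only the URL comes from the listing; the `mcpServers`, `type`, and `url` keys, the `"http"` transport value, the server name `context7`, and the helper `remote_mcp_config` are assumptions for illustration, not the plugin's actual configuration.

```python
import json

# Endpoint taken from the Context7 listing.
CONTEXT7_URL = "https://mcp.context7.com/mcp"


def remote_mcp_config(name: str, url: str) -> dict:
    """Hypothetical helper: build a config dict for one remote MCP server."""
    # Assumption: the client accepts "mcpServers", "type", and "url" keys.
    # There is no command to run, since the server is hosted remotely.
    return {"mcpServers": {name: {"type": "http", "url": url}}}


# Assumption: "context7" is an arbitrary local name for the server.
config_text = json.dumps(remote_mcp_config("context7", CONTEXT7_URL), indent=2)
print(config_text)
```

The sketch stores no credentials, on the assumption that authentication happens at the prompt the listing mentions.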