Brightcove

Manage Brightcove videos, players, live streams, analytics, and more from Claude.

Brightcove is a leading platform for hosting, managing, and delivering video. The Brightcove MCP (Model Context Protocol) server connects Claude to your Brightcove account so you can work with your video content in plain language.

With it you can:

- Search, create, and update videos, playlists, folders, labels, and custom fields

- Start and monitor ingests, and manage captions, audio tracks, and metadata

- Create and configure players and embeds

- Create and manage live jobs and schedules

- Query video and account analytics

- Manage playback authorization, playback rights, and delivery rules

- Work with Gallery, Interactivity, Audience, and Social

- Manage Cloud Playout channels and server-side ad insertion (SSAI) ad configurations

The server exposes roughly 460 tools across the Brightcove platform. Read-only tools run immediately; tools that change or delete data are marked as destructive, so your assistant asks for confirmation before it runs them.
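
A minimal sketch of how a client could apply that rule using the standard MCP annotations `readOnlyHint` and `destructiveHint`. The helper functions and the tool names `example_get_report` and `example_delete_video` are hypothetical.

```python
from typing import Callable


def needs_confirmation(tool: dict) -> bool:
    """Hypothetical helper: True if the user should approve this tool first."""
    annotations = tool.get("annotations", {})
    # Tools marked read-only run immediately.
    if annotations.get("readOnlyHint", False):
        return False
    # Treat any other tool as destructive unless it explicitly says otherwise.
    return annotations.get("destructiveHint", True)


def should_run(tool: dict, confirm: Callable[[str], bool]) -> bool:
    """Hypothetical helper: ask the user only when confirmation is needed."""
    if not needs_confirmation(tool):
        return True
    return confirm(tool["name"])


# Hypothetical tool name, used only for illustration.
read_tool = {"name": "example_get_report", "annotations": {"readOnlyHint": True}}
# Hypothetical tool name, used only for illustration.
delete_tool = {"name": "example_delete_video", "annotations": {"destructiveHint": True}}


def decline(name: str) -> bool:
    """Stands in for a user who refuses every prompt."""
    return False


print(should_run(read_tool, decline))    # True
print(should_run(delete_tool, decline))  # False
```

Defaulting to confirmation means a tool with missing annotations still prompts you instead of silently changing data.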

You need an MCP client that supports remote servers with OAuth, and a Brightcove account with the MCP server enabled. Sign-in uses OAuth 2.0, and every action runs under your account's permissions.

Tools

  • accounts_list_user_accounts
  • ad_insights_get_ad_consumption_over_time
  • ad_insights_get_ad_placement_rate
  • ad_insights_get_attention_index
  • ad_insights_get_completion_breakdown_by_dimension
  • ad_insights_get_completion_rates_by_dimension
  • ad_insights_get_content_engagement_values
  • ad_insights_get_impact_by_dimension
  • ad_insights_get_impact_chart
  • ad_insights_get_key_metrics
  • ad_insights_get_usage_trends_over_time
  • ad_insights_list_milestones
  • analytics_count_threshold
  • analytics_get_account_ccu
  • analytics_get_available_date_range
  • analytics_get_client_ad_mode_events
  • analytics_get_live_events
  • analytics_get_live_timeseries
  • analytics_get_realtime_viewers
  • analytics_get_server_side_ads_served
  • analytics_get_ssai_ad_requests
  • analytics_get_ssai_impressions
  • analytics_get_ssai_session_summary
  • analytics_get_summary
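
The names above are only part of the roughly 460 tools. A minimal sketch of how a client could discover the full set with MCP's `tools/list` request, following the standard `cursor` and `nextCursor` fields. The `send` transport, the helper functions, and the two fake pages are hypothetical stand-ins for a real authenticated connection.

```python
from itertools import count
from typing import Callable

_ids = count(1)


def request(method: str, params: dict) -> dict:
    """Hypothetical helper: build a JSON-RPC 2.0 request with a fresh id."""
    return {"jsonrpc": "2.0", "id": next(_ids), "method": method, "params": params}


def list_all_tools(send: Callable[[dict], dict]) -> list:
    """Hypothetical helper: follow nextCursor until there are no more pages."""
    names = []
    cursor = None
    while True:
        params = {} if cursor is None else {"cursor": cursor}
        result = send(request("tools/list", params))["result"]
        names.extend(tool["name"] for tool in result["tools"])
        cursor = result.get("nextCursor")
        if cursor is None:
            return names


# Hypothetical pages; the split and the cursor value are invented for illustration.
PAGES = {
    None: {"tools": [{"name": "accounts_list_user_accounts"}], "nextCursor": "page-2"},
    "page-2": {"tools": [{"name": "analytics_get_summary"}]},
}


def fake_send(message: dict) -> dict:
    """Stands in for a real transport by serving the fake pages."""
    page = PAGES[message["params"].get("cursor")]
    return {"jsonrpc": "2.0", "id": message["id"], "result": page}


tool_names = list_all_tools(fake_send)
print(tool_names)  # ['accounts_list_user_accounts', 'analytics_get_summary']
```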

Only use plugins from developers you trust. Anthropic does not control which tools developers make available and cannot verify that they will work as intended or that they won’t change.
