Brightdeck

Create PowerPoint-compatible presentations and slides

Use A.I. Slides by Brightdeck to create PowerPoint presentations right inside Claude. Describe the deck you need, and Brightdeck generates a beautifully designed presentation with tables, charts, and illustrations. The deck exports as a native PowerPoint file (.pptx) that is fully compatible with PowerPoint, Google Slides, and Keynote.

Brightdeck can also edit a deck you already have or add slides to it. New slides match the deck's fonts, colors, and layouts, and the rest of the presentation stays exactly as your team built it.

Available features include:

- Generate a full presentation from a topic, outline, or prompt

- Turn documents, reports, and rough notes into a slide deck

- Add new slides to an existing PowerPoint without breaking its design

- Get speaker notes on every slide

- Refine slide content through chat

- Export and download as PDF or PowerPoint (.pptx), with fully editable shapes and text rather than flat images
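One way to see what "editable shapes and text" means in a .pptx export is to look inside the file. A .pptx is a ZIP archive of XML parts, where shapes are `p:sp` elements, tables and charts sit in `p:graphicFrame` elements, pictures are `p:pic` elements, and text runs are `a:t` elements. The following is a minimal sketch, assuming the conventional `ppt/slides/slideN.xml` part names. The `summarize_slides` helper and the one-slide sample archive are hypothetical illustrations, not Brightdeck code or Brightdeck output.

```python
import io
import re
import xml.etree.ElementTree as ET
import zipfile

P_NS = "http://schemas.openxmlformats.org/presentationml/2006/main"
A_NS = "http://schemas.openxmlformats.org/drawingml/2006/main"
# Assumption: slides use the conventional part names ppt/slides/slideN.xml.
SLIDE_PART = re.compile(r"ppt/slides/slide(\d+)\.xml")


def summarize_slides(pptx):
    """Hypothetical helper: count element types and collect text per slide part."""
    summary = {}
    with zipfile.ZipFile(pptx) as archive:  # accepts a path or a file object
        for name in archive.namelist():
            match = SLIDE_PART.fullmatch(name)
            if match is None:
                continue  # skip layouts, notes, media, and relationship parts
            root = ET.fromstring(archive.read(name))
            summary[int(match.group(1))] = {
                "shapes": len(list(root.iter(f"{{{P_NS}}}sp"))),
                "frames": len(list(root.iter(f"{{{P_NS}}}graphicFrame"))),
                "pictures": len(list(root.iter(f"{{{P_NS}}}pic"))),
                "text": [t.text or "" for t in root.iter(f"{{{A_NS}}}t")],
            }
    return dict(sorted(summary.items()))


# Hypothetical sample: a stripped-down archive with one text shape, no picture.
slide_xml = (
    f'<p:sld xmlns:p="{P_NS}" xmlns:a="{A_NS}"><p:cSld><p:spTree>'
    "<p:sp><p:txBody><a:p><a:r><a:t>Roadmap</a:t></a:r></a:p></p:txBody></p:sp>"
    "</p:spTree></p:cSld></p:sld>"
)
sample = io.BytesIO()
with zipfile.ZipFile(sample, "w") as archive:
    archive.writestr("ppt/slides/slide1.xml", slide_xml)

report = summarize_slides(sample)
print(report)
```

A slide with text runs and shapes can be edited in place, while a slide holding only a picture and no text is likely a flattened image. The keys are part numbers, which do not always match the order in which slides are displayed.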

Tools

  • deck_answer_questions
  • deck_approve_plan
  • deck_create_blank_presentation
  • deck_create_presentation
  • deck_create_presentation_v2
  • deck_export_pdf_url
  • deck_export_pptx_url
  • deck_get_presentation
  • deck_get_share_link
  • deck_get_task_status
  • deck_list_permissions
  • deck_list_presentations
  • deck_revoke_permission
  • deck_share_presentation
  • deck_update_presentation

Only use plugins from developers you trust. Anthropic does not control which tools developers make available and cannot verify that they will work as intended or that they won’t change.
