Brightflag

Connect to Brightflag to work with matter, vendor, and spend data within Claude.

Brightflag is an intuitive, AI-powered Enterprise Legal Management platform that helps corporate legal teams and outside counsel support business growth.

Tools

  • get_invoice
  • get_invoice_review
  • get_invoice_workflow
  • get_matter_spend_and_budget
  • get_spend_configuration
  • get_spend_overview
  • list_departments
  • list_entities
  • list_geos
  • list_matter_categories
  • list_users
  • list_vendors
  • resolve_filter_name
  • search_cost_center_budgets
  • search_invoices
  • search_matter_attributes
  • search_matters
  • search_timekeeper_rates

Only use plugins from developers you trust. Anthropic does not control which tools developers make available and cannot verify that those tools will work as intended or that they won’t change.

Other plugins

IP Legal

Runs first-pass trademark clearance and freedom-to-operate triage, screens invention disclosures for initial patentability, drafts and triages cease-and-desist letters and DMCA takedowns (both outgoing notices and responses), checks open source compliance, reviews IP clauses, and tracks registrations and renewal deadlines.

Litigation Legal

Manages the litigation portfolio (matters, deadlines, holds, demands, and outside counsel) and does the work: patent and civil claim charts, chronologies, deposition prep, privilege logs, and brief drafting. Adapts to how you practice litigation: in-house, at a firm, or solo.

Employment Legal

Reviews hires and terminations for jurisdiction-specific risk flags, classifies workers against the controlling state test, tracks leave deadlines so they aren't missed, runs internal investigations, and drafts policies with state supplements where the law differs.

CoCounsel Legal

Delivers comprehensive Westlaw Deep Research reports with inline, linked citations to Westlaw and Practical Law sources.

SuperLawyer

Answers questions about Korean law, analyzes case documents, and lets you browse your cases.

Regulatory Legal

Watches regulatory feeds, diffs new rules against your policy library, tracks comment deadlines and open gaps, and writes the digest your team reads Monday morning.
