BrightHire

Search, summarize and analyze hiring data

Retrieve and analyze hiring data, including:

  • Scheduled interview context and prep materials
  • AI-generated notes and post-interview summaries
  • Interviewer scorecards and candidate assessments from your ATS (e.g., Greenhouse)
  • Structured interview guides with questions and competencies
  • Job descriptions for open positions

Tools

  • search
  • get_scheduled_interviews
  • get_interview_context
  • get_interview_summary
  • get_call_ai_notes
  • get_transcripts
  • get_candidate_summary
  • get_scorecards
  • get_job_description
  • get_interview_guide
  • get_coaching_report

Only use plugins from developers you trust. Anthropic does not control which tools developers make available and cannot verify that they will work as intended or that they won’t change.

Other plugins

Wispr Flow

Auto-connect

Your meetings, notes, and tasks from Wispr Flow, now available as native context for Claude.

By Wispr Flow

Google Calendar

Manage your schedule and coordinate meetings effortlessly

By Google

Microsoft 365

Access SharePoint, OneDrive, Outlook, and Teams directly in Claude

By Anthropic

Notion

Auto-connect

Connect your Notion workspace to search, update, and power workflows across tools

By Notion

Granola

Auto-connect

The AI notepad for meetings, now in Claude. Ask about your notes, transcripts and meeting context.

By Granola

Zoom for Claude

Auto-connect

Search, recap, and act on your Zoom meetings

By Zoom
