Brisk Teaching

Turn your ideas into interactive student activities, standards-aligned materials, and teaching resources

The Brisk Teaching connector brings your classroom toolkit into Claude. Create interactive student activities, quizzes, standards-aligned lessons, and more, right in the tools you already use. Describe what you need, and Brisk builds it in your account with easy-to-share links, turning your ideas into classroom-ready materials in seconds. Edit and refine those materials, then bring them to your students whenever you're ready.

Tools

  • create_teaching_resource
  • create_boost_activity
  • generate_next_ideas
  • create_batch_feedback_assignment
  • list_standards
  • get_boost_activity
  • get_teacher_context
  • finalize_boost_activity
  • get_teaching_resource

Only use plugins from developers you trust. Anthropic does not control which tools developers make available and cannot verify that they will work as intended or that they won’t change.

Diffit

Quality, classroom-ready resources for anything

By Diffit

MagicSchool AI

Save teaching materials directly to your MagicSchool Resource Library

By MagicSchool

Jotform

Create forms, surveys, and quizzes, and analyze submissions

By Jotform

OpenAlex

Search 250M+ research papers, citations, and authors

By OurResearch

Claude Academy

Search, read, and work through Claude Academy courses and tutorials

By Anthropic

Kahoot!

Create kahoots instantly

By Kahoot! ASA
