Broken Link Checker

Find the broken links and missing images on your website, or on a single page, and get a short list of repairs. Claude groups the dead links by cause and tells you where each one is, what is wrong with it, and what to do.
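
The basic idea (collect the links and images on a page, check each one, group the failures by cause) can be sketched in a few lines of Python. This is a minimal illustration, not the plugin's own code: the function names, the cause labels, the repair advice, the mapping from HTTP status to cause, and the example.com URLs are all assumptions.

```python
from collections import defaultdict
from html.parser import HTMLParser
from http.client import HTTPException
from urllib.error import HTTPError
from urllib.parse import urljoin, urlparse
from urllib.request import urlopen

# Assumption: these cause labels and repairs are illustrative only.
ADVICE = {
    "page not found": "Update the link or add a redirect.",
    "image missing": "Upload the image again or correct its path.",
    "access denied": "Check the link by hand; it may need a login.",
    "request rejected": "Check the URL for typos.",
    "server error": "Check again later; the fault may be temporary.",
    "unreachable": "Check whether the domain still exists.",
}


class LinkCollector(HTMLParser):
    """Hypothetical helper: records (tag, absolute URL, source line)."""

    def __init__(self, base_url):
        super().__init__()
        self.base_url = base_url
        self.found = []

    def handle_starttag(self, tag, attrs):
        attr = {"a": "href", "img": "src"}.get(tag)
        value = dict(attrs).get(attr)
        if not value:
            return
        url = urljoin(self.base_url, value)
        # Skip mailto:, tel:, and other non-HTTP targets.
        if urlparse(url).scheme in ("http", "https"):
            self.found.append((tag, url, self.getpos()[0]))


def fetch_status(url):
    """Return the HTTP status code, or None if no response arrives."""
    try:
        with urlopen(url, timeout=10) as response:
            return response.status
    except HTTPError as error:
        return error.code
    except (OSError, HTTPException):
        return None


def classify(tag, status):
    """Map a status to a cause (assumed mapping); None means the target works."""
    if status is None:
        return "unreachable"
    if status in (404, 410):
        return "image missing" if tag == "img" else "page not found"
    if status in (401, 403):
        return "access denied"
    if status >= 500:
        return "server error"
    if status >= 400:
        return "request rejected"
    return None


def build_report(html, base_url, get_status=fetch_status):
    """Group broken targets by cause as {cause: [(line, url), ...]}."""
    collector = LinkCollector(base_url)
    collector.feed(html)
    collector.close()
    report = defaultdict(list)
    for tag, url, line in collector.found:
        cause = classify(tag, get_status(url))
        if cause:
            report[cause].append((line, url))
    return dict(report)


# Offline usage: made-up status codes stand in for real requests.
page = """<a href="/old">Old</a>
<img src="logo.png">
<a href="/about">About</a>
<a href="mailto:me@example.com">Mail</a>"""
fake = {"https://example.com/old": 404, "https://example.com/logo.png": 404}
report = build_report(page, "https://example.com/", lambda u: fake.get(u, 200))
for cause, items in report.items():
    for line, url in items:
        print(f"{cause}: line {line}, {url}. {ADVICE[cause]}")
```

The sketch covers a single page. Checking a whole site would also need a crawl of the internal links and a cache, so that each URL is requested only once.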

What’s included

  • Pagespool for Broken Links: Connects to api.pagespool.com

  • broken-link-checker: Use before checking a website or a page for broken links, dead links, 404 errors or missing images, for example after a move or a relaunch, or when a visitor or a search tool reported dead links. Says…

Supabase

Auto-connect

Manage databases, authentication, and storage

Vercel

Auto-connect

Analyze, debug, and manage projects and deployments

Playwright

Browser automation and end-to-end testing MCP server by Microsoft. Enables Claude to interact with web pages, take screenshots, fill forms, click elements, and perform automated browser testing workflows.

Datadog

Auto-connect

Debug and resolve issues using Datadog telemetry

Netlify

Create, deploy, manage, and secure websites on Netlify.

Sentry

Search, query, and debug errors intelligently
