Bronto

Query your observability data in plain language, then turn what you find into monitors, saved searches, and Investigation Reports.

Bronto is an observability data platform built for petabyte scale: sub-second search across 12 months of always-hot retention, with no rehydration and no waiting on archives.

This connector gives Claude direct access to your live telemetry. Ask what's happening in production and Claude works the way an engineer would: it finds the relevant datasets, inspects their schemas and field values, builds precise filters, then searches raw events or aggregates them into trends and percentiles. You describe what you're looking for instead of having to know the query language up front.
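
To make that workflow concrete, here is a minimal local sketch of the same steps (inspect fields, inspect values, filter, aggregate) over an in-memory list. The events, field names, and helper functions are all hypothetical, and the nearest-rank percentile is a stand-in, not necessarily how Bronto computes percentiles.

```python
import math
from collections import defaultdict

# Hypothetical events: field names and values are illustrative, not Bronto's schema.
events = [
    {"ts": 0, "service": "checkout", "latency_ms": 120},
    {"ts": 20, "service": "checkout", "latency_ms": 480},
    {"ts": 45, "service": "search", "latency_ms": 35},
    {"ts": 70, "service": "checkout", "latency_ms": 900},
]


def discover_keys(rows):
    """Inspect the schema: list every field name that appears."""
    return sorted({key for row in rows for key in row})


def key_values(rows, key):
    """Inspect field values: list the distinct values of one field."""
    return sorted({row[key] for row in rows if key in row})


def percentile(values, p):
    """Nearest-rank percentile (an assumption, chosen for simplicity)."""
    ordered = sorted(values)
    rank = max(1, math.ceil(p * len(ordered) / 100))
    return ordered[rank - 1]


def p95_by_bucket(rows, service, bucket_s):
    """Filter to one service, bucket by time, and take p95 latency per bucket."""
    buckets = defaultdict(list)
    for row in rows:
        if row["service"] == service:
            start = row["ts"] // bucket_s * bucket_s
            buckets[start].append(row["latency_ms"])
    return {start: percentile(vals, 95) for start, vals in sorted(buckets.items())}


print(discover_keys(events))                  # ['latency_ms', 'service', 'ts']
print(key_values(events, "service"))          # ['checkout', 'search']
print(p95_by_bucket(events, "checkout", 60))  # {0: 480, 60: 900}
```

Checking the fields and their values first is what keeps the filter precise: it is built from names that exist in the data rather than from guesses.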

Investigations don't have to end when you find the answer. Claude can turn the query that exposed a problem into a monitor so the problem is caught automatically next time, save useful views for your team as timeseries, top-lists, tables, or geomaps, and attach an investigation playbook that runs when the monitor fires, so on-call starts from a diagnosis rather than a blank page. Monitors are always created muted, so nobody gets paged until you've reviewed the monitor in Bronto.
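
The muted-by-default behavior can be sketched as a small model that separates "the condition is met" from "someone gets paged". The Monitor class, its fields, and the firing rules are assumptions for illustration, not Bronto's data model.

```python
from dataclasses import dataclass
from typing import Optional, Sequence


@dataclass
class Monitor:
    """Hypothetical monitor model; not Bronto's API."""
    name: str
    threshold: Optional[float] = None  # assumption: None means a no-data monitor
    playbook: str = ""                 # investigation prompt attached to the monitor
    muted: bool = True                 # new monitors start muted

    def fires(self, samples: Sequence[float]) -> bool:
        if self.threshold is None:
            return len(samples) == 0   # no-data: nothing arrived in the window
        return any(value > self.threshold for value in samples)

    def should_page(self, samples: Sequence[float]) -> bool:
        # A firing monitor only pages once a person has unmuted it.
        return self.fires(samples) and not self.muted


slow = Monitor("checkout latency", threshold=500, playbook="Check recent deploys")
print(slow.should_page([480, 900]))  # False: firing, but still muted
slow.muted = False                   # stands in for the review step in Bronto
print(slow.should_page([480, 900]))  # True
```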

You can also ask about coverage itself: which datasets are ingesting but unmonitored, which are heavily ingested but never searched, which have gone stale, and where errors are concentrated.
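
One way to picture the first three of those coverage questions is as simple rules over per-dataset statistics. This is a sketch only: the DatasetStats fields, the dataset names, and both cutoffs (100 GB for "heavily ingested", 24 hours for "stale") are made-up assumptions rather than Bronto's definitions.

```python
from dataclasses import dataclass

# Hypothetical cutoffs, chosen only for illustration.
HEAVY_GB = 100.0
STALE_HOURS = 24.0


@dataclass
class DatasetStats:
    """Hypothetical per-dataset summary; not Bronto's response format."""
    name: str
    gb_ingested: float
    monitors: int
    searches: int
    hours_since_last_event: float


def coverage_gaps(stats):
    """Return the coverage problems that apply to one dataset."""
    gaps = []
    if stats.hours_since_last_event > STALE_HOURS:
        gaps.append("stale")
    elif stats.monitors == 0:
        # Only counts as "ingesting" when data has arrived recently.
        gaps.append("ingesting but unmonitored")
    if stats.gb_ingested >= HEAVY_GB and stats.searches == 0:
        gaps.append("heavily ingested, never searched")
    return gaps


datasets = [
    DatasetStats("cdn-logs", 850.0, 0, 0, 0.1),
    DatasetStats("api-logs", 40.0, 3, 120, 0.1),
    DatasetStats("legacy-jobs", 2.0, 1, 5, 72.0),
]
for dataset in datasets:
    print(dataset.name, coverage_gaps(dataset))
```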

What Claude can do:

  • Discover datasets, inspect schemas, and search raw telemetry events over any time range
  • Aggregate with counts, sums, averages, percentiles, grouping, and time bucketing
  • Create, find, and re-run saved searches with tags and custom visualizations
  • Create threshold and no-data monitors, muted for review, with optional AI investigation prompts
  • Health-check existing monitors to spot ones that have silently stopped working
  • Audit per-dataset monitoring, search, and ingestion coverage, and pull org-wide error summaries at no search cost

Authentication uses your existing Bronto login (OAuth, SSO, or Google Social), and admins control which login methods are permitted for MCP access. Connect to the endpoint for your data region, EU or US.

Tools

  • create_monitor
  • create_saved_search
  • get_all_datasets_keys
  • get_coverage
  • get_datasets
  • get_datasets_by_name
  • get_error_summary
  • get_key_values
  • get_keys
  • get_saved_searches
  • get_usage
  • run_saved_search
  • search_logs
  • search_monitors
  • timeseries
  • validate_monitors
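
Claude invokes these tools for you, but for a sense of what travels over MCP, here is a minimal sketch that builds the JSON-RPC `tools/call` message an MCP client sends. The tool names come from the list above; the helper function, the call order (inferred from the names), and the empty arguments are assumptions, since each tool's real parameters are described by the server's `tools/list` response.

```python
import json


def tool_call(request_id, name, arguments=None):
    """Hypothetical helper: build an MCP tools/call request as JSON text."""
    return json.dumps({
        "jsonrpc": "2.0",
        "id": request_id,
        "method": "tools/call",
        # Arguments are left empty here; real ones depend on each tool's input schema.
        "params": {"name": name, "arguments": arguments or {}},
    })


# Assumed order for an investigation: datasets, fields, values, then an aggregate.
plan = ["get_datasets", "get_keys", "get_key_values", "timeseries"]
messages = [tool_call(i, name) for i, name in enumerate(plan, start=1)]
for message in messages:
    print(message)
```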

Only use plugins from developers you trust. Anthropic does not control which tools developers make available and cannot verify that they will work as intended or that they won’t change.
