Browser Use

Give Claude a real browser, either your own Chrome or a Browser Use Cloud browser. Use it whenever a task involves a website or web app: browsing, scraping and data extraction, filling forms, testing sites, taking screenshots, or automating web workflows.

  • Installs: 930

Other plugins

Frontend Design

Frontend design skill for UI/UX implementation

Superpowers

Core skills library for Claude Code: TDD, debugging, collaboration patterns, and proven techniques

Code Review

Automated code review for pull requests using multiple specialized agents with confidence-based scoring

Context7

Upstash Context7 MCP server for up-to-date documentation lookup. Connects to Context7's hosted remote MCP server (https://mcp.context7.com/mcp) to pull version-specific documentation and code examples directly from source repositories into your LLM context. No local Node.js or npx is required. Authenticate with Context7 when prompted.
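
To show why a hosted server needs no local runtime, here is a minimal sketch of what a remote MCP client entry might look like. Only the URL comes from this listing. The `mcpServers`, `type`, and `url` keys, the `http` transport value, and the server name `context7` are assumptions about the client's config format, and `remote_server_entry` is a hypothetical helper. This is not the plugin's own configuration.

```python
import json

# Hosted endpoint given in the plugin description.
CONTEXT7_URL = "https://mcp.context7.com/mcp"


def remote_server_entry(url: str) -> dict:
    """Hypothetical helper: describe a remote MCP server by URL only."""
    # Assumption: the client accepts "type" and "url" keys for remote servers.
    # There is no command to launch, so no local process is started.
    return {"type": "http", "url": url}


# Assumption: servers live under "mcpServers"; "context7" is an arbitrary name.
config = {"mcpServers": {"context7": remote_server_entry(CONTEXT7_URL)}}
config_json = json.dumps(config, indent=2)
print(config_json)
```

The entry holds no credentials, since authentication with Context7 happens when prompted.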

Code Simplifier

Agent that simplifies and refines code for clarity, consistency, and maintainability while preserving functionality

Playwright

Browser automation and end-to-end testing MCP server by Microsoft. Enables Claude to interact with web pages, take screenshots, fill forms, click elements, and perform automated browser testing workflows.