Bruno

Discover, inspect, edit, and run your Bruno API collections from Claude. Requests, folders, and environments stay as plain files on your machine.

What’s included

Bruno: a connector that runs on your computer.

Other plugins

Atlassian

Auto-connect

Search, read, and update Jira, Confluence, Bitbucket, Loom, and other Atlassian apps with your existing Atlassian permissions.

Linear

Auto-connect

Manage issues, projects, and team workflows in Linear.

Small Business

Pre-built workflows to help you run and grow your small business. Supports most of the tools you already use. You approve every step that touches money or customers. Install it, then ask Claude to help you get onboarded.

Google Drive

Search, read, and upload files instantly.

Microsoft 365

Access SharePoint, OneDrive, Outlook, and Teams directly in Claude.

Slack

Auto-connect

Send messages, create canvases, and fetch Slack data.
