Bubble Letter Generator

Turn a name, a list of names, a few words or the alphabet into bubble letters: a colored sign, graffiti-style lettering, a coloring page for each name, or letters to cut out for a wall. The result comes as a PDF to print, a picture of a single sign and an SVG for cutting machines.

What’s included

  • Pagespool for FontForge: Connects to api.pagespool.com

  • bubble-letter-generator: Use when someone wants a name, a list of names, a few words or the alphabet in bubble letters, balloon letters, puffy letters or graffiti letters, for a door sign, name tags, coat hooks, place cards,…

Other plugins

Adobe

Design, combine, and edit with Adobe pro tools

Small Business

Pre-built workflows to help you run and grow your small business. Supports most of the tools you already use. You approve every step that touches money or customers. Install it, then ask Claude to help you get onboarded.

Miro

Access and create new content on Miro boards

Google Drive

Search, read, and upload files instantly

Microsoft 365

Access SharePoint, OneDrive, Outlook, and Teams directly in Claude

Canva

Search, create, autofill, and export Canva designs
