Bubble

Build web and native mobile apps from Claude, with the database, user accounts, and hosting included. You can see and change every part of them visually.

With the Bubble MCP (Model Context Protocol) integration, currently in beta, Claude can create a new app in your Bubble account or connect to one you already have, then build the screens and logic you describe. It shares preview links so you can watch the app take shape.

Your app runs on Bubble, so there's no separate database, login system, or host to set up. User accounts, hosting, security, and privacy rules that control who sees what all come included. Your web app and your iOS and Android apps share one backend. When you're ready to launch, you deploy in one click from the Bubble editor, which is also where you publish to the App Store and Google Play Store.

Bubble is a fully visual app builder, so everything Claude builds stays visible and editable in the editor. You can read your app's logic as plain-language steps, fix what's off yourself, and keep changing the app long after the chat ends. No code required.

You can also ask Claude to:

- Connect your app to other services, like Stripe or your own API

- Match a design from a Figma file or a screenshot

- Look up records in your app's development or live database

- Clear out workflows and fields you no longer use

- Import an app you started in Claude Code and keep building on it visually
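Building on Bubble needs no code, but "your own API" in the list above is a service you run yourself. Here is a minimal sketch of what such a service might look like, assuming it returns JSON and checks a shared key. The /price path, the X-Api-Key header, the plan names, and the prices are all hypothetical and are not Bubble requirements.

```python
import hmac
import json
from http.server import BaseHTTPRequestHandler, HTTPServer
from urllib.parse import parse_qs, urlparse

# Hypothetical values, for illustration only.
API_KEY = "replace-me"
PRICES_IN_CENTS = {"basic": 900, "pro": 2900}


def route(path, key):
    """Return (HTTP status, JSON-serializable body) for a GET request."""
    # Compare in constant time so response timing doesn't leak the key.
    if not hmac.compare_digest(key.encode(), API_KEY.encode()):
        return 401, {"error": "unauthorized"}
    url = urlparse(path)
    if url.path != "/price":  # hypothetical endpoint
        return 404, {"error": "not found"}
    plan = parse_qs(url.query).get("plan", [""])[0]
    if plan not in PRICES_IN_CENTS:
        return 400, {"error": "unknown plan"}
    return 200, {"plan": plan, "cents": PRICES_IN_CENTS[plan]}


class Handler(BaseHTTPRequestHandler):
    def do_GET(self):
        # The header name is an assumption; use whatever your API expects.
        status, body = route(self.path, self.headers.get("X-Api-Key", ""))
        payload = json.dumps(body).encode()
        self.send_response(status)
        self.send_header("Content-Type", "application/json")
        self.send_header("Content-Length", str(len(payload)))
        self.end_headers()
        self.wfile.write(payload)


def serve(port=8000):
    """Serve requests on localhost until interrupted."""
    HTTPServer(("127.0.0.1", port), Handler).serve_forever()
```

Calling serve() starts it locally for testing. Because the app itself runs on Bubble, a real endpoint would need a publicly reachable address and a production-grade server rather than Python's built-in one.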

More than 6 million builders use Bubble, including founders and teams building SaaS products, marketplaces, client portals, and internal tools. Building through Claude doesn't use Bubble AI credits, though your Claude plan's usage limits may apply. Getting started is free.

Tools

  • acknowledge_undo_recovery
  • apply_changes
  • assign_style
  • bulk_create_things
  • change_workflow_item_type
  • check_app_issues
  • check_app_name
  • check_node_issues
  • create_action
  • create_api_call
  • create_api_collection
  • create_app
  • create_branch
  • create_color_token
  • create_conditional
  • create_custom_state
  • create_data_type
  • create_element
  • create_event
  • create_field
  • create_font_token
  • create_global_expression
  • create_mobile_view
  • create_option
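Claude calls these tools for you, so you never write the requests yourself. For a rough picture of what happens underneath, this sketch builds the JSON-RPC messages an MCP client uses to list tools and call them by name. The tool names come from the list above; the tool arguments, connection handshake, transport, and sign-in are left out.

```python
import itertools
import json

_ids = itertools.count(1)  # each request needs its own id


def request(method, params=None):
    """Build a JSON-RPC 2.0 request as a dictionary."""
    message = {"jsonrpc": "2.0", "id": next(_ids), "method": method}
    if params is not None:
        message["params"] = params
    return message


def call_tool(name, arguments):
    """Build an MCP tools/call request for the named tool."""
    return request("tools/call", {"name": name, "arguments": arguments})


messages = [
    # Ask the server which tools it offers and what input each accepts.
    request("tools/list"),
    # Arguments are left empty here; fill them in from each tool's input schema.
    call_tool("check_app_name", {}),
    call_tool("create_app", {}),
]

for message in messages:
    print(json.dumps(message))
```

The real arguments for each tool are described by the input schema the server returns from tools/list, so a client reads them from there instead of guessing.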

Only use plugins from developers you trust. Anthropic does not control which tools developers make available and cannot verify that they will work as intended or that they won’t change.
