Buffer

Plan, schedule and analyze your social media posts

Buffer is a social media tool for planning, scheduling and analyzing your posts. Connect it once, and Claude can work across every channel in your Buffer account.

Ask Claude to:

* Turn notes, docs, blog posts and meeting transcripts into posts for each channel

* Check what’s performing: see reactions, comments and reach, either aggregated across channels and date ranges or post by post

* Add posts to your queue, schedule them for a specific time, or publish them right away

* Save ideas to your Ideas board and turn them into posts when you’re ready

* Keep content organized with reusable templates and tags

Works with all major social networks and publishing platforms: Instagram, Facebook, LinkedIn, X, TikTok, YouTube, Pinterest, Threads, Bluesky, Mastodon, Google Business Profile and Substack.

Want to review before anything goes out? Ask Claude to save posts as drafts, and nothing publishes until you approve it in Buffer. Otherwise, scheduled posts publish automatically.

Built for small businesses, creators and marketing teams who want to post to social media consistently and better understand how their content performs.

Tools

  • create_idea
  • create_post
  • delete_post
  • edit_post
  • get_account
  • get_aggregated_post_metrics
  • get_channel
  • get_post
  • list_channels
  • list_idea_groups
  • list_ideas
  • list_posts
  • get_post_template
  • list_post_templates
  • create_post_template
  • update_post_template
  • delete_post_template
  • get_tag
  • list_tags
  • create_tag
  • update_tag
  • delete_tag

Only use plugins from developers you trust. Anthropic does not control which tools developers make available and cannot verify that they will work as intended or that they won’t change.
