Build Once AI Pages

Publish and host web pages from your AI: one step puts an HTML page or a small static site online at its own address, ready to share. Update it at the same address or take it down later.

What’s included

  • Buildonce: Connects to mcp.buildonce.ai

  • publish-and-host: Publish and host a web page made in this conversation with Build Once AI Pages: it goes online at its own Build Once address in one step, ready to share with a link. Use when someone asks to publish,…

Google Drive

Search, read, and upload files instantly

Microsoft 365

Access SharePoint, OneDrive, Outlook, and Teams directly in Claude

Slack

Auto-connect

Send messages, create canvases, and fetch Slack data

Notion

Auto-connect

Connect your Notion workspace to search and update it, and to power workflows across tools

Atlassian

Auto-connect

Search, read, and update Jira, Confluence, Bitbucket, Loom, and other Atlassian apps with your existing Atlassian permissions

Shopify

Build, manage, and analyze your Shopify store
