Build with WordPress

Craft production-grade WordPress sites and applications, from themes and plugins to commerce and deployment.

Build WordPress themes, plugins, custom blocks, and online stores with Claude. Claude writes clean, well-structured code, whether you're scaffolding a block plugin, modifying a theme, adding commerce to a site, or starting a brand-new project.

The plugin includes a guided site builder that takes you from an idea to a working site. It also includes a site auditor that checks accessibility, design, and performance, fixes the issues it finds, then re-checks until everything passes. Skills for WooCommerce and Jetpack let you add commerce, preview your site, and deploy it.
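
The auditor's check, fix, and re-check cycle can be pictured as a simple loop. What follows is a minimal sketch, not the plugin's actual code: the Check type, the audit function, the two sample rules (a missing page language and images without a loading attribute), the assumed language "en", and the max_rounds limit are all hypothetical, and the regular expressions stand in for real HTML analysis.

```python
import re
from dataclasses import dataclass
from typing import Callable


@dataclass(frozen=True)
class Check:
    """Hypothetical audit rule: a pass/fail test paired with a fix."""
    name: str
    passes: Callable[[str], bool]
    fix: Callable[[str], str]


# Match opening tags that lack the attribute (simplified; not a full HTML parser).
HTML_NO_LANG = re.compile(r"<html(?![^>]*\blang=)")
IMG_NO_LOADING = re.compile(r"<img(?![^>]*\bloading=)")

# Hypothetical sample rules, one for accessibility and one for performance.
CHECKS = [
    Check(
        "accessibility: page language",
        lambda html: HTML_NO_LANG.search(html) is None,
        # Assumption: the site is in English.
        lambda html: HTML_NO_LANG.sub('<html lang="en"', html),
    ),
    Check(
        "performance: image loading",
        lambda html: IMG_NO_LOADING.search(html) is None,
        lambda html: IMG_NO_LOADING.sub('<img loading="lazy"', html),
    ),
]


def audit(html: str, checks: list[Check], max_rounds: int = 5) -> tuple[str, list[str]]:
    """Fix failing checks and re-run all of them until none fail.

    Returns the final HTML and the names of any checks still failing.
    max_rounds is an assumed safeguard against fixes that never converge.
    """
    for _ in range(max_rounds):
        failing = [check for check in checks if not check.passes(html)]
        if not failing:
            return html, []
        for check in failing:
            html = check.fix(html)
    # Out of rounds: report whatever still fails.
    return html, [check.name for check in checks if not check.passes(html)]


page = '<html><body><img src="team.jpg"></body></html>'
fixed, remaining = audit(page, CHECKS)
print(fixed)      # <html lang="en"><body><img loading="lazy" src="team.jpg"></body></html>
print(remaining)  # []
```

The sketch re-runs every check each round, not just the ones that failed, because a fix for one rule can break another.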

How to use: Ask Claude to build a WordPress project, and the relevant skills activate automatically. Try prompts like "I need a custom block that displays team member cards," "Help me plan a WooCommerce store for my bakery," "I want my site to feel more modern and clean," or "Check my site for accessibility and performance issues." The plugin works with WordPress Studio for previews and deployment.

Other plugins

Frontend Design

Frontend design skill for UI/UX implementation

Superpowers

Core skills library for Claude Code: TDD, debugging, collaboration patterns, and proven techniques

Code Review

Automated code review for pull requests using multiple specialized agents with confidence-based scoring

Context7

Upstash Context7 MCP server for up-to-date documentation lookup. Connects to Context7's hosted remote MCP server (https://mcp.context7.com/mcp) to pull version-specific documentation and code examples directly from source repositories into your LLM context. No local Node.js or npx required. Authenticate with Context7 when prompted.

Code Simplifier

Agent that simplifies and refines code for clarity, consistency, and maintainability while preserving functionality

Playwright

Browser automation and end-to-end testing MCP server by Microsoft. Enables Claude to interact with web pages, take screenshots, fill forms, click elements, and perform automated browser testing workflows.