Buildkite

Official Buildkite skills for Claude Code, Cursor, and other AI coding agents, covering pipelines, migration, preflight, the agent runtime, the CLI, and the API

  • Installs: 590

Other plugins

Frontend Design

Frontend design skill for UI/UX implementation

Superpowers

Core skills library for Claude Code: TDD, debugging, collaboration patterns, and proven techniques

Code Review

Automated code review for pull requests using multiple specialized agents with confidence-based scoring
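
One way confidence-based scoring across several agents could work is to merge duplicate findings and report only those at or above a cutoff. The following is a minimal sketch of that idea, not the plugin's actual logic: the Finding record, the filter_findings helper, and the agent names are hypothetical, while the 0 to 100 scale and the default threshold of 80 are the ones the Code Review plugin uses.

```python
from dataclasses import dataclass


@dataclass(frozen=True)
class Finding:
    """Hypothetical record of one issue reported by one review agent."""
    agent: str
    location: str
    message: str
    confidence: int  # Scale: 0 (false positive) to 100 (certain)


def filter_findings(findings, threshold=80):
    """Hypothetical helper: merge duplicates, then drop low-confidence findings."""
    best = {}
    for finding in findings:
        # Treat the same message at the same location as one issue,
        # keeping the highest-confidence report of it.
        key = (finding.location, finding.message)
        if key not in best or finding.confidence > best[key].confidence:
            best[key] = finding
    kept = [f for f in best.values() if f.confidence >= threshold]
    # List the most confident findings first.
    return sorted(kept, key=lambda f: f.confidence, reverse=True)


# Illustrative input; agent names and locations are made up.
reported = filter_findings([
    Finding("bugs", "app.py:10", "possible None access", 70),
    Finding("history", "app.py:10", "possible None access", 90),
    Finding("style", "app.py:22", "unclear name", 40),
])
for item in reported:
    print(item.location, item.message, item.confidence)
```

Raising the threshold yields fewer but more confident comments, at the cost of missing some real issues.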

Context7

Upstash Context7 MCP server for up-to-date documentation lookup. It connects to Context7's hosted remote MCP server (https://mcp.context7.com/mcp) and pulls version-specific documentation and code examples directly from source repositories into your LLM context, with no local Node.js or npx required. Authenticate with Context7 when prompted.
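
To show why no local runtime is needed, here is a minimal sketch that builds a client entry for a remote MCP server. Only the URL comes from the listing; the mcpServers, type, and url keys and the context7 entry name are assumptions based on a common client config shape, so check your client's documentation for the exact format.

```python
import json

# Assumed config shape: key names vary between MCP clients.
config = {
    "mcpServers": {
        "context7": {  # Hypothetical entry name
            "type": "http",  # Assumed label for a remote HTTP transport
            "url": "https://mcp.context7.com/mcp",
        }
    }
}

# Serialize the entry as indented JSON and print it.
config_json = json.dumps(config, indent=2)
print(config_json)
```

The entry holds a URL rather than a command to launch, so the client talks to the hosted server instead of starting a local process.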

Code Simplifier

Agent that simplifies and refines code for clarity, consistency, and maintainability while preserving functionality

Playwright

Microsoft's MCP server for browser automation and end-to-end testing. Lets Claude interact with web pages, take screenshots, fill forms, click elements, and run automated browser testing workflows.