Bulk Edit Listings for Etsy

Bulk edit Etsy listings: change prices, add tags, set the category, colour or occasion, and switch the shipping profile on many listings at once. Compare every listing before and after, schedule the change for later, and undo edits.
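
The preview, approve and undo cycle is easiest to see with prices. This is a minimal sketch, not the plugin's own code or Etsy's API. The function names, listing IDs and sample prices are hypothetical, listings live in an in-memory dictionary, and a two-decimal currency with half-up rounding is assumed.

```python
from decimal import Decimal, ROUND_HALF_UP

CENT = Decimal("0.01")  # assumption: two-decimal currency, rounded half up


def plan_prices(prices, percent=None, fixed=None):
    """Hypothetical helper: return {listing_id: (old, new)} without changing anything."""
    if (percent is None) == (fixed is None):
        raise ValueError("give exactly one of percent or fixed")
    plan = {}
    for listing_id, old in prices.items():
        new = fixed if fixed is not None else old * (1 + percent / 100)
        plan[listing_id] = (old, new.quantize(CENT, rounding=ROUND_HALF_UP))
    return plan


def preview(plan):
    """Hypothetical helper: render the plan as a before and after table."""
    rows = [f"{'listing':<10}{'before':>8}{'after':>8}"]
    rows += [f"{lid:<10}{old:>8}{new:>8}" for lid, (old, new) in plan.items()]
    return "\n".join(rows)


def apply_plan(prices, plan, approved):
    """Hypothetical helper: write the new prices only if the seller approved."""
    if not approved:
        return False
    for listing_id, (_, new) in plan.items():
        prices[listing_id] = new
    return True


def undo_plan(prices, plan):
    """Hypothetical helper: put back the old prices recorded in the plan."""
    for listing_id, (old, _) in plan.items():
        prices[listing_id] = old


# Hypothetical listings: raise both prices by 10%, then revert.
shop = {"mug": Decimal("12.50"), "print": Decimal("8.99")}
raise_plan = plan_prices(shop, percent=Decimal("10"))
print(preview(raise_plan))
apply_plan(shop, raise_plan, approved=True)
undo_plan(shop, raise_plan)
```

The sketch undoes from the recorded old values rather than by applying the opposite percentage, because the two are not equivalent: 12.50 raised by 10% is 13.75, and 13.75 lowered by 10% rounds to 12.38.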

What’s included

  • Makebox: Connects to mcp.makebox.ai

  • bulk-edit-attributes: Set the category, colour, occasion or holiday on many Etsy listings at once, with a preview and approval. Use when a seller wants to fill in attributes in bulk, move listings to another category, or c…
  • bulk-edit-prices: Change prices on many Etsy listings at once, by a percentage or to one fixed price, with a before-and-after table and approval. Use when a seller wants to raise, lower or set prices for several listings…
  • bulk-edit-tags: Add tags to many Etsy listings at once, clear all their tags, or set materials, with a preview and approval. Use when a seller wants the same tag or material on several listings, seasonal tags across…
  • change-shipping-profile: Move several Etsy listings to another delivery profile, with the rates buyers will pay shown first. Use when a seller wants to change shipping, switch the shipping profile or fix postage on many listi…
  • schedule-bulk-edit: Schedule price, tag or attribute changes for many Etsy listings to go live at a chosen day and time, or show and cancel what is planned. Use when a seller wants a bulk change later, overnight, or on…
  • undo-bulk-edit: Undo a bulk edit of Etsy listings and put back the old prices, tags or materials. Use when a seller says undo, revert or go back, or says that a bulk change was a mistake.
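
The tagging and scheduling skills listed above can be combined: queue a tag change for a chosen time, show what is planned, cancel a job, and run the rest when they fall due. This is a minimal sketch, not how Makebox implements it. The class and function names, listing IDs and tags are hypothetical, the queue is held in memory, times are in UTC, and a cap of 13 tags per listing is assumed.

```python
from dataclasses import dataclass, field
from datetime import datetime, timezone

MAX_TAGS = 13  # assumption: per-listing tag cap


def add_tags(tags_by_listing, listing_ids, new_tags):
    """Hypothetical helper: append tags, skipping duplicates and full listings."""
    for listing_id in listing_ids:
        current = tags_by_listing[listing_id]
        for tag in new_tags:
            if tag not in current and len(current) < MAX_TAGS:
                current.append(tag)


@dataclass
class Job:
    """Hypothetical record of one planned tag change."""
    job_id: int
    run_at: datetime
    listing_ids: list
    tags: list


@dataclass
class Schedule:
    """Hypothetical in-memory queue of planned changes."""
    jobs: dict = field(default_factory=dict)
    next_id: int = 1

    def add(self, run_at, listing_ids, tags):
        """Queue a change and return its ID."""
        job = Job(self.next_id, run_at, listing_ids, tags)
        self.jobs[job.job_id] = job
        self.next_id += 1
        return job.job_id

    def planned(self):
        """List pending jobs, earliest first."""
        return sorted(self.jobs.values(), key=lambda job: job.run_at)

    def cancel(self, job_id):
        """Remove a pending job; return False if it was not queued."""
        return self.jobs.pop(job_id, None) is not None

    def run_due(self, now, tags_by_listing):
        """Apply and dequeue every job whose time has come; return how many ran."""
        due = [job for job in self.planned() if job.run_at <= now]
        for job in due:
            add_tags(tags_by_listing, job.listing_ids, job.tags)
            del self.jobs[job.job_id]
        return len(due)


# Hypothetical listings: queue two seasonal changes, cancel one, run the other.
listing_tags = {"mug": ["ceramic"], "print": ["gift"]}
schedule = Schedule()
schedule.add(datetime(2030, 12, 1, 2, 0, tzinfo=timezone.utc), ["mug", "print"], ["gift"])
later = schedule.add(datetime(2030, 12, 26, 2, 0, tzinfo=timezone.utc), ["mug"], ["sale"])
schedule.cancel(later)
schedule.run_due(datetime(2030, 12, 1, 3, 0, tzinfo=timezone.utc), listing_tags)
print(listing_tags)
```

Passing the current time into run_due, instead of reading the clock inside it, makes it possible to check what an overnight change would do without waiting for it.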

Other plugins

Shopify

Build, manage, and analyze your Shopify store

HubSpot

CRM context for every answer, insight, and action

Small Business

Pre-built workflows to help you run and grow your small business. Supports most of the tools you already use. You approve every step that touches money or customers. Install it, then ask Claude to help you get onboarded.

Windsor.ai for E-commerce

Report on and update your shopping feeds, marketplaces and stores from Claude through Windsor.ai: Google Merchant Center, Amazon Seller Central, Shopify, WooCommerce, Klaviyo and BigCommerce. Ask about Merchant Center product issues, Amazon sales by ASIN, sales, orders, average order value, top products, stock and Klaviyo revenue. Add, update and delete Google Merchant Center products; update Amazon listings and prices; update Shopify products, inventory, discounts, collections and tags; and…

Sales

Prep for calls, summarize them and follow up, research accounts, review deals and pipeline, and write the forecast, using uploaded files or the CRM, email, calendar and chat tools your team already uses. When you ask, it updates records, drafts or sends email, posts to chat and books meetings.

Squarespace

Find a domain name for your next idea, and run your Squarespace store's orders, products and customers, all from Claude.
