Bulk Photo & Video Upload for Etsy

Upload photos and videos from a folder to many Etsy listings. Claude matches each file to the right listing, you check the match, then the files are added. Set the main photo and write alt text too.
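
The page does not say how Claude matches files to listings, so here is a minimal sketch of one way a match-then-check step could work. It assumes each listing has a SKU made only of letters and digits and that the SKU appears in the file name. The function propose_matches, the SKUs and the file names are all hypothetical, and nothing here calls Etsy or Makebox.

```python
import re
from pathlib import PurePath


def propose_matches(filenames, skus):
    """Hypothetical helper: group files by SKU and set aside unclear ones."""
    matched = {}
    unresolved = []
    for name in filenames:
        # Split the name (without its extension) into lowercase words.
        words = set(re.split(r"[^a-z0-9]+", PurePath(name).stem.lower()))
        # Assumption: a SKU shows up as a whole word in the file name.
        hits = [sku for sku in skus if sku.lower() in words]
        if len(hits) == 1:
            matched.setdefault(hits[0], []).append(name)
        else:
            # No SKU, or more than one: leave the decision to the seller.
            unresolved.append(name)
    return matched, unresolved


# Hypothetical SKUs and file names, for illustration only.
skus = ["MUG01", "TOTE02"]
files = ["mug01_front.jpg", "MUG01-side.jpg", "tote02.mp4", "IMG_4410.jpg"]

matched, unresolved = propose_matches(files, skus)
for sku, names in matched.items():
    print(sku, names)
print("Needs review:", unresolved)
```

The sketch only proposes a plan. Files that match no listing, or more than one, are set aside rather than guessed, so the seller can check everything before any file is added.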

What’s included

  • Makebox: Connects to mcp.makebox.ai

  • add-listing-videos: Add a video from the computer or a link to an Etsy listing, or swap the video that is there. Use when a seller wants to upload, replace or remove a listing video, or asks what video Etsy accepts.
  • bulk-upload-photos: Upload product photos from a folder or links to one or many Etsy listings, matching each file to its listing first. Use when a seller wants to add, bulk upload or import photos to Etsy listings, or ha…
  • find-photo-gaps: Find Etsy listings with few photos, no video, no alt text or a weak main photo, and list what to add first. Use when a seller asks which listings need better photos, wants a photo audit, or has new ph…
  • main-photo-and-alt-text: Choose the main photo of an Etsy listing and write alt text for its photos. Use when a seller asks which photo should be first, wants to change the main image, or needs alt text or image descriptions…
  • photos-for-options: Link listing photos to options such as colours or styles on Etsy, so buyers see the right picture when they choose. Use when a seller wants variation photos, a photo for each colour, or says the pictu…
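
The kind of audit described for find-photo-gaps can be sketched as a simple checklist. This is an illustration, not the plugin's own logic: the Listing fields, the five-photo threshold and the rule of ranking by number of gaps are all assumptions. The "weak main photo" check is left out because it needs a judgement about the image itself.

```python
from dataclasses import dataclass

MIN_PHOTOS = 5  # Assumption: what counts as "few photos" is not stated.


@dataclass
class Listing:
    """Hypothetical listing record, not an Etsy or Makebox data type."""
    title: str
    alt_texts: list  # One entry per photo; "" means alt text is missing.
    has_video: bool


def find_gaps(listing):
    """Return the gaps found in a single listing."""
    gaps = []
    if len(listing.alt_texts) < MIN_PHOTOS:
        gaps.append("few photos")
    if not listing.has_video:
        gaps.append("no video")
    if any(not text.strip() for text in listing.alt_texts):
        gaps.append("missing alt text")
    return gaps


def audit(listings):
    """List only listings with gaps, those with the most gaps first."""
    report = [(item.title, find_gaps(item)) for item in listings]
    report = [row for row in report if row[1]]
    return sorted(report, key=lambda row: len(row[1]), reverse=True)


# Hypothetical shop data, for illustration only.
shop = [
    Listing("Art print", ["Framed print"] * 5, has_video=False),
    Listing("Tote bag", ["Canvas tote"] * 6, has_video=True),
    Listing("Mug", ["Blue mug", ""], has_video=False),
]

report = audit(shop)
for title, gaps in report:
    print(title, gaps)
```

Ranking by the number of gaps is the simplest way to decide what to add first; a seller might instead rank by which listings matter most to the shop.
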