Business API Inbox for WhatsApp

Manage your TimelinesAI WhatsApp Business API inbox from Claude: find the chats that need a reply, then respond, send approved templates, and label, assign, or close chats. The plugin is built for sales and support teams.

You need a WhatsApp Business API number connected to TimelinesAI. No number yet? You can set one up in TimelinesAI. Every action runs under your TimelinesAI permissions. Messages go to real recipients, so check them before sending.
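
The workflow of finding chats that need a reply and checking each message before it goes out can be pictured with a minimal sketch. Every name in it (Chat, needs_reply, send_if_approved, and the approve and send callbacks) is hypothetical and is not the TimelinesAI API. The rule that an open chat needs a reply when the customer wrote last is also an assumption.

```python
from dataclasses import dataclass
from typing import Callable, List


# Hypothetical chat record, not the TimelinesAI data model.
@dataclass
class Chat:
    chat_id: str
    last_sender: str  # assumed values: "customer" or "agent"
    closed: bool = False


def needs_reply(chats: List[Chat]) -> List[Chat]:
    # Assumed rule: the chat is open and the customer sent the last message.
    return [c for c in chats if not c.closed and c.last_sender == "customer"]


def send_if_approved(
    chat: Chat,
    draft: str,
    approve: Callable[[Chat, str], bool],
    send: Callable[[str, str], None],
) -> bool:
    # Nothing is sent unless the reviewer approves this exact draft.
    if not approve(chat, draft):
        return False
    send(chat.chat_id, draft)
    return True


inbox = [
    Chat("a", "customer"),
    Chat("b", "agent"),
    Chat("c", "customer", closed=True),
    Chat("d", "customer"),
]

outbox = []  # stands in for real delivery
for chat in needs_reply(inbox):
    send_if_approved(
        chat,
        "Thanks, we are looking into it.",
        approve=lambda c, text: c.chat_id == "a",  # reviewer approves chat "a" only
        send=lambda chat_id, text: outbox.append((chat_id, text)),
    )

print(outbox)
```

Keeping the approval step separate from the send step means a rejected draft never reaches a customer.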

  • Made by IniTech Software (TimelinesAI)

Other plugins

Frontend Design

Frontend design skill for UI/UX implementation

Superpowers

Core skills library for Claude Code: test-driven development (TDD), debugging, collaboration patterns, and proven techniques

Code Review

Automated code review for pull requests using multiple specialized agents with confidence-based scoring

Context7

Upstash Context7 MCP server for up-to-date documentation lookup. Connects to Context7's hosted remote MCP server (https://mcp.context7.com/mcp) to pull version-specific documentation and code examples directly from source repositories into your LLM context. No local Node.js or npx is required. Authenticate with Context7 when prompted.
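
As a rough sketch of what connecting to a remote server involves, the snippet below builds a client configuration entry that points at the hosted URL. Only the URL comes from this listing. The mcpServers, type, and url keys and the context7 entry name are assumptions based on a common MCP client layout, and installing the plugin may take care of this step for you.

```python
import json

# Assumed config layout; check your MCP client's documentation for the exact keys.
config = {
    "mcpServers": {
        "context7": {  # hypothetical entry name
            "type": "http",  # assumed transport for a remote server
            "url": "https://mcp.context7.com/mcp",
        }
    }
}

# Serialize to JSON text suitable for a client config file.
config_json = json.dumps(config, indent=2)
print(config_json)
```

The entry holds a URL rather than a command to launch, which is why no local Node.js or npx process is needed.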

Code Simplifier

Agent that simplifies and refines code for clarity, consistency, and maintainability while preserving functionality

Playwright

Browser automation and end-to-end testing MCP server by Microsoft. Lets Claude interact with web pages, take screenshots, fill forms, click elements, and run automated browser testing workflows.