Business Context Skills - Automations.app

12 business context skills for shared business knowledge, KPI definitions, account mapping, audience context, currencies, targets, reporting rules, privacy and AI-agent analysis.

What’s included

  • business-context-account-mapping: Build a safe mapping of businesses, client workspaces, source accounts, properties and permitted reporting groups.
  • business-context-agent-brief: Prepare a concise, scoped business context brief for an AI assistant using authorized facts, metric definitions and assumptions.
  • business-context-audience-segments: Draft business audience definitions and segment inclusion rules for analysis without profiling individuals or exposing personal information.
  • business-context-conflict-freshness: Audit business definitions, targets and notes for conflicting scope, approval, version and effective dates; draft a resolution plan.
  • business-context-currency-timezone: Specify reporting currency, FX source and date, time zone and calendar cutoffs without silently combining incompatible metrics.
  • business-context-intake: Turn business notes into clear, reusable context records with facts, evidence, scope, owner and effective dates.
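
To make the intake and conflict-freshness descriptions concrete, here is a minimal sketch of one way a context record and a date-based audit could look. It is not how these skills are implemented. The fact, evidence, scope, owner and effective-date fields come from the list; the class name, the key field, the helper functions, the inclusive date ranges and all sample values are hypothetical, and approval and version checks are left out.

```python
from dataclasses import dataclass
from datetime import date
from itertools import combinations
from typing import Optional


# Hypothetical record shape, for illustration only.
@dataclass(frozen=True)
class ContextRecord:
    key: str                             # assumed field: what the fact is about
    fact: str
    evidence: str
    scope: str
    owner: str
    effective_from: date
    effective_to: Optional[date] = None  # None means open-ended


def overlaps(a: ContextRecord, b: ContextRecord) -> bool:
    """True if the two date ranges share at least one day (assumed inclusive)."""
    a_end = a.effective_to or date.max
    b_end = b.effective_to or date.max
    return a.effective_from <= b_end and b.effective_from <= a_end


def find_conflicts(records):
    """Pairs with the same key and scope, different facts and overlapping dates."""
    return [
        (a, b)
        for a, b in combinations(records, 2)
        if a.key == b.key and a.scope == b.scope
        and a.fact != b.fact and overlaps(a, b)
    ]


def find_expired(records, today: date):
    """Records whose end date is earlier than `today`."""
    return [r for r in records
            if r.effective_to is not None and r.effective_to < today]


# Made-up sample data.
records = [
    ContextRecord("reporting_currency", "USD", "finance memo", "client-a",
                  "finance", date(2024, 1, 1), date(2024, 12, 31)),
    ContextRecord("reporting_currency", "EUR", "kickoff notes", "client-a",
                  "marketing", date(2024, 10, 1)),
    ContextRecord("reporting_currency", "GBP", "contract", "client-b",
                  "finance", date(2024, 1, 1)),
]

for a, b in find_conflicts(records):
    print(f"conflict: {a.key} {a.scope} {a.fact} vs {b.fact}")
# conflict: reporting_currency client-a USD vs EUR

for r in find_expired(records, date(2025, 3, 1)):
    print(f"expired: {r.key} {r.fact}")
# expired: reporting_currency USD
```

The GBP record is not flagged because it belongs to a different scope. In this sketch conflicts are only reported, never resolved automatically, so the owners on each record can decide which fact stands.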

Notion

Auto-connect

Connect your Notion workspace to search, update, and power workflows across tools.

Vercel

Auto-connect

Analyze, debug, and manage projects and deployments.

Granola

Auto-connect

The AI notepad for meetings, now in Claude. Ask about your notes, transcripts and meeting context.

Context7

Up-to-date docs for LLMs and AI code editors.

Zoom for Claude

Auto-connect

Search, recap, and act on your Zoom meetings.

Small Business

Pre-built small business workflows to help you run and grow your business. Supports most of the tools you already use. You approve every step that touches money or customers. Install it, then ask Claude to help you get onboarded.
