Business Websites by Sitelas

Build and run your business website from Claude. Made for plumbers, electricians, HVAC contractors, roofers, handymen, painters, landscapers, movers, auto shops, spas, gyms, clinics, and other local businesses. Includes quote forms, replies to new enquiries drafted in Claude, price and service updates by chat, and your own domain.

Other plugins

Frontend Design

Frontend design skill for UI/UX implementation

Superpowers

Core skills library for Claude Code: TDD, debugging, collaboration patterns, and proven techniques

Code Review

Automated code review for pull requests using multiple specialized agents with confidence-based scoring

Context7

Upstash Context7 MCP server for up-to-date documentation lookup. Connects to Context7's hosted remote MCP server (https://mcp.context7.com/mcp) to pull version-specific documentation and code examples directly from source repositories into your LLM context. No local Node.js or npx is required. Authenticate with Context7 when prompted.
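
To show why a hosted server needs no local runtime, here is a minimal sketch of what a client-side entry for it might look like. Only the URL comes from this listing. The key names ("mcpServers", "type", "url"), the "http" transport value, the entry name "context7", and the helper remote_server_config are assumptions for illustration, not the plugin's actual configuration.

```python
import json

# Endpoint given in the Context7 listing.
CONTEXT7_URL = "https://mcp.context7.com/mcp"


def remote_server_config(name: str, url: str) -> dict:
    """Hypothetical helper: describe a remote MCP server by its URL alone."""
    # Assumption: the client expects "mcpServers", "type", and "url" keys,
    # and accepts "http" as the transport. Check your client's documentation.
    # There is no "command" entry, so no local process is specified.
    return {"mcpServers": {name: {"type": "http", "url": url}}}


# "context7" is an assumed entry name.
config = remote_server_config("context7", CONTEXT7_URL)
print(json.dumps(config, indent=2))
```

The sketch stores no credentials, since authentication with Context7 happens when prompted.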

Code Simplifier

Agent that simplifies and refines code for clarity, consistency, and maintainability while preserving functionality

Playwright

Microsoft's MCP server for browser automation and end-to-end testing. Lets Claude interact with web pages, take screenshots, fill forms, click elements, and run automated browser testing workflows.