BusyCal

Manage your calendars, events, tasks, and availability in BusyCal.

Search events and tasks, check your availability, find free time, and create or update calendar items, all through BusyCal on your Mac.
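
Finding free time generally means scanning busy intervals for a gap that is long enough. Here is a minimal sketch of that idea, assuming busy time is available as (start, end) pairs. The function find_free_slot, its parameters, and the sample schedule are all hypothetical; this is not BusyCal's implementation.

```python
from datetime import datetime, timedelta


def find_free_slot(busy, window_start, window_end, duration):
    """Hypothetical helper: return the start of the earliest gap of at least
    `duration` inside the window, or None if no such gap exists."""
    cursor = window_start  # earliest time not yet known to be busy
    for start, end in sorted(busy):
        if start - cursor >= duration:
            break  # the gap before this event is long enough
        cursor = max(cursor, end)  # max() handles overlapping events
    # The slot must also finish before the window closes.
    return cursor if cursor + duration <= window_end else None


def at(hour, minute=0):
    # Hypothetical helper: a time on one arbitrary sample day.
    return datetime(2025, 1, 6, hour, minute)


# Made-up schedule: two overlapping events, then a 20-minute gap.
busy = [(at(9), at(10)), (at(9, 30), at(11)), (at(11, 20), at(12))]
slot = find_free_slot(busy, at(9), at(17), timedelta(minutes=30))
print(slot.strftime("%H:%M"))  # prints 12:00
```

The gap from 11:00 to 11:20 is too short for 30 minutes, so the first match comes after the last event. Real calendars would also need time zones, all-day events, and recurring events, which this sketch ignores.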

Tools

  • list_accounts
  • list_calendars
  • selected_items
  • query_items
  • query_events
  • query_tasks
  • query_availability
  • find_next_available
  • create_natural_language_item
  • create_event
  • create_task
  • duplicate_item
  • open_item
  • move_event
  • defer_task
  • complete_task
  • uncomplete_task
  • update_event
  • update_task
  • delete_event
  • delete_task

Only use plugins from developers you trust. Anthropic does not control which tools developers make available and cannot verify that they will work as intended or that they won’t change.

Other plugins

Google Drive

Search, read, and upload files instantly

By Google

Gmail

Draft replies, summarize threads, and search your inbox

By Google

Google Calendar

Manage your schedule and coordinate meetings effortlessly

By Google

Microsoft 365

Access SharePoint, OneDrive, Outlook, and Teams directly in Claude

By Anthropic

Canva

Auto-connect

Search, create, autofill, and export Canva designs

By Canva

Slack

Auto-connect

Send messages, create canvases, and fetch Slack data

By Slack
