BWG Global Research

Primary Research & Data. Actionable Intelligence.

We give investors direct access to our proprietary primary research through the AI tools they already use and have customized. Search our Library, view our upcoming research schedule, and register for upcoming forums, based on your subscription entitlements.

Tools

  • bwg_cancel_event_registration
  • bwg_forward_schedule
  • bwg_forward_schedule_changes
  • bwg_my_registered_events
  • bwg_register_event
  • bwg_search_documents
  • bwg_search_shared_custom_library
  • fetch
  • fetch_shared_custom_library

Only use plugins from developers you trust. Anthropic does not control which tools developers make available and cannot verify that they will work as intended or that they won’t change.

Other plugins

Google Cloud BigQuery

BigQuery: Advanced analytical insights for agents

By Google

Notion

Auto-connect

Connect your Notion workspace to search, update, and power workflows across tools

By Notion

Supabase

Auto-connect

Manage databases, authentication, and storage

By Supabase

Airtable

Bring your structured data to Claude

By Airtable

Cloudflare

Build websites and applications, and manage your Cloudflare account

By Cloudflare

Lovable

Auto-connect

Build, iterate, inspect, and deploy Lovable apps

By Lovable
