Cafeteria

Ask what young consumers think: brand mentions, demographics and real responses from Cafeteria's Gen Next research, scoped to your organization's data.

Cafeteria collects answers from young consumers (Gen Next) through short question sessions in the Cafeteria app. With this connector, brand and research teams that have a Cafeteria account can query, directly from Claude, the responses their organization has access to.

What you can do:

- Find what's most mentioned: ranked brands, products, people, shows and songs for a topic, with mention and unique-respondent counts, filterable by age, gender and US state.

- Analyze named brands or topics side by side: mention counts, unique respondents, age/gender/state breakdowns and sample verbatim responses for each.

- Run read-only ClickHouse SQL against documented Cafeteria tables for slices the other tools don't cover (results capped at 1,000 rows).

- Request a custom research table: when the data doesn't cover a question, you see an offer for one, and the request goes to the Cafeteria team only if you ask for it to be sent.
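
The ranking and analysis features above both report mention counts and unique respondents. Here is a minimal sketch of that kind of query, using Python's built-in SQLite as a stand-in for ClickHouse so it runs locally. The brand_mentions table, its columns, the rank_brands helper and the sample rows are all hypothetical; they are not Cafeteria's schema or data.

```python
import sqlite3

# Hypothetical, made-up rows: (respondent_id, age, gender, state, brand).
SAMPLE_ROWS = [
    (1, 19, "F", "CA", "Brand A"),
    (1, 19, "F", "CA", "Brand A"),
    (1, 19, "F", "CA", "Brand A"),
    (2, 22, "M", "CA", "Brand B"),
    (3, 20, "F", "CA", "Brand B"),
    (4, 21, "F", "TX", "Brand B"),
]

# Hypothetical table and column names. COUNT(*) counts every mention;
# COUNT(DISTINCT ...) counts each respondent once per brand.
# LIMIT 1000 mirrors the 1,000-row cap on SQL results.
QUERY = """
SELECT brand,
       COUNT(*) AS mentions,
       COUNT(DISTINCT respondent_id) AS respondents
FROM brand_mentions
WHERE state = ? AND age BETWEEN ? AND ?
GROUP BY brand
ORDER BY mentions DESC, brand
LIMIT 1000
"""


def rank_brands(state, min_age, max_age):
    """Hypothetical helper: return (brand, mentions, respondents) rows."""
    conn = sqlite3.connect(":memory:")
    try:
        conn.execute(
            "CREATE TABLE brand_mentions "
            "(respondent_id INTEGER, age INTEGER, gender TEXT, state TEXT, brand TEXT)"
        )
        conn.executemany(
            "INSERT INTO brand_mentions VALUES (?, ?, ?, ?, ?)", SAMPLE_ROWS
        )
        return conn.execute(QUERY, (state, min_age, max_age)).fetchall()
    finally:
        conn.close()


print(rank_brands("CA", 18, 24))  # [('Brand A', 3, 1), ('Brand B', 2, 2)]
```

In this sample, Brand A leads on mentions but all three come from one person, while Brand B has fewer mentions from more people. Reading both counts together guards against a few repeat respondents inflating a ranking.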

Requirements and limits: you need a Cafeteria account. Sign-in uses OAuth, and every query is scoped server-side to the tables your organization is licensed for. The data tools are read-only; the only write action notifies the Cafeteria team about a custom table you asked for. Results depend on the data available to your organization and the filters you choose.
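
To illustrate what these limits mean for a query, here is a minimal sketch of read-only, table-scoped access with a row cap. It uses SQLite's authorizer callback as a stand-in and is not how Cafeteria implements its checks. The table names, the helper functions and the generated rows are hypothetical.

```python
import sqlite3

ROW_CAP = 1000  # Matches the 1,000-row cap on SQL results.


def open_scoped_db(licensed_tables):
    """Hypothetical helper: demo database limited to reading licensed tables."""
    conn = sqlite3.connect(":memory:")
    # Hypothetical tables, each filled with 1,500 placeholder rows.
    for table in ("table_a", "table_b"):
        conn.execute(f"CREATE TABLE {table} (id INTEGER)")
        conn.executemany(
            f"INSERT INTO {table} VALUES (?)", [(i,) for i in range(1500)]
        )
    conn.commit()

    def authorize(action, arg1, arg2, db_name, trigger):
        # For read actions, arg1 is the name of the table being read.
        if action == sqlite3.SQLITE_READ:
            if arg1 in licensed_tables:
                return sqlite3.SQLITE_OK
            return sqlite3.SQLITE_DENY
        # Allow SELECT statements and SQL functions such as COUNT.
        if action in (sqlite3.SQLITE_SELECT, sqlite3.SQLITE_FUNCTION):
            return sqlite3.SQLITE_OK
        # Deny everything else, including INSERT, UPDATE, DELETE and DDL.
        return sqlite3.SQLITE_DENY

    conn.set_authorizer(authorize)
    return conn


def run_query(conn, sql):
    """Hypothetical helper: up to ROW_CAP rows, or None if the query fails."""
    try:
        return conn.execute(sql).fetchmany(ROW_CAP)
    except sqlite3.DatabaseError:
        # Raised for denied statements (and for other SQL errors).
        return None


db = open_scoped_db({"table_a"})
print(len(run_query(db, "SELECT id FROM table_a")))  # 1000
print(run_query(db, "SELECT id FROM table_b"))  # None
print(run_query(db, "DELETE FROM table_a"))  # None
```

Because the check sits with the database connection rather than in the query text, rewording the SQL does not give access to an unlicensed table.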

Tools

  • custom_table_offer
  • mention_count
  • query_cafeteria_tables
  • request_custom_table
  • top_entities

Only use plugins from developers you trust. Anthropic does not control which tools developers make available and cannot verify that they will work as intended or that they won’t change.
