Caffeine

Describe an app and Caffeine builds, deploys, and hosts it, with no servers and no setup.

Tamperproof, sovereign infrastructure for AI-built software. Caffeine deploys every app you build onto the Internet Computer (ICP), a sovereign, serverless cloud that stays under your control. Unlike apps in a normal cloud account, yours can't be taken down or shut off. They're built to be immune to infrastructure hacks and traditional cyber attacks, and every upgrade is checked so a change can't silently lose your data. The result is tamperproof serverless software with safe upgrades and no vendor lock-in: your software and data stay yours.
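
One simple way to picture an upgrade check is to compare the stored data's shape before and after a change and flag anything that would be dropped or reinterpreted. Here is a minimal sketch of that idea, assuming a schema can be described as a mapping from field name to type name. The function check_upgrade and the sample fields are hypothetical; this is not Caffeine's or ICP's actual check.

```python
# Assumption: a schema is a plain mapping of field name -> type name.
def check_upgrade(old_schema: dict, new_schema: dict) -> list:
    """Hypothetical helper: list changes that could lose stored data."""
    problems = []
    for field, old_type in old_schema.items():
        if field not in new_schema:
            # The new version has nowhere to keep this field's data.
            problems.append(f"dropped: {field}")
        elif new_schema[field] != old_type:
            # Existing values might not fit the new type.
            problems.append(f"type changed: {field}")
    # Fields that exist only in the new schema are not flagged.
    return problems


# Hypothetical schemas for two versions of an app.
v1 = {"name": "text", "budget": "int"}
v2 = {"name": "text", "owner": "text"}

print(check_upgrade(v1, v2))  # prints ['dropped: budget']
```

In this sketch, an empty list means the upgrade can proceed, and a non-empty list means it should stop until the data is migrated explicitly.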

On top of that infrastructure, Caffeine is an AI app builder. You describe the software you want in plain language, and Claude and Caffeine build and ship it for you: a complete full-stack web app, hosted in one place, with no servers or databases to set up. Create an app in one message and refine it by chatting. It's a no-code way for you or your AI agent to create custom software on demand.

Your apps are more than tools, too. Their data becomes a living model of your business that you can query directly: ask a plain-language question like "which project is most profitable?" and get an answer instead of building a dashboard. Your software doubles as a source of insights.

With this connector, Claude is your hands-on build partner: create from a prompt, refine by conversation, follow live build sessions, preview each draft, and manage every project in one place. A caffeine.ai account is required. Read-only actions run without asking for confirmation, but anything that creates, changes, or deletes a project always asks first.

Tools

  • caffeine_auth_status
  • caffeine_chat_active_sessions
  • caffeine_chat_detach_session
  • caffeine_chat_list
  • caffeine_chat_reply
  • caffeine_chat_resume_session
  • caffeine_chat_send
  • caffeine_chat_session_feed
  • caffeine_chat_session_status
  • caffeine_chat_session_transcript
  • caffeine_chat_start_session
  • caffeine_chat_submit_form
  • caffeine_chat_tail
  • caffeine_chat_url
  • caffeine_chat_watch_session
  • caffeine_create_project
  • caffeine_credit_usage
  • caffeine_delete_project
  • caffeine_go_live
  • caffeine_list_projects
  • caffeine_list_workspaces
  • caffeine_local_setup
  • caffeine_show_project
  • caffeine_show_project_preview

Only use plugins from developers you trust. Anthropic does not control which tools developers make available and cannot verify that they will work as intended or that they won’t change.

Shopify

Build, manage, and analyze your Shopify store

HubSpot

Auto-connect

CRM context for every answer, insight, and action

Firecrawl

Search and extract web data

Playwright

Browser automation and end-to-end testing MCP server by Microsoft. Enables Claude to interact with web pages, take screenshots, fill forms, click elements, and perform automated browser testing workflows.

Netlify

Create, deploy, manage, and secure websites on Netlify.

Lovable

Auto-connect

Build, iterate, inspect, and deploy Lovable apps
