CAISey

CAISey gives CAIS platform users access to the alternative investment product data made available on the platform.

CAISey is an AI-assisted research and information tool embedded directly in the CAIS platform. It helps financial advisors who use the platform quickly evaluate and compare the alternative investment products available there, using plain-language information drawn from materials that asset managers make available.

Tools

  • ask_caisey
  • get_caisey_session
  • list_caisey_sessions
  • render_citation_page

Only use plugins from developers you trust. Anthropic does not control which tools developers make available and cannot verify that they will work as intended or that they won’t change.

Other plugins

Intuit Accountant Suite (Beta)

Categorize, reconcile, close, and report on QuickBooks client books. Built for accounting and bookkeeping firms.

Intuit QuickBooks

Categorize bank transactions, reconcile accounts, send invoices, and run reports with QuickBooks in Claude.

Pennylane

Ask Claude about your Pennylane data (read-only): invoices, bank transactions, ledger, financial statements, and VAT.

AnythingMCP

Connect Claude to SAP, weclapp, DATEV, Odoo, Etsy, Shopware, Billbee, Sendcloud, Deutsche Bahn, Telegram, Bundesbank, and 180+ business APIs, or turn any REST, SOAP, GraphQL, or SQL API into MCP tools.

Gemini

Connect AI assistants to live crypto markets, prediction markets, and your trading accounts, all through our secure read-only plugin.

etoro

etoro. Where Our Collective Intelligence Meets Your Claude
