Calendly

Manage scheduling and access meeting recaps

Schedule smarter and stay on top of meetings with Calendly in Claude. Create and update Event Types, share scheduling links, adjust availability, and book meetings through simple conversations. You can also find and summarize meeting recaps, revisit key decisions and action items, and access transcripts, all without leaving Claude.

Tools

  • event_types-create_event_type
  • event_types-update_event_type
  • event_types-list_event_types
  • event_types-get_event_type
  • event_types-list_event_type_available_times
  • event_types-list_event_type_availability_schedule
  • event_types-update_event_type_availability_schedule
  • locations-list_user_meeting_locations
  • meetings-list_events
  • meetings-get_event
  • meetings-cancel_event
  • meetings-create_invitee
  • meetings-list_event_invitees
  • meetings-get_event_invitee
  • scheduling_links-create_single_use_scheduling_link
  • shares-create_share
  • availability-list_user_availability_schedules
  • availability-get_user_availability_schedule
  • availability-list_user_busy_times
  • meetings-create_invitee_no_show
  • meetings-get_invitee_no_show
  • meetings-delete_invitee_no_show
  • routing_forms-list_routing_forms
  • routing_forms-get_routing_form

Only use plugins from developers you trust. Anthropic does not control which tools developers make available and cannot verify that those tools will work as intended or that they won’t change.

Other plugins

Google Calendar

Manage your schedule and coordinate meetings effortlessly

By Google

Microsoft 365

Access SharePoint, OneDrive, Outlook, and Teams directly in Claude

By Anthropic

Wispr Flow

Auto-connect

Your meetings, notes, and tasks from Wispr Flow, now available as native context for Claude

By Wispr Flow

Superhuman Mail

Auto-connect

The best email & calendar assistant for Gmail & Outlook

By Superhuman Mail

Affinity

Search, update, and prep deals without switching tabs

By Affinity

Circleback

Search and access context from meetings

By Circleback
