/call Me

Claude calls or texts your phone (iPhone or Android) when it needs you, and what you say or type comes back into the session. Requires the /call-me app. Runs a local MCP server, hooks, and background monitors; keeps its files in ~/.aiphone; and contacts only callmemcp.com.

What’s included

  • Callme: Runs on your computer

  • call-me: Call or text your human's actual phone (iPhone or Android) and handle replies from the /call-me app. Use when the user says "call me", "ring me", "phone me if something comes up", "text my phone", ask…

  • SessionEnd: Runs when a session ends
  • SessionStart: Runs when a session starts
  • Stop: Runs when Claude finishes responding
  • UserPromptSubmit: Runs when a prompt is submitted
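
To show how these four events could fit together, here is a minimal sketch of a handler that tracks each session's state in a file. It is not the plugin's code. It assumes each event arrives as JSON with hook_event_name and session_id fields, and the handle_hook function, the state names, and the one-file-per-session layout are all hypothetical. The demo writes to a temporary directory instead of ~/.aiphone.

```python
import json
import tempfile
from pathlib import Path

# Hypothetical state names; only the event names come from the listing.
STATE_FOR_EVENT = {
    "SessionStart": "started",
    "UserPromptSubmit": "working",
    "Stop": "waiting_for_user",
}


def handle_hook(payload: str, state_dir: Path) -> str:
    """Hypothetical handler: record a session's state for one hook event."""
    event = json.loads(payload)
    # Assumption: the payload carries these two fields.
    name = event["hook_event_name"]
    state_file = state_dir / f"{event['session_id']}.json"

    if name == "SessionEnd":
        # Remove the session's file; do nothing if it was never written.
        state_file.unlink(missing_ok=True)
        return "ended"

    state = STATE_FOR_EVENT.get(name)
    if state is None:
        # Events outside the four listed ones leave the file untouched.
        return "ignored"

    state_dir.mkdir(parents=True, exist_ok=True)
    state_file.write_text(json.dumps({"state": state}))
    return state


# Replay one session's lifecycle in a throwaway directory.
with tempfile.TemporaryDirectory() as tmp:
    for name in ("SessionStart", "UserPromptSubmit", "Stop", "SessionEnd"):
        payload = json.dumps({"hook_event_name": name, "session_id": "demo"})
        print(name, "->", handle_hook(payload, Path(tmp)))
```

Keeping the state on disk would let a separate background monitor read it, for example to notice that a session is waiting for a reply after Stop.
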

Gmail

Draft replies, summarize threads, & search your inbox

Microsoft 365

Access SharePoint, OneDrive, Outlook, and Teams directly in Claude

Slack

Auto-connect

Send messages, create canvases, and fetch Slack data

ClickUp

Auto-connect

Project management & collaboration for teams & agents

Indeed

Search for jobs on Indeed

Small Business

Pre-built small business workflows to help you run and grow your business. Supports most of the tools you already use. You approve every step that touches money or customers. Install it, then ask Claude to help you get onboarded.
