CallMeMCP Phone

Your agent calls or texts your phone (iPhone or Android) and gets your spoken answer back as text. The MCP server is hosted at callmemcp.com, so this plugin contains no code of its own. Requires the /call-me app from callmemcp.com.

  • Developer tier: Verified (verified plugins come from developers whose identity Anthropic has verified)
  • Made by Serdar Oztetik

What’s included

  • Callmemcp: Connects to callmemcp.com

  • callmemcp: Call or text the user's own phone through CallMeMCP when they ask for it ("call me", "text me when it's done", "ring me if you get stuck"). Uses the callmemcp MCP tools. Every call or text is shown to…

Other plugins

Gmail

Draft replies, summarize threads, and search your inbox

Microsoft 365

Access SharePoint, OneDrive, Outlook, and Teams directly in Claude

Slack

Auto-connect

Send messages, create canvases, and fetch Slack data

ClickUp

Auto-connect

Project management and collaboration for teams and agents

Small Business

Pre-built workflows to help you run and grow your small business. Supports most of the tools you already use. You approve every step that touches money or customers. Install it, then ask Claude to help you get onboarded.

Marketing

Create content, plan campaigns, and analyze performance across marketing channels. Maintain brand voice consistency, track competitors, and report on what's working.
