Campaign Monitor
Report, audit, and draft campaigns in plain language
Campaign Monitor is a marketing platform for creating, sending and measuring campaigns. Once connected, you can check performance, understand your audience and draft your next campaign, all in plain language.
See what’s working
“Summarise my last four campaigns and tell me what’s working.”
Reports opens, clicks, bounces and unsubscribes for any sent campaign, plus the content that went out and a screenshot of it.
Work out what changed
“Click-through has been dropping. What’s driving it?”
Compares campaigns over time and explains the pattern using subject lines, send dates and content.
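
As a rough illustration of the numeric side of that comparison, here is a minimal sketch that orders campaigns by send date and tracks how click-through moves from one to the next. The `CampaignStats` record, its field names and the rate definition (unique clicks over delivered emails) are assumptions for illustration, not the connector’s actual output or formula.

```python
from dataclasses import dataclass
from datetime import date


@dataclass
class CampaignStats:
    # Hypothetical record: these field names are assumptions.
    subject: str
    sent_on: date
    recipients: int
    bounces: int
    unique_clicks: int


def click_through_rate(campaign):
    # Assumed definition: unique clicks divided by delivered emails.
    delivered = campaign.recipients - campaign.bounces
    return campaign.unique_clicks / delivered if delivered > 0 else 0.0


def click_through_trend(campaigns):
    """Return (subject, rate, change from previous campaign), oldest first."""
    trend = []
    previous = None
    for campaign in sorted(campaigns, key=lambda c: c.sent_on):
        rate = click_through_rate(campaign)
        # The oldest campaign has nothing to compare against.
        change = None if previous is None else rate - previous
        trend.append((campaign.subject, rate, change))
        previous = rate
    return trend
```

Keeping the subject line next to each change makes it easier to see which campaign a drop lines up with.
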
Check before you send
“Audit my latest draft against email best practices.”
Flags issues like subject line length, missing preview text, and link and image problems, without changing anything.
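
To give a feel for this kind of read-only audit, here is a minimal sketch of similar checks. The `audit_draft` helper, the 60-character subject limit and the specific link and image rules are assumptions for illustration; the connector’s own checks may differ.

```python
from html.parser import HTMLParser

MAX_SUBJECT_LENGTH = 60  # Assumed threshold, not Campaign Monitor's rule.


class LinkAndImageScanner(HTMLParser):
    """Hypothetical helper that collects link and image problems."""

    def __init__(self):
        super().__init__()
        self.issues = []

    def handle_starttag(self, tag, attrs):
        attributes = dict(attrs)
        if tag == "a":
            # Treat a missing, empty or "#" href as a link with no destination.
            if (attributes.get("href") or "").strip() in ("", "#"):
                self.issues.append("link has no destination")
        elif tag == "img":
            if not attributes.get("src"):
                self.issues.append("image has no source")
            if "alt" not in attributes:
                self.issues.append("image has no alt text")


def audit_draft(subject, preview_text, html):
    """Return a list of issues; the draft itself is never modified."""
    issues = []
    if len(subject) > MAX_SUBJECT_LENGTH:
        issues.append("subject line is too long")
    if not preview_text.strip():
        issues.append("preview text is missing")
    scanner = LinkAndImageScanner()
    scanner.feed(html)
    scanner.close()
    return issues + scanner.issues
```
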
Understand your audience
“Build a segment of subscribers who haven’t engaged in 90 days.”
Shows your lists, their custom fields and segmentation options, previews the segment with an estimated size, and saves it once you approve.
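
The preview, approve and save order can be sketched as below for the 90-day request. The `preview`, `approve` and `save` callables are this sketch’s own helpers, not the connector’s real parameters.

```python
from datetime import date, timedelta


def build_inactive_segment(preview, approve, save, today, days=90):
    """Preview a segment and save it only if the user approves."""
    cutoff = today - timedelta(days=days)
    # The segment, described in plain language.
    rule = f"Subscribers who haven't engaged since {cutoff.isoformat()}"
    # The preview step gives an estimated size.
    estimated_size = preview(rule)
    if not approve(rule, estimated_size):
        return None  # Nothing is saved without approval.
    return save(rule)
```

Placing the approval check between the preview and the save means a declined segment leaves the account unchanged.
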
Draft your next campaign
“Draft a win-back email for inactive subscribers in our brand.”
Builds the email with your brand colours and fonts, sets the subject line and preview text, and saves it as a draft to review and send in Campaign Monitor.
If you’re an agency, you can ask one question across every client account you manage.
The connector can’t send or schedule campaigns, change subscribers or billing, or export subscriber data, and it only sees what you can already see in Campaign Monitor. It also can’t see personal information about individual subscribers, such as names, email addresses or who opened what.
To connect, an administrator enables the connection under Settings > API & Integrations. You then sign in on Campaign Monitor’s own sign-in page.
Tools
- audit_campaign
- call_get_api
- create_segment
- draft_campaign_add_button_block
- draft_campaign_add_image_block
- draft_campaign_add_social_links_block
- draft_campaign_add_text_block
- draft_campaign_create
- draft_campaign_finalise_email
- draft_campaign_get_branding
- draft_campaign_get_email_summary
- draft_campaign_remove_block
- draft_campaign_replace_button_block
- draft_campaign_replace_image_block
- draft_campaign_replace_social_links_block
- draft_campaign_replace_text_block
- draft_campaign_update_global_styles
- draft_campaign_update_section_style
- get_campaign_content
- get_campaign_performance
- get_campaign_screenshot
- get_segmentation_capabilities
- list_subscriber_lists
- preview_segment
Only use plugins from developers you trust. Anthropic does not control which tools developers make available and cannot verify that they will work as intended or that they won’t change.

