Campfire

Search, analyze, and export Campfire data

Search, analyze, and retrieve data from your Campfire ERP (enterprise resource planning) system directly in Claude. Ask questions about projects, contacts, and financials in natural language. Create board decks, generate insights from your data, and make informed decisions without leaving your AI workflow.

Tools

  • get_accounts
  • get_aging
  • get_budgets
  • get_contracts
  • get_departments
  • get_entities
  • get_tags
  • get_transactions
  • get_vendors
  • balance_sheet
  • cash_flow_statement
  • income_statement

Only use plugins from developers you trust. Anthropic does not control which tools developers make available and cannot verify that they will work as intended or that they won’t change.

Other plugins

[Retiring] Intuit QuickBooks

Retiring January 2027. Send QuickBooks invoices, estimates, and payment links; get reports, bills, customers, leads, payroll, benchmarks, and loans. Move to Intuit QuickBooks to keep working in Claude.

By Intuit QuickBooks

Stripe

Payment processing and financial infrastructure tools

By Stripe

Shopify

Build, manage, and analyze your Shopify store

By Shopify

HubSpot

Auto-connect

CRM context for every answer, insight, and action

By HubSpot

monday.com

Auto-connect

Project management and CRM for projects, tasks, portfolios, boards, workflows, milestones, dependencies, forms, dashboards, cross-project portfolio status, and critical paths

By monday.com

Apollo.io

Auto-connect

Find leads by hiring and funding signals, enrich contacts, and manage outreach sequences

By Apollo.io
