Canary Data

Perform world-class investment analysis

Generate new investment ideas and perform in-depth analysis of any publicly traded business within Claude, using Canary's proprietary datasets, intelligence, and synthesis. Canary works well alongside other financial MCPs, and combining them makes Claude a world-class investment analyst.

Tools

  • new_accounting_issue

Only use plugins from developers you trust. Anthropic does not control which tools developers make available and cannot verify that they will work as intended or that they won’t change.

Other plugins

Intuit QuickBooks

Categorize bank transactions, reconcile accounts, send invoices, and run reports with QuickBooks in Claude.

By Intuit QuickBooks

Intuit Accountant Suite

Beta

Categorize, reconcile, close, and report on QuickBooks client books. Built for accounting and bookkeeping firms.

By Intuit QuickBooks

Bigdata.com

Financial news, SEC filings, earnings call transcripts, fundamentals, sentiment, market data and stock research for AI, with every answer cited. The sources that move markets.

By RavenPack

PitchBook Premium

PitchBook data, embedded in the way you work.

By PitchBook

Pennylane

Ask Claude about your Pennylane data (read-only): invoices, bank transactions, ledger, financial statements, and VAT.

By Pennylane

AnythingMCP

Connect Claude to SAP, weclapp, DATEV, Odoo, Etsy, Shopware, Billbee, Sendcloud, Deutsche Bahn, Telegram, Bundesbank, and 180+ business APIs, or turn any REST, SOAP, GraphQL, or SQL API into MCP tools.

By helpcode.ai
