Candid

Research nonprofits and funders using Candid's data

Bring Candid's comprehensive nonprofit and funder data directly into Claude. Search millions of organizations, discover funding opportunities, and access expert knowledge and social sector news, all through natural conversation.

Tools

  • knowledge_resources
  • identify_mentioned_organizations
  • search_organizations
  • taxonomy_terms
  • identify_locations
  • current_date

Only use plugins from developers you trust. Anthropic does not control which tools developers make available and cannot verify that they will work as intended or that they won’t change.

Other plugins

Vercel

Auto-connect

Analyze, debug, and manage projects and deployments

By Vercel

Context7

Up-to-date docs for LLMs and AI code editors

By Context7

Stripe

Payment processing and financial infrastructure tools

By Stripe

Microsoft Learn

Search trusted Microsoft docs to power your development

By Microsoft

Exa

Auto-connect

Web search and code docs search

By Exa

Jotform

Create forms, surveys, and quizzes, and analyze submissions

By Jotform
