Canva

Create, edit, review, resize, and brand-check Canva designs with the Canva MCP server.

  • Installs: 1,094

Bring your Canva design workflow into Claude. This plugin connects to Canva's MCP server to let you create, edit, review, resize, and brand-check designs through natural conversation. It includes six specialized skills:

  • Edit existing designs with a safe, transaction-based protocol
  • Resize designs for Facebook, Instagram, and LinkedIn in one step
  • Bulk-create designs from spreadsheet data using brand templates
  • Run brand-kit compliance checks for colors, fonts, and logo usage
  • Get structured design feedback on visual hierarchy and accessibility
  • Automatically implement comment feedback on your designs
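
To give a feel for what "transaction-based" editing can mean, here is a minimal sketch, assuming changes are staged separately and only written to the design once approved. The EditTransaction class, its methods, and the dictionary model of a design are all hypothetical; they are not Canva's API or the plugin's actual protocol.

```python
from dataclasses import dataclass, field


@dataclass
class EditTransaction:
    """Hypothetical staged edit. Illustration only, not Canva's API."""

    design: dict[str, str]  # assumption: element name -> text content
    staged: dict[str, str] = field(default_factory=dict)

    def stage(self, element: str, text: str) -> None:
        # Record the change without touching the design itself.
        if element not in self.design:
            raise KeyError(element)
        self.staged[element] = text

    def preview(self) -> dict[str, str]:
        # Return a new dict showing the design with staged changes applied.
        return {**self.design, **self.staged}

    def finish(self, approved: bool) -> None:
        # Commit on approval; either way, discard the staged changes.
        if approved:
            self.design.update(self.staged)
        self.staged.clear()


design = {"headline": "Sumer Sale", "body": "Up to 20% off"}  # sample data
tx = EditTransaction(design)
tx.stage("headline", "Summer Sale")
print(tx.preview()["headline"])  # Summer Sale
print(design["headline"])        # Sumer Sale (nothing committed yet)
tx.finish(approved=True)
print(design["headline"])        # Summer Sale
```

In this sketch, rejecting a preview needs no undo step, because the design was never modified.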

All edits go through a preview-and-approve flow before being committed, so you stay in control. The brand-check skill audits designs across five dimensions — color palette, typography, logo treatment, copy tone, and overall consistency — and flags issues as on-brand, off-brand, or unverifiable. The resize skill handles all major social platforms in parallel with exact pixel specifications.

How to use: Once installed, just describe what you want in plain language. Try prompts like:

  • Check this Canva design against my brand kit
  • Resize design DABcd1234ef for all social media platforms
  • Bulk create designs from this spreadsheet using my brand template
  • Edit the headline text in my Canva design
  • Give me feedback on this design's visual hierarchy

You can also ask it to read comment threads on a design and apply the suggested changes automatically.

Requires a connection to the Canva MCP server. The bulk-create skill also requires a Canva Enterprise plan.

Other plugins

Frontend Design

Frontend design skill for UI/UX implementation

Superpowers

Core skills library for Claude Code: TDD, debugging, collaboration patterns, and proven techniques

Code Review

Automated code review for pull requests using multiple specialized agents with confidence-based scoring

Context7

Upstash Context7 MCP server for up-to-date documentation lookup. Connects to Context7's hosted remote MCP server (https://mcp.context7.com/mcp) to pull version-specific documentation and code examples directly from source repositories into your LLM context. No local Node.js or npx required. Authenticate with Context7 when prompted.

Code Simplifier

Agent that simplifies and refines code for clarity, consistency, and maintainability while preserving functionality

Playwright

Browser automation and end-to-end testing MCP server by Microsoft. Enables Claude to interact with web pages, take screenshots, fill forms, click elements, and perform automated browser testing workflows.