Canva

Search, create, autofill, and export Canva designs

Browse, summarize, and autofill existing Canva designs, or generate new ones, directly from Claude. Canva becomes a native part of your AI workflow: an AI-powered design agent that helps you create polished visuals faster and with less friction.

Tools

  • search-designs
  • get-design
  • get-design-pages
  • get-design-content
  • search
  • fetch
  • import-design-from-url
  • get-design-import-from-url-status
  • export-design
  • get-export-formats
  • get-design-export-status
  • create-folder
  • move-item-to-folder
  • list-folder-items
  • add-comment-thread-to-design
  • generate-design
  • get-design-generation-job

Only use plugins from developers you trust. Anthropic does not control which tools developers make available and cannot verify that they will work as intended or that they won’t change.

Other plugins

Figma

Generate diagrams and better code from Figma context

By Figma

Adobe

Design, combine, and edit with Adobe pro tools

By Adobe Inc.

vidIQ

Research and create for YouTube, Instagram & TikTok

By vidIQ

Miro

Access and create new content on Miro boards

By Miro

HyperFrames by HeyGen

Edit videos and build motion effects, hooks, and captions with Claude

By HeyGen Technologies

Mobbin

Find UI & UX design references

By Mobbin
