Canva Design Skills - Automations.app

Twelve independent Canva design workflows for briefs, brand kits, social assets, ads, presentations, templates, accessibility and export.

  • Developer tier: Verified (verified plugins come from developers whose identity Anthropic has verified)
  • Made by Automations.app

What’s included

  • canva-accessible-layout: Audit Canva layout for readable text, contrast, structure and alternatives.
  • canva-ad-creative: Design testable Canva ad concepts and placement-specific versions without launching ads.
  • canva-asset-rights-check: Track Canva and supplied asset provenance before client or commercial handoff.
  • canva-brand-kit-review: Review a Canva Brand Kit and map approved logos, color roles, typography and reusable assets.
  • canva-design-brief: Clarify the audience, objective and deliverables before building a Canva design.
  • canva-design-review: Review a Canva design with specific, prioritized and actionable feedback.

Other plugins

Canva

Auto-connect

Search, create, autofill, and export Canva designs

Figma

Auto-connect

Generate diagrams and better code from Figma context

Frontend Design

Frontend design skill for UI/UX implementation

Adobe

Design, combine, and edit with Adobe pro tools

Design

Accelerate design workflows from exploration to pixel-perfect specs: critique, design system management, UX writing, accessibility audits, research synthesis, and dev handoff.

vidIQ

Research and create for YouTube, Instagram & TikTok
