Capital Group

Investment and portfolio insights, right in your workflow

Access Capital Group's latest investment thinking right inside Claude. Get insights into equities, fixed income, markets and economies alongside perspectives on portfolio construction, current events and emerging opportunities. Use Capital Group's client-ready articles and charts to inform your research, due diligence and client conversations. Requires a Capital Group Capital Ideas Pro account.

What you can do:

- Get Capital Group's latest investment thinking on markets, the economy, asset classes and key investment themes.

- Explore Capital Group's twice-yearly Outlook, then ask follow-up questions to dig deeper into themes, opportunities and risks.

- View and download client-ready charts to power your storytelling and help clients make better investment decisions.

Tools

- research___knowledge_get_document
- research___knowledge_get_image
- research___knowledge_search

Only use plugins from developers you trust. Anthropic does not control which tools developers make available and cannot verify that they will work as intended or that they won’t change.

Intuit Accountant Suite (Beta)

Categorize, reconcile, close and report on QuickBooks client books. Built for accounting and bookkeeping firms.

Intuit QuickBooks

Categorize bank transactions, reconcile accounts, send invoices, and run reports with QuickBooks in Claude.

Pennylane

Ask Claude about your Pennylane data with read-only access: invoices, bank transactions, ledger, financial statements and VAT.

AnythingMCP

Connect Claude to SAP, weclapp, DATEV, Odoo, Etsy, Shopware, Billbee, Sendcloud, Deutsche Bahn, Telegram, Bundesbank and 180+ business APIs, or turn any REST, SOAP, GraphQL or SQL API into MCP tools.

Gemini

Connect AI assistants to live crypto markets, prediction markets and your trading accounts, all through our secure read-only plugin.

etoro

etoro. Where Our Collective Intelligence Meets Your Claude
