Carbon Arc

Data infrastructure for the AI economy

The Carbon Arc MCP Server is a data infrastructure layer that provides access to proprietary data, turning natural-language questions into real-world signals for decision-making.

Core Functions

1. Ask questions like "Show me Walmart's 2025 credit card spend" and get structured data tables

2. Search the available data for companies, locations, and metrics by name

3. Analyze trends across different time periods and geographic regions

4. Explore relationships between entities and the data available for them

Tools

  • data_library
  • framework_to_insight
  • get_entities_from_insight
  • get_filter_options
  • get_insights_from_entity
  • ontology
  • search_docs
  • search_entities
  • search_insights
  • text_to_insight

Only use plugins from developers you trust. Anthropic does not control which tools developers make available and cannot verify that they will work as intended or that they won’t change.

Other Plugins

Supabase

Auto-connect

Manage databases, authentication, and storage

By Supabase

Cloudflare

Build websites and applications, and manage your Cloudflare account

By Cloudflare

Google Cloud BigQuery

BigQuery: Advanced analytical insights for agents

By Google

Notion

Auto-connect

Connect your Notion workspace to search, update, and power workflows across tools

By Notion

Atlassian

Auto-connect

Search, read, and update Jira, Confluence, Bitbucket, Loom, and other Atlassian apps with your existing Atlassian permissions

By Atlassian

Shopify

Build, manage, and analyze your Shopify store

By Shopify
