Carbone Skill

Official Carbone templating reference: tags, loops, conditions, formatters, aggregators, output formats

The official Carbone skill gives Claude complete knowledge of the Carbone declarative templating language. It covers the full syntax, including data tags ({d.path}), complement tags ({c.path}), aliases, i18n translations, and in-template options, along with loops, conditions, formatters, aggregators, and advanced features like dynamic images, barcodes, and digital signatures. The skill ensures Claude never invents Carbone syntax or confuses it with that of other templating languages like Mustache or Handlebars.
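
To make the two tag prefixes concrete, here is a minimal sketch of how {d.path} and {c.path} could resolve against two separate JSON objects. It is a toy stand-in written for illustration, not Carbone's engine: the function names, the regular expression, and the sample data are all hypothetical, and it handles only plain dotted paths (no aliases, translations, loops, or formatters).

```python
import re

# Assumption: toy tag grammar covering only {d.a.b} and {c.a.b}.
TAG = re.compile(r"\{([dc])\.([A-Za-z_][\w.]*)\}")


def lookup(root, path):
    """Walk a dotted path such as 'customer.name' through nested dicts."""
    for key in path.split("."):
        root = root[key]
    return root


def render(template, data, complement):
    """Hypothetical helper: 'd' tags read from data, 'c' tags from complement."""
    roots = {"d": data, "c": complement}
    return TAG.sub(lambda m: str(lookup(roots[m.group(1)], m.group(2))), template)


# Hypothetical sample inputs.
data = {"customer": {"name": "Ada"}}
complement = {"company": "Acme"}
result = render("Invoice for {d.customer.name}, issued by {c.company}", data, complement)
print(result)  # Invoice for Ada, issued by Acme
```

A Mustache-style placeholder such as {{customer.name}} does not match this pattern and passes through unchanged, which is the kind of syntax mix-up the skill is meant to prevent.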

With this skill installed, Claude can design Carbone templates from scratch or embed correct Carbone tags into generated documents across all supported output formats: DOCX, XLSX, PPTX, ODT, ODS, HTML, Markdown, and PDF. It understands formatter chaining, conditional show/hide blocks, two-row loop declarations (an [i] row followed by an [i+1] row that marks where the repetition ends), spreadsheet formula placement, and enterprise features like aggregation functions.
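
Two of these ideas, two-row loops and formatter chaining, can be sketched together. The example below is a simplified simulation, not Carbone's implementation: it assumes a single-row loop body, treats any row containing [i+1] as the end marker, and reimplements two formatters named lowerCase and ucFirst, which should be checked against the Carbone reference. The helper names and the sample data are hypothetical.

```python
import re

# Assumption: toy versions of two formatters, keyed by their Carbone-style names.
FORMATTERS = {
    "lowerCase": str.lower,
    "ucFirst": lambda s: s[:1].upper() + s[1:],
}

# Matches {d.<array>[i].<field>} plus an optional chain such as :lowerCase:ucFirst.
LOOP_TAG = re.compile(r"\{d\.(\w+)\[i\]\.(\w+)((?::\w+)*)\}")


def apply_chain(value, chain):
    """Apply formatters left to right; each one receives the previous output."""
    for name in filter(None, chain.split(":")):
        value = FORMATTERS[name](value)
    return str(value)


def render_rows(rows, data):
    """Hypothetical helper: repeat each [i] row per item and drop [i+1] rows."""
    out = []
    for row in rows:
        if "[i+1]" in row:
            continue  # The end-marker row is not part of the output.
        first = LOOP_TAG.search(row)
        if first is None:
            out.append(row)  # Static row, e.g. a table header.
            continue
        for item in data[first.group(1)]:
            out.append(
                LOOP_TAG.sub(lambda m: apply_chain(item[m.group(2)], m.group(3)), row)
            )
    return out


# Hypothetical template rows and data.
rows = [
    "Product | Qty",
    "{d.items[i].name:lowerCase:ucFirst} | {d.items[i].qty}",
    "{d.items[i+1].name} | {d.items[i+1].qty}",
]
data = {"items": [{"name": "WIDGET", "qty": 2}, {"name": "gadget", "qty": 5}]}
rendered = render_rows(rows, data)
print("\n".join(rendered))
# Product | Qty
# Widget | 2
# Gadget | 5
```

Order matters in a chain: lowerCase followed by ucFirst turns "WIDGET" into "Widget", while the reverse order yields "widget".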

How to use: The skill activates automatically when you ask about Carbone templates or document generation. Try prompts like: "Create a Carbone DOCX invoice template with line item loops and a total", "How do I use conditional formatting in a Carbone XLSX template?", "Add date and currency formatters to this Carbone template", or "Design a Carbone PPTX template that loops over slides with dynamic images." When paired with the Carbone MCP server, Claude can also render templates via the Carbone API.

Other plugins

Frontend Design

Frontend design skill for UI/UX implementation

Superpowers

Core skills library for Claude Code: TDD, debugging, collaboration patterns, and proven techniques

Code Review

Automated code review for pull requests using multiple specialized agents with confidence-based scoring

Context7

Upstash Context7 MCP server for up-to-date documentation lookup. Connects to Context7's hosted remote MCP server (https://mcp.context7.com/mcp) to pull version-specific documentation and code examples directly from source repositories into your LLM context. No local Node.js or npx is required. Authenticate with Context7 when prompted.

Code Simplifier

Agent that simplifies and refines code for clarity, consistency, and maintainability while preserving functionality

Playwright

Browser automation and end-to-end testing MCP server by Microsoft. Enables Claude to interact with web pages, take screenshots, fill forms, click elements, and perform automated browser testing workflows.