Cardboard

Edit videos in minutes: upload clips, cut, add titles, preview and export in chat

Cardboard is an AI video editor that turns raw footage into finished videos, from social clips and highlight reels to product demos, vlogs and event recaps. Describe the video you want, and the Cardboard app turns your clips, photos, recordings or a link into an edit you can watch, change and export right in the chat.

Cut a long video down to its best moments, turn it into a vertical Reel, Short or TikTok, or pull highlights from hours of footage. Remove pauses, filler words and bad takes, find the exact moment someone said something, and drop in stock or archival B-roll where it fits. Add word-by-word captions, animated titles, music, sound effects and a voiceover, then reframe to keep the speaker in shot, remove the background or change the look with a color grade.
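To make pause removal, filler removal and phrase search concrete, here is a minimal sketch of one common way to do them, assuming a transcript with a start and end time for each word. It is not Cardboard's implementation: the Word type, both function names, the filler list and the 0.5-second pause threshold are hypothetical choices for illustration.

```python
from dataclasses import dataclass


@dataclass
class Word:
    """Hypothetical transcript entry; times are in seconds."""
    text: str
    start: float
    end: float


FILLERS = {"um", "uh", "er"}  # assumption: an example filler list
MAX_PAUSE = 0.5               # assumption: longer gaps between words are cut


def normalize(text):
    """Lowercase a word and drop surrounding punctuation."""
    return text.lower().strip(".,!?")


def keep_segments(words, max_pause=MAX_PAUSE):
    """Hypothetical helper: (start, end) ranges left after cutting fillers and long pauses."""
    segments = []
    prev_kept = False  # True when the previous word survived the cut
    for w in words:
        if normalize(w.text) in FILLERS:
            prev_kept = False  # force a cut so the filler is not merged back in
            continue
        if prev_kept and w.start - segments[-1][1] <= max_pause:
            segments[-1] = (segments[-1][0], w.end)  # short gap: extend the range
        else:
            segments.append((w.start, w.end))  # cut: start a new range
        prev_kept = True
    return segments


def find_phrase(words, phrase):
    """Hypothetical helper: start time of the first match, or None."""
    target = [normalize(t) for t in phrase.split()]
    tokens = [normalize(w.text) for w in words]
    for i in range(len(tokens) - len(target) + 1):
        if target and tokens[i:i + len(target)] == target:
            return words[i].start
    return None


# Made-up transcript for illustration.
words = [
    Word("So", 0.0, 0.2), Word("um", 0.3, 0.5), Word("welcome", 0.6, 1.0),
    Word("back", 1.1, 1.4), Word("everyone", 2.6, 3.1),
]
print(keep_segments(words))                # [(0.0, 0.2), (0.6, 1.4), (2.6, 3.1)]
print(find_phrase(words, "welcome back"))  # 0.6
```

In this sketch, the "um" and the 1.2-second pause before "everyone" are dropped, and the ranges that remain are the clips that would play back to back.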

Not sure where to start? Pick from 50+ templates, called recipes, for podcast clips, travel montages, launch videos, product showcases and more, then refine the pacing, order and text until it feels right. Every edit plays in the chat, and you can undo any change.

Cardboard supports creators, bloggers, YouTubers, podcasters, marketers, engineers, founders, designers, product managers, builders, editors, educators, small business owners and teams who need video without learning a timeline editor. Projects are saved to your Cardboard account, so you can pick them up in any chat and export a 4K MP4 when you’re done.

Tools

  • account_usage
  • apply_timeline
  • cancel_job
  • caption_from_transcript
  • capture_web_page
  • check_timeline
  • create_project
  • detect_scenes
  • detect_silence
  • docs
  • download_media
  • export_video
  • filmstrip
  • grab_frame
  • job_status
  • list_media
  • list_projects
  • look
  • matte_media
  • measure_loudness
  • print_timeline
  • probe_media
  • process_audio
  • project_status

Only use plugins from developers you trust. Anthropic does not control which tools developers make available and cannot verify that they will work as intended or that they won’t change.
