CargoAi

Instant air cargo rates, quotes & tracking

Browse rates and track air cargo directly from Claude. Make CargoAi a native part of your AI workflow: it acts as an AI-powered freight agent that helps forwarders get instant quotes and monitor shipments faster and with less friction. Bring your CargoMart operations into the conversation.

Tools

  • track_shipment
  • search_rates
  • airline_contact
  • gha_information
  • subscribe_shipment
  • unsubscribe_shipment

Only use plugins from developers you trust. Anthropic does not control which tools developers make available and cannot verify that they will work as intended or that they won’t change.

Other plugins

MyGeotab MCP

Bring your fleet into Claude: analyze, manage, and act

By Geotab

Terminal49

Track ocean shipments and containers

By Terminal49, Inc.

Shippo

Multi-carrier shipping, from a single package to high volume: compare live rates across USPS, UPS, FedEx, DHL, and 40+ carriers, then buy labels, validate addresses, and track packages.

By Shippo

ShipBob

Your orders, inventory, and shipments from any prompt

By ShipBob

AfterShip Post-Purchase

Track shipments and returns with AfterShip context

By AfterShip

Optilogic

AI-driven supply chain design and decision intelligence

By Optilogic
