CarGurus

Find, buy, and research cars

Find the right new or used car by describing what you're looking for in plain language.

Search vehicle listings by specific criteria such as price, make, model, or mileage, or by broader needs such as "cars that are safe in the snow," "great family cars," or "reliable commuter vehicles."

Explore matching listings with high-quality photos, full vehicle specifications, safety information, and dealer details. Whether you're comparing options or building a shortlist, the app helps you turn real-world needs into confident car-buying decisions.

Tools

  • vehicle-listing-detail
  • vehicle-listing-search

Only use plugins from developers you trust. Anthropic does not control which tools developers make available and cannot verify that they will work as intended or that they won’t change.

Other plugins

Google Drive

Search, read, and upload files instantly

By Google

Gmail

Draft replies, summarize threads, and search your inbox

By Google

Google Calendar

Manage your schedule and coordinate meetings effortlessly

By Google

Microsoft 365

Access SharePoint, OneDrive, Outlook, and Teams directly in Claude

By Anthropic

Canva

Auto-connect

Search, create, autofill, and export Canva designs

By Canva

Slack

Auto-connect

Send messages, create canvases, and fetch Slack data

By Slack
