Carrefour

Get your grocery shopping done quickly

A recipe idea, an upcoming event, a full grocery run… ask Claude, and Carrefour answers!

- Effortless planning: turn an idea into a shopping cart in an instant.

- Budget under control: enjoy your Club benefits and earn loyalty credit every time you shop.

- Zero stress: complete your order in one click on the Carrefour.fr website.

Tools

  • set_pickup_mode
  • search_store
  • set_store
  • auto_select_delivery_location
  • get_user_info
  • search_products
  • search_multiple_products
  • add_to_cart

Only use plugins from developers you trust. Anthropic does not control which tools developers make available and cannot verify that they will work as intended or that they won’t change.

Zillow

Search homes, rentals, neighborhoods, and affordability.

By Zillow Inc.

Squarespace

Find a domain name for your next idea, and manage your Squarespace store's orders, products, and customers, all from Claude.

By Squarespace

SlickTrip

Search flights, hotels and seats, then get alerted the moment a price drops.

By SlickTrip

Kajabi

Build and grow your Kajabi business with Claude.

By Kajabi

Bling MCP

Access and manage your Bling account directly in Claude.

By Bling

Adspirer Search Ads

PPC and paid search agent for Google Ads and Microsoft Advertising (Bing Ads) that researches competitor ads and plans, launches, and autonomously runs your search advertising campaigns.

By Adspirer
