Carta

The connected ERP and legal platform for private capital

Bring cap table and investor data directly into your AI workflow. Cap table customers can pull ownership data, 409A valuations, and stakeholder details, as well as model pro-forma rounds and analyze exit scenarios. Investors can instantly access investment metrics, fund performance, accounting data, and company financials. Carta Law clients can ask about their legal work and get answers drawn from live matter data and from information extracted from executed documents. Ask questions, run scenarios, and uncover insights without switching context, while your Carta data remains secure and integrated.
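
To show the kind of arithmetic behind a pro-forma round and an exit scenario, here is a minimal sketch. It is not Carta's model. The function names, holders, and dollar figures are all hypothetical, and it assumes a single priced round, no option pool top-up, no convertible notes or SAFEs, and one new investor holding a 1x non-participating liquidation preference.

```python
# Hypothetical sketch: all names and figures are illustrative, not Carta data or Carta's model.

def pro_forma(holdings, pre_money, investment, investor="New investor"):
    """Return (price per share, post-round ownership fractions) for one priced round."""
    # Price per share = pre-money valuation / fully diluted pre-round shares.
    price = pre_money / sum(holdings.values())
    # The new investor buys newly issued shares at that price.
    post = {**holdings, investor: investment / price}
    total = sum(post.values())
    return price, {name: shares / total for name, shares in post.items()}


def investor_exit_payout(exit_value, investment, ownership):
    """Payout under an assumed 1x non-participating preference (only preferred class)."""
    # Take the better of the preference or converting to common,
    # capped at the total exit value.
    return min(exit_value, max(investment, ownership * exit_value))


holdings = {"Founders": 8_000_000, "Employees": 2_000_000}  # assumed share counts
price, ownership = pro_forma(holdings, pre_money=20_000_000, investment=5_000_000)

print(f"Price per share: ${price:.2f}")  # Price per share: $2.00
for name, fraction in ownership.items():
    print(f"{name}: {fraction:.0%}")  # Founders: 64%, Employees: 16%, New investor: 20%

for exit_value in (10_000_000, 50_000_000):
    payout = investor_exit_payout(exit_value, 5_000_000, ownership["New investor"])
    print(f"Exit ${exit_value:,}: investor receives ${payout:,.0f}")
```

Under these assumptions, the investor keeps the $5M preference in a $10M exit and converts to common for $10M in a $50M exit.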

Tools

  • welcome
  • discover
  • fetch
  • list_contexts
  • set_context
  • list_accounts
  • get_current_user
  • cap_table_chart
  • cap_table_healthcheck
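
As a rough picture of how a client might invoke one of these tools, here is a minimal sketch that assumes the plugin follows the Model Context Protocol (MCP) and its JSON-RPC tools/call request. Only the tool names come from the list above. The helper build_tool_call is hypothetical, and the empty arguments are an assumption because this page does not give each tool's parameters.

```python
import json

# Tool names as listed on this page.
CARTA_TOOLS = {
    "welcome", "discover", "fetch", "list_contexts", "set_context",
    "list_accounts", "get_current_user", "cap_table_chart",
    "cap_table_healthcheck",
}


def build_tool_call(request_id, name, arguments=None):
    """Hypothetical helper: build a JSON-RPC request, assuming MCP's tools/call shape."""
    if name not in CARTA_TOOLS:
        raise ValueError(f"Unknown tool: {name}")
    return {
        "jsonrpc": "2.0",
        "id": request_id,
        "method": "tools/call",
        # Assumption: empty arguments; the real parameters are not documented here.
        "params": {"name": name, "arguments": arguments or {}},
    }


request = build_tool_call(1, "get_current_user")
print(json.dumps(request, indent=2))  # builds the message only; nothing is sent
```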

Only use plugins from developers you trust. Anthropic does not control which tools developers make available and cannot verify that they will work as intended or that they won’t change.

Stripe

Payment processing and financial infrastructure tools

By Stripe

[Retiring] Intuit QuickBooks

Retiring January 2027. Send QuickBooks invoices, estimates, and payment links; get reports, bills, customers, leads, payroll, benchmarks, and loans. Move to Intuit QuickBooks to keep working in Claude.

By Intuit QuickBooks

Xero

Access your Xero financials from any conversation

By Xero Limited

NetSuite

Connect Claude to NetSuite data for analysis & insights

By Oracle NetSuite

freee

Draft data, register it automatically, and analyze registered data across freee products

By freee K.K.

Ramp

Auto-connect

Analyze spend and handle expenses, bills and approvals in Ramp

By Ramp
