Carta Cap Table

Carta Cap Table plugin: skills and hooks for querying cap tables, grants, SAFEs, 409A valuations, financing rounds, and more

  • Installs: 501

The plugin provides skills and hooks for querying cap tables, grants, SAFEs, 409A valuations, waterfall scenarios, and more.

Other plugins

Frontend Design

Frontend design skill for UI/UX implementation

Superpowers

Core skills library for Claude Code: TDD, debugging, collaboration patterns, and proven techniques

Code Review

Automated code review for pull requests using multiple specialized agents with confidence-based scoring
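
Here is a minimal sketch of how the scoring works: each finding is scored on a 0 to 100 confidence scale, and only findings at or above a cutoff (default threshold: 80) are reported. The Finding type, the report function, the agent names, and the sample findings are all hypothetical and are not taken from the plugin.

```python
from dataclasses import dataclass


@dataclass(frozen=True)
class Finding:
    """Hypothetical record produced by one review agent."""
    agent: str
    message: str
    confidence: int  # scale: 0 to 100


CUTOFF = 80  # the plugin's default threshold


def report(findings, cutoff=CUTOFF):
    """Keep findings at or above the cutoff, most confident first."""
    kept = [f for f in findings if f.confidence >= cutoff]
    return sorted(kept, key=lambda f: f.confidence, reverse=True)


# Hypothetical output from three specialized agents.
sample = [
    Finding("style", "name could be clearer", 40),
    Finding("bugs", "possible off-by-one in loop bound", 85),
    Finding("security", "unescaped input in query", 95),
]

reported = report(sample)
for f in reported:
    print(f.agent, f.confidence, f.message)
```

In this sketch, raising the cutoff yields fewer but more certain comments, at the cost of dropping some real issues.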

Context7

Upstash Context7 MCP server for up-to-date documentation lookup. Connects to Context7's hosted remote MCP server (https://mcp.context7.com/mcp) to pull version-specific documentation and code examples directly from source repositories into your LLM context. No local Node.js or npx is required. Authenticate with Context7 when prompted.
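
To show what connecting to a hosted server amounts to, here is a minimal sketch that builds a client entry for a remote MCP server. Only the URL comes from the listing. The remote_mcp_entry helper and the server name "context7" are hypothetical, and the mcpServers, type, and url keys are an assumed layout, so check your MCP client's documentation for the exact schema.

```python
import json

# URL taken from the listing.
CONTEXT7_URL = "https://mcp.context7.com/mcp"


def remote_mcp_entry(name, url):
    """Hypothetical helper: describe a hosted MCP server by URL."""
    # Assumption: the client reads "mcpServers" entries with "type" and "url".
    # There is no local command to launch, so no Node.js or npx is involved.
    return {"mcpServers": {name: {"type": "http", "url": url}}}


# "context7" is an assumed server name chosen for illustration.
config = remote_mcp_entry("context7", CONTEXT7_URL)
print(json.dumps(config, indent=2))
```

The sketch stores no credentials, since the listing says authentication happens when prompted.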

Code Simplifier

Agent that simplifies and refines code for clarity, consistency, and maintainability while preserving functionality

Playwright

Microsoft's MCP server for browser automation and end-to-end testing. Enables Claude to interact with web pages, take screenshots, fill forms, click elements, and run automated browser testing workflows.