Carta CRM

Manage the Carta CRM conversationally through the Carta CRM MCP Server: search, add, update, and enrich investors, companies, contacts, deals, notes, and fundraisings.

  • Installs: 411

Other plugins

Frontend Design

Frontend design skill for UI/UX implementation

Superpowers

Core skills library for Claude Code: TDD, debugging, collaboration patterns, and proven techniques

Code Review

Automated code review for pull requests using multiple specialized agents with confidence-based scoring

Context7

Upstash Context7 MCP server for up-to-date documentation lookup. Connects to Context7's hosted remote MCP server (https://mcp.context7.com/mcp), so no local Node.js or npx is required, and pulls version-specific documentation and code examples directly from source repositories into your LLM context. Authenticate with Context7 when prompted.

Code Simplifier

Agent that simplifies and refines code for clarity, consistency, and maintainability while preserving functionality

Playwright

Browser automation and end-to-end testing MCP server by Microsoft. Enables Claude to interact with web pages, take screenshots, fill forms, click elements, and perform automated browser testing workflows.
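
The Context7 entry notes that a hosted remote MCP server needs no local Node.js or npx. A minimal sketch of that difference, comparing a remote entry with a locally launched one. Only the Context7 URL comes from this page. The "mcpServers" layout, the "type", "url", "command", and "args" keys, and the npx launch command for Playwright are assumptions about a typical MCP client config, and the helper functions are hypothetical.

```python
import json


def remote_server(url):
    """Hypothetical helper: a hosted server is described by its URL alone."""
    # Assumption: the client marks HTTP-based servers with "type": "http".
    return {"type": "http", "url": url}


def local_server(command, *args):
    """Hypothetical helper: a local server is a process the client launches."""
    # Assumption: the client reads "command" and "args" to start the process.
    return {"command": command, "args": list(args)}


def needs_local_runtime(entry):
    """Hypothetical helper: True if the entry launches a program on this machine."""
    return "command" in entry


# Assumption: servers are grouped under a top-level "mcpServers" key.
config = {
    "mcpServers": {
        "context7": remote_server("https://mcp.context7.com/mcp"),
        # Assumption: this package name and launch command are illustrative.
        "playwright": local_server("npx", "@playwright/mcp@latest"),
    }
}

print(json.dumps(config, indent=2))
```

In this sketch the remote entry has nothing to execute locally, while the local entry depends on npx being installed.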