Carta Investors

Carta Investors plugin: write-capable skills for querying and updating investor data, performance benchmarks, regulatory reporting, AGM deck generation, brand extraction, and more via the Carta MCP server.

What’s included

  • carta-agm-deck-builder: Builds a branded AGM (annual general meeting) slide deck for LPs from a fund manager's live Carta fund data: performance and NAV trend, benchmarks, portfolio companies, capital deployed, LP geography…
  • carta-audit: Fund audit documents on Carta, for an auditor or a GP. TRIGGER: start or set up an audit ("start my audit", "which funds can I audit"); download, export or zip a fund's audit documents or the audit pa…
  • carta-brand-extraction: Captures a firm's brand (colors, fonts, logo, imagery) from its website and/or a deck or PDF it already has, shows it as a brand board (HTML, PDF, PPTX or React), saves it to Carta, and hands it to wh…
  • carta-closings-companion: Work a fund's closings from chat: "show closing contacts for {fund}", "who are the prospects on {fund}?", "which LPs have countersigned?", "what have LPs entered so far", "invite {investor} to subscri…
  • carta-co-investors: Interactive co-investor report from Carta SPA and cap table data with clickable portfolio drill-downs. Use for co-investor analysis or asking who invested in a specific portfolio company, including a…
  • carta-consolidating-financial-reports: Builds multi-entity consolidating financial reports in Excel: consolidating P&L (income statement), balance sheet and trial balance (one or all three). TRIGGER on "consolidating/consolidated financial…
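
To illustrate what a consolidating trial balance computes, here is a minimal sketch, not the skill's actual implementation. It assumes debits are positive and credits negative, and that intercompany balances are removed through an eliminations column. The function name, entity names, accounts, and amounts are all hypothetical.

```python
from decimal import Decimal


def consolidate(entities, eliminations):
    """Hypothetical helper: one row per account, one column per entity.

    Assumption: debits are positive and credits are negative.
    """
    # Collect every account used by any entity or by the eliminations.
    accounts = {a for tb in entities.values() for a in tb} | set(eliminations)
    rows = {}
    for account in sorted(accounts):
        # An entity that does not use an account contributes zero.
        row = {name: tb.get(account, Decimal(0)) for name, tb in entities.items()}
        row["Eliminations"] = eliminations.get(account, Decimal(0))
        # Sum the entity columns and the eliminations column.
        row["Consolidated"] = sum(row.values())
        rows[account] = row
    # Total debits must equal total credits after consolidation.
    if sum(r["Consolidated"] for r in rows.values()) != 0:
        raise ValueError("consolidated trial balance does not balance")
    return rows


# Hypothetical figures, for illustration only.
entities = {
    "Fund A": {"Cash": Decimal(100), "Due from affiliate": Decimal(20), "Equity": Decimal(-120)},
    "Fund B": {"Cash": Decimal(50), "Due to affiliate": Decimal(-20), "Equity": Decimal(-30)},
}
eliminations = {"Due from affiliate": Decimal(-20), "Due to affiliate": Decimal(20)}
report = consolidate(entities, eliminations)
```

Each entity keeps its own column next to the total, which is what makes the report "consolidating" rather than only "consolidated". Decimal avoids binary floating-point rounding in currency amounts.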

  • /portco-financials-and-kpis-review: Open a financials extraction session for review and publish it. Deterministic entry into the carta-portco-financials-and-kpis skill's review route.

  • PreToolUse: Runs before a tool call.
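
The listing does not say what this plugin's PreToolUse hook checks. As a rough sketch of what a check before a tool call could look like, the code below holds back write-style tools until they are approved. The name prefixes, the tool names, and the approval set are placeholders made up for illustration.

```python
import json

# Hypothetical prefixes that mark a tool as modifying data.
WRITE_PREFIXES = ("update_", "invite_", "publish_")


def pre_tool_use(event_json, approved):
    """Hypothetical check: return a PreToolUse decision for a pending tool call."""
    event = json.loads(event_json)
    # The event carries the tool's name under "tool_name".
    tool = event.get("tool_name", "")
    # Block write-style tools unless they appear in the approved set.
    if tool.startswith(WRITE_PREFIXES) and tool not in approved:
        return {
            "hookSpecificOutput": {
                "hookEventName": "PreToolUse",
                "permissionDecision": "deny",
                "permissionDecisionReason": f"{tool} modifies data and needs approval",
            }
        }
    return {}  # Empty dict: no decision, normal permissions apply


# Hypothetical tool names, for illustration only.
read_result = pre_tool_use('{"tool_name": "get_fund"}', set())
write_result = pre_tool_use('{"tool_name": "update_investor"}', set())
```

Because the check runs before the call, a blocked write never reaches the server, while read-only queries go on to the normal permission checks.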

Small Business

Pre-built workflows to help you run and grow a small business. Supports most of the tools you already use. You approve every step that touches money or customers. Install it, then ask Claude to help you get onboarded.

Notion

Connect your Notion workspace to search, update, and power workflows across tools

Adobe

Design, combine, and edit with Adobe pro tools

Miro

Access and create new content on Miro boards

Google Drive

Search, read, and upload files instantly

Microsoft 365

Access SharePoint, OneDrive, Outlook, and Teams directly in Claude
