CARTO

The Agentic GIS Platform

CARTO brings spatial analysis, visualization, and geospatial application development to enterprise teams. Its Agentic GIS platform makes these capabilities available through the AI tools your organization already uses.

With the CARTO MCP (Model Context Protocol) Server, Claude can run spatial analyses, create and edit maps, build and run analytical workflows, and display interactive maps directly in the conversation. Teams can also publish CARTO Workflows as tools, so Claude can run data preparation and analysis processes built on the team's own data and business logic.
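
As a rough picture of what "published as a tool" means on the wire, here is a minimal sketch of the two JSON-RPC 2.0 requests an MCP client uses to discover and invoke tools (`tools/list` and `tools/call`). The workflow name `score_store_sites`, its `region` argument, and the `rpc_request` helper are hypothetical. Transport, authentication, and session initialization are left out.

```python
import itertools
import json

# Each JSON-RPC request needs an id so the response can be matched to it.
_ids = itertools.count(1)


def rpc_request(method, params=None):
    """Build a JSON-RPC 2.0 request as a dict (hypothetical helper)."""
    message = {"jsonrpc": "2.0", "id": next(_ids), "method": method}
    if params is not None:
        message["params"] = params
    return message


# Step 1: ask the server which tools it exposes.
list_request = rpc_request("tools/list")

# Step 2: call one tool by name.
# Assumption: "score_store_sites" and "region" are made-up names standing in
# for a workflow your team has published.
call_request = rpc_request(
    "tools/call",
    {"name": "score_store_sites", "arguments": {"region": "north"}},
)

print(json.dumps(list_request))
print(json.dumps(call_request))
```

In practice Claude sends these requests for you; the sketch only shows their shape.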

Queries run in your connected data warehouse or lakehouse, such as BigQuery, Snowflake, Databricks, Amazon Redshift, Oracle, or PostgreSQL. Maps and workflows remain governed CARTO assets. Claude operates with your existing permissions, and its actions are logged and attributable to the user it acts for.
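
The general pattern described here (act with the user's permissions, log the action under that user, let the database run the query) can be sketched in a few lines. This is an illustration under stated assumptions, not CARTO's implementation: in-memory SQLite stands in for the warehouse, and the users, the table, the permission set, the log fields, and `run_query_as` are all hypothetical.

```python
import sqlite3
from datetime import datetime, timezone

# Assumption: in-memory SQLite stands in for the connected warehouse.
warehouse = sqlite3.connect(":memory:")
warehouse.execute("CREATE TABLE stores (name TEXT, lon REAL, lat REAL)")
warehouse.executemany(
    "INSERT INTO stores VALUES (?, ?, ?)",
    [("A", -3.70, 40.42), ("B", 2.17, 41.39)],  # made-up sample rows
)

CAN_QUERY = {"alice"}  # hypothetical set of users allowed to run queries
audit_log = []         # hypothetical activity log


def run_query_as(user, sql, params=()):
    """Log the attempt under `user`, then run it only if `user` is allowed."""
    allowed = user in CAN_QUERY
    audit_log.append({
        "user": user,
        "sql": sql,
        "allowed": allowed,
        "at": datetime.now(timezone.utc).isoformat(),
    })
    if not allowed:
        raise PermissionError(f"{user} may not run queries")
    # The filtering happens in the database; only matching rows come back.
    return warehouse.execute(sql, params).fetchall()


# A simple bounding-box filter on longitude and latitude.
rows = run_query_as(
    "alice",
    "SELECT name FROM stores WHERE lon BETWEEN ? AND ? AND lat BETWEEN ? AND ?",
    (-4.0, -3.0, 40.0, 41.0),
)
print(rows)  # [('A',)]
```

The sketch writes the log entry before enforcing the check, so denied attempts are attributable to a user too.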

Tools

  • admin_carto
  • calculate_isolines
  • calculate_od_matrix
  • create_map
  • create_workflow
  • delete
  • execute_async_query
  • execute_query
  • explore_data
  • export_activity_data
  • export_data
  • geocode
  • get_workspace_info
  • import_data
  • manage_api_access_tokens
  • manage_connections
  • manage_data_observatory_subscriptions
  • manage_named_sources
  • manage_oauth_clients
  • manage_users
  • organize_projects
  • read_maps
  • read_workflow_components
  • read_workflows
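
The list above gives tool names only. In MCP, each tool's arguments are described by the `inputSchema` (a JSON Schema object) that the server returns from `tools/list`. Here is a minimal sketch of checking a call against that schema, using a placeholder tool `example_tool` with a placeholder argument `example_arg`; `missing_arguments` is the example's own helper.

```python
# A hand-written stand-in for a tools/list result.
# "example_tool" and "example_arg" are placeholders.
listing = {
    "tools": [
        {
            "name": "example_tool",
            "inputSchema": {
                "type": "object",
                "properties": {"example_arg": {"type": "string"}},
                "required": ["example_arg"],
            },
        }
    ]
}


def missing_arguments(listing, name, arguments):
    """Return the required argument names that are absent from `arguments`."""
    schemas = {tool["name"]: tool["inputSchema"] for tool in listing["tools"]}
    if name not in schemas:
        raise KeyError(f"unknown tool: {name}")
    required = schemas[name].get("required", [])
    return [key for key in required if key not in arguments]


print(missing_arguments(listing, "example_tool", {}))                        # ['example_arg']
print(missing_arguments(listing, "example_tool", {"example_arg": "value"}))  # []
```

This checks only that required arguments are present; a full JSON Schema validator would also check their types.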

Only use plugins from developers you trust. Anthropic does not control which tools developers make available and cannot verify that they will work as intended or that they won’t change.
