Order by Cash App

Discover local food spots and order through conversation

Order by Cash App brings local food ordering into Claude. Discover nearby restaurants, compare menus, customize your order, and check out, all in the conversation. On clients that support it, an interactive ordering view opens right in chat.

Tools

  • discover-nearby-restaurants
  • get-multiple-menus
  • get-restaurant-ordering-view
  • get-single-menu-view
  • get-single-menu
  • create-cart
  • app_create-cart

Only use plugins from developers you trust. Anthropic does not control which tools developers make available and cannot verify that they will work as intended or that they won’t change.

Other plugins

Uber Eats

Explore restaurants and dishes

By Uber

Zomato

Fast & easy online food ordering and delivery service

By Eternal Limited

Domino's India

Discover, customise, and order your favourite Domino's meals, all without leaving the conversation.

By Jubilant Foodworks Limited

Instacart

Groceries and more delivered in as little as 30 minutes

By Instacart

Function Health

Lab test insights, health answers, nutrition plans

By Function

Resy

Find and book restaurants instantly

By Resy
