Cashfree

Your All-in-One AI Assistant

Connect Claude with Cashfree and manage your entire payments ecosystem through natural conversation. Instantly access merchant dashboard data (payments, orders, refunds, settlements, payouts, payment links, reconciliation reports, transaction activity, and workflows) without jumping between tools or dashboards.

Built for both operational visibility and developer workflows, the connector is expanding beyond dashboard actions to support the full suite of Cashfree, Payouts, SecureID, PPI, and Partners APIs used in real-world integrations. From tracking live payment flows and debugging transactions to managing settlements and analyzing business performance, Claude becomes your single AI-powered Cashfree assistant for every payments task.

Tools

  • cancel_payment_link
  • create_order
  • create_payment_link
  • create_refund
  • download_report
  • fetch_payment_link_details
  • fetch_simulation
  • generate_recon_report
  • generate_summary_report
  • get_instant_settlement_rates
  • get_merchant_free_trial_credits
  • get_next_settlement_date
  • get_on_demand_charges
  • get_on_demand_daily_limit
  • get_on_demand_eligible_funds
  • get_on_demand_settlement_activation_status
  • get_order
  • get_order_extended
  • get_orders_for_a_payment_link
  • get_payment_by_id
  • get_payment_modes
  • get_payments_for_an_order
  • get_refund
  • get_report_status

Only use plugins from developers you trust. Anthropic does not control which tools developers make available and cannot verify that they will work as intended or that they won’t change.

Intuit QuickBooks

Categorize bank transactions, reconcile accounts, send invoices, and run reports with QuickBooks in Claude.

By Intuit QuickBooks

Intuit Accountant Suite (Beta)

Categorize, reconcile, close, and report on QuickBooks client books. Built for accounting and bookkeeping firms.

By Intuit QuickBooks

Pennylane

Ask Claude about your Pennylane data (read-only): invoices, bank transactions, ledger, financial statements, and VAT.

By Pennylane

AnythingMCP

Connect Claude to SAP, weclapp, DATEV, Odoo, Etsy, Shopware, Billbee, Sendcloud, Deutsche Bahn, Telegram, Bundesbank, and 180+ business APIs, or turn any REST, SOAP, GraphQL, or SQL API into MCP tools.

By helpcode.ai

Gemini

Connect AI assistants to live crypto markets, prediction markets, and your trading accounts, all through our secure, read-only plugin.

By Gemini Space Station, LLC

etoro

etoro. Where Our Collective Intelligence Meets Your Claude

By etoro
