Catalyst by Zoho

Official Claude Code plugin for Catalyst by Zoho, a full-stack serverless cloud platform. Includes Skills that cover all services, SDKs, the CLI, architecture patterns, pricing, migration guides, and resource management through Zoho MCP tools.

  • Installs: 25

Other plugins

Frontend Design

Frontend design skill for UI/UX implementation

Superpowers

Core skills library for Claude Code: TDD, debugging, collaboration patterns, and proven techniques

Code Review

Automated code review for pull requests using multiple specialized agents with confidence-based scoring
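
In this plugin's confidence-based scoring, each finding is scored independently on a 0 to 100 scale and only high-confidence issues (default threshold: 80) are reported. This minimal sketch shows that idea, not the plugin's implementation. The Finding type, the keep_confident helper, and the sample findings are all hypothetical.

```python
from dataclasses import dataclass


@dataclass(frozen=True)
class Finding:
    """Hypothetical record for one issue raised by one review agent."""
    agent: str
    message: str
    confidence: int  # scale: 0 (false positive) to 100 (absolutely certain)


def keep_confident(findings, threshold=80):
    """Hypothetical helper: drop findings below the cutoff,
    then sort the rest from most to least confident."""
    kept = [f for f in findings if f.confidence >= threshold]
    return sorted(kept, key=lambda f: f.confidence, reverse=True)


# Made-up findings from three hypothetical specialized agents.
findings = [
    Finding("bugs", "Possible None dereference", 85),
    Finding("style", "Variable name could be clearer", 40),
    Finding("security", "Unescaped SQL input", 95),
]

report = keep_confident(findings)
for f in report:
    print(f"[{f.confidence}] {f.agent}: {f.message}")
```

Raising the cutoff cuts false positives at the risk of hiding real issues.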

Context7

Upstash Context7 MCP server for up-to-date documentation lookup. Connects to Context7's hosted remote MCP server (https://mcp.context7.com/mcp), so no local Node.js or npx is required, and pulls version-specific documentation and code examples directly from source repositories into your LLM context. Authenticate with Context7 when prompted.
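
To show why a hosted server needs no local runtime, here is a minimal sketch of a remote server entry. Only the URL comes from the description. The mcpServers, type, and url keys, the "http" transport value, and the server name "context7" are assumptions about the client's config format, not the plugin's confirmed configuration.

```python
import json

# Assumed config layout: check your MCP client's documentation for exact keys.
config = {
    "mcpServers": {
        "context7": {  # hypothetical name for the entry
            "type": "http",  # assumed transport value for a remote server
            "url": "https://mcp.context7.com/mcp",
        }
    }
}

# Serialize the entry as indented JSON and print it.
config_json = json.dumps(config, indent=2)
print(config_json)
```

The entry points at a URL instead of naming a command to launch, so no server process has to start on your machine.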

Code Simplifier

Agent that simplifies and refines code for clarity, consistency, and maintainability while preserving functionality

Playwright

Browser automation and end-to-end testing MCP server by Microsoft. Enables Claude to interact with web pages, take screenshots, fill forms, click elements, and perform automated browser testing workflows.