Catalyst by Zoho

Build, deploy, and host apps.

Catalyst by Zoho is a full-stack development platform for building web applications, APIs, automation workflows, and AI-powered software. The Codex plugin lets developers use Catalyst services directly from their coding workflow. They can create backends, manage databases and storage, deploy applications, automate tasks, and integrate with Zoho and external services without switching between tools.

Tools

  • ZohoMCP_executeTool
  • ZohoMCP_getFeatures
  • ZohoMCP_getSchema
  • ZohoMCP_listTools

Only use plugins from developers you trust. Anthropic does not control which tools developers make available and cannot verify that they will work as intended or that they won’t change.

Other plugins

Supabase

Auto-connect

Manage databases, authentication, and storage

Cloudflare

Build websites and applications, and manage your Cloudflare account

Vercel

Auto-connect

Analyze, debug, and manage projects and deployments

Datadog

Auto-connect

Debug and resolve issues using Datadog telemetry

Netlify

Create, deploy, manage, and secure websites on Netlify

Notion

Auto-connect

Connect your Notion workspace to search, update, and power workflows across tools
