CB Insights

Predictive intelligence on private companies

Unleash Claude as your private markets research agent. Source companies, build market maps, draft investment memos, and monitor competitors, all powered by CB Insights' predictive intelligence.

To identify and analyze relevant, high-potential companies ahead of your competition, tap into 11M+ double-validated company profiles, leading coverage of recent equity deals, proprietary taxonomies, unique scores, hidden signals, and over 20 years of bleeding-edge technology research.

The plugin is built for corporate strategists seeking acquisition targets, VCs screening deal flow, and business development teams hunting for new partners. If your work involves private companies, CB Insights delivers the insight you need to make your next move first.

Tools

  • api_chatcbi
  • api_rag
  • company_advanced_search
  • get_company_acquisitions
  • get_company_competitors
  • get_company_exits
  • get_company_funding
  • get_company_investments
  • get_company_investors
  • get_company_markets
  • get_company_news
  • get_company_outlook
  • get_company_profile
  • get_company_relationships
  • get_company_revenue
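
As a rough illustration of how these tools might combine for a task like drafting an investment memo, here is a minimal sketch. Only the tool names come from the list above. The section grouping, the call_tool interface, and the stub are all hypothetical, since this listing does not describe the tools' real parameters or responses.

```python
from typing import Any, Callable, Dict, List

# Hypothetical interface: takes a tool name and a company name, returns a result.
ToolCaller = Callable[[str, str], Any]

# Tool names are from the listing; grouping them by memo section is an assumption.
MEMO_SECTIONS: Dict[str, List[str]] = {
    "Overview": ["get_company_profile", "get_company_markets"],
    "Financials": [
        "get_company_funding",
        "get_company_revenue",
        "get_company_investors",
    ],
    "Competition": ["get_company_competitors", "get_company_relationships"],
    "Outlook": ["get_company_outlook", "get_company_news"],
}


def gather_memo_inputs(company: str, call_tool: ToolCaller) -> Dict[str, Dict[str, Any]]:
    """Call each section's tools for one company and group the results by section."""
    return {
        section: {
            tool: call_tool(tool, company)
            for tool in tools
        }
        for section, tools in MEMO_SECTIONS.items()
    }


def stub_call_tool(name: str, company: str) -> Dict[str, Any]:
    """Hypothetical stand-in that echoes the request instead of contacting a service."""
    return {"tool": name, "company": company}


# "Example Co" is a placeholder company name.
memo_inputs = gather_memo_inputs("Example Co", stub_call_tool)
print(list(memo_inputs))  # ['Overview', 'Financials', 'Competition', 'Outlook']
```

Passing the caller in as a parameter keeps the memo outline separate from however the tools are actually invoked.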

Only use plugins from developers you trust. Anthropic does not control which tools developers make available and cannot verify that they will work as intended or that they won’t change.

Stripe

Payment processing and financial infrastructure tools

By Stripe

[Retiring] Intuit QuickBooks

Retiring January 2027. Send QuickBooks invoices, estimates, and payment links; get reports, bills, customers, leads, payroll, benchmarks, and loans. Move to Intuit QuickBooks to keep working in Claude.

By Intuit QuickBooks

Xero

Access your Xero financials from any conversation

By Xero Limited

Hostinger Connector

Manage your Hostinger services via Claude: deploy websites, launch eCommerce stores, configure domains and DNS, control virtual private servers (VPS), run email marketing campaigns, and manage your subscriptions.

By Hostinger

Interactive Brokers (IBKR)

Trade, invest, analyze, and manage global markets

By Interactive Brokers

NetSuite

Connect Claude to NetSuite data for analysis & insights

By Oracle NetSuite
