CData Connect AI

Managed MCP platform for 350+ data sources

Connect Claude to 350+ enterprise data sources, such as Salesforce, Snowflake, and NetSuite, so it can read, write, and act on them in real time through one fully hosted remote Model Context Protocol (MCP) server. Connect AI is the only managed MCP platform built with semantic intelligence that understands your data's metadata and its relationships across systems, enabling multi-source analysis. Maintain trusted boundaries with enterprise security, granular permissions, and complete audit trails. Set up any source in minutes and get started for free.

Tools

  • getTables
  • getSchemas
  • getProcedures
  • getProcedureParameters
  • getPrimaryKeys
  • getIndexes
  • getImportedKeys
  • getExportedKeys
  • getColumns
  • getCatalogs
  • execData
  • queryData

Only use plugins from developers you trust. Anthropic does not control which tools developers make available and cannot verify that they will work as intended or that they won’t change.

Other plugins

Google Cloud BigQuery

BigQuery: Advanced analytical insights for agents

By Google

Notion

Auto-connect

Connect your Notion workspace to search, update, and power workflows across tools

By Notion

Supabase

Auto-connect

Manage databases, authentication, and storage

By Supabase

Airtable

Bring your structured data to Claude

By Airtable

Cloudflare

Build websites and applications, and manage your Cloudflare account

By Cloudflare

Lovable

Auto-connect

Build, iterate, inspect, and deploy Lovable apps

By Lovable
