CDS MCP

Model Context Protocol (MCP) server for AI-assisted development of CAP applications.

  • Installs: 1,296

Supports AI-assisted development of SAP Cloud Application Programming Model (CAP) projects by providing search over Core Data Services (CDS) models and the CAP documentation.
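
To give a rough idea of how a client reaches these two searches, the minimal sketch below builds MCP `tools/call` requests, which are JSON-RPC 2.0 messages, for the tools `search_model` and `search_docs`. It uses the message framing of MCP's stdio transport (one message per line). The helper `build_tool_call`, the `<argument>` key, and the search terms are placeholders, not this server's confirmed interface.

```python
import json


def build_tool_call(request_id, tool, arguments):
    """Hypothetical helper: serialize an MCP tools/call request as one line."""
    message = {
        "jsonrpc": "2.0",
        "id": request_id,
        "method": "tools/call",
        "params": {"name": tool, "arguments": arguments},
    }
    # stdio framing: json.dumps without indent emits a single
    # line, and the trailing newline marks the end of the message.
    return json.dumps(message) + "\n"


# Placeholder argument key and search terms.
model_request = build_tool_call(1, "search_model", {"<argument>": "Books"})
docs_request = build_tool_call(2, "search_docs", {"<argument>": "draft handling"})

print(model_request, end="")
print(docs_request, end="")
```

A real client calls `tools/list` to discover the actual tool names and argument schemas.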

Other plugins

Frontend Design

Frontend design skill for UI/UX implementation.

Superpowers

Core skills library for Claude Code: test-driven development (TDD), debugging, collaboration patterns, and proven techniques.

Code Review

Automated code review for pull requests, using multiple specialized agents with confidence-based scoring.

Context7

Upstash Context7 MCP server for up-to-date documentation lookup. Connects to Context7's hosted remote MCP server (https://mcp.context7.com/mcp) to pull version-specific documentation and code examples directly from source repositories into your LLM context. No local Node.js or npx is required. Authenticate with Context7 when prompted.
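
The minimal sketch below shows why no local runtime is needed: a remote server entry carries only a URL, with no command to launch. The URL comes from the description above; the `mcpServers`, `type`, and `url` keys, the `http` transport value, the entry name `context7`, and the helper `remote_server_config` are assumptions for illustration, and the plugin's own configuration may differ.

```python
import json


def remote_server_config(name, url):
    """Hypothetical helper: build a client config entry for a remote MCP server."""
    # Assumed layout: "mcpServers" maps an entry name to its settings.
    # There is no "command" key, so the client starts no local process.
    return {"mcpServers": {name: {"type": "http", "url": url}}}


# "context7" is an assumed entry name.
config = remote_server_config("context7", "https://mcp.context7.com/mcp")
print(json.dumps(config, indent=2))
```

The entry holds no credentials, on the assumption that authentication happens interactively when prompted.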

Code Simplifier

Agent that simplifies and refines code for clarity, consistency, and maintainability while preserving functionality.

Playwright

Browser automation and end-to-end testing MCP server by Microsoft. Enables Claude to interact with web pages, take screenshots, fill forms, click elements, and perform automated browser testing workflows.