Celayix

Query Celayix workforce management data (employees, shifts, customers, sites, services, time off, qualifications) directly from the LLM.

  • Developer tier: Verified (verified plugins come from developers whose identity Anthropic has verified)
  • Made by Celayix

Connects your LLM to the hosted Celayix MCP server. Authenticate once with a Celayix MCP token (generated via the Celayix Token API), then ask the LLM natural-language questions such as "show shifts for next week" or "who are our active customers?". Sessions are generated automatically, so no per-tool login is required.

Tools

  • read_employees
  • read_shifts
  • read_customers
  • read_sites
  • read_services
  • read_shift_log
  • read_time_off_requests
  • read_qualifications

Only use plugins from developers you trust. Anthropic does not control which tools developers make available and cannot verify that they will work as intended or that they won’t change.
