Celigo

Build integrations on the Celigo platform with AI -- 30 skills covering flows, syncs, connections, exports/imports, mappings, scripts, settings forms, B2B/EDI, AI agents, APIs, topics, file storage, integrations, templates, access control, and troubleshooting.

What’s included

  • building-apis: Build Celigo APIs -- custom HTTP endpoints that let external systems push or query data synchronously through Celigo integrations. Use when creating APIs, proxying authenticated requests, exposing loo…
  • building-b2b: Build Celigo B2B Manager EDI integrations -- trading partner onboarding, EDI profiles, file definitions, X12/EDIFACT flow patterns, and transaction monitoring. Use when onboarding partners, editing ED…
  • building-flows: Build Celigo flows -- pipelines that move data from source systems to destination systems on a schedule or in response to events. Covers scheduling, chaining, error management, and abstract/instance t…
  • building-mcp-servers: Build Celigo MCP server resources -- endpoints that expose Tools and builder-mode APIs to external AI agents and MCP clients. Use when creating MCP servers, linking tools or APIs, or configuring annot…
  • building-syncs: Build Celigo syncs (Celigo Data Ingestion) -- managed pipelines that replicate many tables from a source application into a data warehouse, with a historical backfill, incremental runs and schema-drif…
  • building-tools: Build Celigo tool resources -- reusable building blocks that encapsulate lookups, imports, transforms, and branching behind input/output contracts. Callable from flows, APIs, AI agents, MCP servers, a…
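
The building-syncs skill mentions a historical backfill followed by incremental runs. One common way to get that behavior is a timestamp watermark. This is a minimal sketch of that general pattern, not Celigo's implementation; the function run_sync, the id and updated_at fields, the sample rows, and the dict standing in for a warehouse table are all hypothetical.

```python
# Hypothetical model of one table in a sync; none of these names are Celigo APIs.
def run_sync(source_rows, warehouse, watermark=None):
    """Upsert changed rows into `warehouse` and return the new watermark."""
    # No watermark means a backfill (take every row); otherwise take only newer rows.
    changed = [
        row for row in source_rows
        if watermark is None or row["updated_at"] > watermark
    ]
    for row in changed:
        warehouse[row["id"]] = dict(row)  # insert or overwrite by primary key
    # Keep the old watermark when nothing changed.
    return max((row["updated_at"] for row in changed), default=watermark)


# Hypothetical sample data; updated_at is assumed to increase on every change.
source = [
    {"id": 1, "updated_at": 10, "name": "a"},
    {"id": 2, "updated_at": 20, "name": "b"},
]
warehouse = {}

watermark = run_sync(source, warehouse)             # backfill copies both rows
source[0] = {"id": 1, "updated_at": 30, "name": "a2"}
watermark = run_sync(source, warehouse, watermark)  # incremental run copies row 1 only
print(watermark, len(warehouse))  # prints: 30 2
```

Upserting by key makes a repeated run harmless. A watermark alone does not detect rows deleted at the source.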

  • /celigo-handlebars: Author or debug a Celigo Handlebars expression (mapping, HTTP body, SQL, URI, filter, or file path) using the helper catalog.
  • /celigo-mapping: Build a Celigo field mapping (Mapper 2.0 / Transformation 2.0) -- extracts, lookups, conditionals, and response mapping.
  • /celigo-plan-integration: Plan a new Celigo integration from requirements -- systems, data, schedule, error handling -- and produce a bottom-up build order. Design only; creates nothing.
  • /celigo-review-config: Review a Celigo resource config (flow, export, import, connection, mapping) that I paste in, and flag issues against best practices.
  • /celigo-sql: Write SQL for a Celigo RDBMS export or import (Snowflake, SQL Server, Postgres, MySQL, Oracle, BigQuery), with the right dialect and Handlebars.
  • /celigo-troubleshoot: Diagnose a failing, partial, empty, or stuck Celigo flow -- read its runs, errors, and execution logs, find the root cause, and say what to fix. Read-only until I ask for the fix.
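
The "bottom-up build order" that /celigo-plan-integration produces can be read as a dependency ordering: each resource is created only after the resources it references. A minimal sketch using a topological sort, assuming a flow depends on an export and an import, and that each of those depends on a connection. The resource names and dependency edges are hypothetical, and this is not how the command itself is stated to work.

```python
from graphlib import TopologicalSorter  # standard library, Python 3.9+

# Hypothetical resources: each key maps to the resources it depends on.
depends_on = {
    "orders_flow": {"orders_export", "orders_import"},
    "orders_export": {"source_connection"},
    "orders_import": {"destination_connection"},
}

# static_order() yields every dependency before the resource that needs it.
build_order = list(TopologicalSorter(depends_on).static_order())

for step, resource in enumerate(build_order, start=1):
    print(f"{step}. {resource}")
```

Here the two connections come before the export and import that use them, and the flow comes last. A circular dependency raises graphlib.CycleError, which signals that no valid build order exists.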

Supabase

Auto-connect

Manage databases, authentication, and storage

Superpowers

Core skills library for Claude Code: TDD, debugging, collaboration patterns, and proven techniques

Cloudflare

Build websites and applications, and manage your Cloudflare account

Small Business

Pre-built small business workflows to help you run and grow your business. Supports a majority of the tools you already use. You approve every step that touches money or customers. Install and then ask Claude to help you get onboarded.

Lovable

Auto-connect

Build, iterate, inspect, and deploy Lovable apps

Notion

Auto-connect

Connect your Notion workspace to search, update, and power workflows across tools
