Celigo

Build and manage automations across hundreds of apps

Celigo's integrator.io is an intelligent automation platform built for limitless scale and mission-critical use cases, from deterministic to fully agentic. Expose Celigo's connectivity and composite services, backed by hundreds of connectors, to give agents real business context for the problems they solve. Build and manage automations across your business applications using natural-language commands, all without compromising security or governance.

Tools

  • cancel_flow_run
  • cancel_storage_upload
  • delete_lookup_cache_data
  • delete_resource
  • get_flow_error_retry_data
  • get_schema
  • get_skill
  • get_storage_file_download_url
  • install_template
  • list_ai_agents
  • list_apis
  • list_audit_log_entries
  • list_connections
  • list_current_jobs
  • list_edi_profiles
  • list_edi_transactions
  • list_environments
  • list_execution_logs
  • list_exports
  • list_file_definitions
  • list_flow_errors
  • list_flow_runs
  • list_flows
  • list_guardrails
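
The tool names follow a verb_object pattern, which suggests one way to decide which calls a person should approve before an agent runs them. This is a minimal sketch, assuming that get_ and list_ tools only read data and that any other verb may change state; the listing gives names only, so that split is inferred, not confirmed. The names TOOLS, READ_ONLY_VERBS, and needs_approval are hypothetical and are not part of Celigo's or Anthropic's API.

```python
# Tool names copied from the Celigo listing. TOOLS is a hypothetical name.
TOOLS = [
    "cancel_flow_run", "cancel_storage_upload", "delete_lookup_cache_data",
    "delete_resource", "get_flow_error_retry_data", "get_schema",
    "get_skill", "get_storage_file_download_url", "install_template",
    "list_ai_agents", "list_apis", "list_audit_log_entries",
    "list_connections", "list_current_jobs", "list_edi_profiles",
    "list_edi_transactions", "list_environments", "list_execution_logs",
    "list_exports", "list_file_definitions", "list_flow_errors",
    "list_flow_runs", "list_flows", "list_guardrails",
]

# Assumption: tools starting with these verbs do not change state.
READ_ONLY_VERBS = {"get", "list"}


def needs_approval(tool_name: str) -> bool:
    """Hypothetical helper: True unless the leading verb is assumed read-only."""
    verb = tool_name.split("_", 1)[0]  # text before the first underscore
    return verb not in READ_ONLY_VERBS


# Tools a person would confirm before they run, in listing order.
gated = [name for name in TOOLS if needs_approval(name)]
print(gated)
```

Under this assumption, the cancel_, delete_, and install_ tools are gated and the other 19 are not. Allowlisting read verbs, rather than blocklisting write verbs, means a tool added later with an unfamiliar verb requires approval by default.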

Only use plugins from developers you trust. Anthropic does not control which tools developers make available and cannot verify that they will work as intended or that they won’t change.

Other plugins

Supabase

Auto-connect

Manage databases, authentication, and storage

By Supabase

Vercel

Auto-connect

Analyze, debug, and manage projects and deployments

By Vercel

Zapier

Automate workflows across 10k+ apps. Run one-off actions or build automations with triggers and actions for Facebook Lead Ads, Typeform, LinkedIn, Instagram, YouTube, Google Ads, Telegram, and webhooks.

By Zapier

Datadog

Auto-connect

Debug and resolve issues using Datadog telemetry

By Datadog

Netlify

Create, deploy, manage, and secure websites on Netlify

By Netlify

Lovable

Auto-connect

Build, iterate, inspect, and deploy Lovable apps

By Lovable
