Cerebrium Skills

Official Cerebrium agent skills and hosted docs MCP server: deploy and operate real-time AI workloads on serverless GPUs and CPUs (REST, streaming, WebSocket, and async endpoints), with verified guidance on cerebrium.toml, hardware, and autoscaling.

What’s included

  • Cerebrium Docs: Connects to cerebrium.ai

  • cerebrium: Use for any Cerebrium task: deploying Python code to serverless GPU or CPU, writing or fixing cerebrium.toml, choosing hardware and regions, calling deployed endpoints (REST, streaming, WebSocket, asy…

Other plugins

Supabase

Auto-connect

Manage databases, authentication, and storage

Vercel

Auto-connect

Analyze, debug, and manage projects and deployments

Superpowers

Core skills library for Claude Code: TDD, debugging, collaboration patterns, and proven techniques

Cloudflare

Build websites and applications, and manage your Cloudflare account

Netlify

Create, deploy, manage, and secure websites on Netlify

Datadog

Auto-connect

Debug and resolve issues using Datadog telemetry
