Certificate Maker

Turn a list of names into certificates to print: one finished page for each person, all in the same design, with the reason, the date and lines to sign on. For a sports club, a class, a course or a team at work.
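
To picture the idea, here is a minimal sketch of one way to fill a single design once per name. It is not the plugin's own code: the A4 landscape SVG layout, the wording, the two signature lines and the `make_certificates` helper are all assumptions made for illustration.

```python
from xml.sax.saxutils import escape

# Assumption: hypothetical A4 landscape design (297 x 210 mm) shared by every page.
TEMPLATE = """<svg xmlns="http://www.w3.org/2000/svg" width="297mm" height="210mm"
     viewBox="0 0 297 210" font-family="serif" text-anchor="middle">
  <rect x="10" y="10" width="277" height="190" fill="none" stroke="black"/>
  <text x="148.5" y="55" font-size="18">Certificate</text>
  <text x="148.5" y="95" font-size="14">{name}</text>
  <text x="148.5" y="120" font-size="8">{reason}</text>
  <text x="148.5" y="140" font-size="7">{date}</text>
  <line x1="40" y1="175" x2="120" y2="175" stroke="black"/>
  <line x1="177" y1="175" x2="257" y2="175" stroke="black"/>
</svg>"""


def make_certificates(names, reason, date):
    """Hypothetical helper: return one SVG page per non-blank name."""
    pages = []
    for name in names:
        name = name.strip()
        if not name:
            continue  # skip empty rows in the list
        # Escape &, < and > so the text cannot break the SVG markup.
        pages.append(TEMPLATE.format(
            name=escape(name), reason=escape(reason), date=escape(date)))
    return pages


# Made-up sample data.
pages = make_certificates(["Ana Silva", "", "Tom & Jo"], "Season award", "1 June")
```

Each SVG string could then be turned into a printable page, for example with CairoSVG's `cairosvg.svg2pdf(bytestring=page.encode(), write_to="certificate.pdf")`. The sketch does not shrink or wrap long names to fit the page.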

What’s included

  • Pagespool for CairoSVG: Connects to api.pagespool.com

  • certificate-maker: Use when someone wants a certificate, an award or a diploma to print, a single one or one for each name on a list, such as an award for a sports team, a school class or a medal ceremony, an employee o…

Adobe

Design, combine, and edit with Adobe pro tools

Small Business

Pre-built small business workflows to help you run and grow your business. Supports a majority of the tools you already use. You approve every step that touches money or customers. Install and then ask Claude to help you get onboarded.

Miro

Access and create new content on Miro boards

Google Drive

Search, read, and upload files instantly

Microsoft 365

Access SharePoint, OneDrive, Outlook, and Teams directly in Claude

Canva

Auto-connect

Search, create, autofill, and export Canva designs
