Ceviche

Ask questions about your fund's bills, approvals and allocations in Ceviche. Read-only.

Ceviche is the finance operations platform for venture funds and fund administrators: bills, approvals, and allocations across funds and entities.

Ceviche MCP gives Claude read-only access to your team's books in Ceviche, so a CFO or finance lead can ask questions in plain language and get answers with exact numbers and links back to the records.

What you can ask:

- Spend by vendor, entity, project, month or quarter

- Which bills are waiting on approval, and from whom

- How a bill was allocated across funds

- Totals, counts and averages across the whole team's books, computed by Ceviche rather than estimated
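
To show what "computed rather than estimated" means for a question like spend by vendor, here is a minimal sketch. It is not Ceviche's implementation: the records, the field names (`vendor`, `amount`) and the `summarize` helper are all hypothetical.

```python
from collections import defaultdict
from decimal import Decimal

# Hypothetical bill records; field names and values are illustrative only.
bills = [
    {"vendor": "Vendor A", "amount": Decimal("1200.00")},
    {"vendor": "Vendor A", "amount": Decimal("800.50")},
    {"vendor": "Vendor B", "amount": Decimal("450.25")},
]


def summarize(records, key):
    """Hypothetical helper: total, count and average of amounts per group."""
    groups = defaultdict(list)
    for record in records:
        groups[record[key]].append(record["amount"])
    return {
        name: {
            "total": sum(amounts),
            "count": len(amounts),
            # Round the average to two decimal places.
            "average": (sum(amounts) / len(amounts)).quantize(Decimal("0.01")),
        }
        for name, amounts in groups.items()
    }


by_vendor = summarize(bills, "vendor")
print(by_vendor["Vendor A"]["total"])  # 2000.50
```

The sketch uses `Decimal` instead of floats so that currency amounts add up without binary rounding error.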

How it works:

- Sign in with your Ceviche account. Claude sees exactly what you can see in Ceviche, and nothing more.

- Every tool is read-only. Claude cannot create, change, approve or pay anything.

- Ceviche MCP is enabled per team. Contact Ceviche (operations@ceviche.ai) to turn it on for yours.
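
The three rules above can be sketched as a single read path. This is an illustration, not Ceviche's code: `Session` and `read_bills` are the example's own names.

```python
from dataclasses import dataclass


@dataclass(frozen=True)
class Session:
    """Hypothetical signed-in user."""
    team_enabled: bool           # whether the team has the integration turned on
    visible_bill_ids: frozenset  # the bills this user can see in Ceviche


def read_bills(session, bills):
    """Hypothetical read path: return copies of the bills the user can see."""
    if not session.team_enabled:
        raise PermissionError("not enabled for this team")
    # Copies are returned, so callers cannot modify the stored records.
    return [dict(b) for b in bills if b["id"] in session.visible_bill_ids]


# Illustrative data only.
stored = [{"id": 1, "entity": "Fund I"}, {"id": 2, "entity": "Fund II"}]
user = Session(team_enabled=True, visible_bill_ids=frozenset({1}))
visible = read_bills(user, stored)
print([b["id"] for b in visible])  # [1]
```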

Tools:

- aggregate
- describe
- fetch
- search
- whoami
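
Claude calls these tools on your behalf, so you do not write requests yourself. As a rough picture of what such a call looks like, this sketch builds a Model Context Protocol `tools/call` message (JSON-RPC 2.0). Only the tool names come from this listing; the `tool_call` helper is hypothetical, and the arguments are left as a placeholder.

```python
import json

# Tool names as listed by Ceviche MCP.
TOOLS = {"aggregate", "describe", "fetch", "search", "whoami"}


def tool_call(request_id, name, arguments=None):
    """Hypothetical helper: serialize an MCP tools/call request."""
    if name not in TOOLS:
        raise ValueError(f"unknown tool: {name}")
    return json.dumps({
        "jsonrpc": "2.0",
        "id": request_id,
        "method": "tools/call",
        "params": {"name": name, "arguments": arguments or {}},
    })


# Placeholder: fill in from the tool's input schema.
arguments = {}
message = tool_call(1, "whoami", arguments)
print(message)
```

The arguments each tool actually accepts are described by the input schemas an MCP server returns from `tools/list`.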

Only use plugins from developers you trust. Anthropic does not control which tools developers make available and cannot verify that they will work as intended or that they won’t change.

Other plugins

DocSend

Manage data rooms, track engagement, and move deals forward with Dropbox DocSend in Claude

Airwallex

Manage global finances

Zoho Sign

Digital signature workflows for businesses

Papermark

Manage your data rooms and tracked documents from Claude

Intralinks DealCentre AI

AI-powered access to DealCentre AI data rooms for M&A due diligence

PaperOffice

Built for companies. Ready for AI agents. The headless DMS for Claude: search, read, extract, approve, send for signing and archive documents in your own account, with your permissions.
