Chameleon Control

Chameleon Control for Claude: ask about the buildings, apartments and controllers you manage in Chameleon Admin. Read-only. For Chameleon customers in the European Union.

What’s included

  • Chameleon Control: Connects to ai.chameleon-smarthome.com

  • control: How to answer questions about Chameleon projects, buildings, apartments, controllers, heating zones and meters with the Chameleon Control connector, and how to connect it. Use whenever the user mentio…

  • /project-health: Weekly health report for one Chameleon project

Supabase

Auto-connect

Manage databases, authentication, and storage

Vercel

Auto-connect

Analyze, debug, and manage projects and deployments

Small Business

Pre-built workflows to help you run and grow your small business. Supports most of the tools you already use. You approve every step that touches money or customers. Install it, then ask Claude to help you get onboarded.

Cloudflare

Build websites and applications, and manage your Cloudflare account

Datadog

Auto-connect

Debug and resolve issues using Datadog telemetry

Netlify

Create, deploy, manage, and secure websites on Netlify.
