Chamelio

Search contracts, track and start legal workflows, and put questions to Chamelio's AI legal agent.

Chamelio is an AI-native intelligence platform for in-house legal teams. The Chamelio connector lets Claude search your contract repository, track and start legal requests, and hand complex questions to Chamelio's AI legal agent. Ask things like "find our MSA with Acme and summarize the key terms", "which NDA requests are still waiting on legal review?" or "start a new NDA request for Anthropic".

With Chamelio in Claude you can:

• Search contracts by name or structured fields, and read extracted fields, summaries and attributes.

• See which tasks are in progress, which step each is waiting on, and who is involved.

• Start a new workflow run, such as an NDA request, once Claude has confirmed the values with you.

• Get download links for signed documents from completed workflows.

• Delegate multi-contract questions and comparisons to the Chamelio agent.

Every tool runs as the signed-in Chamelio user. The connector never approves, signs, edits or deletes contracts. It requires the MCP feature, which your Chamelio admin must turn on.

Tools

  • ask_chamelio_agent
  • download_file
  • follow_up_with_chamelio_agent
  • get_current_user
  • get_document
  • get_signed_documents
  • get_task
  • get_workflow_schema
  • global_search
  • initiate_workflow
  • list_document_types
  • list_org_fields
  • list_tasks
  • list_users
  • list_workflows
  • respond_to_agent_approval
  • search_documents
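
MCP clients invoke tools like these with a JSON-RPC 2.0 tools/call request. This minimal sketch builds such a request for search_documents, a name taken from the list. The build_tool_call helper is hypothetical; a server describes each tool's actual arguments in the inputSchema it returns from tools/list.

```python
import json
from typing import Any


def build_tool_call(request_id: int, name: str, arguments: dict[str, Any]) -> str:
    """Hypothetical helper: serialize an MCP tools/call request as JSON-RPC 2.0."""
    return json.dumps(
        {
            "jsonrpc": "2.0",
            "id": request_id,  # lets the client match the response to this request
            "method": "tools/call",
            "params": {"name": name, "arguments": arguments},
        }
    )


# Fill in the arguments from the tool's inputSchema.
message = build_tool_call(1, "search_documents", {})
print(message)
```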

Only use plugins from developers you trust. Anthropic does not control which tools developers make available and cannot verify that they will work as intended or that they won’t change.
