ChargebackDesk

Respond to Stripe chargebacks and disputes before the deadline: see each dispute, gather evidence from your own records, and review the response. The response is sent from our website, either when you tap to send it or by Autopilot.
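A minimal sketch of that flow, not ChargebackDesk's actual code: list the disputes that can still be answered, draft evidence from your own records, and send only on a tap or with Autopilot on. The dispute fields (`status`, `evidence_details.due_by`) and evidence keys are assumed to follow Stripe's dispute object; the function names, record layout, IDs, and sample data are hypothetical.

```python
# Assumed: Stripe-style statuses that still accept a response.
OPEN_STATUSES = {"needs_response", "warning_needs_response"}


def disputes_to_answer(disputes, now):
    """Return open disputes whose deadline has not passed, soonest first."""
    pending = [
        d for d in disputes
        if d["status"] in OPEN_STATUSES
        # A missing or zero due_by is treated as "cannot respond".
        and (d["evidence_details"]["due_by"] or 0) > now
    ]
    return sorted(pending, key=lambda d: d["evidence_details"]["due_by"])


def draft_evidence(dispute, records):
    """Collect evidence for the disputed charge from hypothetical local records."""
    order = records.get(dispute["charge"], {})
    evidence = {
        "customer_name": order.get("name"),
        "shipping_tracking_number": order.get("tracking"),
    }
    # Drop fields the records could not fill.
    return {key: value for key, value in evidence.items() if value}


def should_send(tapped_send, autopilot_on):
    """Send on an explicit tap or when Autopilot is enabled."""
    return tapped_send or autopilot_on


# Hypothetical sample data; timestamps are Unix seconds.
DAY = 86_400
now = 1_700_000_000
disputes = [
    {"id": "dp_a", "charge": "ch_1", "status": "needs_response",
     "evidence_details": {"due_by": now + 5 * DAY}},
    {"id": "dp_b", "charge": "ch_2", "status": "needs_response",
     "evidence_details": {"due_by": now + 2 * DAY}},
    {"id": "dp_c", "charge": "ch_3", "status": "won",
     "evidence_details": {"due_by": now - DAY}},
]
records = {"ch_2": {"name": "Sample Customer", "tracking": "TRACK123"}}

queue = disputes_to_answer(disputes, now)
print([d["id"] for d in queue])  # ['dp_b', 'dp_a']
```

Sorting by deadline puts the dispute closest to expiring at the top of the review queue.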

Other plugins

Frontend Design

Frontend design skill for UI/UX implementation

Superpowers

Core skills library for Claude Code: TDD, debugging, collaboration patterns, and proven techniques

Code Review

Automated code review for pull requests using multiple specialized agents with confidence-based scoring
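One way confidence-based scoring could work, as a rough sketch rather than the plugin's implementation: merge the findings from several agents and report only those above a cutoff. The 0 to 100 scale and the default threshold of 80 are the plugin's own. The agent names are short labels for three of its reviewers (bug detection, CLAUDE.md compliance checking, and git history context analysis), and the finding layout is sample data.

```python
THRESHOLD = 80  # The plugin's default cutoff on its 0-100 confidence scale.


def report(findings, threshold=THRESHOLD):
    """Keep the top-scored finding per location, then drop low-confidence ones."""
    best = {}
    for finding in findings:
        location = (finding["file"], finding["line"])
        if location not in best or finding["score"] > best[location]["score"]:
            best[location] = finding
    kept = [f for f in best.values() if f["score"] >= threshold]
    # Highest confidence first.
    return sorted(kept, key=lambda f: f["score"], reverse=True)


# Hypothetical output from three specialized agents.
findings = [
    {"agent": "bugs", "file": "app.py", "line": 10, "score": 92},
    {"agent": "claude_md", "file": "app.py", "line": 10, "score": 60},
    {"agent": "claude_md", "file": "util.py", "line": 4, "score": 45},
    {"agent": "history", "file": "auth.py", "line": 7, "score": 85},
]
result = report(findings)
print([f["agent"] for f in result])  # ['bugs', 'history']
```

A higher threshold yields fewer, more certain comments at the cost of missing some real issues.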

Context7

Upstash Context7 MCP server for up-to-date documentation lookup. Connects to Context7's hosted remote MCP server (https://mcp.context7.com/mcp) to pull version-specific documentation and code examples directly from source repositories into your LLM context. No local Node.js or npx is required. Authenticate with Context7 when prompted.
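Because the server is remote, a client entry should need only a URL and no local launch command. A minimal sketch that generates such an entry, assuming the `mcpServers` layout with `type` and `url` keys; only the URL comes from the listing, the `context7` entry name is illustrative, and the plugin's own configuration may differ.

```python
import json

# Assumed layout: "mcpServers" maps a server name to its connection settings.
config = {
    "mcpServers": {
        "context7": {  # Illustrative entry name.
            "type": "http",  # Remote transport, so no "command" or "args" keys.
            "url": "https://mcp.context7.com/mcp",
        }
    }
}

config_json = json.dumps(config, indent=2)
print(config_json)
```

The sketch stores no credentials, since authentication happens when Context7 prompts for it.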

Code Simplifier

Agent that simplifies and refines code for clarity, consistency, and maintainability while preserving functionality

Playwright

Browser automation and end-to-end testing MCP server by Microsoft. Enables Claude to interact with web pages, take screenshots, fill forms, click elements, and perform automated browser testing workflows.
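Browser actions like these reach an MCP server as JSON-RPC `tools/call` requests. A minimal sketch that builds two such requests without sending them; the tool names (`browser_navigate`, `browser_take_screenshot`) and their arguments are assumptions to check against the server's `tools/list` response, and the helper and URL are illustrative.

```python
import itertools
import json

_ids = itertools.count(1)  # Gives each request a unique JSON-RPC id.


def tool_call(name, arguments):
    """Hypothetical helper: serialize one MCP tools/call request."""
    return json.dumps({
        "jsonrpc": "2.0",
        "id": next(_ids),
        "method": "tools/call",
        "params": {"name": name, "arguments": arguments},
    })


# Assumed tool names: open a page, then capture a screenshot of it.
messages = [
    tool_call("browser_navigate", {"url": "https://example.com"}),
    tool_call("browser_take_screenshot", {}),
]
for message in messages:
    print(message)
```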