Chargebee

Live billing intelligence for your revenue team

Connect Claude to your live Chargebee subscription, invoice, customer, and payment data. Ask billing questions in natural language and get immediate answers on renewal risk, payment failure patterns, credit note gaps, lifetime value (LTV) by billing cadence, and trial conversion.

These cross-references work because Chargebee holds the full commercial event chain in one linked data model: payment events, plan changes, invoice records, and cancellation reasons are all connected and timestamped.
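To see why linked, timestamped records matter, here is a minimal sketch of two such cross-references: cancellation reasons that follow a failed payment, and LTV by billing cadence. The record types, field names, 30-day window, and sample rows are all hypothetical and are not Chargebee's schema or data. LTV is simplified here to revenue collected to date per customer.

```python
from collections import Counter, defaultdict
from dataclasses import dataclass
from datetime import date, timedelta
from typing import Optional


# Assumption: hypothetical record shapes, not Chargebee's actual schema.
@dataclass(frozen=True)
class Subscription:
    id: str
    customer_id: str
    cadence: str
    cancelled_on: Optional[date] = None
    cancel_reason: Optional[str] = None


@dataclass(frozen=True)
class Payment:
    subscription_id: str  # the link back to Subscription.id
    attempted_on: date
    amount_cents: int
    succeeded: bool


def reasons_after_failure(subs, payments, window=timedelta(days=30)):
    """Count cancel reasons where a payment failed within `window` beforehand."""
    failures = defaultdict(list)
    for p in payments:
        if not p.succeeded:
            failures[p.subscription_id].append(p.attempted_on)
    counts = Counter()
    for s in subs:
        if s.cancelled_on is None:
            continue
        # Timestamps let us require that the failure came on or before the cancellation.
        if any(timedelta(0) <= s.cancelled_on - d <= window for d in failures[s.id]):
            counts[s.cancel_reason] += 1
    return counts


def ltv_by_cadence(subs, payments):
    """Assumption: LTV = collected cents / distinct customers, per cadence."""
    cadence_of = {s.id: s.cadence for s in subs}
    customers = defaultdict(set)
    for s in subs:
        customers[s.cadence].add(s.customer_id)
    revenue = Counter()
    for p in payments:
        if p.succeeded:
            revenue[cadence_of[p.subscription_id]] += p.amount_cents
    return {c: revenue[c] / len(ids) for c, ids in customers.items()}


# Made-up rows, for illustration only.
subs = [
    Subscription("s1", "c1", "monthly", date(2025, 3, 20), "unpaid"),
    Subscription("s2", "c2", "monthly"),
    Subscription("s3", "c3", "annual", date(2025, 6, 1), "too_expensive"),
]
payments = [
    Payment("s1", date(2025, 2, 1), 2000, True),
    Payment("s1", date(2025, 3, 1), 2000, False),
    Payment("s2", date(2025, 2, 1), 2000, True),
    Payment("s2", date(2025, 3, 1), 2000, True),
    Payment("s3", date(2025, 1, 15), 20000, True),
]

print(dict(reasons_after_failure(subs, payments)))  # {'unpaid': 1}
print(ltv_by_cadence(subs, payments))  # {'monthly': 3000.0, 'annual': 20000.0}
```

Both answers depend on the shared subscription ID. Without that link, a failed payment cannot be tied to a later cancellation or to a billing cadence.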

Tools

  • docs_explanation_agent_as_tool
  • code_generation_agent_as_tool
  • customer_lookup-retrieve_customer_tool
  • customer_lookup-fetch_customers_via_email_tool
  • customer_lookup-fetch_customers_via_company_tool
  • customer_lookup-list_customers_tool
  • data_lookup-get_filter_conditions_metadata_tool
  • data_lookup-get_response_field_metadata_tool
  • products_lookup-search_plans_tool
  • products_lookup-search_addons_tool
  • products_lookup-retrieve_plan_tool
  • products_lookup-retrieve_addon_tool
  • products_lookup-retrieve_item_tool
  • products_lookup-retrieve_item_price_tool
  • products_lookup-list_item_prices_tool
  • products_lookup-list_items_tool
  • subscription_lookup-retrieve_subscription_tool
  • subscription_lookup-list_subscriptions_for_customer_tool
  • subscription_lookup-list_subscriptions_tool
  • payment_intent_lookup-retrieve_payment_intent_tool
  • invoice_lookup-retrieve_invoice_tool
  • invoice_lookup-list_invoices_by_customer_tool
  • invoice_lookup-list_invoices_tool
  • invoice_lookup-list_invoices_by_subscription_tool
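
Most names in this list appear to follow a pattern: a data domain ending in _lookup, a hyphen, then an action ending in _tool. That pattern is inferred from the list and is not a documented convention. The minimal sketch here groups a few of the names by domain; the group_tools helper and the "other" bucket are hypothetical.

```python
from collections import defaultdict

# A subset of the tool names listed on this page.
TOOLS = [
    "docs_explanation_agent_as_tool",
    "customer_lookup-fetch_customers_via_email_tool",
    "subscription_lookup-list_subscriptions_for_customer_tool",
    "invoice_lookup-retrieve_invoice_tool",
    "invoice_lookup-list_invoices_by_subscription_tool",
]


def group_tools(names):
    """Hypothetical helper. Assumption: names look like domain_lookup-action_tool."""
    groups = defaultdict(list)
    for name in names:
        prefix, sep, action = name.partition("-")
        if sep:
            # str.removesuffix requires Python 3.9 or later.
            groups[prefix.removesuffix("_lookup")].append(action.removesuffix("_tool"))
        else:
            # Names without a hyphen do not fit the pattern and are kept whole.
            groups["other"].append(name)
    return dict(groups)


grouped = group_tools(TOOLS)
print(grouped["invoice"])  # ['retrieve_invoice', 'list_invoices_by_subscription']
```

Read this way, the names suggest a natural lookup path: find a customer, list that customer's subscriptions, then list the invoices for each subscription.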

Only use plugins from developers you trust. Anthropic does not control which tools developers make available and cannot verify that they will work as intended or that they won’t change.

Other plugins

[Retiring] Intuit QuickBooks

Retiring January 2027. Send QuickBooks invoices, estimates, and payment links; get reports, bills, customers, leads, payroll, benchmarks, and loans. Move to Intuit QuickBooks to keep working in Claude.

By Intuit QuickBooks

Stripe

Payment processing and financial infrastructure tools

By Stripe

Shopify

Build, manage, and analyze your Shopify store

By Shopify

HubSpot

Auto-connect

CRM context for every answer, insight, and action

By HubSpot

monday.com

Auto-connect

monday.com project management & CRM for projects, tasks, portfolios, boards, workflows, milestones, dependencies, forms, dashboards, cross-project portfolio status, and critical paths.

By monday.com

Apollo.io

Auto-connect

Find leads by hiring and funding signals, enrich contacts, and manage outreach sequences

By Apollo.io
