Chariot

Manage your nonprofit's donor-advised fund (DAF) donations and deposits

Manage your nonprofit's gift processing directly from Claude. Connect your Chariot account to look up, create, edit, and reconcile donations and to process checks received by mail. You can also manage the custom properties and policies that automate your donation pipeline; read deposits, ledger transactions, and invoices; and export your data for reporting.

Built for nonprofits and their finance teams, Chariot brings your entire donation workflow (records, deposits, reconciliation, and reporting) into your conversation, with secure OAuth access scoped to exactly the data and actions you authorize.
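
To make "reconcile" concrete, here is a minimal sketch of one common approach: total the donations linked to each deposit and flag anything that does not line up. The record types, field names (deposit_id, amount_cents), and sample values are hypothetical, and this is not necessarily how Chariot performs reconciliation.

```python
from collections import defaultdict
from dataclasses import dataclass
from typing import Optional


# Hypothetical record shapes, not Chariot's actual schema.
@dataclass(frozen=True)
class Deposit:
    id: str
    amount_cents: int


@dataclass(frozen=True)
class Donation:
    id: str
    deposit_id: Optional[str]  # None if not yet linked to a deposit
    amount_cents: int


def reconcile(deposits, donations):
    """Return (mismatches, unmatched).

    mismatches maps a deposit id to deposit amount minus linked donations.
    unmatched lists ids of donations not linked to any known deposit.
    """
    known_ids = {deposit.id for deposit in deposits}
    totals = defaultdict(int)
    unmatched = []
    for donation in donations:
        if donation.deposit_id in known_ids:
            totals[donation.deposit_id] += donation.amount_cents
        else:
            unmatched.append(donation.id)
    mismatches = {
        deposit.id: deposit.amount_cents - totals[deposit.id]
        for deposit in deposits
        if deposit.amount_cents != totals[deposit.id]
    }
    return mismatches, unmatched


# Made-up sample data for illustration only.
deposits = [Deposit("dep_1", 15000), Deposit("dep_2", 5000)]
donations = [
    Donation("don_a", "dep_1", 10000),
    Donation("don_b", "dep_1", 5000),
    Donation("don_c", "dep_2", 4000),
    Donation("don_d", None, 2500),
]
mismatches, unmatched = reconcile(deposits, donations)
print(mismatches)  # {'dep_2': 1000}
print(unmatched)   # ['don_d']
```

Amounts are kept in integer cents so that the equality check is exact and free of floating-point rounding.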

Tools

  • add_policy_clause
  • add_policy_section
  • assign_property
  • bulk_create_enum_options
  • count_donations
  • create_asset_upload_url
  • create_donation
  • create_enum_option
  • create_export
  • create_filter_view
  • create_payment_source
  • create_property
  • delete_donation
  • delete_enum_option
  • delete_filter_view
  • delete_policy
  • delete_property
  • finalize_upload
  • get_dafpay_components
  • get_deposit
  • get_donation
  • get_export
  • get_export_download_url
  • get_invoice

Only use plugins from developers you trust. Anthropic does not control which tools developers make available and cannot verify that they will work as intended or that they won’t change.

Other plugins

Stripe

Payment processing and financial infrastructure tools

By Stripe

Retiring January 2027. Send QuickBooks invoices, estimates, payment links; get reports, bills, customers, leads, payroll, benchmarks and loans. Move to Intuit QuickBooks to keep working in Claude.

By Intuit QuickBooks

Xero

Access your Xero financials from any conversation

By Xero Limited

NetSuite

Connect Claude to NetSuite data for analysis & insights

By Oracle NetSuite

freee

Draft data, register it automatically, and analyze registered data across freee products

By freee K.K.

Ramp

Analyze spend and handle expenses, bills and approvals in Ramp

By Ramp
