ChartMogul

Analyze subscribers, recurring revenue, and churn

ChartMogul’s Model Context Protocol (MCP) server gives AI assistants secure access to your subscription analytics and customer data. Use natural language to analyze MRR, ARR, churn, retention, cohorts, subscriptions, revenue trends, and customer activity. Investigate business performance, identify growth opportunities, uncover churn drivers, explore customer relationships, and answer complex questions about your SaaS business. Built for founders and for go-to-market, product, and finance teams, it turns ChartMogul data into actionable insights and supports faster decisions.

Tools

  • ARPA
  • ASP
  • CMRR
  • CMRR_movements
  • LTV
  • MRR_and_ARR
  • MRR_movements
  • account_retention_for_benchmarks
  • benchmarks
  • benchmarks_metadata
  • benchmarks_segmented
  • cash_flow
  • cash_flow_analytics
  • cash_flow_summary
  • cfl_reference
  • cfl_reference_for_plan_filters
  • churn_summary
  • churned_subscribers
  • cohorts
  • cohorts_summary
  • currency_fluctuation
  • currency_fluctuation_summary
  • customer_count
  • free_and_paid_subscriber_movements
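
Several of the tools above are named after common SaaS metrics (MRR_and_ARR, ARPA, LTV, churn_summary). The sketch below shows how those metrics typically relate, assuming simple textbook definitions: MRR normalizes each subscription to a monthly amount, ARR is 12 times MRR, ARPA is MRR per customer, and LTV is ARPA divided by customer churn rate. It does not call the MCP server, and ChartMogul’s own calculations may differ. The Subscription type, the function names, and the sample figures are all hypothetical.

```python
from dataclasses import dataclass


# Hypothetical record type for illustration, not a ChartMogul schema.
@dataclass(frozen=True)
class Subscription:
    customer: str
    amount: float          # price charged per billing interval
    interval_months: int   # 1 = monthly, 12 = annual


def mrr(subs):
    """Normalize each subscription to a monthly amount and sum them."""
    return sum(s.amount / s.interval_months for s in subs)


def summarize(start, end):
    """Compare subscriptions at the start and end of one month.

    Assumes both lists are non-empty and uses simplified definitions.
    """
    start_customers = {s.customer for s in start}
    end_customers = {s.customer for s in end}
    end_mrr = mrr(end)
    arpa = end_mrr / len(end_customers)
    # Share of starting customers who are gone by the end of the month.
    churn = len(start_customers - end_customers) / len(start_customers)
    return {
        "MRR": end_mrr,
        "ARR": end_mrr * 12,
        "ARPA": arpa,
        "customer_churn": churn,
        # Assumed simple formula; undefined when nobody churned.
        "LTV": arpa / churn if churn else None,
    }


# Made-up sample data: customer "c" churns and customer "e" joins.
start = [
    Subscription("a", 100, 1),
    Subscription("b", 1200, 12),
    Subscription("c", 50, 1),
    Subscription("d", 150, 1),
]
end = [
    Subscription("a", 100, 1),
    Subscription("b", 1200, 12),
    Subscription("d", 150, 1),
    Subscription("e", 50, 1),
]

metrics = summarize(start, end)
print(metrics)
# {'MRR': 400.0, 'ARR': 4800.0, 'ARPA': 100.0, 'customer_churn': 0.25, 'LTV': 400.0}
```

In this sample, MRR is 400 at both the start and the end of the month even though one of four customers left, which is why revenue totals and churn are worth querying separately.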

Only use plugins from developers you trust. Anthropic does not control which tools developers make available and cannot verify that they will work as intended or that they won’t change.

[Retiring] Intuit QuickBooks

Retiring January 2027. Send QuickBooks invoices, estimates, and payment links; get reports, bills, customers, leads, payroll, benchmarks, and loans. Move to Intuit QuickBooks to keep working in Claude.

By Intuit QuickBooks

Shopify

Build, manage, and analyze your Shopify store

By Shopify

HubSpot

Auto-connect

CRM context for every answer, insight, and action

By HubSpot

monday.com

Auto-connect

Project management and CRM covering projects, tasks, portfolios, boards, workflows, milestones, dependencies, forms, dashboards, cross-project portfolio status, and critical paths.

By monday.com

Stripe

Payment processing and financial infrastructure tools

By Stripe

Apollo.io

Auto-connect

Find leads by hiring and funding signals, enrich contacts, and manage outreach sequences

By Apollo.io
