Chaser

Task management and project tracking inside Slack

Chaser is a Slack-native project and task management app built for teams that already work in Slack. Instead of switching to a separate tool, your team creates, assigns, and tracks tasks directly in Slack conversations, with no new app to learn and no training required.

Tools

  • tasks_acknowledge
  • tasks_complete
  • tasks_complete_for
  • tasks_complete_for_all
  • tasks_create
  • tasks_delete
  • tasks_info
  • tasks_list
  • tasks_log_time
  • tasks_reopen
  • tasks_update

Only use plugins from developers you trust. Anthropic does not control which tools developers make available and cannot verify that they will work as intended or that they won’t change.
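
Because the available tools can change, one simple check is to compare the tools a plugin currently exposes with the list you last reviewed. This is a minimal sketch, assuming you can obtain the current tool names as plain strings; the `diff_tools` helper and the `tasks_archive` name are hypothetical and not part of Chaser or Claude.

```python
from collections.abc import Iterable

# Tool names as shown in this listing.
REVIEWED_TOOLS = frozenset({
    "tasks_acknowledge", "tasks_complete", "tasks_complete_for",
    "tasks_complete_for_all", "tasks_create", "tasks_delete",
    "tasks_info", "tasks_list", "tasks_log_time",
    "tasks_reopen", "tasks_update",
})


def diff_tools(current: Iterable[str]) -> tuple[list[str], list[str]]:
    """Hypothetical helper: return (added, removed) tool names, sorted."""
    names = set(current)
    return sorted(names - REVIEWED_TOOLS), sorted(REVIEWED_TOOLS - names)


# Hypothetical later snapshot: one tool added, one removed.
snapshot = (REVIEWED_TOOLS - {"tasks_log_time"}) | {"tasks_archive"}
print(diff_tools(snapshot))  # (['tasks_archive'], ['tasks_log_time'])
```

Comparing names catches added or removed tools, but not a tool that keeps its name and changes its behavior.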

Wispr Flow

Auto-connect

Your meetings, notes, and tasks from Wispr Flow, now available as native context for Claude.

By Wispr Flow

Notion

Auto-connect

Connect your Notion workspace to search, update, and power workflows across tools.

By Notion

Atlassian

Auto-connect

Search, read, and update Jira, Confluence, Bitbucket, Loom, and other Atlassian apps with your existing Atlassian permissions.

By Atlassian

HubSpot

Auto-connect

CRM context for every answer, insight, and action.

By HubSpot

Linear

Auto-connect

Manage issues, projects, and team workflows in Linear.

By Linear (Linear Orbit, Inc.)

Granola

Auto-connect

The AI notepad for meetings, now in Claude. Ask about your notes, transcripts, and meeting context.

By Granola
