Chatamatic

Set up comment-to-DM campaigns on Instagram, Facebook, Threads, LinkedIn and WhatsApp from your AI assistant. When someone comments or messages a keyword, Chatamatic sends them your link, freebie or lead magnet.

What’s included

  • Chatamatic: Connects to mcp.chatamatic.io

  • comment-to-dm: Set up comment-to-DM and keyword DM campaigns with Chatamatic on Instagram, Facebook, WhatsApp, Threads and LinkedIn. When someone comments, DMs or messages a keyword ("Comment GUIDE and I'll send you…

Small Business

Pre-built workflows to help you run and grow your small business. Supports most of the tools you already use. You approve every step that touches money or customers. Install it, then ask Claude to help you get onboarded.

Gmail

Draft replies, summarize threads, and search your inbox

Microsoft 365

Access SharePoint, OneDrive, Outlook, and Teams directly in Claude

Slack

Auto-connect

Send messages, create canvases, and fetch Slack data

Shopify

Build, manage, and analyze your Shopify store

HubSpot

Auto-connect

CRM context for every answer, insight, and action
