Chatbase

Official MCP server for your AI customer support chatbot and help desk: work tickets, fix wrong answers, update knowledge, review conversations, leads and calls.

This is the official Chatbase customer support MCP server and Claude connector. Chatbase is an AI customer support platform and AI agent builder for customer service and customer experience teams.

Teams train AI chatbots on their own documents, help center and private data (a no-code knowledge base). They run those chatbots as live chat on their website, WhatsApp, Instagram, Messenger, Slack and email, and as AI voice agents on the phone. Human handoff goes through the Chatbase help desk, HubSpot or Salesforce. Agents can also take ecommerce actions, such as handling Shopify orders and Stripe refunds, and generate and capture leads, which are sent to your CRM or Zapier.

What Claude can do in your Chatbase workspace:

Help desk ticketing: search, read, create and update support tickets, reply to customers, add internal notes, and check teams and statuses.

Fix wrong answers: search and export conversations and call transcripts, find the questions your AI agent could not answer, then add or edit knowledge sources (links, text, Q&A) and retrain.

Leads: read the leads and customer data your agents collect, for follow-up in your CRM.

Analytics: review conversations, sentiment, escalations and ratings per agent.

Agents: create, clone and update support agents (for example, one per store, brand or agency client), and configure their actions and widgets.

Example requests:

  • "Find the questions my agent couldn't answer this week and turn the top ones into Q&A."
  • "Rank today's leads as hot, warm or cold."
  • "Our return window is now 45 days, not 30: update my agent."
  • "Write this week's support report for leadership."
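
The first request comes down to filtering, counting and ranking. Here is a minimal sketch of that logic, assuming conversations arrive as records with `question`, `answered` and `date` fields. Those field names, the helper functions and the sample data are hypothetical and are not the Chatbase schema.

```python
from collections import Counter
from datetime import date, timedelta


def top_unanswered(conversations, today, days=7, limit=3):
    """Hypothetical helper: most frequent unanswered questions in the window."""
    cutoff = today - timedelta(days=days)
    counts = Counter(
        # Lowercase and collapse whitespace so trivial variants count together.
        " ".join(c["question"].lower().split())
        for c in conversations
        if not c["answered"] and cutoff < c["date"] <= today
    )
    return counts.most_common(limit)


def to_qa_drafts(ranked):
    """Hypothetical helper: Q&A drafts with the answer left blank to fill in."""
    return [{"question": q, "times_asked": n, "answer": None} for q, n in ranked]


# Illustrative records only; the field names are assumptions.
sample = [
    {"question": "Do you ship to Canada?", "answered": False, "date": date(2025, 1, 9)},
    {"question": "do you  ship to canada?", "answered": False, "date": date(2025, 1, 8)},
    {"question": "What is the return window?", "answered": False, "date": date(2025, 1, 7)},
    {"question": "Where is my order?", "answered": True, "date": date(2025, 1, 9)},
    {"question": "Do you sell gift cards?", "answered": False, "date": date(2024, 12, 1)},
]

ranked = top_unanswered(sample, today=date(2025, 1, 10))
drafts = to_qa_drafts(ranked)
print(ranked)
# [('do you ship to canada?', 2), ('what is the return window?', 1)]
```

The answered question and the one outside the seven-day window drop out. Matching on normalized text is a simplification, since it treats differently worded versions of the same question as separate entries.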

Setup and access: this is a remote MCP server, so there is nothing to install. You sign in with Chatbase over OAuth 2.1, with no API key. You choose permissions per resource: read-only access is supported, and delete and export are off by default. It works in Claude, Claude Code and any MCP client. A Chatbase account is required.
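
One way to picture those permission rules is as a set of allowed actions per resource. This is a rough sketch, not how Chatbase enforces access: the resource names, action names and both functions are hypothetical.

```python
def default_grants(resources, read_only):
    """Hypothetical defaults: delete and export are never granted up front."""
    # The caller chooses between read-only and read plus write.
    actions = {"read"} if read_only else {"read", "write"}
    # Copy the set so each resource can be changed independently.
    return {resource: set(actions) for resource in resources}


def is_allowed(grants, resource, action):
    """Deny anything not explicitly granted for that resource."""
    return action in grants.get(resource, set())


# Resource names below are sample data.
grants = default_grants(["agents", "sources", "conversations", "tickets"], read_only=False)
print(is_allowed(grants, "tickets", "write"))         # True
print(is_allowed(grants, "conversations", "export"))  # False

# Opting in on one resource leaves the others unchanged.
grants["conversations"].add("export")
print(is_allowed(grants, "conversations", "export"))  # True
print(is_allowed(grants, "sources", "delete"))        # False
```

Denying by default means destructive or data-extracting actions require a deliberate choice for each resource.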

Tools

  • chatbase_list_agents
  • chatbase_create_agent
  • chatbase_create_source
  • chatbase_search_conversations
  • chatbase_list_tickets
  • chatbase_get_agent_analytics
  • chatbase_create_ticket_message
  • chatbase_update_ticket
  • chatbase_open_app
  • chatbase_whoami
  • chatbase_chat
  • chatbase_get_agent
  • chatbase_clone_agent
  • chatbase_update_agent
  • chatbase_update_agent_styles
  • chatbase_update_agent_auto_retrain
  • chatbase_delete_agent
  • chatbase_list_sources
  • chatbase_get_source
  • chatbase_get_sources_summary
  • chatbase_update_source
  • chatbase_delete_source
  • chatbase_export_conversations
  • chatbase_update_conversation
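
MCP clients discover and invoke tools like these with JSON-RPC 2.0 messages, using the `tools/list` and `tools/call` methods. The sketch below only builds the message bodies and skips transport, initialization and OAuth. The helper functions are hypothetical; the real argument schema for each tool comes back from `tools/list`.

```python
import json
from itertools import count

# Each JSON-RPC request needs an id so its response can be matched to it.
_ids = count(1)


def rpc_request(method, params=None):
    """Hypothetical helper: serialize one JSON-RPC 2.0 request."""
    message = {"jsonrpc": "2.0", "id": next(_ids), "method": method}
    if params is not None:
        message["params"] = params
    return json.dumps(message)


def tool_call(name, arguments=None):
    """Hypothetical helper: wrap a tool name and arguments in tools/call."""
    return rpc_request("tools/call", {"name": name, "arguments": arguments or {}})


list_message = rpc_request("tools/list")

print(list_message)
```

Claude and Claude Code send these messages for you, so building them by hand mainly matters when writing a custom MCP client.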

Only use plugins from developers you trust. Anthropic does not control which tools developers make available and cannot verify that they will work as intended or that they won’t change.
