Chattermill

Connect your AI agent to Chattermill customer feedback. Includes the Chattermill MCP server (sign in with your Chattermill account) and the chattermill-best-practices skill, which covers discovery, filters, and deep links back into the Chattermill app.

Other plugins

Frontend Design

Frontend design skill for UI/UX implementation.

Superpowers

Core skills library for Claude Code: test-driven development (TDD), debugging, collaboration patterns, and proven techniques.

Code Review

Automated pull request review that uses multiple specialized agents and confidence-based scoring.
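
As a rough illustration of how confidence-based scoring can combine output from several agents, here is a minimal sketch. The 0 to 100 scale and the default threshold of 80 are the plugin's own. The Finding fields, the filter_findings helper, and the sample findings are all assumptions, not the plugin's actual implementation.

```python
from dataclasses import dataclass


@dataclass(frozen=True)
class Finding:
    """Hypothetical record for one issue reported by one review agent."""
    agent: str
    location: str
    message: str
    confidence: int  # scale: 0 to 100


def filter_findings(findings: list[Finding], threshold: int = 80) -> list[Finding]:
    """Merge duplicates, drop low-confidence findings, and sort the rest.

    The helper name is an assumption. 80 is the plugin's default threshold.
    """
    best: dict[tuple[str, str], Finding] = {}
    for finding in findings:
        # Treat the same message at the same location as one issue,
        # keeping the copy with the highest confidence.
        key = (finding.location, finding.message)
        if key not in best or finding.confidence > best[key].confidence:
            best[key] = finding
    kept = [f for f in best.values() if f.confidence >= threshold]
    # Most confident findings first.
    return sorted(kept, key=lambda f: f.confidence, reverse=True)


# Hypothetical output from three agents.
sample = [
    Finding("bugs", "app.py:10", "possible None access", 85),
    Finding("security", "app.py:10", "possible None access", 95),
    Finding("style", "app.py:3", "long line", 40),
]
reported = filter_findings(sample)
for f in reported:
    print(f.location, f.message, f.confidence)
```

A higher threshold trades missed issues for fewer false positives in the review comments.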

Context7

Upstash Context7 MCP server for up-to-date documentation lookup. Connects to Context7's hosted remote MCP server (https://mcp.context7.com/mcp), so no local Node.js or npx is required, and pulls version-specific documentation and code examples directly from source repositories into your LLM context. Authenticate with Context7 when prompted.
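
To show what a remote connection looks like in practice, this minimal sketch builds a client config entry that points at the hosted endpoint. Only the URL comes from the listing; the remote_server_entry helper is hypothetical, and the mcpServers, type, and url keys are assumed, so check them against your MCP client's documentation.

```python
import json


def remote_server_entry(name: str, url: str) -> dict:
    """Hypothetical helper: describe an MCP server reached over HTTP."""
    # Assumed key names; a remote entry needs a URL but no local command.
    return {"mcpServers": {name: {"type": "http", "url": url}}}


config = remote_server_entry("context7", "https://mcp.context7.com/mcp")
# Print the entry as JSON for a client config file.
print(json.dumps(config, indent=2))
```

The entry holds no credentials, since authentication happens when Context7 prompts for it.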

Code Simplifier

Agent that simplifies and refines code for clarity, consistency, and maintainability while preserving its behavior.
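
A small sketch of the kind of behavior-preserving rewrite this describes, with a check that both versions agree on sample inputs. The shipping-fee functions and their values are hypothetical and are not output from the agent.

```python
def shipping_fee_before(total: float, is_member: bool) -> int:
    """Hypothetical original: nested branches and a temporary variable."""
    if is_member:
        fee = 0
    else:
        if total >= 50:
            fee = 0
        else:
            fee = 5
    return fee


def shipping_fee_after(total: float, is_member: bool) -> int:
    """Hypothetical simplification: both free-shipping cases in one condition."""
    return 0 if is_member or total >= 50 else 5


# Compare the versions on inputs that straddle the assumed 50 boundary.
cases = [(total, member) for total in (0, 49.99, 50, 120) for member in (True, False)]
unchanged = all(shipping_fee_before(*c) == shipping_fee_after(*c) for c in cases)
print(unchanged)
```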

Playwright

Microsoft's MCP server for browser automation and end-to-end testing. Enables Claude to interact with web pages, take screenshots, fill forms, click elements, and run automated browser testing workflows.
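
A minimal sketch of how such a server might be registered as a local process, assuming it is launched through npx. The local_server_entry helper is hypothetical, and the mcpServers, command, and args keys and the @playwright/mcp package name are assumptions to verify against your MCP client's and Microsoft's documentation.

```python
import json


def local_server_entry(name: str, command: str, args: list[str]) -> dict:
    """Hypothetical helper: describe an MCP server started as a local process."""
    # Assumed key names; the client runs `command` with `args`.
    return {"mcpServers": {name: {"command": command, "args": list(args)}}}


# Assumed launcher and package name.
config = local_server_entry("playwright", "npx", ["@playwright/mcp@latest"])
# Print the entry as JSON for a client config file.
print(json.dumps(config, indent=2))
```

Under these assumptions the machine needs Node.js installed, because npx ships with npm.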