Omnichannel Customer Support - Chatway

Manage omnichannel customer support in Claude with Chatway. Reply to customers from one shared inbox that covers website live chat, WhatsApp Business, Facebook Messenger, Instagram DMs, and email. Use AI to answer questions from your knowledge base, triage and assign conversations, hand off to human agents, and analyze support trends. Chatway’s customer service helpdesk includes a built-in AI chatbot, ticketing, automations, and mobile apps. It works with Shopify, WordPress, Wix, and any other website.
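
The answer, assign, and hand-off flow can be pictured with a minimal sketch. It is not Chatway's API or logic: plain keyword matching stands in for the AI step, and the Conversation type, triage function, channel names, team names, and knowledge base entries are all hypothetical.

```python
import re
from dataclasses import dataclass


@dataclass
class Conversation:
    # Hypothetical shape of a message in the shared inbox.
    channel: str
    text: str


# Hypothetical knowledge base: topic keyword -> canned answer.
KNOWLEDGE_BASE = {
    "shipping": "See the shipping policy page for delivery times.",
    "refund": "Refunds can be requested from the order page.",
}

# Hypothetical words that signal the customer wants a person.
HANDOFF_WORDS = {"human", "agent", "complaint"}

# Hypothetical assignment rule; unlisted channels go to "general".
TEAM_BY_CHANNEL = {"instagram": "social", "messenger": "social"}


def triage(conv: Conversation) -> tuple[str, str]:
    """Return ("reply", answer) or ("handoff", team)."""
    words = set(re.findall(r"[a-z]+", conv.text.lower()))
    team = TEAM_BY_CHANNEL.get(conv.channel, "general")
    # An explicit request for a person takes priority over any auto-reply.
    if words & HANDOFF_WORDS:
        return ("handoff", team)
    # Keyword lookup stands in for an AI search of the knowledge base.
    for topic, answer in KNOWLEDGE_BASE.items():
        if topic in words:
            return ("reply", answer)
    # No match: assign to a human team instead of guessing.
    return ("handoff", team)


print(triage(Conversation("instagram", "Can I talk to a human?")))
# prints ('handoff', 'social')
```

Falling back to a human when nothing matches keeps the automated path from answering questions the knowledge base does not cover.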

Other plugins

Frontend Design

Frontend design skill for UI/UX implementation

Superpowers

Core skills library for Claude Code: test-driven development (TDD), debugging, collaboration patterns, and proven techniques

Code Review

Automated code review for pull requests, using multiple specialized agents and confidence-based scoring

Context7

Upstash Context7 MCP server for up-to-date documentation lookup. Connects to Context7's hosted remote MCP server (https://mcp.context7.com/mcp) to pull version-specific documentation and code examples directly from source repositories into your LLM context. No local Node.js or npx is required. Authenticate with Context7 when prompted.

Code Simplifier

Agent that simplifies and refines code for clarity, consistency, and maintainability while preserving functionality

Playwright

Browser automation and end-to-end testing MCP server by Microsoft. Lets Claude interact with web pages, take screenshots, fill forms, click elements, and run automated browser tests.
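
The confidence-based scoring mentioned for Code Review can be illustrated with a small sketch. The plugin scores each finding on a 0 to 100 scale and has a default threshold of 80. The sketch is not the plugin's implementation: the Finding type and the rule of keeping the highest score per location are hypothetical.

```python
from dataclasses import dataclass


@dataclass(frozen=True)
class Finding:
    # Hypothetical record reported by one review agent.
    agent: str
    path: str
    line: int
    confidence: int  # scale: 0 to 100


def select_findings(findings: list[Finding], threshold: int = 80) -> list[Finding]:
    """Keep the most confident finding per location, then drop weak ones."""
    best: dict[tuple[str, int], Finding] = {}
    for finding in findings:
        key = (finding.path, finding.line)
        # Several agents may flag the same line; keep the highest score.
        if key not in best or finding.confidence > best[key].confidence:
            best[key] = finding
    kept = [f for f in best.values() if f.confidence >= threshold]
    # Most confident findings come first.
    return sorted(kept, key=lambda f: f.confidence, reverse=True)


# Hypothetical sample data.
sample = [
    Finding("bugs", "app.py", 10, 90),
    Finding("style", "app.py", 10, 60),
    Finding("style", "util.py", 3, 40),
]
print([f.agent for f in select_findings(sample)])
# prints ['bugs']
```

A higher threshold trades missed issues for fewer false positives.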
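
Context7 connects to a hosted server by URL, while an MCP server can also be launched as a local process. The sketch below contrasts the two styles by building a client configuration. Only the Context7 URL comes from the listing; the mcpServers layout, the "type": "http" field, the server keys, and launching Playwright with npx @playwright/mcp@latest are assumptions to check against your client's documentation, and the build_mcp_config helper is hypothetical.

```python
import json


def build_mcp_config() -> dict:
    """Hypothetical helper returning an assumed MCP client configuration."""
    return {
        "mcpServers": {
            # Remote server: only a URL, so no local Node.js or npx is needed.
            "context7": {
                "type": "http",  # assumed field name and value
                "url": "https://mcp.context7.com/mcp",
            },
            # Local server: the client starts a process (assumed package name).
            "playwright": {
                "command": "npx",
                "args": ["@playwright/mcp@latest"],
            },
        }
    }


print(json.dumps(build_mcp_config(), indent=2))
```

The remote entry names no command, whereas the local entry as sketched depends on npx being available on the machine.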