chDB
Anthropic verified
Other plugins
Frontend Design
Anthropic verified
Frontend design skill for UI/UX implementation
Superpowers
Anthropic verified
Core skills library for Claude Code: TDD, debugging, collaboration patterns, and proven techniques
Code Review
Anthropic verified
Automated code review for pull requests using multiple specialized agents with confidence-based scoring
Context7
Anthropic verified
Upstash Context7 MCP server for up-to-date documentation lookup. Connects to Context7's hosted remote MCP server (https://mcp.context7.com/mcp) to pull version-specific documentation and code examples directly from source repositories into your LLM context. No local Node.js or npx is required. Authenticate with Context7 when prompted.
Code Simplifier
Anthropic verified
Agent that simplifies and refines code for clarity, consistency, and maintainability while preserving functionality
Playwright
Anthropic verified
Browser automation and end-to-end testing MCP server by Microsoft. Enables Claude to interact with web pages, take screenshots, fill forms, click elements, and perform automated browser testing workflows.
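
Context7 and Playwright are both MCP servers, but Context7 is reached at a hosted URL rather than through a local process. A minimal sketch of how that difference might look in an MCP client configuration follows. Only the Context7 URL comes from the listing. The `mcpServers` layout, the server keys, the `type`/`url`/`command`/`args` fields, and the `npx @playwright/mcp@latest` launch command are assumptions, and `build_mcp_config` is a hypothetical helper. The plugins' own configuration may differ.

```python
import json

# From the Context7 listing: the hosted remote MCP endpoint.
CONTEXT7_URL = "https://mcp.context7.com/mcp"


def build_mcp_config() -> dict:
    """Hypothetical helper that returns an MCP client config as a dict."""
    return {
        # Assumption: the client reads servers from an "mcpServers" object.
        "mcpServers": {
            # Remote server: only a URL, so no local command is launched.
            # Assumption: the "type" and "url" field names.
            "context7": {"type": "http", "url": CONTEXT7_URL},
            # Assumption: Playwright runs as a local process started via npx.
            "playwright": {
                "command": "npx",
                "args": ["@playwright/mcp@latest"],
            },
        }
    }


# Serialize to JSON text and print it; nothing is written to disk.
config_text = json.dumps(build_mcp_config(), indent=2)
print(config_text)
```

The Context7 entry has no `command`, which matches the listing's note that no local Node.js or npx is required. It also holds no credentials, since authentication happens when prompted.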