Checkatrade

Find trusted local tradespeople and book fixed-price jobs — without leaving Claude.

Checkatrade connects Claude to the UK's trusted network of vetted, reviewed tradespeople: plumbers, electricians, builders, handymen, roofers, plasterers, carpenters and joiners, painters and decorators, tilers, kitchen and bathroom fitters, locksmiths, gardeners and landscapers, plus Gas Safe registered heating engineers and many more trades.

Just give a UK postcode and describe the job in plain English. It might be a leaking or dripping tap, a broken boiler, no hot water, a blocked drain or toilet, a burst pipe, faulty wiring, a tripping fuse box, a roof leak or missing tiles, damp, an odd job for a handyman, a repair, an emergency callout, or a bigger project like a renovation, loft conversion or extension. Claude returns ranked local results with star ratings, review counts, Checkatrade badges, contact numbers and direct profile links, so you can compare tradespeople and get in touch.

For common, straightforward jobs such as boiler servicing and repair, gas safety certificates (CP12), central heating maintenance, and basic plumbing or electrical work, Claude can also surface fixed-price Checkatrade Express options. It guides you through booking one from start to finish: collecting your details, gathering the time slots that suit you, and handing off to secure payment.

Every tradesperson is background-checked and rated by real customers, so you can hire with confidence. No account, sign-up or login is needed, just a valid UK postcode and a description of what needs doing.

Tools

  • bookExpressJobV1
  • findTradespeopleV1

Only use plugins from developers you trust. Anthropic does not control which tools developers make available and cannot verify that they will work as intended or that they won’t change.
