Checkly

Checkly skills for creating, testing, and managing monitoring checks with AI coding agents.

What’s included

  • checkly: Set up, create, test and manage monitoring checks using the Checkly CLI. Use when working with API Checks, Browser Checks, URL Monitors, ICMP Monitors, Playwright Check Suites, Heartbeat Monitors, Ale…
  • playwright-best-practices-for-agents: Agent-first best practices for writing, structuring, debugging, and stabilizing Playwright tests in TypeScript/JavaScript, built around Playwright's agent CLI (`playwright-cli`) and no-GUI agentic deb…
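
As a rough illustration of what the checkly skill works with, here is a minimal sketch of an API Check defined as code. It assumes a project already set up with the `checkly` package and a `checkly.config.ts`. The file name, logical ID, check name, URL, frequency, and location are hypothetical, and the skill's actual output may differ.

```typescript
// health.check.ts (hypothetical file name)
import { ApiCheck, AssertionBuilder, Frequency } from 'checkly/constructs'

// 'health-api-check' is a hypothetical logical ID; it must be unique in the project.
new ApiCheck('health-api-check', {
  name: 'Health endpoint', // hypothetical display name
  frequency: Frequency.EVERY_5M, // assumed schedule: every five minutes
  locations: ['us-east-1'], // assumed region
  request: {
    method: 'GET',
    url: 'https://example.com/health', // placeholder URL
    assertions: [
      // The check fails unless the endpoint responds with HTTP 200.
      AssertionBuilder.statusCode().equals(200),
    ],
  },
})
```

A definition like this is declarative and does not send the request when run directly. It would typically be tried out with `npx checkly test` and then scheduled with `npx checkly deploy`.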

Supabase

Auto-connect

Manage databases, authentication, and storage

Vercel

Auto-connect

Analyze, debug, and manage projects and deployments

Cloudflare

Build websites and applications, and manage your Cloudflare account

Datadog

Auto-connect

Debug and resolve issues using Datadog telemetry

Superpowers

Core skills library for Claude Code: TDD, debugging, collaboration patterns, and proven techniques

Playwright

Microsoft's MCP server for browser automation and end-to-end testing. Lets Claude interact with web pages, take screenshots, fill forms, click elements, and run automated browser tests.
