Checkly

Access and manage your monitors, tests, alerts, and status pages.

Checkly MCP is Checkly’s official Model Context Protocol (MCP) server. It lets you inspect checks, test sessions, Rocky root cause analyses, result assets, status pages, incidents, and account context.

Use it when your agent needs live Checkly account context, check status, check results, test sessions, root cause analyses, result assets, status pages, incidents, or account environment variables, or when it needs to trigger existing checks.
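
As a rough picture of how an agent asks an MCP server for this data, here is a minimal sketch that builds the JSON-RPC 2.0 messages MCP uses to discover and call tools (tools/list and tools/call). The tool name list-check-results comes from this page. The helper functions are hypothetical, and the sketch leaves out the tool's arguments, transport, authentication, and the initialization handshake.

```python
import itertools
import json

# Each request needs its own id so that responses can be matched to it.
_request_ids = itertools.count(1)


def mcp_request(method, params=None):
    """Hypothetical helper: build a JSON-RPC 2.0 request as a dict."""
    message = {"jsonrpc": "2.0", "id": next(_request_ids), "method": method}
    if params is not None:
        message["params"] = params
    return message


def call_tool(name, arguments):
    """Hypothetical helper: build a tools/call request for one tool."""
    return mcp_request("tools/call", {"name": name, "arguments": arguments})


# Ask the server which tools it offers and which arguments they accept.
discover = mcp_request("tools/list")

# Fill in the arguments from the tool's input schema in the tools/list response.
fetch_results = call_tool("list-check-results", {})

for message in (discover, fetch_results):
    print(json.dumps(message))
```

The tools/list response describes each tool's input schema, so a client can read the real argument names from there instead of hard-coding them.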

Tools

  • create-account-environment-variable
  • create-status-page-incident
  • fetch-check-result-asset
  • fetch-test-session-result-asset
  • get-account-entitlements
  • get-account-environment-variable
  • get-check-performance-summary
  • get-check-result
  • get-error-group-root-cause-analyses
  • get-root-cause-analysis
  • get-status-page
  • get-status-page-incident
  • get-test-session
  • get-test-session-result
  • invite-account-member
  • list-account-environment-variables
  • list-account-members
  • list-check-result-assets
  • list-check-results
  • list-check-stats
  • list-status-page-incidents
  • list-status-pages
  • list-test-session-result-assets
  • list-test-session-results

Only use plugins from developers you trust. Anthropic does not control which tools developers make available and cannot verify that they will work as intended or that they won’t change.

Other plugins

Atlassian

Auto-connect

Search, read, and update Jira, Confluence, Bitbucket, Loom, and other Atlassian apps with your existing Atlassian permissions.

By Atlassian

Supabase

Auto-connect

Manage databases, authentication, and storage.

By Supabase

Vercel

Auto-connect

Analyze, debug, and manage projects and deployments.

By Vercel

Linear

Auto-connect

Manage issues, projects, and team workflows in Linear.

By Linear (Linear Orbit, Inc.)

Context7

Up-to-date docs for LLMs and AI code editors.

By Context7

Cloudflare

Build websites and applications, and manage your Cloudflare account.

By Cloudflare
