Checkout.com

Investigate, troubleshoot, and understand payment operations.

The Checkout.com MCP (Model Context Protocol) server gives you direct, natural-language access to documentation, guidance, and operational tools for onboarding and for investigating payments. Explore our documentation and API schemas, and look up payment details, payment history, entities, and processing channels in your Production account (read-only).

GET ONBOARDING GUIDANCE: Ask your AI agent to use the Guide tool to help you choose the best integration path for your use case and tech stack.

FIND INFORMATION: Search through the docs, browse API schemas, read integration guides, or troubleshoot issues directly from your code editor.

INVESTIGATE PAYMENT OPERATIONS: Query payment data and statuses, and review your payment operations.

Tools

  • developer-documentation___api_search
  • developer-documentation___docs_fetch
  • developer-documentation___docs_search
  • developer-documentation___get_operation
  • developer-documentation___get_schema
  • developer-documentation___guide
  • developer-documentation___list_operations
  • developer-documentation___support_search
  • payment-actions___get_payment_actions
  • payment-actions___get_payment_details
  • payment-actions___list_entities
  • payment-actions___list_processing_channels
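Your AI agent normally calls these tools for you, but it can help to see roughly what such a call looks like. The following is a minimal sketch using the standard MCP "tools/call" message over JSON-RPC 2.0. The helper function is the example's own, and the argument name and value are placeholders; the real argument names come from the input schema the server publishes for each tool. The sketch only builds the message and does not connect to Checkout.com.

```python
import json


def build_tool_call(request_id: int, tool_name: str, arguments: dict) -> str:
    """Example helper: serialize an MCP tools/call request as JSON text."""
    message = {
        "jsonrpc": "2.0",
        "id": request_id,  # Lets the client match the response to this request.
        "method": "tools/call",
        "params": {"name": tool_name, "arguments": arguments},
    }
    return json.dumps(message)


tool_name = "payment-actions___get_payment_details"

# Placeholders: replace with the arguments from the tool's input schema.
request = build_tool_call(1, tool_name, {"<argument_name>": "<value>"})

print(request)
```

Going by their names, the tools fall into two groups: developer-documentation tools for searching docs and schemas, and payment-actions tools for read-only account lookups.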

Only use plugins from developers you trust. Anthropic does not control which tools developers make available and cannot verify that they will work as intended or that they won’t change.

Intuit QuickBooks

Categorize bank transactions, reconcile accounts, send invoices, and run reports with QuickBooks in Claude.

By Intuit QuickBooks

Intuit Accountant Suite (Beta)

Categorize, reconcile, close, and report on QuickBooks client books. Built for accounting and bookkeeping firms.

By Intuit QuickBooks

Pennylane

Ask Claude about your Pennylane data (read-only): invoices, bank transactions, ledger, financial statements, and VAT.

By Pennylane

AnythingMCP

Connect Claude to SAP, weclapp, DATEV, Odoo, Etsy, Shopware, Billbee, Sendcloud, Deutsche Bahn, Telegram, Bundesbank, and 180+ business APIs, or turn any REST, SOAP, GraphQL, or SQL API into MCP tools.

By helpcode.ai

Gemini

Connect AI assistants to live crypto markets, prediction markets, and your trading accounts, all through our secure, read-only plugin.

By Gemini Space Station, LLC

etoro

etoro. Where Our Collective Intelligence Meets Your Claude

By etoro
