ChEMBL

Access the ChEMBL Database

The ChEMBL Connector gives Claude access to the ChEMBL Database, a manually curated resource of bioactive, drug-like compounds with quantitative binding and functional data measured against biological targets.

Tools

  • get_admet
  • get_bioactivity
  • compound_search
  • drug_search
  • get_mechanism
  • target_search
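
This page names the tools but not their parameters. The following is a minimal sketch of how a client might address them, assuming the connector speaks the Model Context Protocol (MCP), where tools are discovered with a JSON-RPC "tools/list" request and invoked with "tools/call". It only builds the request messages and does not send them. The two helper functions are hypothetical; only the six tool names come from the list above.

```python
import itertools
import json

# Tool names as listed for the ChEMBL Connector.
CHEMBL_TOOLS = frozenset({
    "get_admet",
    "get_bioactivity",
    "compound_search",
    "drug_search",
    "get_mechanism",
    "target_search",
})

# Each JSON-RPC request gets a fresh id so responses can be matched to it.
_request_ids = itertools.count(1)


def list_tools_request():
    """Hypothetical helper: build a request for the server's tool definitions."""
    # Assumption: the connector follows MCP's JSON-RPC message format.
    return {"jsonrpc": "2.0", "id": next(_request_ids), "method": "tools/list"}


def call_tool_request(name, arguments):
    """Hypothetical helper: build a request that invokes one listed tool."""
    # Reject names outside the list before anything is sent.
    if name not in CHEMBL_TOOLS:
        raise ValueError(f"unknown ChEMBL tool: {name}")
    return {
        "jsonrpc": "2.0",
        "id": next(_request_ids),
        "method": "tools/call",
        "params": {"name": name, "arguments": dict(arguments)},
    }


discover = list_tools_request()

print(json.dumps(discover))
```

Under the MCP assumption, the "tools/list" response includes an input schema for each tool, so the real argument names should be read from that schema rather than guessed.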

Vercel

Auto-connect

Analyze, debug, and manage projects and deployments

By Vercel

PubMed

Search biomedical literature from PubMed

By Anthropic

Context7

Up-to-date docs for LLMs and AI code editors

By Context7

Stripe

Payment processing and financial infrastructure tools

By Stripe

mgdb: metagenomic database

Explore proteins and genomes from public archives

By Anthropic

Clinical Trials

Access ClinicalTrials.gov data

By Anthropic
