Chess Analysis

Paste a finished chess game and see where it turned. Claude has Stockfish check every move, explains the blunders and the stronger alternatives, and gives you a printable page with boards and a chart. It also handles up to twelve positions or puzzles in one PDF.
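
To give a feel for what checking every move can mean, here is a minimal sketch that flags a move as a blunder when the engine evaluation drops sharply for the side that played it. It is an illustration, not the plugin's actual method: the function name `find_blunders`, the 300-centipawn threshold, and the sample evaluations are all hypothetical, and it assumes you already have one engine score per position.

```python
# Assumption: hypothetical threshold in centipawns (100 = one pawn).
BLUNDER_CP = 300


def find_blunders(moves, evals, threshold=BLUNDER_CP):
    """Hypothetical helper: list moves that lose at least `threshold` centipawns.

    evals[0] scores the starting position and evals[i + 1] scores the position
    after moves[i], always from White's point of view. Assumes White moves first.
    """
    if len(evals) != len(moves) + 1:
        raise ValueError("need one evaluation per position")

    blunders = []
    for ply, move in enumerate(moves):
        white_moved = ply % 2 == 0
        # A falling score hurts White; a rising score hurts Black.
        drop = evals[ply] - evals[ply + 1]
        loss = drop if white_moved else -drop
        if loss >= threshold:
            side = "White" if white_moved else "Black"
            blunders.append((ply // 2 + 1, side, move, loss))
    return blunders


# Placeholder scores, not real Stockfish output; 10000 stands in for a forced mate.
moves = ["e4", "e5", "Qh5", "Nc6", "Bc4", "Nf6"]
evals = [20, 30, 30, -20, -20, -30, 10000]
print(find_blunders(moves, evals))  # [(3, 'Black', 'Nf6', 10030)]
```

Keeping every score from White's point of view means the same list could also be plotted as an evaluation chart, where the largest swing marks where the game turned.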

What’s included

  • Pagespool for Stockfish: Connects to api.pagespool.com

  • chess-analysis: Use when someone wants a finished chess game reviewed or analyzed, from a PGN, a pasted list of moves or a score sheet, asks where they went wrong, why they lost, which moves were blunders or what the…

Google Drive

Search, read, and upload files instantly

Microsoft 365

Access SharePoint, OneDrive, Outlook, and Teams directly in Claude

Slack

Auto-connect

Send messages, create canvases, and fetch Slack data

Notion

Auto-connect

Connect your Notion workspace to search, update, and power workflows across tools

Atlassian

Auto-connect

Search, read and update Jira, Confluence, Bitbucket, Loom and other Atlassian apps with your existing Atlassian permissions.

Linear

Auto-connect

Manage issues, projects & team workflows in Linear
