Chrome DevTools

Control and inspect a live Chrome browser directly from your coding agent. Chrome DevTools MCP provides 29 tools spanning browser automation, performance profiling, network analysis, and debugging. It gives Claude full DevTools capabilities by driving the browser through Puppeteer and the Chrome DevTools Protocol.

Automate browser interactions with tools for clicking, typing, filling forms, uploading files, navigating pages, and handling dialogs. Emulate mobile devices and custom viewports to test responsive designs. Record performance traces and memory snapshots to diagnose bottlenecks, run Lighthouse audits, and get actionable performance insights, including real-user field data from the Chrome User Experience Report (CrUX).
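One common way to find bottlenecks in a trace is to look for long tasks, meaning main-thread tasks that run longer than 50 ms. The minimal sketch below assumes a Chrome-style trace in which tasks appear as complete events (ph "X") named RunTask, with ts and dur in microseconds. The function, the thread ids, and the sample values are hypothetical, and this is not presented as the plugin's own analysis.

```python
LONG_TASK_US = 50_000  # 50 ms long-task threshold, in microseconds


def long_tasks(trace: dict, main_tid: int) -> list:
    """Hypothetical helper: return (start_ms, duration_ms) pairs, slowest first."""
    found = [
        (event["ts"] / 1000, event["dur"] / 1000)
        for event in trace["traceEvents"]
        # Assumption: tasks are complete ("X") events named "RunTask".
        if event.get("name") == "RunTask"
        and event.get("ph") == "X"
        and event.get("tid") == main_tid
        and event.get("dur", 0) > LONG_TASK_US
    ]
    return sorted(found, key=lambda task: task[1], reverse=True)


# Made-up events for illustration; tid 1 stands in for the main thread.
sample_trace = {
    "traceEvents": [
        {"name": "RunTask", "ph": "X", "tid": 1, "ts": 0, "dur": 12_000},
        {"name": "RunTask", "ph": "X", "tid": 1, "ts": 20_000, "dur": 180_000},
        {"name": "RunTask", "ph": "X", "tid": 1, "ts": 250_000, "dur": 75_000},
        {"name": "RunTask", "ph": "X", "tid": 2, "ts": 0, "dur": 300_000},
    ]
}

slow = long_tasks(sample_trace, main_tid=1)
print(slow)  # [(20.0, 180.0), (250.0, 75.0)]
```

The thread filter matters because a long task on a background thread does not block input handling the way a main-thread task does.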

Inspect network requests, read console messages with source-mapped stack traces, capture screenshots, take DOM snapshots, and execute JavaScript in the page context. A lighter slim mode is available for basic browser tasks.
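A source-mapped stack trace translates each position in bundled code back to the file you wrote. Here is a minimal sketch of that lookup, assuming a version 3 source map (Base64 VLQ mappings, zero-based lines and columns, no index-map sections). The function names and the tiny sample map are hypothetical and illustrate the format rather than the plugin's internals.

```python
import string

B64 = string.ascii_uppercase + string.ascii_lowercase + string.digits + "+/"


def decode_vlq(segment: str) -> list:
    """Decode one Base64 VLQ segment into signed integers."""
    values, acc, shift = [], 0, 0
    for char in segment:
        digit = B64.index(char)
        acc |= (digit & 31) << shift  # low 5 bits carry data
        if digit & 32:  # continuation bit: more digits follow
            shift += 5
        else:
            # The lowest bit of the assembled value is the sign.
            values.append(-(acc >> 1) if acc & 1 else acc >> 1)
            acc = shift = 0
    return values


def original_position(source_map: dict, line: int, column: int):
    """Hypothetical helper: map a generated position to (file, line, column)."""
    src = src_line = src_col = 0  # these deltas accumulate across lines
    best = None
    for gen_line, group in enumerate(source_map["mappings"].split(";")):
        gen_col = 0  # the generated column resets on every line
        for segment in filter(None, group.split(",")):
            fields = decode_vlq(segment)
            gen_col += fields[0]
            mapped = None  # a one-field segment has no original position
            if len(fields) >= 4:
                src += fields[1]
                src_line += fields[2]
                src_col += fields[3]
                mapped = (source_map["sources"][src], src_line, src_col)
            # Keep the last segment starting at or before the target column.
            if gen_line == line and gen_col <= column:
                best = mapped
        if gen_line == line:
            break
    return best


# Made-up map: column 0 maps to app.ts 0:0, column 10 maps to app.ts 2:2.
sample_map = {"version": 3, "sources": ["app.ts"], "mappings": "AAAA,UAEE"}
print(original_position(sample_map, 0, 14))  # ('app.ts', 2, 2)
```

Console stack traces usually display one-based line and column numbers, so subtract one from each before the lookup.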

How to use: Ask Claude to interact with your running application in Chrome. Example prompts:

"Open my app at localhost:3000 and click the login button"
"Record a performance trace while I scroll the page and tell me what's slow"
"Take a screenshot of the homepage on a mobile viewport"
"Check the console for errors after submitting the form"
"Run a Lighthouse audit on this page and summarize the results"
"List all network requests made when the dashboard loads"

Other plugins

Frontend Design

Frontend design skill for UI/UX implementation

Superpowers

Core skills library for Claude Code: TDD, debugging, collaboration patterns, and proven techniques

Code Review

Automated code review for pull requests using multiple specialized agents with confidence-based scoring

Context7

Upstash Context7 MCP server for up-to-date documentation lookup. Connects to Context7's hosted remote MCP server (https://mcp.context7.com/mcp) to pull version-specific documentation and code examples directly from source repositories into your LLM context. No local Node.js or npx is required. Authenticate with Context7 when prompted.

Code Simplifier

Agent that simplifies and refines code for clarity, consistency, and maintainability while preserving functionality

Playwright

Browser automation and end-to-end testing MCP server by Microsoft. Enables Claude to interact with web pages, take screenshots, fill forms, click elements, and run automated browser tests.