Chronograph

Interact with your Chronograph data directly in Claude

The Chronograph MCP server lets users query portfolio data, analyze investments, search for entities, retrieve performance metrics, and access Chronograph's help documentation. Designed for private investment workflows, the connector provides programmatic access to portfolio analytics and reporting data.

Tools

  • query-help-center-documentation
  • get-help-center-article
  • top-exposures
  • run-query
  • entity-search
  • commitment-history
  • investment-metrics
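
As a rough illustration of how a client might address these tools, the sketch below builds the JSON-RPC 2.0 messages that the Model Context Protocol uses for tool discovery (tools/list) and invocation (tools/call). Only the tool names come from the list above. The helper functions are hypothetical, and no tool arguments are shown, since the input schemas are not given here. Transport, authentication, and session initialization are left out.

```python
import json
from itertools import count

# Tool names as listed for the Chronograph connector.
TOOLS = {
    "query-help-center-documentation",
    "get-help-center-article",
    "top-exposures",
    "run-query",
    "entity-search",
    "commitment-history",
    "investment-metrics",
}

# Each JSON-RPC request gets its own id so responses can be matched to it.
_ids = count(1)


def build_request(method, params=None):
    """Hypothetical helper: serialize one JSON-RPC 2.0 request."""
    message = {"jsonrpc": "2.0", "id": next(_ids), "method": method}
    if params is not None:
        message["params"] = params
    return json.dumps(message)


def build_tool_call(name, arguments):
    """Hypothetical helper: build a tools/call request for a listed tool."""
    if name not in TOOLS:
        raise ValueError(f"unknown tool: {name}")
    return build_request("tools/call", {"name": name, "arguments": arguments})


# Ask the server which tools it offers and what inputs they accept.
list_message = build_request("tools/list")

print(list_message)
```

A real client would read each tool's input schema from the tools/list response and shape its arguments to match.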

Only use plugins from developers you trust. Anthropic does not control which tools developers make available and cannot verify that they will work as intended or that they won’t change.

Other plugins

Stripe

Payment processing and financial infrastructure tools

By Stripe

[Retiring] Intuit QuickBooks

Retiring January 2027. Send QuickBooks invoices, estimates, and payment links; get reports, bills, customers, leads, payroll, benchmarks, and loans. Move to Intuit QuickBooks to keep working in Claude.

By Intuit QuickBooks

Bigdata.com

Financial news, SEC filings, earnings call transcripts, fundamentals, sentiment, market data and stock research for AI, with every answer cited. The sources that move markets.

By RavenPack

PitchBook Premium

PitchBook data, embedded in the way you work.

By PitchBook

Financial Datasets

Access stock market data

By Financial Datasets, Inc.

Quartr

Financial data and AI infrastructure for company research.

By Quartr
