Chronograph GP

Portfolio monitoring, valuations, and analytics for private capital GP teams. Portfolio-company one-pagers, fund quarterly review packs, markup/markdown briefs, TVPI attribution, and budget-vs-actuals against your Chronograph data.

What’s included

  • chronograph-budget-vs-actuals-variance: Compare portfolio company operating actuals against budget/plan, compute variances, flag off-plan companies, and roll up to the fund, using Chronograph company metrics.
  • chronograph-fund-quarterly-review-pack: Generate a consolidated quarterly review pack for a single fund (a fund-level summary plus a one-pager section for every portfolio company in the fund), using Chronograph data.
  • chronograph-markup-markdown-brief: Identify which portfolio companies were marked up or down this period, quantify each change, surface the stated basis, and rank by impact on fund NAV, using Chronograph investment metrics.
  • chronograph-portfolio-company-one-pager: Generate one-pagers and investor reports for private equity portfolio companies. Handles live data fetching via the Chronograph MCP or an uploaded Excel model, metric formatting, AI-generated or model…
  • chronograph-tvpi-attribution-by-company: Decompose a fund's total value / TVPI into per-company contributions, split realized vs. unrealized, and rank top contributors and detractors, using Chronograph investment metrics.
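
The arithmetic behind TVPI attribution and markup/markdown ranking can be sketched as follows. This is a minimal illustration, not the plugin's implementation: the Holding record, its field names, both functions, and the sample figures are hypothetical rather than Chronograph's schema. It assumes TVPI is (realized + unrealized value) divided by paid-in capital, and it ignores fund-level items such as fees, carry, and cash.

```python
from dataclasses import dataclass


# Hypothetical record; field names are illustrative, not Chronograph's schema.
@dataclass(frozen=True)
class Holding:
    company: str
    invested: float          # cumulative cost
    realized: float          # cumulative proceeds
    unrealized: float        # current-period fair value
    prior_unrealized: float  # prior-period fair value
    net_invested: float      # this period's follow-ons minus proceeds


def tvpi_attribution(holdings, paid_in):
    """Per-company share of TVPI, sorted from top contributor to top detractor."""
    rows = [
        {
            "company": h.company,
            "realized": h.realized / paid_in,
            "unrealized": h.unrealized / paid_in,
            "total": (h.realized + h.unrealized) / paid_in,
            # Assumption: rank by value above (or below) cost, in turns of TVPI.
            "gain": (h.realized + h.unrealized - h.invested) / paid_in,
        }
        for h in holdings
    ]
    return sorted(rows, key=lambda r: r["gain"], reverse=True)


def valuation_marks(holdings):
    """Markups and markdowns, sorted by absolute impact on prior-period NAV."""
    # Assumption: fund NAV is approximated by the sum of holding fair values.
    prior_nav = sum(h.prior_unrealized for h in holdings)
    rows = []
    for h in holdings:
        # Remove period cash flows so only the valuation change remains.
        mark = h.unrealized - h.prior_unrealized - h.net_invested
        if mark != 0:
            rows.append(
                {"company": h.company, "mark": mark, "nav_impact": mark / prior_nav}
            )
    return sorted(rows, key=lambda r: abs(r["mark"]), reverse=True)


# Made-up figures for illustration only.
fund = [
    Holding("Company A", 40, 30, 50, 40, 0),
    Holding("Company B", 30, 0, 20, 35, 5),
    Holding("Company C", 30, 45, 15, 25, -10),
]

attribution = tvpi_attribution(fund, paid_in=100)
marks = valuation_marks(fund)

for r in attribution:
    print(f"{r['company']}: {r['total']:.2f}x "
          f"({r['realized']:.2f}x realized, {r['unrealized']:.2f}x unrealized)")
for r in marks:
    print(f"{r['company']}: mark {r['mark']:+}, NAV impact {r['nav_impact']:+.1%}")
```

Because every company is divided by the same paid-in figure, the per-company totals sum to the fund multiple. Adjusting for period cash flows keeps a partial exit (Company C here) from being reported as a markdown.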

  • chronograph-budget-vs-actuals-variance: Budget vs. actuals agent that compares portfolio company actuals to plan via the Chronograph company-metrics Scenario field and flags off-plan companies.
  • chronograph-fund-quarterly-review-pack: Fund quarterly review agent that builds a consolidated review pack for a single fund with a one-pager section for every portfolio company, using Chronograph data.
  • chronograph-gp-analyst: End-to-end GP portfolio and fund analysis orchestrator that builds portfolio-company one-pagers and LP quarterly updates, fund quarterly review packs, markup/markdown briefs, TVPI attribution, and budget…
  • chronograph-markup-markdown-brief: Markup/markdown agent that identifies valuation changes by holding, quantifies them, surfaces the stated basis, and ranks them by NAV impact using Chronograph investment metrics.
  • chronograph-portfolio-company-one-pager: GP report builder that generates fully styled, self-contained HTML one-pagers and LP quarterly updates for private equity portfolio companies using Chronograph MCP data or an uploaded Excel model.
  • chronograph-tvpi-attribution-by-company: TVPI attribution agent that decomposes a fund's total value into per-company contributions, split into realized vs. unrealized, using Chronograph investment metrics.
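
A budget-vs-actuals comparison might look like the sketch that follows. It is illustrative only: the row layout, the labels "Budget" and "Actual", the 10% off-plan threshold, the function names, and the sample figures are the sketch's own, not Chronograph's API or the agent's actual logic. It covers a single metric where higher is better, such as revenue.

```python
from collections import defaultdict


def variance(budget, actual):
    """Return absolute and percentage variance (percentage is None if budget is 0)."""
    delta = actual - budget
    pct = delta / abs(budget) if budget else None
    return delta, pct


def budget_vs_actuals(rows, threshold=0.10):
    """Hypothetical helper: per-company variances plus a fund-level roll-up."""
    # Pivot rows so each company has one total per label.
    by_company = defaultdict(lambda: {"Budget": 0.0, "Actual": 0.0})
    for row in rows:
        # Rows with any other label are skipped.
        if row["kind"] in ("Budget", "Actual"):
            by_company[row["company"]][row["kind"]] += row["value"]

    companies = {}
    for name, s in by_company.items():
        delta, pct = variance(s["Budget"], s["Actual"])
        # In this sketch, off plan means a shortfall larger than the threshold.
        off_plan = pct is not None and pct < -threshold
        companies[name] = {"delta": delta, "pct": pct, "off_plan": off_plan}

    # This sketch's roll-up: a plain sum, not weighted by ownership stake.
    fund_delta, fund_pct = variance(
        sum(s["Budget"] for s in by_company.values()),
        sum(s["Actual"] for s in by_company.values()),
    )
    return companies, {"delta": fund_delta, "pct": fund_pct}


# Made-up revenue figures for illustration only.
revenue_rows = [
    {"company": "Company A", "kind": "Budget", "value": 100},
    {"company": "Company A", "kind": "Actual", "value": 104},
    {"company": "Company B", "kind": "Budget", "value": 50},
    {"company": "Company B", "kind": "Actual", "value": 40},
    {"company": "Company C", "kind": "Budget", "value": 50},
    {"company": "Company C", "kind": "Actual", "value": 48},
]

companies, fund_total = budget_vs_actuals(revenue_rows)
flagged = [name for name, v in companies.items() if v["off_plan"]]
print("Off plan:", flagged)
print(f"Fund variance: {fund_total['delta']:+} ({fund_total['pct']:+.1%})")
```

In this sample the fund is only 4% under plan while Company B is 20% under, which is why company-level flags are useful alongside the roll-up. For cost metrics, the sign of the off-plan test would be reversed.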

Small Business

Pre-built workflows to help you run and grow your small business. Supports most of the tools you already use. You approve every step that touches money or customers. Install it, then ask Claude to help you get onboarded.

Notion

Auto-connect

Connect your Notion workspace to search, update, and power workflows across tools

Stripe

Payment processing and financial infrastructure tools

Google Drive

Search, read, and upload files instantly

Microsoft 365

Access SharePoint, OneDrive, Outlook, and Teams directly in Claude

Slack

Auto-connect

Send messages, create canvases, and fetch Slack data
