Chronograph LP

Portfolio monitoring and analytics for private capital LP teams. Cashflow forecasting, commitment pacing, look-through exposure scans, and GP-meeting prep against your Chronograph data.

What’s included

  • chronograph-cashflow-forecast: Forecast LP-level private capital cashflows for existing portfolios using Chronograph MCP data and a Takahashi-Alexander style model.
  • chronograph-commitment-pacing-planner: Plan forward fund commitments to reach and hold a target private capital allocation, using Chronograph portfolio data and a cashflow-projection model.
  • chronograph-gp-meeting-prep: Prepare an LP (investor) to meet with their fund manager (GP). This is an LP-side skill: the user is the LP, not the GP. Review the fund's latest reporting, surface what changed since last period, and d…
  • chronograph-look-through-exposure-scan: Aggregate an LP's look-through portfolio exposure across funds (by company, sector, geography, vintage, strategy, and currency) and surface concentration, using the Chronograph top-exposures tool.
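
To make the forecasting and pacing ideas concrete, here is a minimal sketch of an annual Takahashi-Alexander style projection, plus a level-commitment pacing calculation built on it. It is not the plugin's implementation and does not call Chronograph: the names (Fund, forecast, level_commitment) and every parameter value are illustrative assumptions, as is the simplification that capital calls stop in a fund's final year.

```python
from dataclasses import dataclass
from typing import NamedTuple


@dataclass
class Fund:
    """Hypothetical fund record; all defaults are illustrative assumptions."""
    unfunded: float            # commitment not yet called
    nav: float = 0.0           # current net asset value
    age: int = 0               # years already elapsed
    life: int = 12             # fund life in years
    growth: float = 0.10       # annual NAV growth rate
    bow: float = 2.5           # higher values push distributions later
    yield_floor: float = 0.0   # minimum distribution rate
    call_rates: tuple = (0.25, 1 / 3, 0.5)  # last rate repeats in later years


class Year(NamedTuple):
    call: float
    distribution: float
    nav: float


def forecast(fund: Fund, years: int) -> list:
    """Project calls, distributions, and end-of-year NAV for `years` years."""
    unfunded, nav, rows = fund.unfunded, fund.nav, []
    for age in range(fund.age + 1, fund.age + years + 1):
        # Calls are a fraction of the remaining unfunded commitment.
        # Assumption: no calls in or after the final year of the fund's life.
        rate = fund.call_rates[min(age, len(fund.call_rates)) - 1]
        call = rate * unfunded if age < fund.life else 0.0
        # The distribution rate climbs toward 100% as age approaches life.
        dist_rate = min(1.0, max(fund.yield_floor, (age / fund.life) ** fund.bow))
        grown = nav * (1 + fund.growth)
        dist = dist_rate * grown
        unfunded -= call
        nav = grown + call - dist
        rows.append(Year(call, dist, nav))
    return rows


def level_commitment(existing: list, target_nav: float, years: int) -> float:
    """Equal annual commitment that brings total NAV to `target_nav` at the horizon."""
    runoff = sum(forecast(f, years)[-1].nav for f in existing)
    # NAV is linear in commitment size, and one new fund per year leaves
    # vintages aged 1..years at the horizon, so their unit NAVs add up.
    unit_nav = sum(row.nav for row in forecast(Fund(unfunded=1.0), years))
    return max(0.0, (target_nav - runoff) / unit_nav)


# Hypothetical portfolio: one mature fund and one young fund.
portfolio = [Fund(unfunded=10, nav=80, age=7), Fund(unfunded=60, nav=45, age=2)]
print(f"Commit per year: {level_commitment(portfolio, target_nav=200, years=5):.1f}")
```

Here target_nav stands in for the target allocation multiplied by projected total portfolio value. This calculation only reaches the target at one horizon; holding the allocation would mean re-solving each year as actual calls and distributions arrive.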

  • chronograph-cashflow-forecast: Private capital cashflow forecasting agent for LP-level portfolio analysis using the Chronograph MCP and a Takahashi-Alexander style model.
  • chronograph-commitment-pacing-planner: Commitment pacing agent that plans forward fund commitments to reach and hold a target private capital allocation using Chronograph data and a cashflow-projection model.
  • chronograph-gp-meeting-prep: LP-side meeting preparation agent (preparing an LP to meet their GP) that reviews fund reporting, surfaces period-over-period changes, and drafts prioritized questions for GP meetings.
  • chronograph-look-through-exposure-scan: Look-through exposure agent that aggregates underlying exposure across funds and surfaces concentration using the Chronograph top-exposures tool.
  • chronograph-lp-analyst: End-to-end LP portfolio analysis orchestrator covering cashflow forecasting, commitment pacing, look-through exposure scans, and GP-meeting prep, all from permissioned Chronograph data. Use for LP-side portf…
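
The arithmetic behind a look-through scan can be sketched as follows: scale each fund holding by the LP's share of that fund, then sum along one dimension such as company or sector. The function names, record fields, and sample data are hypothetical and do not reflect the output of the Chronograph top-exposures tool. The Herfindahl-Hirschman index is just one possible concentration measure, chosen here for illustration.

```python
from collections import defaultdict


def look_through(lp_share: dict, holdings: list, key: str) -> list:
    """Return (name, exposure, weight) tuples grouped by `key`, largest first."""
    totals = defaultdict(float)
    for h in holdings:
        # The LP's exposure is its pro rata share of the fund's holding value.
        totals[h[key]] += lp_share[h["fund"]] * h["value"]
    total = sum(totals.values())
    if total == 0:
        return []
    rows = [(name, amount, amount / total) for name, amount in totals.items()]
    return sorted(rows, key=lambda row: row[1], reverse=True)


def herfindahl(rows: list) -> float:
    """Sum of squared weights; 1.0 means all exposure sits in one bucket."""
    return sum(weight ** 2 for _, _, weight in rows)


# Hypothetical data; assumes all values are already in one reporting currency.
lp_share = {"Fund A": 0.10, "Fund B": 0.05}
holdings = [
    {"fund": "Fund A", "company": "Company X", "sector": "Software", "value": 300},
    {"fund": "Fund A", "company": "Company Y", "sector": "Healthcare", "value": 200},
    {"fund": "Fund B", "company": "Company X", "sector": "Software", "value": 400},
    {"fund": "Fund B", "company": "Company Z", "sector": "Industrials", "value": 600},
]

by_company = look_through(lp_share, holdings, "company")
for name, amount, weight in by_company:
    print(f"{name}: {amount:.1f} ({weight:.0%})")
# Company X: 50.0 (50%)
# Company Z: 30.0 (30%)
# Company Y: 20.0 (20%)
```

Company X is held by both funds, so its combined 50% weight only shows up once the positions are aggregated across funds.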

Stripe

Payment processing and financial infrastructure tools.

Small Business

Pre-built workflows to help you run and grow your small business. Supports most of the tools you already use. You approve every step that touches money or customers. Install it, then ask Claude to help you get onboarded.

Intuit QuickBooks

Do your QuickBooks Online bookkeeping in Claude. New to QuickBooks? Create your company right in Claude and connect your bank to get started. Categorize and match transactions, reconcile accounts, and run reports like P&L, balance sheet, cash flow, and A/R and A/P aging. Create and send invoices, estimates, and payment links, and record bills, expenses, and payments, always with a preview and your confirmation first. Switch between companies in one conversation.

Intuit Accountant Suite [Beta]

Bring your client books and firm permissions into Claude. Don't have an Intuit Accountant Suite account? Create a free one to get started. Switch between clients in one conversation with the same role-based access. Categorize and match transactions, reconcile accounts, close the books, and run reports like P&L, balance sheet, and A/R and A/P aging. You choose which actions need your approval, with a full audit log of completed work. Running a small business? Use Intuit QuickBooks instead.

[Retiring] Intuit QuickBooks

This connector is retiring. It leaves the directory on Dec 22, 2026, and stops working in January 2027. To keep using QuickBooks in Claude, connect Intuit QuickBooks, or Intuit Accountant Suite [Beta] if you're an accountant. Then move your automations and skills over and disconnect this connector. Until it retires, you can still send invoices, estimates, and payment links, and get reports, bills, customers, payroll, and loan details.

freee

Official freee plugin for working with freee Accounting, HR, Invoice, and other freee products through the freee Remote MCP server, with API references and task recipes. A skill for operating the freee API via MCP, it provides a detailed API reference and a guide to making API calls with freee-mcp.
