Circle Skills

Ship stablecoin apps faster. This plugin bundles best-practice skills for USDC payments, cross-chain transfers, wallets, and smart contracts, plus Circle's MCP server for real-time SDK and documentation guidance.

What’s included

  • Circle: Connects to api.circle.com

  • accept-agent-payments: Use when a developer wants to monetize an API, endpoint, service, model, dataset, tool, or agent-facing resource with Circle USDC pay-per-call payments, Gateway Nanopayments, x402, HTTP 402, or Agent…
  • agent-wallet-policy: View the spending policy on a Circle agent wallet (per-transaction, daily, weekly, and monthly USDC caps) via the `circle` CLI. Use when the user wants to inspect current limits. Setting or resetting limi…
  • bridge-stablecoin: Build browser or server USDC bridging with Circle App Kit or standalone Bridge Kit and CCTP. Supports EVM and Solana browser wallets, private-key and Circle Wallets adapters, bridge events, custom fee…
  • fund-agent-wallet: Fund a Circle agent wallet with USDC via the `circle` CLI. Payments are gas-abstracted, so users can pay with USDC only; no ETH is required. Covers two top-level paths: fiat on-ramp (buy USDC with USD/cred…
  • pay-via-agent-wallet: Use this skill when the user wants to call a paid API, look something up online, search for data, get prices, odds, or stats, or use any paid service with automatic USDC payment. Also use as a rescue…
  • recover-eco-funds: Recover USDC from a legacy Circle CLI Gateway `--method eco` deposit whose fixed refund recipient is the SCA's backing EOA. Use this skill for legacy Eco intents that are stuck, expired, waiting for r…
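
Three of these skills describe different sides of one exchange: a service charges per call with HTTP 402 (accept-agent-payments), an agent pays automatically in USDC (pay-via-agent-wallet), and the wallet has per-transaction, daily, weekly, and monthly caps (agent-wallet-policy). The in-memory sketch here shows one way those pieces could fit together. It is not Circle's SDK, the `circle` CLI, or the x402 wire format. `SpendingPolicy`, `PaidEndpoint`, `call_with_payment`, the receipt fields, and the prices are all hypothetical.

```python
from dataclasses import dataclass
from uuid import uuid4

USDC = 10**6  # 1 USDC = 10**6 integer base units (6 decimals).


@dataclass
class SpendingPolicy:
    """Hypothetical caps, all expressed in base units."""
    per_tx: int
    daily: int
    weekly: int
    monthly: int
    spent: int = 0  # Running total; every call in this sketch falls in one day.

    def allows(self, amount):
        if amount > self.per_tx:
            return False
        caps = [self.daily, self.weekly, self.monthly]
        return all(self.spent + amount <= cap for cap in caps)


class PaidEndpoint:
    """Hypothetical seller that answers 402 until it sees a fresh receipt."""

    def __init__(self, price):
        self.price = price
        self.used_receipts = set()

    def handle(self, receipt=None):
        if (receipt is None
                or receipt["amount"] < self.price
                or receipt["id"] in self.used_receipts):
            return 402, {"price": self.price}
        self.used_receipts.add(receipt["id"])  # Reject replays of this receipt.
        return 200, {"data": "paid result"}


def call_with_payment(endpoint, policy):
    """Hypothetical buyer: request, check the caps, pay, then retry once."""
    status, body = endpoint.handle()
    if status != 402:
        return status, body
    price = body["price"]
    if not policy.allows(price):
        return status, body  # Over a cap: return the 402 without paying.
    policy.spent += price
    # Stand-in for a real, verifiable USDC payment proof.
    receipt = {"id": uuid4().hex, "amount": price}
    return endpoint.handle(receipt)


policy = SpendingPolicy(per_tx=5 * USDC, daily=5 * USDC,
                        weekly=20 * USDC, monthly=50 * USDC)
endpoint = PaidEndpoint(price=2 * USDC)
statuses = [call_with_payment(endpoint, policy)[0] for _ in range(3)]
print(statuses)  # [200, 200, 402]: a third 2 USDC call exceeds the daily cap.
```

Amounts stay in integer base units to avoid floating-point rounding, and the caps are checked before any payment is recorded. A real seller would need to verify the payment itself rather than trust a receipt supplied by the client.
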

Supabase

Manage databases, authentication, and storage

Cloudflare

Build websites and applications, and manage your Cloudflare account

Superpowers

Core skills library for Claude Code: TDD, debugging, collaboration patterns, and proven techniques

Vercel

Analyze, debug, and manage projects and deployments

Small Business

Pre-built small business workflows to help you run and grow your business. Supports most of the tools you already use. You approve every step that touches money or customers. Install it, then ask Claude to help you get onboarded.

Playwright

Browser automation and end-to-end testing MCP server by Microsoft. Enables Claude to interact with web pages, take screenshots, fill forms, click elements, and perform automated browser testing workflows.
