Circleback

Conversational context from Circleback. Search and access meetings, emails, calendar events, and more.

  • Installs: 12,396

Circleback brings your meeting notes, transcripts, emails, and calendar events directly into Claude Code. Search across your entire conversational history to find relevant context from past meetings, review action items, or recall what was discussed with specific people or companies.

The plugin connects to Circleback's hosted MCP (Model Context Protocol) server and authenticates with OAuth. You can read meeting transcripts, search emails, look up calendar events, and find information about the people and companies you've interacted with, all without leaving your development workflow.
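To show what a hosted connection can look like, here is a minimal sketch that builds a remote HTTP server entry in Claude Code's .mcp.json format. The endpoint URL and the server name are placeholders, and remote_mcp_config is this example's own helper; this is not the plugin's own configuration.

```python
import json

# Placeholder URL, not Circleback's real endpoint.
MCP_SERVER_URL = "https://mcp.example.com/mcp"


def remote_mcp_config(name: str, url: str) -> dict:
    """Example helper: build a .mcp.json entry for a hosted server."""
    # Reject plain HTTP so tokens are never sent unencrypted.
    if not url.startswith("https://"):
        raise ValueError("a hosted MCP server URL should use HTTPS")
    # The entry holds no credentials because OAuth sign-in happens separately.
    return {"mcpServers": {name: {"type": "http", "url": url}}}


# Placeholder server name.
config = remote_mcp_config("example-server", MCP_SERVER_URL)
print(json.dumps(config, indent=2))
```

The entry only says where the server lives. In Claude Code, OAuth sign-in for a remote server is typically completed from the /mcp menu, which keeps tokens out of the config file.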

How to use: Once connected, you can ask Claude natural questions about your meeting data. Try prompts like:

  • "What did we discuss in last week's product meeting?"
  • "Find all meetings with the engineering team this month"
  • "What action items came out of my call with [client name]?"
  • "Search my emails for discussions about the API integration project"
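Prompts like these can also be scripted. The sketch below fills in the client name from the action-items prompt and passes it to the Claude Code CLI in print mode (claude -p). It assumes the CLI is on your PATH, the plugin is already authenticated, and its tools are permitted for non-interactive use. The helpers build_command and ask and the client name "Acme" are hypothetical.

```python
import subprocess

ACTION_ITEMS_PROMPT = "What action items came out of my call with {client}?"


def build_command(client: str) -> list[str]:
    """Hypothetical helper: build the argument list for a one-shot query."""
    prompt = ACTION_ITEMS_PROMPT.format(client=client)
    # -p prints the response and exits instead of opening a session.
    return ["claude", "-p", prompt]


def ask(client: str) -> str:
    """Hypothetical helper: run the query and return Claude's reply."""
    # Assumption: the CLI is installed and the plugin is authenticated.
    result = subprocess.run(
        build_command(client), capture_output=True, text=True, check=True
    )
    return result.stdout.strip()


# "Acme" is a made-up client name; this line only prints the command.
print(build_command("Acme"))
```

Passing the arguments as a list rather than a shell string means that quotes or apostrophes in a client name need no escaping.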

Other plugins

Frontend Design

Frontend design skill for UI/UX implementation

Superpowers

Core skills library for Claude Code: TDD, debugging, collaboration patterns, and proven techniques

Code Review

Automated code review for pull requests using multiple specialized agents with confidence-based scoring

Context7

Upstash Context7 MCP server for up-to-date documentation lookup. Connects to Context7's hosted remote MCP server (https://mcp.context7.com/mcp) to pull version-specific documentation and code examples directly from source repositories into your LLM context. No local Node.js or npx is required. Authenticate with Context7 when prompted.

Code Simplifier

Agent that simplifies and refines code for clarity, consistency, and maintainability while preserving functionality

Playwright

Browser automation and end-to-end testing MCP server by Microsoft. Enables Claude to interact with web pages, take screenshots, fill forms, click elements, and perform automated browser testing workflows.