Circleback

Search and access context from meetings

Bring context from Circleback into Claude. Search and access meeting notes, transcripts, calendar events, emails, people, companies, and more.

Tools

  • SearchMeetings
  • SearchTranscripts
  • GetTranscriptsForMeetings
  • ReadMeetings
  • FindProfiles
  • FindDomains
  • SearchCalendarEvents
  • SearchEmails
  • SearchSupportArticles

Only use plugins from developers you trust. Anthropic does not control which tools developers make available and cannot verify that they will work as intended or that they won’t change.

Other plugins

Microsoft 365

Access SharePoint, OneDrive, Outlook, and Teams directly in Claude

Small Business

Pre-built workflows to help you run and grow your small business. Supports most of the tools you already use. You approve every step that touches money or customers. Install it, then ask Claude to help you get onboarded.

Wispr Flow

Auto-connect

Your meetings, notes, and tasks from Wispr Flow are now native context for Claude.

Gmail

Draft replies, summarize threads, and search your inbox

Google Calendar

Manage your schedule and coordinate meetings effortlessly

Slack

Auto-connect

Send messages, create canvases, and fetch Slack data
