CircleCI

Manage CI/CD pipelines, debug failed builds, and optimize test suites directly from Claude, with no terminal required.

The CircleCI MCP Server is a remote server hosted by CircleCI that connects Claude directly to your CI/CD pipelines, giving you a conversational interface to the same pipeline, workflow, job, and artifact data you'd normally reach through the CircleCI CLI or dashboard.
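
To make the connection concrete, here is a minimal sketch of the message an MCP client sends when it invokes one of the server's tools. MCP messages use JSON-RPC 2.0, and tools are invoked with the tools/call method. The helper build_tool_call is hypothetical, and the tool name and arguments are placeholders. Transport, session setup, and authentication are left out.

```python
import json


def build_tool_call(request_id, tool_name, arguments=None):
    """Hypothetical helper: serialize an MCP tools/call request as JSON-RPC 2.0."""
    return json.dumps({
        "jsonrpc": "2.0",
        "id": request_id,  # lets the client match the response to this request
        "method": "tools/call",
        "params": {"name": tool_name, "arguments": arguments or {}},
    })


# Placeholders: substitute a tool name from the list below and the arguments it takes.
payload = build_tool_call(1, "your_tool", {"your_argument": "your_value"})
print(payload)
```

When the connector is enabled, requests like this are produced on your behalf from your natural-language prompt, so you would not normally write them by hand.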

With this connector, you can ask Claude to check a project's latest pipeline status or roll back a deployment without leaving your conversation. When something breaks, Claude can pull the failure logs for a specific build and help you understand what went wrong, or dig into a job's test results to pinpoint which tests failed and why.
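
One way to pinpoint which tests failed and why is to group failures by their error message, so that a shared root cause stands out. The following is a rough sketch of that idea, not the server's own logic. The record fields (name, result, message), the helper group_failures, and the sample records are all assumptions for illustration.

```python
from collections import defaultdict


def group_failures(tests):
    """Hypothetical helper: map each failure's first message line to test names."""
    groups = defaultdict(list)
    for test in tests:
        if test["result"] == "failure":  # assumed field name and value
            lines = test["message"].splitlines()
            groups[lines[0] if lines else "(no message)"].append(test["name"])
    # Put the message shared by the most tests first.
    return dict(sorted(groups.items(), key=lambda item: -len(item[1])))


# Made-up records in an assumed shape.
sample_tests = [
    {"name": "test_total", "result": "failure", "message": "AssertionError: 3 != 4"},
    {"name": "test_login", "result": "failure", "message": "ConnectionError: db\ntrace"},
    {"name": "test_health", "result": "success", "message": ""},
    {"name": "test_signup", "result": "failure", "message": "ConnectionError: db\ntrace"},
]

failures = group_failures(sample_tests)
print(failures)
```

In the sample, two tests fail with the same connection error, which suggests a shared environment problem rather than two unrelated bugs.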

Beyond troubleshooting individual runs, the server supports broader pipeline health and efficiency work. Claude can identify underused resource classes to help you right-size compute and control costs, and list artifacts produced by your builds so you can retrieve build outputs without hunting through the UI.
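
A plausible way to spot an underused resource class is to average CPU and memory utilization across the jobs that run on it and flag classes where both stay low. This is a minimal sketch under stated assumptions: the field names, the 40% threshold, the helper find_underused, and the sample numbers are hypothetical, and the server may use different criteria.

```python
from collections import defaultdict
from statistics import mean


def find_underused(jobs, threshold=40.0):
    """Hypothetical helper: list classes whose mean CPU and RAM use are both low."""
    by_class = defaultdict(list)
    for job in jobs:
        by_class[job["resource_class"]].append(job)  # assumed field name
    return sorted(
        name
        for name, group in by_class.items()
        # Both averages must fall below the (assumed) percentage threshold.
        if mean(j["cpu_pct"] for j in group) < threshold
        and mean(j["ram_pct"] for j in group) < threshold
    )


# Made-up utilization figures, in percent.
sample_jobs = [
    {"resource_class": "large", "cpu_pct": 20, "ram_pct": 25},
    {"resource_class": "large", "cpu_pct": 30, "ram_pct": 35},
    {"resource_class": "medium", "cpu_pct": 85, "ram_pct": 30},
]

underused = find_underused(sample_jobs)
print(underused)  # ['large']
```

Requiring both metrics to be low avoids flagging a class that is light on memory but CPU-bound. Averages can hide short peaks, so peak usage is worth checking before downsizing.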

It also helps with day-to-day project management, such as checking component versions across your fleet and pulling usage data for cost and consumption analysis. For configuration work, it can help you validate and troubleshoot your .circleci/config.yml file.
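
As an example of the kind of mistake config validation can catch, the sketch below looks for workflow entries that name a job the config never defines. It assumes the YAML has already been parsed into a Python dict. The helper undefined_jobs and the sample config are hypothetical, and this single check is not how validate_config is implemented.

```python
def undefined_jobs(config):
    """Hypothetical helper: return (workflow, job) pairs with no job definition."""
    defined = set(config.get("jobs", {}))
    missing = []
    for workflow_name, workflow in config.get("workflows", {}).items():
        if not isinstance(workflow, dict):
            continue  # skip scalar keys such as a workflows-level version
        for entry in workflow.get("jobs", []):
            # An entry is either a bare job name or a {name: options} mapping.
            if isinstance(entry, str):
                name, options = entry, {}
            else:
                name, options = next(iter(entry.items()))
            # Orb jobs (orb/job) and approval steps need no local definition.
            if "/" in name or (options or {}).get("type") == "approval":
                continue
            if name not in defined:
                missing.append((workflow_name, name))
    return missing


# Made-up parsed config with a deliberate typo ("tset"); job bodies omitted.
sample_config = {
    "version": 2.1,
    "jobs": {"build": {}, "test": {}},
    "workflows": {
        "main": {
            "jobs": [
                "build",
                {"tset": {"requires": ["build"]}},
                {"hold": {"type": "approval"}},
            ]
        }
    },
}

problems = undefined_jobs(sample_config)
print(problems)  # [('main', 'tset')]
```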

In short, this MCP server turns Claude into a working partner for CI/CD: it monitors pipeline health, debugs build and test failures, manages releases and rollbacks, and keeps an eye on cost and reliability, all through natural conversation instead of dashboard digging or CLI commands.

Tools

  • cancel_workflow
  • download_usage_data
  • get_deploy_component
  • get_deploy_environment
  • get_job
  • get_job_logs
  • get_job_resource_usage
  • get_me
  • get_orb
  • get_orb_source
  • get_run
  • get_workflow
  • list_deploy_component_versions
  • list_deploy_components
  • list_deploy_environments
  • list_deployments
  • list_job_artifacts
  • list_job_tests
  • list_run_workflows
  • list_runs
  • list_workflow_jobs
  • rerun_workflow
  • rollback_deploy_component
  • validate_config

Only use plugins from developers you trust. Anthropic does not control which tools developers make available and cannot verify that they will work as intended or that they won’t change.
