Circuit Diagram Maker

Describe a circuit and get its diagram, from a battery with an LED to an Arduino with sensors. Claude draws the parts, their values and the wires with the usual schematic symbols, and delivers the result as a printable file. The drawing is not tested or checked for safety.

What’s included

  • Pagespool for Schemdraw: Connects to api.pagespool.com

  • circuit-diagram-maker: Use when someone wants a circuit diagram, a schematic or a wiring diagram drawn, such as a battery with a switch and an LED, resistors in series and in parallel, an Arduino, ESP32 or Raspberry Pi with…
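
Since the drawing is not tested, you may want to check the values in a simple circuit yourself. Here is a minimal sketch for two of the examples above: resistors in series and in parallel, and a battery with an LED. The function names are hypothetical and are not part of the plugin. The 9 V battery, 2 V LED forward voltage, 20 mA current and resistor values are assumptions chosen for illustration.

```python
# Hypothetical helpers for checking values by hand; not part of the plugin.

def series(*resistances):
    """Total resistance in ohms of resistors in series: the values add up."""
    return sum(resistances)


def parallel(*resistances):
    """Total resistance in ohms of resistors in parallel: the reciprocals add up."""
    return 1 / sum(1 / r for r in resistances)


def led_resistor(supply_v, forward_v, current_a):
    """Series resistor in ohms that limits the LED current (Ohm's law).

    The resistor drops whatever voltage the LED does not, so
    R = (supply - forward voltage) / current.
    """
    if supply_v <= forward_v:
        raise ValueError("supply voltage must exceed the LED forward voltage")
    return (supply_v - forward_v) / current_a


# Assumed example values, in ohms.
print(series(100, 220))           # 320
print(round(parallel(100, 100)))  # 50

# Assumed: 9 V battery, 2 V forward voltage, 20 mA target current.
print(round(led_resistor(9.0, 2.0, 0.020)))  # 350
```

The sketch treats the battery as ideal and the forward voltage as fixed. Rounding the result up to the next available resistor value keeps the current at or below the target.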