Cirra AI Salesforce Admin

Salesforce admin plugin for use with the Cirra AI MCP Server.

What’s included

  • Cirra AI: Connects to mcp.cirra.ai

  • sf-apex: Generates and reviews Salesforce Apex code with 2026 best practices and 150-point scoring using the Cirra AI MCP Server. Use when writing Apex classes, triggers, test classes, batch jobs, or reviewing…
  • sf-audit: Run a Salesforce org audit across Apex, Flows, LWC, the data model, permissions, and the other domains in the argument hint. A full scan can produce 15 documents. A scoped scan reports only the domain…
  • sf-cms: Salesforce CMS content expert. Use whenever the user wants to create, update, clone, publish, unpublish, tag, or search CMS managed content, manage CMS workspaces (spaces), folders, or channels, or ch…
  • sf-data: Salesforce data and SOQL expert. Execute SOQL queries (natural language or raw SOQL), build optimized queries with selectivity analysis, insert/update/upsert/delete records, merge the duplicate groups…
  • sf-diagram: Creates Salesforce architecture diagrams using Mermaid with ASCII fallback. Use when visualizing OAuth flows, data models (ERDs), integration sequences, system landscapes, role hierarchies, or Agentfo…
  • sf-experience-cloud: Salesforce Experience Cloud site expert. Use whenever the user wants to list or inspect Experience Cloud sites (communities, portals, help centers), see which Experience Builder templates are availabl…

  • PreToolUse: Runs before a tool call
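
This listing does not say what the plugin's PreToolUse hook checks, so the following is only a minimal sketch of how such a hook can gate a tool call, not the plugin's own code. It assumes the Claude Code command-hook convention (the event arrives as JSON on stdin, and exit code 2 blocks the call with the reason on stderr). The function run_hook, the tool name run_soql, the query field, and the rule itself (reject SOQL with neither WHERE nor LIMIT) are all hypothetical.

```python
import io
import json
import re
import sys
from typing import TextIO

# Hypothetical: the tool_input key holding the SOQL text (the real schema may differ).
QUERY_FIELD = "query"


def run_hook(stdin: TextIO, stderr: TextIO) -> int:
    """Hypothetical hook: return 0 to let the tool call proceed, 2 to block it."""
    # Assumption: the hook event is a JSON object with a "tool_input" member.
    event = json.load(stdin)
    query = event.get("tool_input", {}).get(QUERY_FIELD, "")

    # Rough keyword matching, not a SOQL parser.
    is_soql = re.match(r"\s*SELECT\b", query, re.IGNORECASE)
    is_bounded = re.search(r"\b(WHERE|LIMIT)\b", query, re.IGNORECASE)

    if is_soql and not is_bounded:
        print("Blocked: add a WHERE or LIMIT clause to the query.", file=stderr)
        return 2  # Assumption: exit code 2 blocks the call.
    return 0


# Hypothetical event; "run_soql" is an invented tool name.
sample = {"tool_name": "run_soql", "tool_input": {"query": "SELECT Id FROM Account"}}
print(run_hook(io.StringIO(json.dumps(sample)), sys.stderr))  # prints 2
```

Passing the streams as arguments keeps the check easy to test; a script registered as a hook would end with sys.exit(run_hook(sys.stdin, sys.stderr)) instead of the sample call.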

Supabase

Auto-connect

Manage databases, authentication, and storage

Small Business

Pre-built workflows to help you run and grow your small business. Supports most of the tools you already use. You approve every step that touches money or customers. Install it, then ask Claude to help you get onboarded.

Cloudflare

Build websites and applications, and manage your Cloudflare account

Notion

Auto-connect

Connect your Notion workspace to search, update, and power workflows across tools

Atlassian

Auto-connect

Search, read and update Jira, Confluence, Bitbucket, Loom and other Atlassian apps with your existing Atlassian permissions.

Superpowers

Core skills library for Claude Code: TDD, debugging, collaboration patterns, and proven techniques
