CiteLLM
Anthropic verified
Answers from your PDFs, cited to the exact passage and highlighted in an interactive viewer.
- Made by Superdocs
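
To make "cited to the exact passage" concrete, here is a minimal sketch of one way a quoted passage could be mapped back to a page and character range for highlighting. It is not CiteLLM's implementation or API: `Citation`, `locate_passage`, and the sample pages are hypothetical, and it assumes the PDF text has already been extracted into one string per page.

```python
import re
from dataclasses import dataclass
from typing import List, Optional


@dataclass(frozen=True)
class Citation:
    """Hypothetical record of where a quoted passage appears."""
    page: int   # 1-based page number
    start: int  # offset of the first matched character in the page text
    end: int    # offset just past the last matched character


def locate_passage(pages: List[str], quote: str) -> Optional[Citation]:
    """Hypothetical helper: return the first match of `quote`, or None."""
    words = quote.split()
    if not words:
        return None
    # Allow any run of whitespace between words, so a line break in the
    # extracted text does not prevent a match.
    pattern = re.compile(r"\s+".join(re.escape(word) for word in words))
    for number, text in enumerate(pages, start=1):
        match = pattern.search(text)
        if match:
            return Citation(number, match.start(), match.end())
    return None


# Made-up page text (assumption: already extracted from a PDF).
pages = ["Terms and conditions.", "The warranty lasts\ntwo years from purchase."]
citation = locate_passage(pages, "lasts two years")
print(citation)  # Citation(page=2, start=13, end=28)
```

Returning `None` when the quote is absent would let a caller reject a citation that the document does not support.
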
Other plugins
Frontend Design
Anthropic verified
Frontend design skill for UI/UX implementation
Superpowers
Anthropic verified
Core skills library for Claude Code: TDD, debugging, collaboration patterns, and proven techniques
Code Review
Anthropic verified
Automated code review for pull requests using multiple specialized agents with confidence-based scoring
Context7
Anthropic verified
Upstash Context7 MCP server for up-to-date documentation lookup. Connects to Context7's hosted remote MCP server (https://mcp.context7.com/mcp) to pull version-specific documentation and code examples directly from source repositories into your LLM context. No local Node.js or npx is required. Authenticate with Context7 when prompted.
Code Simplifier
Anthropic verified
Agent that simplifies and refines code for clarity, consistency, and maintainability while preserving functionality
Playwright
Anthropic verified
Browser automation and end-to-end testing MCP server by Microsoft. Enables Claude to interact with web pages, take screenshots, fill forms, click elements, and perform automated browser testing workflows.
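
Two of these plugins, Context7 and Playwright, wrap MCP servers. The sketch below builds a client configuration that contrasts a remote server with a locally launched one, which is why the hosted Context7 server needs no Node.js or npx. Only the Context7 URL comes from the listing. The `mcpServers` layout, its field names, the server keys, and launching Playwright through `npx @playwright/mcp@latest` are assumptions, and the plugins may configure their servers differently.

```python
import json

# Assumed layout: an "mcpServers" object keyed by a server name you choose.
config = {
    "mcpServers": {
        # Remote server: the client only needs a URL (taken from the listing).
        # The "type" and "url" field names are assumptions.
        "context7": {"type": "http", "url": "https://mcp.context7.com/mcp"},
        # Local server: the client spawns a process, so npx must be installed.
        # The command and package name are assumptions.
        "playwright": {"command": "npx", "args": ["@playwright/mcp@latest"]},
    }
}

# In this layout, entries with a "command" key run as local processes.
local_servers = [
    name for name, entry in config["mcpServers"].items() if "command" in entry
]

config_json = json.dumps(config, indent=2)
print(config_json)
print(local_servers)  # ['playwright']
```

No credentials appear in the Context7 entry because the listing says authentication happens when prompted.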