CiteLLM

The verification layer for answers from your PDFs

CiteLLM is the verification layer for answers from your documents. Ask Claude about a PDF, such as figures from a 10-K, a clause in a contract, or the key points of a report, and every answer comes with a precise citation: the page and passage it came from, highlighted in an interactive viewer. Click any answer to jump to its source and verify it in seconds instead of searching the document. Calculated figures show their formula, with each input highlighted.

Review up to 20 PDFs and 100 answers at once, approve or flag each answer, and export a highlighted PDF or an evidence report for your audit trail.

Sign in with Google. Your PDFs are private and temporary by default and are never used for training.
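
To make the idea concrete, here is a minimal sketch of what checking a cited, calculated figure can involve: confirm that each input's passage appears on its cited page, then recompute the formula and compare. It is not CiteLLM's implementation or API. The names (Citation, review), the exact substring matching, and the sample figures are all hypothetical.

```python
from dataclasses import dataclass
from decimal import Decimal
from typing import Callable


@dataclass(frozen=True)
class Citation:
    """Hypothetical record tying one input value to its source passage."""
    page: int       # 1-based page number
    passage: str    # exact text quoted from that page
    value: Decimal  # number taken from the passage


def is_supported(pages: list[str], cite: Citation) -> bool:
    """Return True if the passage is on the cited page and contains the value."""
    if not 1 <= cite.page <= len(pages):
        return False
    # Assumption: exact substring match, with commas as thousands separators.
    return (cite.passage in pages[cite.page - 1]
            and str(cite.value) in cite.passage.replace(",", ""))


def review(pages: list[str], answer: Decimal,
           formula: Callable[..., Decimal],
           inputs: dict[str, Citation]) -> str:
    """Approve only if every input is supported and the formula matches."""
    if not all(is_supported(pages, c) for c in inputs.values()):
        return "flag"
    recomputed = formula(**{name: c.value for name, c in inputs.items()})
    return "approve" if recomputed == answer else "flag"


def gross_margin(revenue: Decimal, cost: Decimal) -> Decimal:
    """Example formula: (revenue - cost) / revenue."""
    return (revenue - cost) / revenue


# Made-up page text and figures, for illustration only.
pages = ["Total revenue was 1,200.", "Cost of revenue was 900."]
inputs = {
    "revenue": Citation(1, "revenue was 1,200", Decimal("1200")),
    "cost": Citation(2, "Cost of revenue was 900", Decimal("900")),
}

print(review(pages, Decimal("0.25"), gross_margin, inputs))  # approve
print(review(pages, Decimal("0.30"), gross_margin, inputs))  # flag
```

The sketch uses Decimal so that the comparison is exact for figures like these. Text extracted from real PDFs would likely need looser matching and a rounding tolerance.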

Tools

  • citellm_delete_pdf
  • citellm_open_pdf_upload
  • citellm_prepare_pdf_upload
  • citellm_read_pdf
  • citellm_read_pdf_pages
  • citellm_review_evidence
  • citellm_usage
  • citellm_validate_evidence
  • citellm_list_templates
  • citellm_save_template
  • citellm_search_pdf
  • citellm_export_pdf
  • citellm_export_report
  • citellm_export_xlsx
  • citellm_refresh_pdf_access

Only use plugins from developers you trust. Anthropic does not control which tools developers make available and cannot verify that they will work as intended or that they won’t change.

Other plugins

Wispr Flow

Auto-connect

Your meetings, notes, and tasks from Wispr Flow, now available as native context for Claude.

By Wispr Flow

Notion

Auto-connect

Connect your Notion workspace to search and update it, and to power workflows across tools.

By Notion

Atlassian

Auto-connect

Search, read, and update Jira, Confluence, Bitbucket, Loom, and other Atlassian apps with your existing Atlassian permissions.

By Atlassian

HubSpot

Auto-connect

CRM context for every answer, insight, and action.

By HubSpot

Linear

Auto-connect

Manage issues, projects, and team workflows in Linear.

By Linear (Linear Orbit, Inc.)

Granola

Auto-connect

The AI notepad for meetings, now in Claude. Ask about your notes, transcripts, and meeting context.

By Granola
