Civic IQ

Sales intelligence for selling to US state and local government: open RFPs, pre-RFP meeting signals, agency contacts and vendor spend.

Civic IQ helps companies that sell to US state and local government find and win public-sector work, from inside Claude.

Ask in plain language and Civic IQ searches its government data:

- Open and past solicitations (RFPs, RFQs and bids), filtered by keyword, agency, state, agency type and status

- Pre-RFP signals: projects that agencies discuss in public council and board meetings, often months before a solicitation is published

- Decision-maker contacts at an agency, by name and job title

- Vendor spend: which vendors agencies pay, and for what, line by line

- Public contracts and purchase orders

- Government agencies near a location

- Signals from your saved Civic IQ digest workspaces

Results link to the source document, so every answer can be checked.

Civic IQ can also save a search as an alert and email you new results daily or weekly. Your own alerts are the only thing it can change; everything else is read-only.

Requires a Civic IQ account. A free plan is available with no credit card; it includes RFP search, signal search and limited contact lookups. Vendor spend, contracts, nearby agencies, digest workspaces and alerts are part of paid plans.

Tools

  • account_details
  • create_alert
  • delete_alert
  • discover_contracts
  • find_nearby_agencies
  • find_vendors
  • get_contacts
  • get_workspace_signals
  • list_alerts
  • list_digest_workspaces
  • search_rfps
  • search_signals
  • search_vendor
  • get_signal
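
The description says alerts are the only thing Civic IQ changes, so the tool list splits into read-only tools and tools that modify data. Here is a minimal sketch of that split, assuming from the names alone that create_alert and delete_alert are the only tools that write. The is_read_only helper is hypothetical and is not part of Civic IQ.

```python
# Tool names copied from the listing.
TOOLS = frozenset({
    "account_details", "create_alert", "delete_alert",
    "discover_contracts", "find_nearby_agencies", "find_vendors",
    "get_contacts", "get_workspace_signals", "list_alerts",
    "list_digest_workspaces", "search_rfps", "search_signals",
    "search_vendor", "get_signal",
})

# Assumption: inferred from the tool names, not from published tool metadata.
WRITE_TOOLS = frozenset({"create_alert", "delete_alert"})


def is_read_only(tool: str) -> bool:
    """Hypothetical helper: True if the listed tool is assumed not to modify data."""
    if tool not in TOOLS:
        # Reject unknown names instead of treating them as safe by default.
        raise ValueError(f"unknown tool: {tool}")
    return tool not in WRITE_TOOLS


# Tools a cautious user might want to confirm before each call.
needs_confirmation = sorted(t for t in TOOLS if not is_read_only(t))
print(needs_confirmation)  # ['create_alert', 'delete_alert']
```

Under this assumption list_alerts counts as read-only, since it appears only to list existing alerts.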

Only use plugins from developers you trust. Anthropic does not control which tools developers make available and cannot verify that they will work as intended or that they won’t change.
