Civitatis

Search, plan, and book tours and activities worldwide with Civitatis.

Civitatis helps travelers discover and book guided tours, day trips, and activities in destinations worldwide. Ask about a city to get an interactive carousel of top-rated activities with prices, durations, and categories, then filter by type (walking tours, museums, food experiences, free tours, and more).

Open any activity to see its full details: real photos, description, cancellation policy, and traveler ratings. Check live availability by date and time slot, including options for adults and children. Add a session to your cart and get a secure checkout link to complete the booking on civitatis.com.

Planning a multi-day trip? Ask for a day-by-day itinerary and Civitatis builds one automatically from the destination's top activities. You can also customize it with specific tours you've already found.
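
One way to picture this kind of planning is a minimal greedy sketch: tours you have already chosen are placed first, and top-rated activities fill the remaining time. This is an illustration, not how Civitatis is known to build itineraries. The `Activity` fields, the `build_itinerary` helper, the 8-hour daily budget, and the sample values are all hypothetical.

```python
from dataclasses import dataclass


# Hypothetical record; the fields are assumptions for illustration.
@dataclass(frozen=True)
class Activity:
    name: str
    rating: float
    hours: float


def build_itinerary(candidates, days, pinned=(), hours_per_day=8.0):
    """Hypothetical greedy planner: pinned tours first, then by rating."""
    pinned = list(pinned)
    ranked = sorted(
        (a for a in candidates if a not in pinned),
        key=lambda a: a.rating,
        reverse=True,
    )
    plan = [[] for _ in range(days)]
    remaining = [hours_per_day] * days  # assumed daily time budget
    for activity in pinned + ranked:
        # Try the day with the most free time; skip the activity if it won't fit.
        day = max(range(days), key=lambda d: remaining[d])
        if activity.hours <= remaining[day]:
            plan[day].append(activity)
            remaining[day] -= activity.hours
    return plan


# Placeholder values, not real inventory.
walking = Activity("Walking tour", 4.8, 3)
museum = Activity("Museum visit", 4.6, 2)
day_trip = Activity("Day trip", 4.9, 8)
food = Activity("Food experience", 4.2, 3)

plan = build_itinerary([walking, museum, day_trip, food], days=2, pinned=[food])
for number, activities in enumerate(plan, start=1):
    print(f"Day {number}:", ", ".join(a.name for a in activities))
# Day 1: Food experience, Walking tour, Museum visit
# Day 2: Day trip
```

Filling the emptiest day first spreads activities across the trip. The sketch ignores start times and travel between locations, which a real plan would need to check.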

The plugin is built on real-time inventory and pricing from Civitatis, one of the leading online marketplaces for tours and activities, with destinations across Europe, the Americas, and beyond.

Tools

  • add-to-cart
  • check-availability
  • check-availability-batch
  • get-activity-detail
  • list-activities
  • search-activities
  • suggest-itinerary

Only use plugins from developers you trust. Anthropic does not control which tools developers make available and cannot verify that they will work as intended or that they won’t change.

Other plugins

Booking.com

Find hotels, homes and more

By Booking BV

Expedia

Plan travel: search flights and hotels with real-time prices and maps

By Expedia Group

Kiwi.com

Search flights in Claude

By Kiwi.com

AccuWeather®

Hyper-local forecasts & alerts

By AccuWeather Inc.

lastminute.com

Search, compare and book flights, dynamic packages (flight + hotel) and hotels across global airlines and hotel suppliers.

By lastminute.com

SlickTrip

Search flights, hotels and seats, then get alerted the moment a price drops.

By SlickTrip
