CKAN MCP Server

Explore open data portals based on CKAN (dati.gov.it, data.gov, open.canada.ca, ...)

Model Context Protocol (MCP) server for CKAN-based open data portals. Provides tools to search datasets with Solr query syntax, run DataStore queries on tabular data, explore organizations and groups, and read complete dataset metadata.
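
To make the Solr search and DataStore queries concrete, here is a minimal sketch of requests against CKAN's own Action API (the package_search, datastore_search, and datastore_search_sql actions). The portal URL, resource ID, column names, and the action_url helper are hypothetical. The code only builds URLs and sends nothing.

```python
import json
from urllib.parse import urlencode

# Hypothetical values, for illustration only.
PORTAL = "https://portal.example.org"
RESOURCE_ID = "example-resource-id"


def action_url(base, action, **params):
    """Hypothetical helper: build a GET URL for a CKAN Action API call."""
    # Dict-valued parameters (such as DataStore filters) are sent as JSON text.
    encoded = {
        key: json.dumps(value) if isinstance(value, dict) else value
        for key, value in params.items()
    }
    return f"{base.rstrip('/')}/api/3/action/{action}?{urlencode(encoded)}"


# Dataset search: q is a Solr query, fq is a Solr filter, rows caps the results.
search_url = action_url(
    PORTAL, "package_search",
    q='title:"air quality"', fq="res_format:CSV", rows=5,
)

# DataStore query: exact-match filter on a hypothetical "year" column.
rows_url = action_url(
    PORTAL, "datastore_search",
    resource_id=RESOURCE_ID, filters={"year": 2023}, limit=10,
)

# DataStore SQL: the resource ID acts as the double-quoted table name.
sql_url = action_url(
    PORTAL, "datastore_search_sql",
    sql=f'SELECT year, COUNT(*) FROM "{RESOURCE_ID}" GROUP BY year',
)

for url in (search_url, rows_url, sql_url):
    print(url)
```

The DataStore actions only work for resources a portal has loaded into its DataStore, and not every portal enables the SQL action, so results will vary from one portal to the next.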

Tools

  • ckan_package_search
  • ckan_find_relevant_datasets
  • ckan_package_show
  • ckan_list_resources
  • ckan_organization_list
  • ckan_organization_show
  • ckan_organization_search
  • ckan_datastore_search
  • ckan_datastore_search_sql
  • ckan_status_show
  • ckan_tag_list
  • ckan_group_list
  • ckan_group_show
  • ckan_group_search
  • ckan_get_mqa_quality
  • ckan_get_mqa_quality_details
  • ckan_analyze_datasets
  • ckan_catalog_stats
  • sparql_query
  • ckan_find_portals

Only use plugins from developers you trust. Anthropic does not control which tools developers make available and cannot verify that they will work as intended or that they won’t change.
