CKEditor

Install, configure, and integrate CKEditor 5 (free and premium) in any JavaScript project.

Install, configure, and integrate CKEditor 5 in any JavaScript project. This plugin provides expert guidance for setting up CKEditor's rich-text editor across vanilla JavaScript and popular frameworks including React, Vue, Angular, Next.js, Nuxt, Svelte, and more. It handles the full setup workflow: choosing an install method (npm, CDN, or ZIP), selecting an editor type (Classic, Decoupled, Inline, Balloon, or multi-root), wiring up framework wrappers, configuring plugins and toolbar items, loading CSS, and setting license keys for both free (GPL) and premium editions.
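To make that workflow concrete, here is a minimal sketch of one path through it: an npm install, the Classic editor, a few plugins, the stylesheet, and a GPL key. It assumes a CKEditor 5 release that ships as the single ckeditor5 package and accepts 'GPL' as a license key, plus a bundler that can import CSS files. The helpers buildEditorConfig and mountClassicEditor are hypothetical names, and this is not necessarily what the plugin would generate for your project.

```javascript
// Hypothetical helper: assembles the config object passed to the editor.
// Each toolbar item needs a loaded plugin that provides it.
function buildEditorConfig(plugins, licenseKey = 'GPL') {
  return {
    licenseKey, // 'GPL' for the free edition, or your premium key
    plugins,
    toolbar: ['undo', 'redo', '|', 'bold', 'italic'],
  };
}

// Hypothetical helper: loads the editor on demand and attaches it to a DOM element.
// Assumption: the ckeditor5 package is installed and the bundler handles CSS imports.
async function mountClassicEditor(element, licenseKey) {
  const { ClassicEditor, Essentials, Paragraph, Bold, Italic } =
    await import('ckeditor5');
  await import('ckeditor5/ckeditor5.css');

  // Essentials includes undo/redo; Bold and Italic supply their toolbar buttons.
  const plugins = [Essentials, Paragraph, Bold, Italic];
  return ClassicEditor.create(element, buildEditorConfig(plugins, licenseKey));
}
```

In the browser, you would call mountClassicEditor(document.querySelector('#editor')), where #editor is a placeholder element. Because the imports run only when the function is called, calling it from client-side code alone keeps the editor out of server rendering.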

The plugin encodes CKEditor's official best practices and guards against common pitfalls such as mismatched package versions, deprecated import patterns, duplicate imports, and server-side rendering (SSR) hydration errors. It detects your existing project setup (Node version, bundler, framework) and tailors its integration steps accordingly. Supported premium features include collaborative editing, track changes, and AI writing assistance.
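As a rough illustration of how such pitfalls can be spotted, the sketch below inspects a parsed package.json for a version mismatch and for legacy build packages. It assumes premium features come from the ckeditor5-premium-features package and that older predefined builds use the @ckeditor/ckeditor5-build- prefix. The function checkCkeditorDeps is hypothetical and does not represent the plugin's own detection logic.

```javascript
// Hypothetical check: returns a list of warnings for a parsed package.json object.
function checkCkeditorDeps(pkg) {
  const deps = { ...pkg.devDependencies, ...pkg.dependencies };
  const warnings = [];

  // Assumption: the core and premium packages should declare the same version.
  const core = deps['ckeditor5'];
  const premium = deps['ckeditor5-premium-features'];
  if (core && premium && core !== premium) {
    warnings.push(`Version mismatch: ckeditor5 ${core} vs premium ${premium}`);
  }

  // Assumption: packages with this prefix are legacy predefined builds.
  for (const name of Object.keys(deps)) {
    if (name.startsWith('@ckeditor/ckeditor5-build-')) {
      warnings.push(`Legacy build package: ${name}`);
    }
  }

  return warnings;
}
```

The comparison uses the declared version strings only, so two different ranges that resolve to the same release are still flagged; a stricter check would read the lockfile instead.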

How to use: Ask Claude for help with any CKEditor task and the plugin will guide the process. Try prompts like "Add CKEditor 5 to my React app", "Set up CKEditor with premium features in my Next.js project", "Configure the CKEditor toolbar with image upload and markdown support", or "Troubleshoot my CKEditor integration: the editor isn't rendering".
