Claap

Your sales context, inside Claude. Ask about any deal, call or objection and get a sourced answer in seconds.

Most connectors hand Claude raw transcripts to wade through. Claap hands it answers.

Claap records your calls, syncs your emails and sorts every customer signal into structured AI fields, so Claude reasons over your full sales context instead of a slice of it.

Ask what happened. "Summarise yesterday's demo with Contoso and list the next steps." Claude reads the AI summary, not the whole transcript.

Ask what is being said. Search every call semantically or by keyword, already labelled by pain point, objection, feature request and competitor mention.
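
To see why pre-labelled signals help, here is a minimal sketch of the keyword case only (semantic search is not modelled). The Signal record, the label strings, the search function and the sample data are all hypothetical and are not Claap's schema or API.

```python
from dataclasses import dataclass


# Hypothetical record shape; Claap's real schema may differ.
@dataclass(frozen=True)
class Signal:
    call_id: str
    label: str  # e.g. pain_point, objection, feature_request, competitor_mention
    text: str


def search(signals, keyword, label=None):
    """Case-insensitive substring match, optionally narrowed to one label."""
    needle = keyword.lower()
    return [
        s for s in signals
        if needle in s.text.lower() and (label is None or s.label == label)
    ]


# Made-up sample data for illustration.
signals = [
    Signal("call-1", "objection", "The price is above our budget"),
    Signal("call-2", "competitor_mention", "Their price list is public"),
    Signal("call-3", "feature_request", "We need SSO before rollout"),
]

price_objections = search(signals, "price", label="objection")
print([s.call_id for s in price_objections])  # ['call-1']
```

The keyword alone matches two calls. Adding the label drops the competitor mention without anyone rereading a transcript.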

Ask about the pipeline. Query deals, companies and contacts with their CRM fields, or pull a saved view (MEDDIC, SPICED, objection trackers) so the answer comes back in the shape your team already works in.

Ask across email too, so deal context is not limited to what was said out loud.

Then act on it. Create AI fields and views, update contacts, and change a deal's stage, amount or owner, with changes written straight through to your connected HubSpot account.
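
Since deal changes reach the CRM directly, it can help to review them as a before/after diff first. This is a hypothetical sketch of that check, not a Claap feature: the preview_update helper, the field keys and the deal values are assumptions, and only the three editable properties (stage, amount, owner) come from the description.

```python
# The three deal properties named as editable; key spelling is assumed.
WRITABLE = {"stage", "amount", "owner"}


def preview_update(current, requested):
    """Return {field: (old, new)} for real changes; reject other fields."""
    unknown = set(requested) - WRITABLE
    if unknown:
        raise ValueError(f"not writable: {sorted(unknown)}")
    return {
        field: (current.get(field), new)
        for field, new in requested.items()
        if current.get(field) != new
    }


# Made-up deal; the amount is unchanged, so only the stage is reported.
deal = {"stage": "demo", "amount": 20000, "owner": "alice"}
changes = preview_update(deal, {"stage": "proposal", "amount": 20000})
print(changes)  # {'stage': ('demo', 'proposal')}
```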

Because answers are read from Claap's structured fields rather than inferred from raw recordings, they come back sourced and consistent instead of re-derived on every run.

The connector works with the Claap workspace you already have. Every tool call is scoped to one workspace and to your own permissions, so Claude sees exactly what you see in Claap. Private spaces stay private.

Tools

  • create_admin_automation
  • create_company_field
  • create_company_view
  • create_contact
  • create_contact_view
  • create_deal_field
  • create_deal_view
  • create_recording_field
  • create_recording_view
  • get_company
  • get_company_view
  • get_contact
  • get_contact_view
  • get_deal
  • get_deal_view
  • get_email
  • get_recording
  • get_recording_transcript
  • get_recording_view
  • get_recordings
  • get_user
  • list_admin_automations
  • list_companies
  • list_company_fields

Only use plugins from developers you trust. Anthropic does not control which tools developers make available and cannot verify that they will work as intended or that they won’t change.
