Clangd LSP

C/C++ language server (clangd) for code intelligence

  • Installs: 29,851

Integrates clangd, the official LLVM/Clang language server, into Claude Code to provide C and C++ code assistance. Get real-time error detection, code completion, and automatic formatting for your C/C++ projects. Supports the common source and header extensions, including .c, .h, .cpp, .cc, .cxx, .hpp, and .hxx.
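To see which files in a project match those extensions, a minimal sketch like the one below can help. The function name list_c_family_files is hypothetical and not part of the plugin; it only checks the seven extensions named above, and the plugin's own matching rules may differ.

```shell
# Hypothetical helper (not part of the plugin): print, in sorted order,
# every regular file under directory $1 with one of the listed extensions.
list_c_family_files() {
  find "$1" -type f \( \
    -name '*.c' -o -name '*.h' -o \
    -name '*.cpp' -o -name '*.cc' -o -name '*.cxx' -o \
    -name '*.hpp' -o -name '*.hxx' \
  \) | sort
}
```

For example, running list_c_family_files . from the project root lists the matching files and skips everything else, such as README or build scripts.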

Key features: Code intelligence with IntelliSense and symbol navigation, real-time diagnostics and linting, automatic code formatting, and background indexing for improved performance on large codebases.
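clangd's diagnostics and background index work from a compilation database, compile_commands.json, which records how each file is compiled. The sketch below writes a minimal one by hand to show its shape. The function name write_compile_commands is hypothetical, and the flat directory of .cpp files, the clang++ compiler, and the -std=c++17 flag are assumptions; substitute your project's real flags.

```shell
# Hypothetical helper: write $1/compile_commands.json with one entry per
# top-level .cpp file.
# Assumptions: clang++ with -std=c++17, and paths containing no quotes or
# backslashes (nothing is JSON-escaped here).
write_compile_commands() {
  root=$(cd "$1" && pwd) || return 1   # "directory" should be an absolute path
  sep=''
  {
    printf '['
    for src in "$root"/*.cpp; do
      [ -e "$src" ] || continue        # skip the literal glob when nothing matches
      printf '%s\n  {"directory": "%s", "file": "%s", "arguments": ["clang++", "-std=c++17", "-c", "%s"]}' \
        "$sep" "$root" "$src" "$src"
      sep=','                          # comma goes before every entry after the first
    done
    printf '\n]\n'
  } > "$root/compile_commands.json"
}
```

In practice a build system usually generates this file; with CMake's Makefile or Ninja generators, passing -DCMAKE_EXPORT_COMPILE_COMMANDS=ON produces it in the build directory.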

How to use: Once the plugin is installed, the language server activates automatically when you open C or C++ files. Claude can then draw on clangd's understanding of your code, so you can make requests like "What's wrong with this function?" or "Find all references to this struct."

The plugin requires clangd to be installed on your system:

  • macOS: brew install llvm
  • Ubuntu/Debian: apt install clangd
  • Windows: winget install LLVM.LLVM
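A quick way to confirm the prerequisite is to check whether clangd is on your PATH and, if not, print the matching install command. This is a minimal sketch: the function names clangd_install_hint and check_clangd are hypothetical, it assumes any Linux system is Ubuntu/Debian, and it assumes Windows is detected through a Git Bash, MSYS2, or Cygwin shell.

```shell
# Hypothetical helper: map a "uname -s" value to the install command above.
clangd_install_hint() {
  case "$1" in
    Darwin) echo "brew install llvm" ;;
    Linux) echo "apt install clangd" ;;                       # assumes Ubuntu/Debian
    MINGW*|MSYS*|CYGWIN*) echo "winget install LLVM.LLVM" ;;  # assumes a Unix-like shell on Windows
    *) echo "install clangd with your package manager" ;;
  esac
}

# Hypothetical helper: print the clangd version if it is on PATH,
# otherwise print how to install it.
check_clangd() {
  if command -v clangd >/dev/null 2>&1; then
    clangd --version
  else
    echo "clangd not found; try: $(clangd_install_hint "$(uname -s)")"
  fi
}

check_clangd
```

Homebrew installs llvm as keg-only, so on macOS you may also need to add "$(brew --prefix llvm)/bin" to your PATH before that copy of clangd is found.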

Other plugins

Frontend Design

Frontend design skill for UI/UX implementation

Superpowers

Core skills library for Claude Code: TDD, debugging, collaboration patterns, and proven techniques

Code Review

Automated code review for pull requests using multiple specialized agents with confidence-based scoring

Context7

Upstash Context7 MCP server for up-to-date documentation lookup. Connects to Context7's hosted remote MCP server (https://mcp.context7.com/mcp) to pull version-specific documentation and code examples directly from source repositories into your LLM context. No local Node.js or npx is required. Authenticate with Context7 when prompted.

Code Simplifier

Agent that simplifies and refines code for clarity, consistency, and maintainability while preserving functionality

Playwright

Browser automation and end-to-end testing MCP server by Microsoft. Enables Claude to interact with web pages, take screenshots, fill forms, click elements, and perform automated browser testing workflows.