Clarify

Query your CRM. Create records. Ask anything.

Connect Clarify and work with your CRM in natural language. Retrieve, create, and update records, analyze your pipeline, and generate insights, all through conversation.

Query deals, companies, people, and meetings without switching apps. Find and import new leads that match your ideal customer profile (ICP) directly from the conversation. Create tasks, lists, and outbound sequences automatically.

Build and configure Clarify Agents from Claude to automate your entire go-to-market (GTM) motion.

Your Clarify data is retrieved in real time, and permissions are respected.

Stop clicking through interfaces. Just ask for what you need.

Tools

  • get-current-user
  • get-schema
  • get-records
  • create-records
  • update-records
  • merge-records
  • query-data
  • add-comment
  • find-leads
  • import-leads
  • get-lists
  • create-list
  • update-list
  • create-campaign
  • get-campaign
  • list-campaigns
  • update-campaign
  • create-custom-object
  • update-custom-object
  • create-or-update-fields
  • delete-fields
  • create-or-update-agent
  • delete-agent
  • get-agents
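
Some of these tools appear to only look data up, while others change it. The sketch below splits the list by the leading verb in each name, which can help when deciding which tools to review before use. It assumes the verb reflects what a tool does; that rule, the READ_VERBS set, and the looks_read_only helper are hypothetical and not part of Clarify.

```python
# Tool names copied from the list above.
TOOLS = [
    "get-current-user", "get-schema", "get-records", "create-records",
    "update-records", "merge-records", "query-data", "add-comment",
    "find-leads", "import-leads", "get-lists", "create-list",
    "update-list", "create-campaign", "get-campaign", "list-campaigns",
    "update-campaign", "create-custom-object", "update-custom-object",
    "create-or-update-fields", "delete-fields", "create-or-update-agent",
    "delete-agent", "get-agents",
]

# Assumption: these leading verbs mark tools that do not modify CRM data.
READ_VERBS = {"get", "list", "query", "find"}


def looks_read_only(tool: str) -> bool:
    """Hypothetical helper: guess from the name's first word only."""
    return tool.split("-", 1)[0] in READ_VERBS


read_tools = [t for t in TOOLS if looks_read_only(t)]
write_tools = [t for t in TOOLS if not looks_read_only(t)]

print(len(read_tools), len(write_tools))  # prints "9 15"
```

Any verb outside READ_VERBS is treated as a write, so an unfamiliar tool name falls into the group that gets reviewed. A name is only a hint, not a guarantee of behavior.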

Only use plugins from developers you trust. Anthropic does not control which tools developers make available and cannot verify that they will work as intended or that they won’t change.
