Clarity AI

Simulate fund classifications under the proposed SFDR 2.0

Assess, directly from Claude, how investment funds may be classified under the European Commission's proposed SFDR 2.0 (Sustainable Finance Disclosure Regulation) framework. Search funds by name, ISIN, or CUSIP and get simulated Article classifications based on Clarity AI's regulatory disclosure data and proprietary modelling of the November 2025 proposal. Ideal for ESG analysts, portfolio managers, and compliance teams preparing for the regulatory transition before final rules are published. This is a live tool that will evolve as we learn more from ongoing EU discussions and guidance.
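Because a fund can be looked up by name, ISIN, or CUSIP, it may help to confirm which kind of identifier you have before searching. The snippet here is a minimal sketch of such a pre-check, using the standard ISIN and CUSIP check-digit rules. The functions `is_valid_isin`, `is_valid_cusip`, and `classify_query` are hypothetical helpers written for illustration; they are not part of the plugin and do not describe how Clarity AI parses queries.

```python
import re


def is_valid_isin(code: str) -> bool:
    """Hypothetical helper: check ISIN format and its Luhn check digit."""
    # 2-letter prefix, 9 alphanumeric characters, 1 check digit.
    if not re.fullmatch(r"[A-Z]{2}[A-Z0-9]{9}[0-9]", code):
        return False
    # Expand letters to numbers (A=10 ... Z=35) to get a pure digit string.
    digits = "".join(str(int(ch, 36)) for ch in code)
    total = 0
    for i, ch in enumerate(reversed(digits)):
        d = int(ch)
        if i % 2 == 1:  # double every second digit, counting from the right
            d *= 2
        total += d // 10 + d % 10
    return total % 10 == 0


def is_valid_cusip(code: str) -> bool:
    """Hypothetical helper: check CUSIP format and its check digit."""
    # 8 identifier characters followed by 1 check digit.
    if not re.fullmatch(r"[A-Z0-9*@#]{8}[0-9]", code):
        return False
    special = {"*": 36, "@": 37, "#": 38}
    total = 0
    for i, ch in enumerate(code[:8]):
        v = special[ch] if ch in special else int(ch, 36)
        if i % 2 == 1:  # double the 2nd, 4th, 6th and 8th characters
            v *= 2
        total += v // 10 + v % 10
    return (10 - total % 10) % 10 == int(code[8])


def classify_query(query: str) -> str:
    """Hypothetical helper: label a query as 'isin', 'cusip' or 'name'."""
    code = query.strip().upper()
    if is_valid_isin(code):
        return "isin"
    if is_valid_cusip(code):
        return "cusip"
    return "name"  # assumption: anything else is treated as a fund name


# Apple's share identifiers are used only as well-known valid codes.
print(classify_query("US0378331005"))       # isin
print(classify_query("037833100"))          # cusip
print(classify_query("Example ESG Fund"))   # name (made-up fund name)
```

In this sketch a mistyped ISIN or CUSIP fails its check digit and falls through to "name", so an unexpected "name" result is a hint to re-check the code before searching.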

Tools

  • search_securities
  • sfdr20_check
  • sfdr20_check_by_query
  • interpret_sfdr20_result

Only use plugins from developers you trust. Anthropic does not control which tools developers make available and cannot verify that they will work as intended or that they won’t change.

Intuit QuickBooks

Categorize bank transactions, reconcile accounts, send invoices, and run reports with QuickBooks in Claude.

Intuit Accountant Suite (Beta)

Categorize, reconcile, close, and report on QuickBooks client books. Built for accounting and bookkeeping firms.

Bigdata.com

Financial news, SEC filings, earnings call transcripts, fundamentals, sentiment, market data and stock research for AI, with every answer cited. The sources that move markets.

Intuit QuickBooks

Do your QuickBooks Online bookkeeping in Claude. New to QuickBooks? Create your company right in Claude and connect your bank to get started. Categorize and match transactions, reconcile accounts, and run reports like P&L, balance sheet, cash flow, A/R aging, and A/P aging. Create and send invoices, estimates, and payment links, and record bills, expenses, and payments, always with a preview and your confirmation first. Switch between companies in one conversation.

PitchBook Premium

PitchBook data, embedded in the way you work.

Pennylane

Ask Claude about your Pennylane data (read-only access): invoices, bank transactions, ledger, financial statements, and VAT.
