Clarity Insights Skills - Automations.app

A set of 17 advanced Agent Skills for Microsoft Clarity (MSFT) Insights, covering behavioral metric contracts, heatmap confidence, click and scroll diagnosis, conversion maps, content and user intent, performance and script errors, funnel evidence, cohort mix, export limits, and consent-aware conversion rate optimization (CRO) decisions.

What’s included

  • clarity-cohort-mix-decomposition: Explain changes in aggregate Clarity behavior rates by separating within-cohort rate changes from shifts in device, source, or page-template composition, using compatible numerators and denominators.
  • clarity-consent-coverage-discontinuity: Identify whether a change in aggregate Clarity behavior trends plausibly reflects a consent, masking, tracking, or retention discontinuity rather than a UX change; prescribe privacy-preserving measurement…
  • clarity-content-insight-depth: Interpret Clarity article and content reading metrics, headline abandonment, and browsing patterns from aggregate Content Insights to improve educational or editorial pages.
  • clarity-conversion-map-contract: Interpret Microsoft Clarity e-commerce conversion maps and clicked-area outcome associations using the exact displayed definitions, separate revenue denominators, and guardrails against causal claims.
  • clarity-data-export-window-limit: Review an authorized, sanitized Microsoft Clarity Data Export API result, or plan a secure, bounded aggregate export contract; diagnose UTC rolling windows, the three-dimension limit, quotas, the row cap, and mis…
  • clarity-element-area-disambiguation: Interpret element-based Clarity click maps versus area maps for tap-target hierarchy, non-link clicks, overlapping components, and competing CTAs.
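
The idea behind clarity-cohort-mix-decomposition can be sketched with a midpoint (Kitagawa-style) decomposition, which splits the change in an aggregate rate into a within-cohort part and a mix part. This is a minimal sketch of one common technique, and the listing does not say which method the skill uses. The function name, the (events, sessions) input shape, and the sample counts are all hypothetical.

```python
from fractions import Fraction


def decompose_rate_change(before, after):
    """Split an aggregate rate change into (within_cohort, mix) effects.

    Hypothetical input shape: {cohort: (events, sessions)} for each period.
    Both periods must use the same event and session definitions.
    """
    if before.keys() != after.keys():
        raise ValueError("both periods must contain the same cohorts")

    total_before = sum(sessions for _, sessions in before.values())
    total_after = sum(sessions for _, sessions in after.values())

    within = Fraction(0)
    mix = Fraction(0)
    for cohort, (events0, sessions0) in before.items():
        events1, sessions1 = after[cohort]
        rate0, rate1 = Fraction(events0, sessions0), Fraction(events1, sessions1)
        share0 = Fraction(sessions0, total_before)
        share1 = Fraction(sessions1, total_after)
        # Rate change, weighted by the cohort's average share of sessions.
        within += (rate1 - rate0) * (share0 + share1) / 2
        # Share change, weighted by the cohort's average rate.
        mix += (share1 - share0) * (rate0 + rate1) / 2
    return within, mix


# Hypothetical counts: each device keeps its rate while traffic shifts to mobile.
before = {"mobile": (60, 400), "desktop": (30, 600)}   # aggregate rate 9%
after = {"mobile": (105, 700), "desktop": (15, 300)}   # aggregate rate 12%
within, mix = decompose_rate_change(before, after)
print(f"within={float(within):+.3f} mix={float(mix):+.3f}")  # within=+0.000 mix=+0.030
```

With midpoint weights the two effects sum exactly to the aggregate change, so there is no leftover interaction term. In the sample, the 3-point rise comes entirely from composition: mobile stays at 15% and desktop stays at 5%.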
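
Some of the checks named for clarity-data-export-window-limit might look roughly like the sketch here. Only the three-dimension limit comes from the listing. The function, its parameters, and the sample quota and row cap values are hypothetical and should be confirmed against the Data Export API documentation. The sketch makes no API calls.

```python
MAX_DIMENSIONS = 3  # the three-dimension limit named in the skill description


def review_export(dimensions, rows_returned, row_cap, requests_used, daily_quota):
    """Hypothetical review: return a list of warnings."""
    warnings = []
    if len(dimensions) > MAX_DIMENSIONS:
        warnings.append("too many dimensions")
    if rows_returned >= row_cap:
        # Reaching the cap means rows may have been dropped from the result.
        warnings.append("possible truncation at row cap")
    if requests_used >= daily_quota:
        warnings.append("quota exhausted")
    return warnings


# Placeholder limits for illustration only, not real API values.
warnings = review_export(
    ["device", "source"],
    rows_returned=500, row_cap=500, requests_used=2, daily_quota=5,
)
print(warnings)
```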