Clarivate IPOne CompuMark Trademarks

Trusted Trademark Intelligence from Clarivate CompuMark

The Clarivate IPOne CompuMark Trademark MCP server helps teams search, review, and validate trademarks faster across global trademark registers. It combines broad jurisdiction coverage with flexible search by mark name, phonetic variation, applicant, class, goods and services, and filing details. Users can quickly gauge result volumes, retrieve record details, read goods text, and open full-text records, which makes the server a strong fit for brand clearance, watch support, and trademark research workflows.

Tools

  • ip-one___trademark-content
  • ip-one___trademark-count
  • ip-one___trademark-fulltext
  • ip-one___trademark-goods
  • ip-one___trademark-knockout-search
  • ip-one___trademark-search-field-names
  • ip-one___trademark-search-field-operators
  • ip-one___trademark-search-register-office-codes
  • ip-one___trademark-search

Only use plugins from developers you trust. Anthropic does not control which tools developers make available and cannot verify that they will work as intended or that they won’t change.
