Claude Academy

Search, read, and work through Claude Academy courses and tutorials

Claude Academy (academy.claude.com) is Anthropic’s free learning site for Claude. Its courses, lessons, tutorials, and use cases cover Claude, Claude Cowork, Claude Code, the Claude Developer Platform, and more.

Ask Claude to find a course on a topic, list what’s available for a product, or walk you through a tutorial. In apps that support cards, the item Claude finds appears as an interactive card you can read in place, images included. Picking a lesson on a course’s card usually opens the lesson in that same card. Most exercises also run in the card if you use a recent version of the Claude desktop app, or a recent version of Chrome on a computer. Videos, quizzes, quick checks, and members-only lessons open outside the card. Apps without card support get the item’s text and a link instead.
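These display rules can be read as a short decision function. This is a rough sketch, not the connector’s actual logic: the function, the Display values, and the kind strings are hypothetical names. It treats “usually” and “most” as “always”, and it assumes an exercise that can’t run in the card opens outside it.

```python
from enum import Enum


class Display(Enum):
    """Hypothetical labels for where an item ends up."""
    IN_CARD = "in card"
    OUTSIDE_CARD = "outside card"
    TEXT_AND_LINK = "text and link"


# Hypothetical kind names for the items that always open outside the card.
OPENS_OUTSIDE = {"video", "quiz", "quick_check", "members_only_lesson"}


def where_it_opens(kind: str, supports_cards: bool,
                   recent_desktop_or_chrome: bool = False) -> Display:
    """Return where an item of the given kind would likely appear."""
    # Apps without card support get only the text and a link.
    if not supports_cards:
        return Display.TEXT_AND_LINK
    if kind in OPENS_OUTSIDE:
        return Display.OUTSIDE_CARD
    # Assumption: exercises open outside the card on other clients.
    if kind == "exercise" and not recent_desktop_or_chrome:
        return Display.OUTSIDE_CARD
    return Display.IN_CARD


print(where_it_opens("lesson", supports_cards=True).value)   # in card
print(where_it_opens("quiz", supports_cards=True).value)     # outside card
print(where_it_opens("lesson", supports_cards=False).value)  # text and link
```

Card support is checked first because the other rules only matter once there is a card to open things in.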

Claude uses four read-only tools:

  • search_academy searches courses, lessons, tutorials, and use cases, with filters for kind and product.
  • show_content shows one item, as a card where the app supports it.
  • get_content returns one item’s text, or a course’s summary, objectives, and lesson list. Quizzes and members-only lessons don’t return their full text.
  • list_content lists what’s published, with individual lessons only on request.

Content is in English.

No account or sign-in is needed, and the connector doesn’t know who you are or see your conversation. It receives only the search words, filters, or page path that Claude sends, and the card requests the pages, images, and exercise code it needs. Server logs never record your search text or your identity. When search ranks results by meaning, one of Anthropic’s service providers also processes the search words. What you type in an exercise isn’t saved, and the card doesn’t send it to the connector or to Claude. Learn more at academy.claude.com/help/mcp.
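One way to picture this data flow is as two filters: one on what reaches the connector, and one on what reaches the logs. The sketch below only illustrates the policy and is not Anthropic’s implementation. Every field and function name is hypothetical, and its log entry shows only the filter values, one of the things that Academy’s help page says server logs record.

```python
# Hypothetical field names for the data the connector receives.
SENT_TO_CONNECTOR = ("search_words", "filters", "page_path")


def connector_request(session: dict) -> dict:
    """Keep only allowlisted fields; all other fields are left out."""
    return {k: session[k] for k in SENT_TO_CONNECTOR if k in session}


def log_entry(request: dict) -> dict:
    """Drop the search text. Show the filter values, which server logs record."""
    return {k: v for k, v in request.items() if k == "filters"}


# Made-up session data, for illustration only.
session = {
    "user_identity": "example-user",
    "conversation": ["Find me a tutorial"],
    "exercise_input": "my answer",
    "search_words": "prompting basics",
    "filters": {"kind": "course"},
}

request = connector_request(session)
print(sorted(request))             # ['filters', 'search_words']
print(sorted(log_entry(request)))  # ['filters']
```

The first filter is an allowlist, so identity, conversation, and exercise input are excluded without having to be named.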

Tools

  • search_academy
  • get_content
  • list_content
  • show_content