Claude Code Setup

Analyze codebases and recommend tailored Claude Code automations such as hooks, skills, MCP servers, and subagents.

  • Installs: 195,067

Claude Code Setup analyzes your codebase and recommends Claude Code automations that fit your development workflow. It examines your project's structure, dependencies, and code patterns, then suggests the most valuable integrations in five categories: MCP servers, skills, hooks, subagents, and slash commands.

The plugin is read-only: it makes recommendations without modifying your files. It detects your project type from package.json, language files, and directory structure, then tailors its suggestions to your tech stack. For example, it recommends Playwright MCP when it finds a React project and a security-reviewer subagent when it finds authentication code.
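
To make the detection idea concrete, here is a minimal sketch of read-only, rule-based detection covering the two examples above. It is not the plugin's actual logic: the function name recommend, the AUTH_HINTS keywords, the skipped directories, and the sample project are all hypothetical.

```python
import json
import tempfile
from pathlib import Path

# Assumption: hypothetical filename keywords that suggest authentication code.
AUTH_HINTS = ("auth", "login", "session")
# Assumption: directories whose contents should not count as project code.
SKIP_DIRS = {"node_modules", ".git"}


def recommend(root):
    """Return (category, suggestion) pairs. Only reads files under root."""
    root = Path(root)
    found = []

    # Signal 1: dependencies declared in package.json.
    manifest = root / "package.json"
    if manifest.is_file():
        pkg = json.loads(manifest.read_text(encoding="utf-8"))
        deps = {**pkg.get("dependencies", {}), **pkg.get("devDependencies", {})}
        if "react" in deps:
            found.append(("MCP servers", "Playwright MCP"))

    # Signal 2: file and directory names; stop at the first match.
    for path in root.rglob("*"):
        if SKIP_DIRS.intersection(path.relative_to(root).parts):
            continue
        if any(hint in path.name.lower() for hint in AUTH_HINTS):
            found.append(("subagents", "security-reviewer"))
            break

    return found


# Build a throwaway sample project (hypothetical) and inspect it.
with tempfile.TemporaryDirectory() as tmp:
    project = Path(tmp)
    (project / "package.json").write_text(
        json.dumps({"dependencies": {"react": "*"}}), encoding="utf-8"
    )
    (project / "src").mkdir()
    (project / "src" / "login.ts").write_text("", encoding="utf-8")
    result = recommend(project)

print(result)
```

Matching on names alone is crude (a file called AUTHORS would also match), so a real analyzer would likely look at file contents as well.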

How to use: Invoke the automation recommender with a prompt such as "recommend automations for this project", "help me set up Claude Code", or "what hooks should I use?" The plugin analyzes your codebase and surfaces the 1-2 highest-value recommendations per category. Ask about a specific type (e.g., "what MCP servers should I use?") to get an expanded list of 3-5 options.
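
The difference between a general request and a category-specific one can be sketched as a top-N selection. This is only an illustration, assuming each candidate carries a numeric value score; the function shortlist, the scores, and the placeholder names (server-a, server-b, format-hook) are hypothetical, and the plugin may rank its suggestions quite differently.

```python
from collections import defaultdict


def shortlist(candidates, category=None):
    """Group (category, name, score) tuples and keep the best of each group."""
    # General request: at most 2 per category. Specific request: at most 5.
    limit = 2 if category is None else 5

    grouped = defaultdict(list)
    for cat, name, score in candidates:
        if category is None or cat == category:
            grouped[cat].append((score, name))

    # Sort each group by descending score, then truncate it to the limit.
    return {
        cat: [name for _, name in sorted(items, key=lambda i: -i[0])[:limit]]
        for cat, items in grouped.items()
    }


# Assumption: made-up scores and placeholder names, for illustration only.
candidates = [
    ("MCP servers", "server-a", 0.4),
    ("MCP servers", "Playwright MCP", 0.9),
    ("MCP servers", "server-b", 0.6),
    ("hooks", "format-hook", 0.7),
]

print(shortlist(candidates))
print(shortlist(candidates, category="MCP servers"))
```

The first call returns a short list for every category, while the second drops the other categories and returns a longer list for the one you asked about.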

Other plugins

Frontend Design

Frontend design skill for UI/UX implementation

Superpowers

Core skills library for Claude Code: TDD, debugging, collaboration patterns, and proven techniques

Code Review

Automated code review for pull requests using multiple specialized agents with confidence-based scoring
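
In Code Review's confidence-based scoring, each issue is independently scored on a 0-100 scale, and only high-confidence issues (default threshold: 80) are posted as comments. The sketch below uses that scale and cutoff; the function filter_findings and the sample findings are hypothetical rather than taken from the plugin.

```python
# Default cutoff on the 0-100 confidence scale.
THRESHOLD = 80


def filter_findings(findings, threshold=THRESHOLD):
    """Drop low-confidence issues from a list of (issue, confidence) pairs."""
    kept = [(issue, c) for issue, c in findings if c >= threshold]
    # Most confident findings first.
    return sorted(kept, key=lambda pair: -pair[1])


# Hypothetical findings, one score per issue.
findings = [
    ("naming nit", 40),
    ("unchecked null", 85),
    ("SQL injection", 95),
]

print(filter_findings(findings))
```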

Context7

Upstash Context7 MCP server for up-to-date documentation lookup. Connects to Context7's hosted remote MCP server (https://mcp.context7.com/mcp) to pull version-specific documentation and code examples directly from source repositories into your LLM context. No local Node.js or npx is required. Authenticate with Context7 when prompted.
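
A remote server needs only a URL, not a local launch command. As a rough sketch, the snippet below prints what such an entry might look like, assuming the mcpServers layout of a project-level .mcp.json file. The entry name context7 and the "http" transport type are assumptions; only the URL comes from the description above.

```python
import json

# Assumption: .mcp.json layout, entry name, and "http" transport type.
config = {
    "mcpServers": {
        "context7": {
            "type": "http",
            # Hosted endpoint, so there is no "command" to run locally.
            "url": "https://mcp.context7.com/mcp",
        }
    }
}

print(json.dumps(config, indent=2))
```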

Code Simplifier

Agent that simplifies and refines code for clarity, consistency, and maintainability while preserving functionality

Playwright

Browser automation and end-to-end testing MCP server by Microsoft. Lets Claude interact with web pages, take screenshots, fill forms, click elements, and run automated browser tests.
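
For a locally launched MCP server, the configuration typically names a command to run. This sketch adds such an entry to a configuration object without overwriting an existing one. The mcpServers layout, the npx command, the @playwright/mcp package name, and the helper with_server are assumptions, so check them against the plugin source.

```python
import json


def with_server(config, name, entry):
    """Return a copy of config that includes the entry (hypothetical helper)."""
    servers = dict(config.get("mcpServers", {}))
    # setdefault leaves an existing entry with the same name untouched.
    servers.setdefault(name, entry)
    return {**config, "mcpServers": servers}


# Assumption: the server is started locally through npx with this package name.
playwright = {"command": "npx", "args": ["@playwright/mcp@latest"]}

updated = with_server({}, "playwright", playwright)
print(json.dumps(updated, indent=2))
```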