Claude for Financial Advisors

Ready-to-run workflows for financial advisors in Claude Cowork, drawing live data from the tools their firm already uses through third-party connectors. The plugin holds no client data, and the advisor approves any write back to an external system. Claude gathers, organizes, summarizes, compares and presents information, while the advisor exercises judgment, makes the recommendation and gives the advice. For financial professional use only; not investment, legal, or tax advice.
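
The approval rule can be pictured as a gate between a drafted change and the external system. This is a minimal sketch, not the plugin's implementation: `ProposedWrite`, `apply_if_approved`, the two callbacks and the sample values are all hypothetical.

```python
from dataclasses import dataclass
from typing import Callable


@dataclass(frozen=True)
class ProposedWrite:
    """Hypothetical record of a change that has been drafted but not sent."""
    system: str
    record_id: str
    changes: dict


def apply_if_approved(
    proposal: ProposedWrite,
    approve: Callable[[ProposedWrite], bool],
    write: Callable[[ProposedWrite], None],
) -> bool:
    """Send the proposal only if the advisor approves it; report whether it was sent."""
    if not approve(proposal):
        return False  # Declined: the external system is never touched.
    write(proposal)
    return True


# Assumption: a plain list stands in for the connected system.
sent = []
note = ProposedWrite("crm", "household-1", {"next_action": "Schedule review"})

apply_if_approved(note, approve=lambda p: False, write=sent.append)
print(len(sent))  # 0

apply_if_approved(note, approve=lambda p: True, write=sent.append)
print(len(sent))  # 1
```

Keeping the draft separate from the write means the advisor can inspect exactly what would change before anything leaves the session.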

What’s included

  • alts-brief: Prepare a meeting-ready alternative-investments brief for a client, household, IRA, trust, or named account before a review. Pulls the alts book from the alts platforms iCapital, Addepar and CAIS (po…
  • compliance: Write or review any client-facing message or material (emails, letters, newsletters, social posts, website copy, presentations, reports, proposals) against the SEC rules that govern investment advisers: t…
  • estate-and-tax-brief: Prepare a meeting-ready estate and tax brief for a household. Opens with what was discussed and actioned since the last meeting, as recorded in the CRM (Wealthbox/Redtail/Salesforce), pulls the estate plan from t…
  • onboarding: Welcome and set up a new Claude for Financial Advisors user. Gets to know the advisor's firm, learns their day-to-day pain points and tech stack, walks them through connecting their tools, explains th…
  • portfolio-rebalance-review: Run a portfolio review for a client or household, with performance pulled from the connected portfolio platform (Orion Connect, Addepar or Envestnet/Tamarac), holdings and tax lots from the custodian (Sch…
  • post-meeting: Turn a client meeting into next-best-action follow-up for a financial advisor, with no drafting required. Given a meeting from the meeting-intelligence tool or the CRM (for example Zocks or Wealthbox), or…
  • pre-meeting: Prepare a complete prep document for a financial advisor's client review meeting, for whatever timeframe the review covers (quarterly, annual, ad hoc). Given a household name or email and a timeframe, p…
  • prospect-intake: Start a new prospect's intake, with or without their files in hand. A request that names a new prospect and attaches no documents is a normal starting point, because Step 1 searches the connected tools…

  • compliance-lookup: Check one thing against one connected system on behalf of the compliance skill, such as who a testimonial's author is to the firm (client status, relationships, conflicts), or whether a specific factual clai…
  • compliance-scan: Scan one piece of client-facing content against the Marketing Rule's seven general prohibitions and the specific content rules (performance, testimonials, third-party ratings, promissory language, fid…
  • holdings-sanity: Run the seven data-sanity checks over one household's holdings and performance data before any drift or tax figure is computed from it: temporal, magnitude, aggregation, reconciliation, completeness,…
  • research-read: Search one connected research platform, an asset manager's published research (for example Capital Group), for the topics a skill hands it, and return each topic's findings as finished entries with th…
  • source-extract: Pull one system's data for one already-identified household and return it as a filled field schema. Dispatched once per source by a skill that needs several systems read at once: email, CRM, portfoli…
  • statement-extract: Read one account statement, export, or screenshot and return its accounts and holdings as a normalized record, with every unreadable field marked rather than guessed and every computed figure marked a…
  • titling-compare: Compare what a household's estate plan intends against how its accounts are actually titled and which beneficiaries they name, row by row, and return a comparison table plus categorized mismatches. Reports unmatched…
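
The row-by-row comparison described for titling-compare can be sketched as follows, borrowing the statement-extract rule that an unreadable field is marked rather than guessed. This is an illustration under stated assumptions, not the plugin's code: the `Row` fields, the category names, exact-string matching, the handling of accounts that appear on only one side and the sample data are all hypothetical.

```python
from dataclasses import dataclass
from typing import Optional


@dataclass(frozen=True)
class Row:
    """Hypothetical row; None marks a field that could not be read."""
    account: str
    title: Optional[str]
    beneficiary: Optional[str]


def compare_titling(intended, actual):
    """Return (comparison table, {category: [accounts]})."""
    plan = {row.account: row for row in intended}
    held = {row.account: row for row in actual}
    table, categories = [], {}

    for account in sorted(plan.keys() | held.keys()):
        want, have = plan.get(account), held.get(account)
        if want is None:
            issues = ["not_in_plan"]       # Account exists, plan never mentions it.
        elif have is None:
            issues = ["not_in_accounts"]   # Plan mentions it, no account was found.
        else:
            issues = []
            for field in ("title", "beneficiary"):
                expected, found = getattr(want, field), getattr(have, field)
                if expected is None or found is None:
                    # Flag the gap instead of counting it as a match or mismatch.
                    issues.append(f"{field}_unreadable")
                elif expected != found:    # Assumption: exact-string comparison.
                    issues.append(f"{field}_mismatch")

        table.append((account, want, have, issues))
        for issue in issues:
            categories.setdefault(issue, []).append(account)

    return table, categories


# Hypothetical sample data.
intended = [
    Row("annuity", "Client A", "Spouse"),
    Row("brokerage", "Family Trust", "Family Trust"),
    Row("ira", "Client A", "Spouse"),
]
actual = [
    Row("brokerage", "Client A", "Family Trust"),
    Row("ira", "Client A", None),
    Row("savings", "Client A", "Spouse"),
]

table, categories = compare_titling(intended, actual)
for category, accounts in categories.items():
    print(category, accounts)
# not_in_accounts ['annuity']
# title_mismatch ['brokerage']
# beneficiary_unreadable ['ira']
# not_in_plan ['savings']
```

Giving unreadable fields their own category keeps a missing value from being reported as a titling error, and leaves the judgment on each row to the advisor.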