Claude for Manufacturing

The manufacturing plugin. Skills for the work a plant actually runs on: joining exports and systems into one dataset, quoting make-to-order jobs from drawings, writing nonconformances and 8Ds, diagnosing breakdowns, and reporting the morning numbers. It works with Microsoft 365, Oracle NetSuite, Infor M3 and Autodesk Fusion once they are connected, reaches other systems through custom-connector, and runs on scheduled file exports when a system has no connector at all. Install and then ask Claude to…

What’s included

  • Fusion: Sends data to another service

  • breakdown-diagnosis: When a machine goes down, reads the sensor window before the failure, the asset's maintenance history including the free-text close-out notes technicians actually wrote, photos of what they can see, a…
  • breakdown-to-next-report: Runs the chain from a machine going down to the diagnosis landing in tomorrow's production report: reads the sensor window, the maintenance history and its free-text close-out notes, technician photog…
  • custom-connector: Gets the plugin talking to a manufacturing system that has no vendor MCP, working down a seven-tier access ladder in order: vendor MCP, community MCP, a scoped API wrapper, a read-only database view,…
  • customer-inquiry-intake: Reads a customer RFQ in whatever shape it arrived: a PDF drawing package, a 40-line spreadsheet, a portal export, a phone photo of a marked-up print, or a forwarded thread where the real requirement…
  • daily-production-report: Produces the morning production report: output against plan by line, cell and product; OEE with availability, performance and quality shown separately; the downtime log ranked both by minutes and by f…
  • data-consolidate: Joins the plant's scheduled exports and connector data into one working dataset: ERP items (NetSuite or Infor M3), sales orders, production work orders, purchase orders, inventory, routings and close…
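
The access ladder that custom-connector works down amounts to an ordered fallback: try the best tier first and stop at the first one that is available. Here is a minimal sketch of that idea, not the skill's actual code. It covers only the four tiers named in the description; the pick_tier function, the probe callables and their results are hypothetical.

```python
from typing import Callable, Optional

# The four tiers named in the description, best first.
# The remaining tiers of the seven are not listed, so they are left out here.
TIERS = [
    "vendor MCP",
    "community MCP",
    "scoped API wrapper",
    "read-only database view",
]


def pick_tier(probes: dict[str, Callable[[], bool]]) -> Optional[str]:
    """Hypothetical helper: return the first tier whose probe succeeds."""
    for tier in TIERS:
        probe = probes.get(tier)
        # A tier with no probe is treated as unavailable.
        if probe is not None and probe():
            return tier
    return None


# Hypothetical system: no MCP server, but both an API and a database view.
probes = {
    "vendor MCP": lambda: False,
    "community MCP": lambda: False,
    "scoped API wrapper": lambda: True,
    "read-only database view": lambda: True,
}

chosen = pick_tier(probes)
print(chosen)  # → scoped API wrapper
```

Because the loop returns on the first success, lower tiers are never probed once a higher one works.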
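
To show OEE with availability, performance and quality kept separate, as daily-production-report reports them, here is a minimal sketch using the common definition, OEE = availability × performance × quality, along with a downtime ranking by minutes. The oee function, the shift figures and the downtime causes are hypothetical.

```python
from collections import Counter


def oee(planned_min, downtime_min, ideal_cycle_min, total_count, good_count):
    """Hypothetical helper: common OEE definition, factors kept separate."""
    run_min = planned_min - downtime_min
    availability = run_min / planned_min                   # share of planned time running
    performance = ideal_cycle_min * total_count / run_min  # actual speed vs ideal speed
    quality = good_count / total_count                     # share of units that are good
    return {
        "availability": availability,
        "performance": performance,
        "quality": quality,
        "oee": availability * performance * quality,
    }


# Hypothetical downtime log for one shift: (cause, minutes).
downtime_log = [("changeover", 20), ("jam", 10), ("material wait", 15), ("jam", 15)]

# Sum minutes per cause, then rank from largest to smallest.
minutes_by_cause = Counter()
for cause, minutes in downtime_log:
    minutes_by_cause[cause] += minutes
ranked = minutes_by_cause.most_common()

# Hypothetical shift: 480 planned minutes, 0.5 min ideal cycle time.
report = oee(480, sum(minutes_by_cause.values()), 0.5, total_count=756, good_count=720)

for name, value in report.items():
    print(f"{name}: {value:.1%}")
print(ranked)
```

With these figures availability is 87.5%, performance 90% and quality about 95.2%, for an OEE of 75%. The combined number alone would not show that lost time, rather than speed or scrap, is the largest loss.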
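
The kind of join data-consolidate describes can be sketched on three of its sources: ERP items, production work orders and inventory. This is a minimal sketch assuming the exports are CSV files that share an item number; the column names, the sample rows and the normalization rule are hypothetical and do not reflect real NetSuite or Infor M3 export layouts.

```python
import csv
import io

# Hypothetical exports, inlined as CSV text so the example is self-contained.
ITEMS = "item,description\nA-100,Bracket\nB-200,Shaft\n"
WORK_ORDERS = "wo,item,qty\nWO1,a-100 ,50\nWO2,B-200,20\nWO3,C-300,5\n"
INVENTORY = "item,on_hand\nA-100,12\n"


def read_rows(text):
    """Parse CSV text into a list of dicts keyed by the header row."""
    return list(csv.DictReader(io.StringIO(text)))


def key(item):
    """Assumed rule: trim whitespace and uppercase so item numbers match."""
    return item.strip().upper()


items = {key(row["item"]): row for row in read_rows(ITEMS)}
on_hand = {key(row["item"]): int(row["on_hand"]) for row in read_rows(INVENTORY)}

dataset, unmatched = [], []
for order in read_rows(WORK_ORDERS):
    item = key(order["item"])
    if item not in items:
        # Keep orders with an unknown item visible instead of dropping them.
        unmatched.append(order["wo"])
        continue
    dataset.append({
        "wo": order["wo"],
        "item": item,
        "description": items[item]["description"],
        "qty": int(order["qty"]),
        "on_hand": on_hand.get(item),  # None means no inventory row, not zero stock
    })

print(dataset)
print(unmatched)  # → ['WO3']
```

Collecting unmatched rows separately makes mismatched item numbers between systems easy to spot before the dataset feeds a report.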

Small Business

Pre-built small business workflows to help you run and grow your business. Supports a majority of the tools you already use. You approve every step that touches money or customers. Install and then ask Claude to help you get onboarded.

Supabase

Auto-connect

Manage databases, authentication, and storage

Vercel

Auto-connect

Analyze, debug, and manage projects and deployments

Notion

Auto-connect

Connect your Notion workspace to search, update, and power workflows across tools

Adobe

Design, combine, and edit with Adobe pro tools

Cloudflare

Build websites and applications, and manage your Cloudflare account
