Claude for Microsoft 365 Install

Provision direct cloud access (Vertex AI, Bedrock, Azure AI Foundry, or an LLM gateway) for the Claude Office add-in. The plugin generates the customized add-in manifest, walks you through Azure admin consent, and writes per-user config via Microsoft Graph extension attributes.
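
To make the per-user config step concrete, here is a minimal sketch of one way such a write could look. The plugin's write is a Microsoft Graph PATCH on the user with properties named extension_c2995f3111e74882b7a7ef9def0a0266_{name}, which is the app ID c2995f31-11e7-4882-b7a7-ef9def0a0266 without hyphens. The helper names, user, token, key, and value are hypothetical placeholders.

```python
import json
import urllib.parse
import urllib.request

GRAPH_ROOT = "https://graph.microsoft.com/v1.0"


def extension_property(app_id: str, name: str) -> str:
    """Hypothetical helper: full property name of a directory extension."""
    # The property name embeds the app ID without hyphens.
    return f"extension_{app_id.replace('-', '')}_{name}"


def build_config_request(
    user_id: str, app_id: str, config: dict, token: str
) -> urllib.request.Request:
    """Hypothetical helper: build (but do not send) a PATCH on one user."""
    body = {extension_property(app_id, key): value for key, value in config.items()}
    return urllib.request.Request(
        url=f"{GRAPH_ROOT}/users/{urllib.parse.quote(user_id, safe='@')}",
        data=json.dumps(body).encode("utf-8"),
        method="PATCH",
        headers={
            "Authorization": f"Bearer {token}",
            "Content-Type": "application/json",
        },
    )


# The user, key, value, and token below are hypothetical placeholders.
request = build_config_request(
    user_id="alice@example.com",
    app_id="c2995f31-11e7-4882-b7a7-ef9def0a0266",
    config={"<key>": "<value>"},
    token="PLACEHOLDER_TOKEN",
)
print(request.get_method(), request.full_url)
```

Building the request separately from sending it lets you inspect the payload first. Passing it to urllib.request.urlopen with a real token that has permission to update users would perform the write.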

What’s included

  • /access-policies: Build the access_policies value, the granular, IAM-shaped way to allow or deny add-in features
  • /bootstrap: Build the bootstrap endpoint (per-user MCP servers, skills, dynamic config)
  • /consent: Azure admin consent URLs (one-time tenant approval for Entra SSO and Outlook Graph access)
  • /debug: Diagnose deployment issues (stale config, connect failures, missing add-in)
  • /entra-app
  • /export-data: Export a copy of a user's add-in chat history, skills, MCP registrations, and settings before a machine is rebuilt
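
As an illustration of the kind of URL /consent deals with, this minimal sketch assembles the Outlook admin consent link, using the Microsoft identity platform v2.0 adminconsent endpoint and the Graph scopes Mail.ReadWrite, Calendars.Read, People.Read, User.Read, and offline_access. The helper name is a hypothetical placeholder.

```python
import urllib.parse

LOGIN_ROOT = "https://login.microsoftonline.com"
GRAPH_SCOPES = " ".join(
    [
        "https://graph.microsoft.com/Mail.ReadWrite",
        "https://graph.microsoft.com/Calendars.Read",
        "https://graph.microsoft.com/People.Read",
        "https://graph.microsoft.com/User.Read",
        "offline_access",
    ]
)


def admin_consent_url(tenant: str, client_id: str, redirect_uri: str) -> str:
    """Hypothetical helper: URL an admin opens to approve the app tenant-wide."""
    query = urllib.parse.urlencode(
        {
            "client_id": client_id,
            "scope": GRAPH_SCOPES,
            "redirect_uri": redirect_uri,  # must be registered on the app
        },
        quote_via=urllib.parse.quote,
        safe=":/",
    )
    return f"{LOGIN_ROOT}/{urllib.parse.quote(tenant)}/v2.0/adminconsent?{query}"


url = admin_consent_url(
    tenant="organizations",
    client_id="c2995f31-11e7-4882-b7a7-ef9def0a0266",
    redirect_uri="https://pivot.claude.ai/auth/callback",
)
print(url)
```

A tenant administrator opens the link once and approves the requested permissions for the whole organization, so individual users are not prompted for those permissions.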

Supabase

Auto-connect

Manage databases, authentication, and storage

Vercel

Auto-connect

Analyze, debug, and manage projects and deployments

Cloudflare

Build websites and applications, and manage your Cloudflare account

Small Business

Pre-built workflows to help you run and grow your small business. Supports most of the tools you already use. You approve every step that touches money or customers. Install it, then ask Claude to help you get onboarded.

Netlify

Create, deploy, manage, and secure websites on Netlify.

Datadog

Auto-connect

Debug and resolve issues using Datadog telemetry
