Claude Md Composer

Audit, compose, and refactor CLAUDE.md files using the 'recipe book, not filing cabinet' pattern, which keeps memory files scannable, token-lean, and organized across the four-level hierarchy (enterprise → project → user → local).
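
A minimal sketch of what such an audit could check, not the plugin's actual implementation: it walks the four levels in order, estimates each file's token count, and flags lines that repeat a rule already stated at an earlier level. The function names, the budget value, and the sample contents are all assumptions made for illustration.

```python
# The four levels named above, in the order they are listed.
LEVELS = ("enterprise", "project", "user", "local")

# Roughly 2.5 characters per token on the current tokenizer; an estimate, not a real tokenizer.
CHARS_PER_TOKEN = 2.5
# Assumption: hypothetical per-file budget, not the plugin's real limit.
TOKEN_BUDGET = 500


def estimate_tokens(text):
    """Approximate the token count, rounding up."""
    return int(-(-len(text) // CHARS_PER_TOKEN))


def audit(files, budget=TOKEN_BUDGET):
    """Hypothetical helper: `files` maps a level name to its CLAUDE.md text."""
    first_seen = {}  # rule text -> first level that stated it
    report = []
    for level in LEVELS:
        text = files.get(level)
        if text is None:
            continue  # no memory file at this level
        duplicates = []
        for line in text.splitlines():
            rule = line.strip()
            if not rule:
                continue
            # Record the first level for a new rule; otherwise get the old one.
            origin = first_seen.setdefault(rule, level)
            if origin != level:
                duplicates.append((rule, origin))
        tokens = estimate_tokens(text)
        report.append({
            "level": level,
            "tokens": tokens,
            "over_budget": tokens > budget,
            "duplicates": duplicates,
        })
    return report


# Hypothetical sample contents; the local file repeats a project rule.
sample = {
    "project": "- Run tests before committing.\n- Use tabs.\n",
    "local": "- Use tabs.\n",
}
for entry in audit(sample):
    print(entry)
```

Exact-match duplicates are the simplest lines to cut; catching reworded repeats would need a fuzzier comparison than this sketch attempts.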

What’s included

claude-md-composerAudit, compose, and refactor CLAUDE.md files so they stay under the token budget. Use when the user says "audit my CLAUDE.md", "my CLAUDE.md is too long", "compose a CLAUDE.md", "refactor CLAUDE.md",…Skill

Notion

Auto-connect

Connect your Notion workspace to search, update, and power workflows across tools.

Granola

Auto-connect

The AI notepad for meetings, now in Claude. Ask about your notes, transcripts and meeting context.

Zoom for Claude

Auto-connect

Search, recap, and act on your Zoom meetings.

Wispr Flow

Auto-connect

Your meetings, notes, and tasks from Wispr Flow, now native context for Claude.

Fathom – Your Meeting Intelligence Layer

Your meeting notes, transcripts, and context, now part of every Claude conversation.

Plaud

Search and extract insights from your Plaud recordings.
