CLAUDE.md Management

Tools to maintain and improve CLAUDE.md files: audit their quality, capture session learnings, and keep project memory current.

  • Installs: 287,247

Keep your project memory accurate and useful. This plugin provides a skill that audits CLAUDE.md quality and a command that captures session learnings, so Claude has the context it needs to work efficiently in your codebase.

The claude-md-improver skill scans your repository for all CLAUDE.md files, evaluates them against quality criteria (commands, architecture, gotchas, conciseness), and generates a detailed quality report with scores and grades. It then proposes targeted additions based on gaps it discovers.
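The scan, score, and report loop can be pictured with a minimal sketch. It is not the skill's implementation: the heading keywords and the function names audit_text and audit_repo are hypothetical, and simple keyword matching and caller-supplied pass/fail results stand in for whatever evaluation the skill actually performs. The six criteria, their point values, and the letter scale follow the skill's SKILL.md; in this sketch each criterion earns all of its points or none.

```python
from pathlib import Path

# Assumption: hypothetical keywords; a criterion counts as covered when any
# line starting with "#" mentions one of its words.
KEYWORDS = {
    "commands": ("command", "build", "test"),
    "architecture": ("architecture", "structure"),
    "gotchas": ("gotcha", "caveat"),
}
POINTS = {  # Maximum points per criterion, 100 in total.
    "commands": 20,
    "architecture": 20,
    "gotchas": 15,
    "conciseness": 15,
    "currency": 15,
    "actionability": 15,
}
# Lowest score for each grade.
GRADES = ((90, "A"), (70, "B"), (50, "C"), (30, "D"), (0, "F"))


def audit_text(text: str, judged: dict) -> dict:
    """Hypothetical helper: score one file and list its unmet criteria."""
    lines = text.splitlines()
    headings = [line.lower() for line in lines if line.startswith("#")]
    checks = {
        name: any(word in heading for heading in headings for word in words)
        for name, words in KEYWORDS.items()
    }
    checks.update(judged)  # conciseness, currency, actionability
    score = sum(POINTS[name] for name, ok in checks.items() if ok)
    return {
        "score": score,
        "grade": next(grade for floor, grade in GRADES if score >= floor),
        "gaps": [name for name, ok in checks.items() if not ok],
    }


def audit_repo(root: str, judge) -> dict:
    """Hypothetical helper: audit every CLAUDE.md found under root."""
    return {
        path: audit_text(path.read_text(encoding="utf-8"), judge(path))
        for path in sorted(Path(root).rglob("CLAUDE.md"))
    }


sample = "# Commands\nmake test\n# Architecture\nsrc/ holds the app\n"
judged = {"conciseness": True, "currency": True, "actionability": True}
report = audit_text(sample, judged)
print(report)  # {'score': 85, 'grade': 'B', 'gaps': ['gotchas']}
```

Returning the gaps alongside the score is what makes targeted proposals possible: each unmet criterion identifies something to address in the file.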

The /revise-claude-md command helps you capture what you learned at the end of a session (bash commands discovered, code patterns followed, environment quirks encountered) and suggests updates to the appropriate CLAUDE.md or .claude.local.md file.
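One plausible way to pick the appropriate file is sketched here, assuming that notes useful to the whole team belong in CLAUDE.md and notes specific to one person or machine belong in .claude.local.md. That routing rule, the Learning type, the plan_updates function, the bullet format, and the sample notes are hypothetical; the command's own logic may differ.

```python
from collections import defaultdict
from dataclasses import dataclass


@dataclass(frozen=True)
class Learning:
    """Hypothetical record of one thing learned during a session."""
    category: str           # e.g. "command", "pattern", "quirk"
    note: str
    personal: bool = False  # True for user- or machine-specific notes


def plan_updates(learnings: list, existing: dict) -> dict:
    """Hypothetical helper: map each target file to the lines to suggest."""
    plan = defaultdict(list)
    for item in learnings:
        # Assumption: personal notes go to the local file, the rest are shared.
        target = ".claude.local.md" if item.personal else "CLAUDE.md"
        line = f"- [{item.category}] {item.note}"
        # Skip notes already in the file or already planned for it.
        if item.note in existing.get(target, "") or line in plan[target]:
            continue
        plan[target].append(line)
    return dict(plan)


# Hypothetical session notes and current file contents.
session = [
    Learning("command", "make test"),
    Learning("pattern", "handlers return early on error"),
    Learning("quirk", "port 5432 is taken on my laptop", personal=True),
]
current = {"CLAUDE.md": "# Commands\nmake test\n"}
updates = plan_updates(session, current)
for target, lines in updates.items():
    print(target, lines)
```

Here "make test" is dropped because CLAUDE.md already mentions it, which keeps repeated sessions from piling up duplicate notes.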

How to use:

  • Say "audit my CLAUDE.md files" or "check if my CLAUDE.md is up to date" to trigger the claude-md-improver audit skill.
  • Run /revise-claude-md after a productive session to capture new insights.

The plugin shows proposed changes as diffs and applies them only with your approval.
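The diff-then-approve pattern might look like this minimal sketch, which uses Python's standard difflib module to produce a unified diff. The names render_diff, propose, and ask, the choice of unified diff format, and the sample file contents are assumptions for illustration, not the plugin's API.

```python
import difflib
import tempfile
from pathlib import Path
from typing import Callable


def render_diff(name: str, old: str, new: str) -> str:
    """Hypothetical helper: unified diff, empty when nothing changed."""
    return "".join(difflib.unified_diff(
        old.splitlines(keepends=True),
        new.splitlines(keepends=True),
        fromfile=f"a/{name}",
        tofile=f"b/{name}",
    ))


def propose(path: Path, new_text: str, approve: Callable[[str], bool]) -> bool:
    """Hypothetical helper: write new_text only if the diff is approved."""
    old = path.read_text(encoding="utf-8") if path.exists() else ""
    diff = render_diff(path.name, old, new_text)
    if not diff or not approve(diff):
        return False  # No change to make, or the change was rejected.
    path.write_text(new_text, encoding="utf-8")
    return True


def ask(diff: str) -> bool:
    """Hypothetical interactive approver; anything but "y" means no."""
    print(diff, end="")
    return input("Apply? [y/N] ").strip().lower() == "y"


# Demo in a throwaway directory, with fixed answers in place of ask().
with tempfile.TemporaryDirectory() as tmp:
    target = Path(tmp) / "CLAUDE.md"
    target.write_text("# Commands\n", encoding="utf-8")
    proposal = "# Commands\nmake test\n"
    rejected = propose(target, proposal, lambda diff: False)
    after_reject = target.read_text(encoding="utf-8")
    accepted = propose(target, proposal, lambda diff: True)
    after_accept = target.read_text(encoding="utf-8")

print(rejected, accepted)  # False True
```

Passing ask as the approve argument makes the flow interactive. Because the only write happens after the approval check, a rejected proposal leaves the file untouched.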

Other plugins

Frontend Design

Frontend design skill for UI/UX implementation.

Superpowers

Core skills library for Claude Code: test-driven development (TDD), debugging, collaboration patterns, and proven techniques.

Code Review

Automated pull request review using multiple specialized agents with confidence-based scoring.

Context7

Upstash Context7 MCP server for up-to-date documentation lookup. Connects to Context7's hosted remote MCP server (https://mcp.context7.com/mcp) to pull version-specific documentation and code examples directly from source repositories into your LLM context. No local Node.js or npx is required. Authenticate with Context7 when prompted.

Code Simplifier

Agent that simplifies and refines code for clarity, consistency, and maintainability while preserving its functionality.

Playwright

Microsoft's MCP server for browser automation and end-to-end testing. Lets Claude interact with web pages, take screenshots, fill forms, click elements, and run automated browser test workflows.