Claude Motion to Mirage

Import a Claude Motion video into Mirage

Import a Claude Motion video into Mirage so you can continue editing it there.

Tools

  • import-claude-motion-from-url

Only use plugins from developers you trust. Anthropic does not control which tools developers make available and cannot verify that they will work as intended or that they won’t change.

Canva

Auto-connect

Search, create, autofill, and export Canva designs

Figma

Auto-connect

Generate diagrams and better code from Figma context

Frontend Design

Frontend design skill for UI/UX implementation

Adobe

Design, combine, and edit with Adobe pro tools

Design

Accelerate design workflows from exploration to pixel-perfect specs: critique, design system management, UX writing, accessibility audits, research synthesis, and dev handoff.

vidIQ

Research and create for YouTube, Instagram & TikTok
