Claude Opus 4.5 Migration
Anthropic verified
Migrate your code and prompts from Sonnet 4.x and Opus 4.1 to Opus 4.5.
Other plugins
Frontend Design
Anthropic verified
Frontend design skill for UI/UX implementation.
Superpowers
Anthropic verified
Core skills library for Claude Code, covering test-driven development (TDD), debugging, collaboration patterns, and proven techniques.
Code Review
Anthropic verified
Automated code review for pull requests using multiple specialized agents with confidence-based scoring.
Context7
Anthropic verified
Upstash Context7 MCP server for up-to-date documentation lookup. Connects to Context7's hosted remote MCP server (https://mcp.context7.com/mcp) to pull version-specific documentation and code examples directly from source repositories into your LLM context. No local Node.js or npx is required. Authenticate with Context7 when prompted.
Code Simplifier
Anthropic verified
Agent that simplifies and refines code for clarity, consistency, and maintainability while preserving functionality.
Playwright
Anthropic verified
Browser automation and end-to-end testing MCP server by Microsoft. Enables Claude to interact with web pages, take screenshots, fill forms, click elements, and perform automated browser testing workflows.
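
The Context7 entry describes a hosted server that needs no local Node.js or npx. As a rough illustration of what that means for a client, here is a minimal sketch that adds a URL-only server entry to an MCP client configuration. Only the URL comes from the listing. The "mcpServers", "type", and "url" keys, the "http" transport value, the "context7" server name, and the add_context7 helper are assumptions, not the plugin's actual configuration.

```python
import json

# Hosted endpoint, taken from the Context7 listing.
CONTEXT7_URL = "https://mcp.context7.com/mcp"


def add_context7(config):
    """Hypothetical helper: return a copy of config with a Context7 entry."""
    # Assumption: servers are stored under an "mcpServers" key.
    # Copy the mapping so the caller's config is left unmodified.
    servers = dict(config.get("mcpServers", {}))
    # Assumption: a remote server is declared by a transport type and a URL,
    # with no local command to launch. The name "context7" is illustrative.
    servers["context7"] = {"type": "http", "url": CONTEXT7_URL}
    return {**config, "mcpServers": servers}


if __name__ == "__main__":
    # Start from an empty config and print the result as JSON.
    print(json.dumps(add_context7({}), indent=2))
```

The sketch stores no credentials, because the listing says to authenticate with Context7 when prompted.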