Claude Security

Vulnerability scanning and patch generation with research agents and adversarial validation

This plugin packages the vulnerability detection and patching capabilities behind Claude Security for Claude Code. Scans run inside your session, on your machine, against any repository you can clone.

Scan Codebase maps your repository's architecture, threat-models every component, fans research agents out across the code, and verifies what they find. Each finding comes back with a severity, a CWE (Common Weakness Enumeration) category, its potential impact, reproduction steps, and a suggested path to remediation.
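
To make the shape of a finding concrete, here is a minimal sketch of how those five pieces of information might be modeled and triaged. The class names, field names, severity scale, verified flag, and sample findings are all hypothetical; this is not the plugin's actual output format.

```python
from dataclasses import dataclass
from enum import IntEnum


class Severity(IntEnum):
    # Assumption: a four-level scale; the plugin's own levels may differ.
    LOW = 1
    MEDIUM = 2
    HIGH = 3
    CRITICAL = 4


@dataclass(frozen=True)
class Finding:
    # Hypothetical record holding the fields a finding is described as having.
    severity: Severity
    cwe: str
    impact: str
    reproduction_steps: tuple[str, ...]
    remediation: str
    verified: bool  # Assumption: True once the verification step confirms it.


def triage(findings: list[Finding]) -> list[Finding]:
    """Drop unverified findings and order the rest, most severe first."""
    confirmed = [f for f in findings if f.verified]
    return sorted(confirmed, key=lambda f: f.severity, reverse=True)


# Invented sample data, for illustration only.
sample = [
    Finding(Severity.MEDIUM, "CWE-79", "Script runs in a victim's browser",
            ("Submit a comment containing a script tag",),
            "Escape output when rendering", True),
    Finding(Severity.CRITICAL, "CWE-89", "Attacker reads database rows",
            ("Send a quote character in the search field",),
            "Use parameterized queries", True),
    Finding(Severity.HIGH, "CWE-22", "Files outside the web root are read",
            ("Request a path containing ../",),
            "Normalize and restrict paths", False),
]

for finding in triage(sample):
    print(finding.severity.name, finding.cwe)
# CRITICAL CWE-89
# MEDIUM CWE-79
```

Filtering on verification before sorting keeps an unconfirmed high-severity report from outranking a confirmed one.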

How it works: Install the plugin, run /claude-security, and choose an option.

  • Scan Codebase covers the whole repository, including code you didn't write.
  • Scan Changes applies the same analysis to a pull request, a single commit, or the changes on a branch. Research agents still read the whole repository for context, not just the diff. Run it in CI, or locally before you commit.
  • Suggest Patches turns confirmed findings into patches, with an adversarial panel reviewing each one. The output is a .patch file that Claude can apply and use to open a pull request.
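
As a rough illustration of what these options touch, the sketch below maps each Scan Changes target to a standard git command that lists the changed files, and applies a .patch file by hand. It assumes a git repository and a patch that git apply accepts. The function names, branch names, and patch filename are hypothetical, and the plugin may compute its scope differently.

```python
import subprocess


def branch_changes(base: str, head: str) -> list[str]:
    # Hypothetical helper for a branch or pull request. The three-dot form
    # diffs head against its merge base with base.
    return ["git", "diff", "--name-only", f"{base}...{head}"]


def commit_changes(commit: str) -> list[str]:
    # Hypothetical helper for one commit; --root also handles a first commit.
    return ["git", "diff-tree", "--root", "--no-commit-id",
            "--name-only", "-r", commit]


def uncommitted_changes() -> list[str]:
    # Hypothetical helper: staged and unstaged edits to tracked files.
    return ["git", "diff", "--name-only", "HEAD"]


def apply_patch(path: str, run=subprocess.run) -> None:
    """Dry-run the patch, then apply it to the working tree."""
    # check=True raises CalledProcessError if git exits with a nonzero status,
    # so a failed dry run stops before the real apply.
    run(["git", "apply", "--check", path], check=True)
    run(["git", "apply", path], check=True)


# Assumed branch names, for illustration only.
print(" ".join(branch_changes("main", "feature")))
# git diff --name-only main...feature
```

Inside a repository, apply_patch("fix.patch") would leave the changes uncommitted for review. The changed-file list only marks where to focus; the research agents still read the rest of the repository.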

In beta. Scans use the Claude access you already have.

Other plugins

Frontend Design

Craft production-grade frontends with distinctive design. Generates polished code that avoids generic AI aesthetics.

Superpowers

Teaches Claude brainstorming, subagent development with code review, debugging, test-driven development (TDD), and skill authoring.

Code Review

AI code review for pull requests, with specialized agents and confidence-based filtering.

Context7

Upstash Context7 MCP server for live docs lookup. Pull version-specific docs and code examples from source repos into LLM context.

Code Simplifier

Code clarity agent: simplifies and refines recently modified code while preserving functionality and consistency.

Browser automation and end-to-end testing MCP server by Microsoft. Enables Claude to interact with web pages, take screenshots, fill forms, and automate testing workflows.