Clawifi
Anthropic verified
Agent-native internet gateway: search, fetch, scrape, crawl, map, and extract web content through the hosted Clawifi API.
- Made by ReARC Labs Inc.
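
The listing names six operations without defining them. The sketch below shows one common reading of those terms, run against a small in-memory site. It is not the Clawifi API: the function names, their return values, the `SITE` pages, and the example.com URLs are all hypothetical, and the hosted service may define these operations differently.

```python
from collections import deque
from html.parser import HTMLParser
from urllib.parse import urljoin

# Assumption: hypothetical pages standing in for the live web.
SITE = {
    "https://example.com/": '<h1>Home</h1><a href="/docs">Docs</a>',
    "https://example.com/docs": '<h1>Docs</h1><p>Install guide</p><a href="/">Home</a>',
}


class PageParser(HTMLParser):
    """Collects text, link targets, and h1 headings from one page."""

    def __init__(self):
        super().__init__()
        self.text, self.links, self.headings = [], [], []
        self._in_h1 = False

    def handle_starttag(self, tag, attrs):
        if tag == "h1":
            self._in_h1 = True
        href = dict(attrs).get("href")
        if tag == "a" and href:
            self.links.append(href)

    def handle_endtag(self, tag):
        if tag == "h1":
            self._in_h1 = False

    def handle_data(self, data):
        self.text.append(data)
        if self._in_h1:
            self.headings.append(data)


# All functions below are hypothetical helpers, not Clawifi calls.
def fetch(url):
    """Return the raw HTML of one page."""
    return SITE[url]


def parse(url):
    """Fetch one page and run it through PageParser."""
    parser = PageParser()
    parser.feed(fetch(url))
    parser.close()
    return parser


def scrape(url):
    """Return the page text with the markup removed."""
    return " ".join(parse(url).text)


def extract(url):
    """Return a structured field (the first h1) instead of free text."""
    headings = parse(url).headings
    return {"title": headings[0] if headings else None}


def map_site(start):
    """List known URLs reachable from start, in breadth-first order."""
    seen, queue = [start], deque([start])
    while queue:
        url = queue.popleft()
        for href in parse(url).links:
            target = urljoin(url, href)  # resolve relative links
            if target in SITE and target not in seen:
                seen.append(target)
                queue.append(target)
    return seen


def crawl(start):
    """Scrape every page reachable from start."""
    return {url: scrape(url) for url in map_site(start)}


def search(query):
    """Return URLs whose text contains query, ignoring case."""
    return [url for url in SITE if query.lower() in scrape(url).lower()]


print(search("install"))  # ['https://example.com/docs']
```

Under this reading, map returns only URLs while crawl also returns page content.
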
Other plugins
Frontend Design
Anthropic verified
Frontend design skill for UI/UX implementation.
Superpowers
Anthropic verified
Core skills library for Claude Code: TDD, debugging, collaboration patterns, and proven techniques.
Code Review
Anthropic verified
Automated code review for pull requests using multiple specialized agents with confidence-based scoring.
Context7
Anthropic verified
Upstash Context7 MCP server for up-to-date documentation lookup. Connects to Context7's hosted remote MCP server (https://mcp.context7.com/mcp) to pull version-specific documentation and code examples directly from source repositories into your LLM context. No local Node.js or npx is required. Authenticate with Context7 when prompted.
Code Simplifier
Anthropic verified
Agent that simplifies and refines code for clarity, consistency, and maintainability while preserving functionality.
Playwright
Anthropic verified
Browser automation and end-to-end testing MCP server by Microsoft. Enables Claude to interact with web pages, take screenshots, fill forms, click elements, and perform automated browser testing workflows.
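
The Context7 entry needs no local Node.js or npx because the client connects to a hosted URL rather than launching a local process. A minimal sketch of such a client entry follows. Only the URL comes from the listing; the `mcpServers`, `type`, and `url` keys are assumed to follow Claude Code's `.mcp.json` layout, and the server name `context7` and the `remote_mcp_entry` helper are hypothetical. The plugin's own configuration may differ.

```python
import json


def remote_mcp_entry(name, url):
    """Hypothetical helper: build a config entry for a hosted MCP server."""
    # Assumption: key names follow the .mcp.json layout for HTTP servers.
    # There is no command to run, since the server is not started locally.
    return {"mcpServers": {name: {"type": "http", "url": url}}}


# The URL is from the listing; the name "context7" is an assumption.
config = remote_mcp_entry("context7", "https://mcp.context7.com/mcp")
config_json = json.dumps(config, indent=2)
print(config_json)
```

The sketch stores no credentials, since the listing says to authenticate with Context7 when prompted.
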