Clay

Find prospects. Research accounts. Personalize outreach.

Prospect with Clay inside Claude: run deep company and contact research without leaving your conversation. Use Clay's contact databases, enrichment providers, and AI agents to research target accounts, surface verified and enriched contact info, and draft personalized outreach, all in Claude. Ask something like "Find VP-level finance leaders at Okta who joined in the last 6 months," and Clay returns the results directly in your chat.

Tools

  • find-and-enrich-contacts-at-company
  • find-and-enrich-list-of-contacts
  • find-and-enrich-company
  • add-contact-data-points
  • add-company-data-points
  • get-credits-available
  • get-existing-search

Only use plugins from developers you trust. Anthropic does not control which tools developers make available and cannot verify that they will work as intended or that they won’t change.

Other plugins

HubSpot

Auto-connect

CRM context for every answer, insight, and action.

By HubSpot

Apollo.io

Auto-connect

Find leads by hiring and funding signals, enrich contacts, and manage outreach sequences.

By Apollo.io

Shopify

Build, manage, and analyze your Shopify store.

By Shopify

monday.com

Auto-connect

Project management and CRM from monday.com, covering projects, tasks, portfolios, boards, workflows, milestones, dependencies, forms, dashboards, cross-project portfolio status, and critical paths.

By monday.com

[Retiring] Intuit QuickBooks

Retiring January 2027. Send QuickBooks invoices, estimates, and payment links; get reports, bills, customers, leads, payroll, benchmarks, and loans. Move to Intuit QuickBooks to keep working in Claude.

By Intuit QuickBooks

Salesforce - Beta

Sell, serve, and operate at scale with Salesforce.

By Salesforce
