Clear Street Studio

Query your Clear Street Studio portfolio in Claude: holdings, positions, orders, trades, P&L and more.

Clear Street Studio connects Claude to your Clear Street accounts, so you can ask questions about your portfolio and activity in plain language instead of pulling reports.

What you can do

- Holdings and P&L: view custodial holdings, real-time holdings and P&L summaries across your accounts.

- Positions, orders and trades: look up positions, orders and executions, including event contracts and digital asset orders.

- Account activity: search activity for an account or a legal entity over a date range.

- Securities lending: check locate orders, available inventory and the easy-to-borrow list.

- Reference data: list the accounts and entities you have access to.

Example prompts

- "What are my largest positions across all accounts today?"

- "Show me yesterday's filled orders in account ABC123."

- "Summarize P&L for my entity this month."

- "Is TSLA on the easy-to-borrow list, and what locates do I have open?"
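To illustrate the kind of work behind the first prompt, here is a minimal sketch of ranking positions across accounts. It assumes "largest" means absolute net market value per symbol. The field names (`account`, `symbol`, `quantity`, `price`), the `largest_positions` helper, account `XYZ789` and all sample values are hypothetical; the connector's actual response format may differ.

```python
from collections import defaultdict
from decimal import Decimal


def largest_positions(positions, top_n=3):
    """Hypothetical helper: net market value per symbol, largest absolute value first."""
    totals = defaultdict(Decimal)
    for p in positions:
        # Assumed fields: a negative quantity represents a short position.
        totals[p["symbol"]] += p["quantity"] * p["price"]
    # Rank by absolute value so large shorts are not pushed to the bottom.
    ranked = sorted(totals.items(), key=lambda item: abs(item[1]), reverse=True)
    return ranked[:top_n]


# Made-up sample rows for illustration only.
sample = [
    {"account": "ABC123", "symbol": "AAA", "quantity": 100, "price": Decimal("10.00")},
    {"account": "XYZ789", "symbol": "AAA", "quantity": 50, "price": Decimal("10.00")},
    {"account": "ABC123", "symbol": "BBB", "quantity": -200, "price": Decimal("9.00")},
    {"account": "XYZ789", "symbol": "CCC", "quantity": 10, "price": Decimal("20.00")},
]

for symbol, value in largest_positions(sample, top_n=2):
    print(symbol, value)
```

"Largest" could also mean share count or gross exposure, so it can help to say which measure you want in the prompt.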

Access and security

The connector is read-only. It can't place orders, move cash or change your accounts. You sign in with your existing Clear Street Studio login, and Claude sees only the accounts and data your Studio permissions allow. Clear Street's own services check every request against your entitlements.
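The two rules above (read-only access and a per-request entitlement check) can be pictured with a small sketch. This is a conceptual model under stated assumptions, not Clear Street's implementation: the action names, the entitlement table, the user name and the `is_allowed` helper are all hypothetical.

```python
# Hypothetical allowlist: any action not listed here (orders, cash moves) is refused.
READ_ONLY_ACTIONS = frozenset({"read_positions", "read_orders", "read_activity"})

# Hypothetical entitlement table mapping each login to the accounts it may view.
entitlements = {"example_user": {"ABC123"}}


def is_allowed(user, action, account_id, table):
    """Return True only for a read action on an account the user is entitled to."""
    if action not in READ_ONLY_ACTIONS:
        return False
    # Looked up on every call.
    return account_id in table.get(user, set())


print(is_allowed("example_user", "read_orders", "ABC123", entitlements))  # True
print(is_allowed("example_user", "place_order", "ABC123", entitlements))  # False
print(is_allowed("example_user", "read_orders", "XYZ789", entitlements))  # False
```

The sketch uses an allowlist rather than a blocklist, so an unknown action or unknown user is denied by default.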

Requirements

You need a Clear Street Studio login with AI connector access enabled. To turn it on, contact your Clear Street representative.

Tools

- studio-public-api.create_regt_margin_simulation
- studio-public-api.fetch_account_activity
- studio-public-api.fetch_account_real_time_activity
- studio-public-api.fetch_entity_activity
- studio-public-api.fetch_entity_real_time_activity
- studio-public-api.get_account
- studio-public-api.get_account_pnl_summary
- studio-public-api.get_digital_asset_order
- studio-public-api.get_digital_asset_trade
- studio-public-api.get_election
- studio-public-api.get_election_withdrawal
- studio-public-api.get_entity
- studio-public-api.get_entity_pnl_summary
- studio-public-api.get_event_contract_cash_balance
- studio-public-api.get_event_contract_order
- studio-public-api.get_event_contract_trade
- studio-public-api.get_inventory
- studio-public-api.get_locate_order
- studio-public-api.get_market_maker_margin
- studio-public-api.get_order
- studio-public-api.get_portfolio_margin
- studio-public-api.get_portfolio_margin_details
- studio-public-api.get_position
- studio-public-api.get_regt_margin
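Claude picks and calls these tools for you, but it can help to see roughly what one call might look like. The sketch below follows the Model Context Protocol (MCP), where a tool is invoked with a JSON-RPC 2.0 `tools/call` request. The tool name comes from the list above, while the `build_tool_call` helper is hypothetical and `<argument_name>` is a placeholder.

```python
import json


def build_tool_call(request_id, tool_name, arguments):
    """Hypothetical helper: build an MCP-style JSON-RPC 2.0 tools/call request."""
    return {
        "jsonrpc": "2.0",
        "id": request_id,
        "method": "tools/call",
        "params": {"name": tool_name, "arguments": arguments},
    }


request = build_tool_call(
    1,
    "studio-public-api.get_account_pnl_summary",
    {"<argument_name>": "ABC123"},  # Placeholder; take the real names from the tool's inputSchema.
)

# This only builds and prints the message; nothing is sent over the network.
print(json.dumps(request, indent=2))
```

Under MCP, a client learns each tool's actual arguments from the `inputSchema` returned by `tools/list`, so that schema, not this sketch, is the place to confirm parameter names.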

Only use plugins from developers you trust. Anthropic does not control which tools developers make available and cannot verify that they will work as intended or that they won’t change.
