Clear Street

Research and analyze stocks and options

Clear Street MCP lets you access your Clear Street account information, such as balances, positions, orders, trades, and portfolio history, along with real-time market data and financial news. Use it to research opportunities, analyze portfolio performance, assess risk scenarios, and evaluate sophisticated trades and hedging strategies.

Tools

  • get_account_balances
  • get_account_positions
  • get_all_instrument_events
  • get_clock
  • get_instrument_analyst_reporting
  • get_instrument_balance_sheets
  • get_instrument_by_id
  • get_instrument_cash_flow_statements
  • get_instrument_events
  • get_instrument_fundamentals
  • get_instrument_income_statements
  • get_instruments
  • get_market_data_daily_summary
  • get_market_data_snapshot
  • get_market_hours
  • get_news
  • get_option_contracts
  • get_order_by_id
  • get_orders
  • get_portfolio_history
  • list_accounts
  • screen_instruments
  • search_instruments

Only use plugins from developers you trust. Anthropic does not control which tools developers make available and cannot verify that they will work as intended or that they won’t change.

Stripe

Payment processing and financial infrastructure tools

By Stripe

[Retiring] Intuit QuickBooks

Retiring January 2027. Send QuickBooks invoices, estimates, and payment links; get reports, bills, customers, leads, payroll, benchmarks, and loans. Move to Intuit QuickBooks to keep working in Claude.

By Intuit QuickBooks

Xero

Access your Xero financials from any conversation

By Xero Limited

Hostinger Connector

Manage your Hostinger services via Claude: deploy websites, launch eCommerce stores, configure domains and DNS, control VPS instances, run email marketing campaigns, and manage your subscriptions.

By Hostinger

Interactive Brokers (IBKR)

Trade, invest in, analyze, and manage global markets

By Interactive Brokers

NetSuite

Connect Claude to NetSuite data for analysis & insights

By Oracle NetSuite
