Clerk

Add authentication, organizations, and billing

Add Clerk authentication to your app directly through Claude. Access up-to-date SDK snippets and implementation patterns for sign-in flows, session management, and route protection. Build multi-tenant B2B apps with organizations and role-based access, configure waitlists and early-access flows, and implement billing. Use natural-language prompts to get framework-specific examples for Next.js, React, Expo, and more.
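
To make route protection and role-based access concrete, here is a minimal, framework-free sketch of the decision a multi-tenant app typically makes on each request. It is not Clerk's SDK: the Session shape, the authorize function, the role names, and the /orgs/:orgId URL layout are all assumptions for illustration.

```typescript
// Hypothetical types for illustration only; not Clerk's API.
type Role = "admin" | "member";
type Decision = "allow" | "sign-in" | "forbidden";

interface Session {
  userId: string;
  orgId: string | null; // the organization currently active in the session
  orgRole: Role | null; // the user's role in that organization
}

// Assumed layout: everything under /orgs/:orgId is tenant data, the rest is public.
function authorize(path: string, session: Session | null): Decision {
  const match = /^\/orgs\/([^/]+)(\/.*)?$/.exec(path);
  if (!match) return "allow"; // public route

  if (!session) return "sign-in"; // protected route, no session

  const [, orgId, rest = ""] = match;
  if (session.orgId !== orgId) return "forbidden"; // another tenant's data

  // Assumed rule: only admins may open billing pages.
  const adminOnly = rest === "/billing" || rest.startsWith("/billing/");
  if (adminOnly && session.orgRole !== "admin") return "forbidden";

  return "allow";
}

const member: Session = { userId: "u1", orgId: "acme", orgRole: "member" };
console.log(authorize("/orgs/acme/projects", member)); // allow
console.log(authorize("/orgs/acme/billing", member)); // forbidden
console.log(authorize("/orgs/acme/projects", null)); // sign-in
```

The tenant check runs before the role check, so an admin of one organization gains no access to another.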

Tools

  • clerk_sdk_snippet
  • list_clerk_sdk_snippets

Only use plugins from developers you trust. Anthropic does not control which tools developers make available and cannot verify that they will work as intended or that they won’t change.

Vercel

Auto-connect

Analyze, debug, and manage projects and deployments

By Vercel

Context7

Up-to-date docs for LLMs and AI code editors

By Context7

Microsoft Learn

Search trusted Microsoft docs to power your development

By Microsoft

Atlassian

Auto-connect

Search, read, and update Jira, Confluence, Bitbucket, Loom, and other Atlassian apps with your existing Atlassian permissions

By Atlassian

Supabase

Auto-connect

Manage databases, authentication, and storage

By Supabase

Linear

Auto-connect

Manage issues, projects, and team workflows in Linear

By Linear (Linear Orbit, Inc.)
