Clerq MCP

AI-powered patent retrieval and analysis capabilities

The Clerq MCP brings semantic patent retrieval and analysis to your LLM-driven workflows. Connecting to it improves patent research by giving your LLMs access to Clerq's proprietary semantic patent search engine and retrieval capabilities. You can search for patents using either natural language or patent numbers as queries. Clerq's corpus covers over 169 million patents across more than 60 patent jurisdictions.

Tools

  • find_similar_patents
  • get_patentability_triage
  • get_patents
  • natural_language_patent_search
  • start_patentability_triage

Only use plugins from developers you trust. Anthropic does not control which tools developers make available and cannot verify that they will work as intended or that they won’t change.

Arca FDA, Trials & PubMed

Free biomedical research and regulatory intelligence: FDA guidance, warning letters, drug labels, device approvals & scientific literature, with original-source citations. No account needed.

Clio

Research the law, analyze dockets and develop case strategy with Clio Library and Clio Docket, with citations back to the sources.

DocSend

Manage data rooms, track engagement, and move deals forward with Dropbox DocSend in Claude

Airwallex

Manage global finances

Zoho Sign

Digital signature workflows for businesses

SpotDraft

Search, review, and manage contracts from your SpotDraft workspace, right inside Claude.
