ClickFunnels

Connect Claude to ClickFunnels to view, create, and update your funnels, contacts, courses, and store data.

Connect Claude to your ClickFunnels account to work with your business data conversationally. Ask Claude to look up contacts, review store orders, check funnel performance, update course content, manage form submissions, draft email campaigns, and more. The connector covers every major area of ClickFunnels, including funnels, contacts, courses, emails, store, forms, blogs, sites, and workflows.

The connector uses a discovery-based design: Claude first explores what's available in a category, then reads, creates, or updates records on your behalf. Every write goes through the ClickFunnels V2 API and runs with your permissions.

Access and security: When connecting, you choose exactly which workspaces Claude can access and grant read/write permissions per category. Every request is scoped to those grants, so Claude can never reach a workspace you didn't authorize. Connections use OAuth; no passwords or API keys are shared with Claude.
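
One way to picture per-request scoping is as a deny-by-default check on workspace, category, and action. This is a minimal sketch. Grant, is_allowed, and the workspace names are hypothetical, and ClickFunnels may model and enforce grants differently.

```python
from dataclasses import dataclass


@dataclass(frozen=True)
class Grant:
    """Hypothetical record of what was authorized at connection time."""

    workspaces: frozenset  # workspaces Claude may access
    permissions: dict      # category -> set of "read" / "write"


def is_allowed(grant, workspace, category, action):
    """Hypothetical check run on every request; anything not granted is denied."""
    if workspace not in grant.workspaces:
        return False
    # A category with no entry has an empty permission set.
    return action in grant.permissions.get(category, set())


grant = Grant(
    workspaces=frozenset({"workspace-a"}),
    permissions={"contacts": {"read", "write"}, "store": {"read"}},
)

print(is_allowed(grant, "workspace-a", "contacts", "write"))  # True
print(is_allowed(grant, "workspace-a", "store", "write"))     # False: read-only
print(is_allowed(grant, "workspace-b", "contacts", "read"))   # False: not authorized
```

The workspace test comes first, so a category permission never opens up a workspace that was left out of the grant.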

Requirements: A ClickFunnels account with team admin access is required to connect.

Tools

  • create
  • current_workspace
  • describe_category
  • destroy
  • fetch
  • list
  • list_workspaces
  • read_action
  • switch_workspace
  • take_action
  • update

Only use plugins from developers you trust. Anthropic does not control which tools developers make available and cannot verify that they will work as intended or that they won’t change.
