ClickHouse
A ClickHouse plugin for Claude Code that bundles skills (ClickHouse best practices), rules, and an MCP (Model Context Protocol) integration.
Connect Claude to your ClickHouse Cloud databases and work with them through natural conversation. Browse organizations, services, databases, and table schemas. Run read-only SQL queries against your data and get instant analytical answers. Monitor service backups, review billing costs, and inspect ClickPipe configurations.
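To give a sense of what a read-only schema lookup involves, here is a minimal sketch that builds one against ClickHouse's HTTP interface. It is an illustration only, not the plugin's implementation: the use of the HTTP interface, port 8443, the host name, the credentials, and the helper name build_schema_request are all assumptions.

```python
from urllib.parse import quote, urlencode
from urllib.request import Request

# List every column in one database. {db:String} is a ClickHouse query
# parameter whose value is supplied separately as param_db.
SCHEMA_SQL = (
    "SELECT table, name, type "
    "FROM system.columns "
    "WHERE database = {db:String} "
    "ORDER BY table, position "
    "FORMAT JSONEachRow"
)


def build_schema_request(host: str, user: str, password: str, database: str) -> Request:
    """Hypothetical helper: build (but do not send) a read-only schema query."""
    # Percent-encode the SQL text and the parameter value for the URL.
    params = urlencode({"query": SCHEMA_SQL, "param_db": database}, quote_via=quote)
    return Request(
        f"https://{host}:8443/?{params}",  # assumption: HTTPS on port 8443
        headers={"X-ClickHouse-User": user, "X-ClickHouse-Key": password},
        method="GET",  # ClickHouse runs GET requests in read-only mode
    )


# Hypothetical host and credentials; replace them with your service's values.
request = build_schema_request("your-service.example.com", "analyst", "secret", "default")
print(request.get_method(), request.full_url)
```

Passing the request to urllib.request.urlopen would send it and return one JSON object per column. Using GET leaves the read-only restriction to the server, and passing the database name as a query parameter avoids splicing user input into the SQL text.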