ClickHouse Best Practices

28 best practice rules for ClickHouse schema design, query optimization, and data ingestion, prioritized by impact

  • Developer tier: Verified (verified plugins come from developers whose identity Anthropic has verified)
  • Installs: 840

What’s included

  • chdb-datastore: Use when the user has tabular data (pandas DataFrame, parquet, csv, Arrow, json) and wants to filter, group, aggregate, join, or speed up slow pandas. Provides chDB DataStore: same pandas API, ClickH…
  • chdb-sql: Use when the user wants to run SQL, especially analytical SQL, on local files (parquet/csv/json), URLs, S3 paths, or remote databases (Postgres, MySQL, MongoDB, ClickHouse Cloud, Iceberg, Delta Lake…
  • clickhouse-architecture-advisor: MUST USE when designing ClickHouse architectures, selecting between ingestion or modeling patterns, or translating best practices into workload-specific system designs. Complements clickhouse-best-pra…
  • clickhouse-best-practices: MUST USE when reviewing ClickHouse schemas, queries, or configurations. Contains 31 rules that MUST be checked before providing recommendations. Always read relevant rule files and cite specific rules…
  • clickhouse-js-node-coding: Write idiomatic application code with the ClickHouse Node.js client (`@clickhouse/client`). Use this skill whenever a user is *building* against the Node.js client: configuring the client, pinging, i…
  • clickhouse-js-node-rowbinary: Generate TypeScript/JavaScript code that reads/decodes AND writes/encodes ClickHouse RowBinary streams for the ClickHouse HTTP server. Use this skill whenever a user wants to parse or produce `RowBina…
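
To give a sense of the task clickhouse-js-node-rowbinary targets, here is a minimal sketch of a RowBinary encoder and decoder. It is not output from the skill. It assumes a hypothetical two-column schema (`id UInt32`, `name String`), a complete in-memory buffer rather than a chunked HTTP stream, and UTF-8 text in the string column; all function names are hypothetical.

```javascript
// Hypothetical schema (assumption): id UInt32, name String.
// RowBinary writes rows back to back with no header and no separators.
const encoder = new TextEncoder();
const decoder = new TextDecoder();

// Hypothetical helper: append an unsigned LEB128 varint (7 bits per byte).
function writeVarUInt(out, value) {
  while (value >= 0x80) {
    out.push((value & 0x7f) | 0x80); // high bit set: more bytes follow
    value >>>= 7;
  }
  out.push(value);
}

// Hypothetical helper: serialize rows into one RowBinary buffer.
function encodeRows(rows) {
  const out = [];
  for (const { id, name } of rows) {
    // UInt32: four bytes, little-endian.
    for (let shift = 0; shift < 32; shift += 8) out.push((id >>> shift) & 0xff);
    // String: varint byte length, then the raw bytes (assumed UTF-8).
    const bytes = encoder.encode(name);
    writeVarUInt(out, bytes.length);
    for (const b of bytes) out.push(b);
  }
  return Uint8Array.from(out);
}

// Hypothetical helper: parse a complete buffer (assumption: no partial rows).
function decodeRows(buf) {
  const view = new DataView(buf.buffer, buf.byteOffset, buf.byteLength);
  const rows = [];
  let pos = 0;
  while (pos < buf.length) {
    const id = view.getUint32(pos, true); // true selects little-endian
    pos += 4;
    // Read the varint length prefix.
    let length = 0;
    let shift = 0;
    let byte;
    do {
      byte = view.getUint8(pos++);
      length += (byte & 0x7f) * 2 ** shift;
      shift += 7;
    } while (byte & 0x80);
    if (pos + length > buf.length) throw new RangeError("truncated string");
    const name = decoder.decode(buf.subarray(pos, pos + length));
    pos += length;
    rows.push({ id, name });
  }
  return rows;
}

const encoded = encodeRows([{ id: 1, name: "ab" }]);
console.log(Array.from(encoded).join(",")); // prints 1,0,0,0,2,97,98
```

Because plain RowBinary carries no column names or types, the reader must already know the schema, and a streaming reader would also need to buffer rows that are split across chunks.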

Supabase

Auto-connect

Manage databases, authentication, and storage

Cloudflare

Build websites and applications, and manage your Cloudflare account

Superpowers

Core skills library for Claude Code: TDD, debugging, collaboration patterns, and proven techniques

Playwright

Browser automation and end-to-end testing MCP server by Microsoft. Enables Claude to interact with web pages, take screenshots, fill forms, click elements, and perform automated browser testing workflows.

Lovable

Auto-connect

Build, iterate, inspect, and deploy Lovable apps

Notion

Auto-connect

Connect your Notion workspace to search, update, and power workflows across tools
