ClickHouse

Query and explore your ClickHouse Cloud data

Connect Claude to your ClickHouse Cloud databases. Browse organizations, services, databases, and table schemas. Run read-only SQL queries against your data and get analytical answers directly in the chat. Monitor service backups, review billing costs, and inspect ClickPipe configurations, all through natural conversation.

Tools

  • get_organizations
  • get_organization_details
  • get_services_list
  • get_service_details
  • get_organization_cost
  • run_select_query
  • list_databases
  • list_tables
  • list_service_backups
  • get_service_backup_details
  • get_service_backup_configuration
  • list_clickpipes
  • get_clickpipe

Only use plugins from developers you trust. Anthropic does not control which tools developers make available and cannot verify that they will work as intended or that they won’t change.

Other plugins

Supabase

Auto-connect

Manage databases, authentication, and storage

Vercel

Auto-connect

Analyze, debug, and manage projects and deployments

Cloudflare

Build websites and applications, and manage your Cloudflare account

Netlify

Create, deploy, manage, and secure websites on Netlify

Lovable

Auto-connect

Build, iterate, inspect, and deploy Lovable apps

Notion

Auto-connect

Connect your Notion workspace to search, update, and power workflows across tools
