ClickUp

Project management & collaboration for teams & agents

The ClickUp connector enables secure, real-time interaction between AI agents like Claude and your ClickUp workspace. Connect your favorite AI tools directly to ClickUp tasks, docs, Chat, and more to automate work such as searching the workspace, creating and updating tasks, posting comments, and tracking time.

Tools

  • clickup_search
  • clickup_get_workspace_hierarchy
  • clickup_create_task
  • clickup_get_task
  • clickup_update_task
  • clickup_get_task_comments
  • clickup_create_task_comment
  • clickup_attach_task_file
  • clickup_create_bulk_tasks
  • clickup_update_bulk_tasks
  • clickup_get_workspace_tasks
  • clickup_get_task_time_entries
  • clickup_start_time_tracking
  • clickup_stop_time_tracking
  • clickup_add_time_entry
  • clickup_get_current_time_entry
  • clickup_create_list
  • clickup_create_list_in_folder
  • clickup_get_list
  • clickup_update_list
  • clickup_create_folder
  • clickup_get_folder
  • clickup_update_folder
  • clickup_add_tag_to_task

Only use plugins from developers you trust. Anthropic does not control which tools developers make available and cannot verify that they will work as intended or that they won’t change.

Other plugins

Microsoft 365

Access SharePoint, OneDrive, Outlook, and Teams directly in Claude

By Anthropic

Slack

Auto-connect

Send messages, create canvases, and fetch Slack data

By Slack

Atlassian

Auto-connect

Search, read, and update Jira, Confluence, Bitbucket, Loom, and other Atlassian apps with your existing Atlassian permissions

By Atlassian

Linear

Auto-connect

Manage issues, projects & team workflows in Linear

By Linear (Linear Orbit, Inc.)

monday.com

Auto-connect

Project management & CRM in monday.com, covering projects, tasks, portfolios, boards, workflows, milestones, dependencies, forms, dashboards, cross-project portfolio status, and critical paths

By monday.com

Google Drive

Search, read, and upload files instantly

By Google
