ClickUp

Search, create, retrieve, and update tasks and documents, add comments, and track time through natural-language commands.

Tools

  • getTaskById
  • addComment
  • updateTask
  • createTask
  • searchTasks
  • searchSpaces
  • getListInfo
  • updateListInfo
  • getTimeEntries
  • createTimeEntry
  • readDocument
  • updateDocumentPage
  • createDocumentOrPage

Only use plugins from developers you trust. Anthropic does not control which tools developers make available and cannot verify that they will work as intended or that they won’t change.

Other plugins

Google Drive

Search, read, and upload files instantly

By Google

Gmail

Draft replies, summarize threads, and search your inbox

By Google

Google Calendar

Manage your schedule and coordinate meetings effortlessly

By Google

Microsoft 365

Access SharePoint, OneDrive, Outlook, and Teams directly in Claude

By Anthropic

Canva

Auto-connect

Search, create, autofill, and export Canva designs

By Canva

Slack

Auto-connect

Send messages, create canvases, and fetch Slack data

By Slack
