Clinical Trials

Access ClinicalTrials.gov data

The Clinical Trials Connector gives Claude access to ClinicalTrials.gov, the NIH/NLM registry of FDA-regulated clinical studies conducted worldwide.

Tools

  • get_trial_details
  • search_by_eligibility
  • analyze_endpoints
  • search_investigators
  • search_trials
  • search_by_sponsor
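
The sketch below shows what a request to one of these tools might look like, assuming the connector is exposed over the Model Context Protocol (MCP), where tools are invoked with a JSON-RPC "tools/call" message. Only the tool names come from this page. The helper build_tool_call, the argument names "condition" and "nct_id", and the sample values are hypothetical; the real input schemas may differ.

```python
import json

# Tool names as listed for the Clinical Trials Connector.
TOOLS = {
    "get_trial_details",
    "search_by_eligibility",
    "analyze_endpoints",
    "search_investigators",
    "search_trials",
    "search_by_sponsor",
}


def build_tool_call(request_id, tool, arguments):
    """Hypothetical helper: build an MCP-style JSON-RPC tools/call request."""
    if tool not in TOOLS:
        raise ValueError(f"unknown tool: {tool}")
    return {
        "jsonrpc": "2.0",
        "id": request_id,
        "method": "tools/call",
        "params": {"name": tool, "arguments": arguments},
    }


# Assumption: "condition" is a hypothetical argument name.
search = build_tool_call(1, "search_trials", {"condition": "asthma"})

# Assumption: "nct_id" is a hypothetical argument name; the ID is a placeholder.
details = build_tool_call(2, "get_trial_details", {"nct_id": "NCT00000000"})

# Print the requests; nothing is sent over the network.
print(json.dumps(search))
print(json.dumps(details))
```

A plausible pattern is to run one of the search tools first, then pass a returned trial identifier to get_trial_details.
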

Other plugins

Vercel

Analyze, debug, and manage projects and deployments

PubMed

Search biomedical literature from PubMed

Context7

Up-to-date docs for LLMs and AI code editors

Stripe

Payment processing and financial infrastructure tools

ChEMBL

Access the ChEMBL Database

NPI Registry

Access the US National Provider Identifier (NPI) Registry
