Clio

Research the law, analyze dockets and develop case strategy using Clio Library and Clio Docket, with citations back to the sources.

Bring Vincent's legal intelligence into Claude. Draw on Clio Library and Clio Docket to research the law, analyze dockets and develop case strategy, with citations back to the underlying sources.

Research and reason. Search case law, legislation and commentary in Clio Library, and read the full text of any decision or statute. Hand harder questions to Vincent, Clio's legal AI agent, which plans its own research, reads the sources and returns a cited answer. Claude shows Vincent's progress and asks you before Vincent takes any step that needs your approval.

Analyze dockets. Review filings in US federal and state cases, build procedural timelines, and see how a judge or opposing counsel has handled similar matters.

Draft. Turn research into memos, letters, clauses and motions. Revise them in conversation and export them to Word or PDF.

Review documents at scale. Ask the same questions across a set of contracts or filings, and get a review table with one row per document and one column per question.
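
A minimal sketch of that table shape, assuming documents are plain strings. The function names, file names and contract text are hypothetical, and a simple keyword lookup stands in for the actual analysis; none of this is Clio's API.

```python
from typing import Callable


def build_review_table(
    documents: dict[str, str],
    questions: list[str],
    answer: Callable[[str, str], str],
) -> list[dict[str, str]]:
    """Hypothetical helper: one row per document, one column per question."""
    return [
        {"document": name, **{q: answer(text, q) for q in questions}}
        for name, text in documents.items()
    ]


def keyword_answer(text: str, question: str) -> str:
    """Hypothetical stand-in: return the first sentence containing the
    question's last word, or "not found" if no sentence contains it."""
    keyword = question.rstrip("?").split()[-1].lower()
    for sentence in text.split("."):
        if keyword in sentence.lower():
            return sentence.strip()
    return "not found"


# Hypothetical sample contracts, for illustration only.
contracts = {
    "nda.txt": "New York law governs. Termination needs 30 days' notice.",
    "msa.txt": "Texas law governs.",
}
questions = ["Governing law?", "Notice period for termination?"]

table = build_review_table(contracts, questions, keyword_answer)
for row in table:
    print(row)
```

Because every document gets the same questions, every row has the same columns, so a gap such as a missing termination clause shows up as an explicit cell.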

Check citations. Verify the authorities cited in a document you supply.

Work with your firm's records. Check a matter's status, parties and deadlines, find documents and notes, review tasks and the calendar, and log time in Clio Manage. Vincent asks before it creates or changes a record, and Claude puts that request to you.
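
A rough sketch of that ask-before-writing pattern, assuming records are a simple key-value store and that lookups need no approval. `Action`, `run_action`, `ask_user` and the record names are hypothetical and do not reflect how Clio or Claude implement it.

```python
from dataclasses import dataclass
from typing import Callable


@dataclass
class Action:
    """Hypothetical request against a record."""
    kind: str  # "read", "create" or "update"
    key: str
    value: str = ""


def run_action(
    action: Action,
    records: dict[str, str],
    ask_user: Callable[[str], bool],
) -> str:
    """Hypothetical gate: writes happen only after the user approves."""
    if action.kind == "read":
        # Assumption: lookups change nothing, so they skip the approval step.
        return records.get(action.key, "not found")
    if action.kind not in ("create", "update"):
        raise ValueError(f"unknown action: {action.kind}")
    if not ask_user(f"Allow {action.kind} of {action.key}?"):
        return "declined"  # the record is left untouched
    records[action.key] = action.value
    return "done"


# Hypothetical record; the lambdas stand in for the user's reply.
records = {"matter-1/status": "open"}
close = Action("update", "matter-1/status", "closed")

first = run_action(close, records, lambda prompt: False)
second = run_action(close, records, lambda prompt: True)
print(first, second, records)
```

The approval check comes before the write, so a declined request leaves the record as it was.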

Pick up where you left off. Continue earlier conversations instead of starting over.

Your matters and firm data stay securely governed in Clio, and Claude can access only what your Clio permissions allow. Requires Clio Work. Available features and jurisdictions depend on your plan.

Tools

  • attach_document
  • continue_conversation
  • export_document
  • get_authority_match
  • get_conversation_messages
  • get_conversation_metadata
  • get_file_status
  • get_legal_document
  • get_live_conversation
  • get_live_conversation_event
  • get_output_document
  • list_approval_keys
  • list_collections
  • list_conversation_history
  • list_output_documents
  • match_authority
  • read_review_table
  • respond_to_interruption
  • search_courts
  • search_legal_documents
  • show_cited_authorities
  • show_documents
  • start_research
  • stop_conversation

Only use plugins from developers you trust. Anthropic does not control which tools developers make available and cannot verify that they will work as intended or that they won’t change.
