Close

Connect Claude to Close CRM to securely access and act on your sales data

The Close MCP server is a secure, standardized interface that lets Claude access and act on your Close data directly. With Claude, the server:

• Connects Close to Claude via the Model Context Protocol (MCP), so Claude can use Close as a trusted system of record.

• Reads data (e.g., leads, contacts, opportunities, activities) within the limits of your Close permissions.

• Optionally writes data: during setup, you can allow only safe writes (e.g., creating a lead) or full writes (e.g., editing or deleting records).

• Enables Claude to answer questions, summarize information, and perform actions in Close.
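
The read, safe-write, and full-write options above can be pictured as an ordered set of access levels. This is a minimal sketch, not Close's implementation: every name in it (AccessLevel, REQUIRED_LEVEL, is_allowed, the action strings) is hypothetical.

```python
from enum import IntEnum


class AccessLevel(IntEnum):
    """Hypothetical names for the setup choices, ordered by privilege."""
    READ_ONLY = 0
    SAFE_WRITE = 1  # e.g., create a lead
    FULL_WRITE = 2  # e.g., edit or delete


# Hypothetical mapping from an action to the lowest level that permits it.
REQUIRED_LEVEL = {
    "read": AccessLevel.READ_ONLY,
    "create": AccessLevel.SAFE_WRITE,
    "edit": AccessLevel.FULL_WRITE,
    "delete": AccessLevel.FULL_WRITE,
}


def is_allowed(action: str, granted: AccessLevel) -> bool:
    """Return True only if the setup choice allows it."""
    required = REQUIRED_LEVEL.get(action)
    if required is None:
        return False  # deny actions that are not in the mapping
    return granted >= required


print(is_allowed("create", AccessLevel.SAFE_WRITE))  # True
print(is_allowed("delete", AccessLevel.SAFE_WRITE))  # False
```

In this model, choosing safe writes blocks a delete.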

Tools

  • mcp.read
  • activity_search
  • fetch_contact
  • fetch_email_template
  • fetch_lead_smart_view
  • fetch_lead_status
  • fetch_lead
  • fetch_opportunity_status
  • fetch_opportunity
  • fetch_pipeline_and_opportunity_statuses
  • fetch_sms_template
  • find_email_templates
  • find_lead_smart_views
  • find_lead_statuses
  • find_opportunities
  • find_pipelines_and_opportunity_statuses
  • find_scheduling_links
  • find_sms_templates
  • find_workflows
  • lead_search
  • org_info
  • org_users
  • paginate_search
  • perform_search
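
An MCP client such as Claude invokes tools like these with JSON-RPC 2.0 messages: tools/list to discover them and tools/call to run one. The minimal sketch below only builds those messages and leaves out transport, authentication, and the initialization handshake. The tool names come from the list above; the helper functions are hypothetical and the arguments are placeholders, since the real schemas are whatever the server reports.

```python
import itertools
import json

_ids = itertools.count(1)  # each JSON-RPC request gets its own id


def mcp_request(method: str, params: dict) -> dict:
    """Hypothetical helper: wrap a method call in a JSON-RPC 2.0 envelope."""
    return {"jsonrpc": "2.0", "id": next(_ids), "method": method, "params": params}


def call_tool(name: str, arguments: dict) -> dict:
    """Hypothetical helper: build a tools/call request for one named tool."""
    return mcp_request("tools/call", {"name": name, "arguments": arguments})


# Ask the server which tools it exposes and what arguments they accept.
discover = mcp_request("tools/list", {})

# Placeholders: replace with the arguments the server reports for each tool.
search = call_tool("lead_search", {"<argument_name>": "<value>"})
fetch = call_tool("fetch_lead", {"<argument_name>": "<value>"})

for message in (discover, search, fetch):
    print(json.dumps(message))
```

In practice, a client would read each tool's inputSchema from the tools/list response rather than hard-coding argument names.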

Only use plugins from developers you trust. Anthropic does not control which tools developers make available and cannot verify that they will work as intended or that they won’t change.

Other plugins

HubSpot

Auto-connect

CRM context for every answer, insight, and action

By HubSpot

Apollo.io

Auto-connect

Find leads by hiring and funding signals, enrich contacts, and manage outreach sequences

By Apollo.io

Shopify

Build, manage, and analyze your Shopify store

By Shopify

monday.com

Auto-connect

Project management and CRM covering projects, tasks, portfolios, boards, workflows, milestones, dependencies, forms, dashboards, cross-project portfolio status, and critical paths.

By monday.com

[Retiring] Intuit QuickBooks

Retiring January 2027. Send QuickBooks invoices, estimates, and payment links; get reports, bills, customers, leads, payroll, benchmarks, and loans. Move to Intuit QuickBooks to keep working in Claude.

By Intuit QuickBooks

Salesforce - Beta

Sell, serve, and operate at scale with Salesforce.

By Salesforce
