Cloud SQL MySQL
Anthropic verified
Connect to and interact with a Cloud SQL for MySQL database and its data.
- Installs: 517
Other plugins
Frontend Design
Anthropic verified
Frontend design skill for UI/UX implementation.
Superpowers
Anthropic verified
Core skills library for Claude Code: TDD, debugging, collaboration patterns, and proven techniques.
Code Review
Anthropic verified
Automated code review for pull requests using multiple specialized agents with confidence-based scoring.
Context7
Anthropic verified
Upstash Context7 MCP server for up-to-date documentation lookup. Connects to Context7's hosted remote MCP server (https://mcp.context7.com/mcp) to pull version-specific documentation and code examples directly from source repositories into your LLM context. No local Node.js or npx is required. Authenticate with Context7 when prompted.
Code Simplifier
Anthropic verified
Agent that simplifies and refines code for clarity, consistency, and maintainability while preserving functionality.
Playwright
Anthropic verified
Browser automation and end-to-end testing MCP server by Microsoft. Enables Claude to interact with web pages, take screenshots, fill forms, click elements, and perform automated browser testing workflows.
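
The Context7 entry above connects to a hosted server instead of launching a local one. A minimal sketch of what such a remote server entry might look like follows. Only the URL comes from the listing; the "mcpServers", "type", and "url" keys, the "http" value, the server name "context7", and the helper remote_server_config are assumptions for illustration, not the plugin's actual configuration.

```python
import json

# URL taken from the Context7 listing.
CONTEXT7_URL = "https://mcp.context7.com/mcp"


def remote_server_config(name: str, url: str) -> dict:
    """Hypothetical helper: build a config entry for a remote MCP server."""
    if not url.startswith("https://"):
        raise ValueError("expected an https:// URL for a hosted server")
    # Assumed schema: the key names and the "http" value are illustrative.
    # There is no local command to run, so the entry holds only a URL.
    return {"mcpServers": {name: {"type": "http", "url": url}}}


# "context7" is an assumed server name.
config = remote_server_config("context7", CONTEXT7_URL)
print(json.dumps(config, indent=2))
```

Because the entry names a URL and no executable, nothing has to be started through Node.js or npx. The sketch stores no credentials, since the listing says to authenticate when prompted.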