Cloud SQL PostgreSQL
Anthropic verified
Create, connect to, and interact with a Cloud SQL for PostgreSQL database and its data.
- Installs: 2,520
Other plugins
Frontend Design
Anthropic verified
Frontend design skill for UI/UX implementation.
Superpowers
Anthropic verified
Core skills library for Claude Code: TDD, debugging, collaboration patterns, and proven techniques.
Code Review
Anthropic verified
Automated code review for pull requests using multiple specialized agents with confidence-based scoring.
Context7
Anthropic verified
Upstash Context7 MCP server for up-to-date documentation lookup. Connects to Context7's hosted remote MCP server (https://mcp.context7.com/mcp) to pull version-specific documentation and code examples directly from source repositories into your LLM context. No local Node.js or npx is required. Authenticate with Context7 when prompted.
Code Simplifier
Anthropic verified
Agent that simplifies and refines code for clarity, consistency, and maintainability while preserving functionality.
Playwright
Anthropic verified
Browser automation and end-to-end testing MCP server by Microsoft. Enables Claude to interact with web pages, take screenshots, fill out forms, click elements, and run automated browser testing workflows.
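
The Context7 entry above connects to a hosted server, which is why it needs no local Node.js or npx: the client only needs a URL, not a command to launch. The following is a minimal sketch of what such a client entry could look like. Only the URL comes from the listing. The `mcpServers`, `type`, and `url` keys, the server name `context7`, and the helper `remote_mcp_config` are assumptions for illustration and may differ from what the plugin actually installs.

```python
import json


def remote_mcp_config(name: str, url: str) -> dict:
    """Hypothetical helper: build a config entry for a remote MCP server."""
    # Assumption: the client accepts this "mcpServers"/"type"/"url" layout.
    # The entry holds a URL only, with no local command or arguments to run.
    return {"mcpServers": {name: {"type": "http", "url": url}}}


# The URL comes from the listing; the name "context7" is an assumption.
config = remote_mcp_config("context7", "https://mcp.context7.com/mcp")
print(json.dumps(config, indent=2))
```

The sketch stores no credentials, since the listing says to authenticate with Context7 when prompted.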