Cloud SQL SQL Server
Anthropic verified
Connect to Cloud SQL for SQL Server
- Installs: 406
Other plugins
Frontend Design
Anthropic verified
Frontend design skill for UI/UX implementation
Superpowers
Anthropic verified
Core skills library for Claude Code: TDD, debugging, collaboration patterns, and proven techniques
Code Review
Anthropic verified
Automated code review for pull requests using multiple specialized agents with confidence-based scoring
Context7
Anthropic verified
Upstash Context7 MCP server for up-to-date documentation lookup. Connects to Context7's hosted remote MCP server (https://mcp.context7.com/mcp) to pull version-specific documentation and code examples directly from source repositories into your LLM context. No local Node.js or npx is required. Authenticate with Context7 when prompted.
Code Simplifier
Anthropic verified
Agent that simplifies and refines code for clarity, consistency, and maintainability while preserving functionality
Playwright
Anthropic verified
Browser automation and end-to-end testing MCP server by Microsoft. Enables Claude to interact with web pages, take screenshots, fill forms, click elements, and perform automated browser testing workflows.