CloudBees Unify MCP Server

Connect AI agents to CloudBees Unify: feature flags, CI/CD, release orchestration, and security

CloudBees Unify is a DevSecOps platform for building, releasing, and securing software. This connector gives an AI agent direct access to it: inspect components and environments, run and troubleshoot workflows, manage feature flags and their targeting, orchestrate releases, and review security findings and policy results. Agents authenticate with the same sign-in used for the web interface, and tool access can be scoped per request so an agent receives only the tools relevant to its task.
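
The listing does not say how per-request scoping is configured on the server, so the sketch below shows the idea with a stand-in technique: a client-side filter over the tool descriptors an MCP server returns from tools/list. The tool names come from this listing. The task names, the prefix mapping, and the scope_tools helper are hypothetical and are not part of the CloudBees API.

```python
from typing import Any

# Hypothetical mapping from a task to the tool-name prefixes it needs.
# This grouping is an assumption based on the tool names, not CloudBees config.
TASK_PREFIXES: dict[str, tuple[str, ...]] = {
    "feature_flags": ("flag_",),
    "workflows": ("automation_", "actions_", "branches_"),
}


def scope_tools(tools: list[dict[str, Any]], task: str) -> list[dict[str, Any]]:
    """Hypothetical helper: keep only tools whose name matches the task's prefixes."""
    prefixes = TASK_PREFIXES[task]  # raises KeyError for an unknown task
    return [tool for tool in tools if tool["name"].startswith(prefixes)]


# Trimmed stand-in for a tools/list result; real entries also carry an inputSchema.
advertised = [
    {"name": "automation_rerun"},
    {"name": "branches_list"},
    {"name": "controllers_list"},
    {"name": "flag_configuration_get"},
    {"name": "flag_target_groups_add"},
]

flag_tools = scope_tools(advertised, "feature_flags")
print([tool["name"] for tool in flag_tools])
# prints ['flag_configuration_get', 'flag_target_groups_add']
```

A client-side filter like this only narrows what the agent sees. It does not replace scoping enforced by the server.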

Tools

  • actions_list
  • automation_approve_manual_gate
  • automation_jobs_list
  • automation_pending_tasks_list
  • automation_reject_manual_gate
  • automation_rerun
  • automation_stop
  • automation_trigger_by_branch
  • branches_list
  • controllers_data_get
  • controllers_list
  • endpoint_add
  • endpoint_list
  • extensions_list
  • flag_approval_requests_list
  • flag_configuration_conditions_set
  • flag_configuration_get
  • flag_custom_properties_add
  • flag_custom_properties_delete
  • flag_custom_properties_flag_usage_per_environment
  • flag_custom_properties_list
  • flag_custom_properties_target_group_usage
  • flag_serve_to_target_group
  • flag_target_groups_add
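
The tools above appear to mix lookups with operations that change state, such as approving a gate or stopping a run. A minimal sketch of how a client might invoke them: it builds a standard MCP tools/call message (JSON-RPC 2.0) and asks for confirmation before any tool whose name does not end in _list or _get. The suffix rule, the build_tool_call helper, and the empty arguments are this example's own; the listing does not give argument schemas, so the real ones should be read from each tool's inputSchema.

```python
import json
from itertools import count
from typing import Any

# This example's own rule: names ending in these suffixes skip confirmation.
NO_CONFIRM_SUFFIXES = ("_list", "_get")

_request_ids = count(1)  # each JSON-RPC request gets a fresh id


def build_tool_call(
    name: str, arguments: dict[str, Any], confirmed: bool = False
) -> dict[str, Any]:
    """Hypothetical helper: build a tools/call request, gating possible writes."""
    if not name.endswith(NO_CONFIRM_SUFFIXES) and not confirmed:
        raise PermissionError(f"{name} may change state; confirm before calling")
    return {
        "jsonrpc": "2.0",
        "id": next(_request_ids),
        "method": "tools/call",
        "params": {"name": name, "arguments": arguments},
    }


# Empty arguments are a placeholder; the tool may require real ones.
request = build_tool_call("controllers_list", {})
print(json.dumps(request))

try:
    build_tool_call("automation_approve_manual_gate", {})
except PermissionError as err:
    print(err)  # blocked because confirmed was left False
```

The rule errs toward caution: a name such as flag_custom_properties_target_group_usage matches neither suffix, so it needs confirmation.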

Only use plugins from developers you trust. Anthropic does not control which tools developers make available and cannot verify that they will work as intended or that they won’t change.
