Cloudflare

Build, test, and deploy applications on Cloudflare using platform-guidance Skills and the Cloudflare MCP server.

  • Installs: 17,653

Skills for the Cloudflare developer platform: Workers, Durable Objects, Agents SDK, MCP servers, Wrangler CLI, and web performance.
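For a sense of the kind of code these skills cover, here is a minimal sketch of a Worker in module syntax. It is an illustration rather than code from the plugin, and the "/health" route and its JSON body are hypothetical.

```typescript
// Minimal Worker: the default export's fetch handler receives each HTTP request.
const worker = {
  fetch(request: Request): Response {
    const { pathname } = new URL(request.url);

    // Hypothetical route, chosen only for illustration.
    if (pathname === "/health") {
      return new Response(JSON.stringify({ ok: true }), {
        headers: { "content-type": "application/json" },
      });
    }

    // Every other path gets a plain-text 404.
    return new Response("Not found", { status: 404 });
  },
};

export default worker;
```

Assuming a Wrangler configuration whose entry point is this file, `npx wrangler dev` runs it locally and `npx wrangler deploy` publishes it.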

Other plugins

Frontend Design

Frontend design skill for UI/UX implementation.

Superpowers

Core skills library for Claude Code: TDD, debugging, collaboration patterns, and proven techniques.

Code Review

Automated code review for pull requests, using multiple specialized agents and confidence-based scoring.
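In the Code Review plugin, each finding is scored on a 0 to 100 confidence scale, and anything under a cutoff (default threshold: 80) is dropped. The `Finding` shape and the `selectFindings` helper below are this example's own, not the plugin's code.

```typescript
// Hypothetical shape for one issue reported by one review agent.
interface Finding {
  agent: string;
  location: string; // e.g. "src/app.ts:42"
  message: string;
  confidence: number; // scale: 0 to 100
}

// Hypothetical helper; the default threshold is 80.
function selectFindings(findings: Finding[], threshold = 80): Finding[] {
  // Drop findings below the threshold and list the strongest first.
  return findings
    .filter((finding) => finding.confidence >= threshold)
    .sort((a, b) => b.confidence - a.confidence);
}
```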

Context7

Upstash Context7 MCP server for up-to-date documentation lookup. Connects to Context7's hosted remote MCP server (https://mcp.context7.com/mcp) to pull version-specific documentation and code examples directly from source repositories into your LLM context. No local Node.js or npx is required. Authenticate with Context7 when prompted.
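A minimal sketch of why a hosted server needs no local runtime: the client entry holds a URL instead of a command to launch. The URL comes from the listing; the `mcpServers` layout, the `type` values, the "context7" key, and the `needsLocalRuntime` helper are assumptions, and the exact fields vary by MCP client.

```typescript
// Assumed config shapes; check your MCP client's documentation for the real fields.
type ServerEntry =
  | { type: "stdio"; command: string; args: string[] } // launched as a local process
  | { type: "http"; url: string }; // reached over the network

interface McpConfig {
  mcpServers: Record<string, ServerEntry>;
}

const config: McpConfig = {
  mcpServers: {
    // "context7" is a hypothetical key; the URL is the hosted endpoint.
    context7: { type: "http", url: "https://mcp.context7.com/mcp" },
  },
};

// Hypothetical helper: only stdio entries start a program on the local machine.
function needsLocalRuntime(entry: ServerEntry): boolean {
  return entry.type === "stdio";
}

console.log(JSON.stringify(config, null, 2));
```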

Code Simplifier

Agent that simplifies and refines code for clarity, consistency, and maintainability while preserving functionality.

Playwright

Browser automation and end-to-end testing MCP server by Microsoft. Enables Claude to interact with web pages, take screenshots, fill forms, click elements, and perform automated browser testing workflows.