Cloudflare

Build websites and applications, and manage your Cloudflare account

Use the whole Cloudflare API from Claude. Search the API and docs, then read, create, update or delete resources in your Cloudflare accounts: Workers, DNS, R2, D1, KV, Zero Trust and more. Interactive apps draw a diagram of your Worker and let you query your D1 databases.
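
To make "read, create, update or delete" concrete, here is a minimal sketch of how those four actions could map onto HTTP requests for DNS records. It assumes the public v4 REST base URL, the `/zones/{zone_id}/dns_records` path and bearer-token authentication. The `dns_request` helper and the placeholder IDs are hypothetical, and this is not the plugin's own code. The sketch only builds requests; it does not send them.

```python
import json
import urllib.request

# Assumption: Cloudflare's public v4 REST API base URL.
API_BASE = "https://api.cloudflare.com/client/v4"

# Assumption: conventional REST mapping, with PATCH for partial updates.
METHODS = {"read": "GET", "create": "POST", "update": "PATCH", "delete": "DELETE"}


def dns_request(action, zone_id, token, record_id=None, body=None):
    """Hypothetical helper: build (but do not send) a DNS record request."""
    # Updates and deletes must target one specific record.
    if action in ("update", "delete") and record_id is None:
        raise ValueError(f"{action} requires a record_id")

    url = f"{API_BASE}/zones/{zone_id}/dns_records"
    if record_id is not None:
        url += f"/{record_id}"

    headers = {"Authorization": f"Bearer {token}"}
    data = None
    if body is not None:
        # Only requests that carry a payload need a JSON content type.
        data = json.dumps(body).encode("utf-8")
        headers["Content-Type"] = "application/json"

    return urllib.request.Request(
        url, data=data, headers=headers, method=METHODS[action]
    )


# Placeholder zone ID, token and record values for illustration only.
create_req = dns_request(
    "create",
    "ZONE_ID",
    "API_TOKEN",
    body={"type": "A", "name": "www.example.com", "content": "192.0.2.1"},
)
print(create_req.get_method(), create_req.full_url)
```

Separating the step that builds a request from the step that sends it leaves room to review a create, update or delete before it changes a live account.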

Tools

  • docs
  • search
  • execute
  • whoami
  • submit_feedback
  • workers_diagram
  • d1_studio
  • d1_raw

Only use plugins from developers you trust. Anthropic does not control which tools developers make available and cannot verify that they will work as intended or that they won’t change.

Other plugins

Supabase

Auto-connect

Manage databases, authentication, and storage

By Supabase

Vercel

Auto-connect

Analyze, debug, and manage projects and deployments

By Vercel

Datadog

Auto-connect

Debug and resolve issues using Datadog telemetry

By Datadog

Netlify

Create, deploy, manage, and secure websites on Netlify

By Netlify

Lovable

Auto-connect

Build, iterate, inspect, and deploy Lovable apps

By Lovable

Notion

Auto-connect

Connect your Notion workspace to search, update, and power workflows across tools

By Notion
