Cloudglue

Analyze, search, and extract structured data from video collections using Cloudglue's video understanding platform.

  • Developer tier: Verified (verified plugins come from developers whose identity Anthropic has verified)
  • Made by Aviary Inc.

Tools

  • list_collections
  • list_videos
  • describe_video
  • extract_video_entities
  • get_video_metadata
  • retrieve_summaries
  • search_video_moments
  • search_video_summaries
  • segment_video_camera_shots
  • segment_video_chapters
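
The listing gives only tool names, so the sketch below shows one way a client might address them. It assumes the plugin exposes its tools over the Model Context Protocol (MCP), where a tool is invoked with a JSON-RPC 2.0 "tools/call" request. The helper build_tool_call is hypothetical; the real argument names would come from the schemas the server publishes.

```python
import json

# Tool names copied from the listing above.
CLOUDGLUE_TOOLS = frozenset({
    "list_collections",
    "list_videos",
    "describe_video",
    "extract_video_entities",
    "get_video_metadata",
    "retrieve_summaries",
    "search_video_moments",
    "search_video_summaries",
    "segment_video_camera_shots",
    "segment_video_chapters",
})


def build_tool_call(request_id, name, arguments=None):
    """Hypothetical helper: serialize an MCP-style tools/call request.

    Assumption: the plugin is reached over MCP (JSON-RPC 2.0).
    """
    # Reject names that are not in the listing before anything is sent.
    if name not in CLOUDGLUE_TOOLS:
        raise ValueError(f"unknown tool: {name}")
    return json.dumps({
        "jsonrpc": "2.0",
        "id": request_id,
        "method": "tools/call",
        "params": {"name": name, "arguments": arguments or {}},
    })


# No arguments are passed here; whether any are required is not stated in the listing.
list_request = build_tool_call(1, "list_collections")

print(list_request)
```

The sketch only builds the request text and sends nothing. Under the same MCP assumption, a "tools/list" request would return each tool's input schema, which is a safer source for argument names than guessing.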

Only use plugins from developers you trust. Anthropic does not control which tools developers make available and cannot verify that they will work as intended or that they won’t change.

Other plugins

Google Drive

Search, read, and upload files instantly

By Google

Gmail

Draft replies, summarize threads, and search your inbox

By Google

Google Calendar

Manage your schedule and coordinate meetings effortlessly

By Google

Microsoft 365

Access SharePoint, OneDrive, Outlook, and Teams directly in Claude

By Anthropic

Canva

Auto-connect

Search, create, autofill, and export Canva designs

By Canva

Slack

Auto-connect

Send messages, create canvases, and fetch Slack data

By Slack
