Cloudinary

Use Cloudinary directly in Claude. Manage assets, apply transformations, optimize media, and more through natural conversation.

  • Installs: 2,462

Bring Cloudinary's full media management platform into Claude. This plugin connects five MCP servers covering asset management, environment configuration, structured metadata, AI-powered image and video analysis, and automated media workflows (Mediaflows). Upload, organize, and transform images and videos without leaving the conversation.

The plugin includes a transformations skill that builds and validates Cloudinary delivery URLs from natural language. It supports resize and crop modes, format and quality optimization, effects like background removal and generative fill, video trimming, overlays, and more. A documentation skill fetches live Cloudinary docs so responses are grounded in current official references.
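To give a sense of what such a delivery URL looks like, here is a minimal sketch that chains transformation steps into one. It is not the skill's own code: the helper name delivery_url, the small key allowlist, the cloud name "my-cloud", and the asset names are all hypothetical, and it assumes Cloudinary's standard res.cloudinary.com URL layout with the upload delivery type.

```python
# Hypothetical allowlist: a small subset of transformation keys, used only as a basic check.
# c=crop mode, w/h=size, g=gravity, f=format, q=quality, e=effect, so/eo=video start/end offset
KNOWN_KEYS = {"c", "w", "h", "g", "f", "q", "e", "so", "eo"}


def delivery_url(cloud_name, public_id, steps, asset_type="image"):
    """Hypothetical helper: join transformation steps into a delivery URL."""
    components = []
    for step in steps:
        unknown = set(step) - KNOWN_KEYS
        if unknown:
            raise ValueError(f"unsupported keys: {sorted(unknown)}")
        # Parameters in one step are comma-separated; sorting keeps the URL deterministic.
        components.append(",".join(f"{key}_{value}" for key, value in sorted(step.items())))
    # Assumed layout: /<cloud>/<asset type>/upload/<step>/.../<asset>
    path = "/".join([cloud_name, asset_type, "upload", *components, public_id])
    return f"https://res.cloudinary.com/{path}"


# Remove the background, resize, then let Cloudinary pick format and quality.
cutout = delivery_url(
    "my-cloud",
    "hero.jpg",
    [{"e": "background_removal"}, {"c": "fit", "w": 800}, {"f": "auto"}, {"q": "auto"}],
)
print(cutout)
# https://res.cloudinary.com/my-cloud/image/upload/e_background_removal/c_fit,w_800/f_auto/q_auto/hero.jpg

# Trim a video to the span from 2 s to 10 s.
clip = delivery_url("my-cloud", "intro.mp4", [{"so": 2, "eo": 10}, {"q": "auto"}], asset_type="video")
print(clip)
# https://res.cloudinary.com/my-cloud/video/upload/eo_10,so_2/q_auto/intro.mp4
```

Each slash-separated step is applied to the result of the previous one, so the order of steps matters.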

How to use: After installing, authorize via OAuth to connect your Cloudinary account (the Mediaflows server requires manual API key setup). Then ask Claude to perform tasks like:

  • "Upload this image to my Cloudinary account"
  • "Generate a transformation URL that crops to 400x300 with face detection and auto quality"
  • "Analyze this product photo and suggest optimizations"
  • "Remove the background from my hero image and replace it with a gradient"
  • "Show me the Cloudinary docs for video transcoding options"
  • "Set up a Mediaflow to auto-optimize images on upload"

Other plugins

Frontend Design

Frontend design skill for UI/UX implementation.

Superpowers

Core skills library for Claude Code: TDD, debugging, collaboration patterns, and proven techniques.

Code Review

Automated code review for pull requests, using multiple specialized agents with confidence-based scoring.

Context7

Upstash Context7 MCP server for up-to-date documentation lookup. Connects to Context7's hosted remote MCP server (https://mcp.context7.com/mcp) to pull version-specific documentation and code examples directly from source repositories into your LLM context, with no local Node.js or npx required. Authenticate with Context7 when prompted.

Code Simplifier

Agent that simplifies and refines code for clarity, consistency, and maintainability while preserving functionality.

Playwright

Browser automation and end-to-end testing MCP server by Microsoft. Enables Claude to interact with web pages, take screenshots, fill forms, click elements, and perform automated browser testing workflows.