Cloudinary Asset Management

Cloudinary Asset Management MCP Server

A Model Context Protocol (MCP) server for managing your Cloudinary assets. Upload, organize, search, and transform images, videos, and other files with AI-powered tools.

Tools

  • upload-asset
  • asset-rename
  • generate-archive
  • download-asset-backup
  • delete-asset
  • list-images
  • list-videos
  • list-files
  • get-asset-details
  • asset-update
  • list-tags
  • delete-derived-assets
  • get-usage-details
  • create-asset-relations
  • delete-asset-relations
  • move-folder
  • create-folder
  • delete-folder
  • search-folders
  • search-assets
  • visual-search-assets
  • get-tx-reference
  • transform-asset
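
To show how a client might invoke one of these tools, here is a minimal sketch that builds an MCP tools/call request, which is a JSON-RPC 2.0 message carrying a tool name and an arguments object. The tool names come from the list above. The helper build_tool_call is hypothetical. This listing does not give argument schemas, so the arguments object is left empty. Transport and authentication are left out.

```python
import itertools
import json

# A subset of the tool names listed above.
KNOWN_TOOLS = {"list-tags", "search-assets", "get-asset-details"}

# Each JSON-RPC request carries an id so its reply can be matched to it.
_request_ids = itertools.count(1)


def build_tool_call(name, arguments=None):
    """Hypothetical helper: serialize an MCP tools/call request as JSON."""
    if name not in KNOWN_TOOLS:
        # Catch misspelled tool names before anything is sent.
        raise ValueError(f"unknown tool: {name}")
    return json.dumps({
        "jsonrpc": "2.0",
        "id": next(_request_ids),
        "method": "tools/call",
        "params": {"name": name, "arguments": arguments or {}},
    })


message = build_tool_call("search-assets")
print(message)
```

In practice, a client would first send a tools/list request and take each tool's name and input schema from the response instead of hard-coding them.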

Only use plugins from developers you trust. Anthropic does not control which tools developers make available and cannot verify that they will work as intended or that they won’t change.

Other plugins

Google Drive

Search, read, and upload files instantly

By Google

Gmail

Draft replies, summarize threads, and search your inbox

By Google

Google Calendar

Manage your schedule and coordinate meetings effortlessly

By Google

Microsoft 365

Access SharePoint, OneDrive, Outlook, and Teams directly in Claude

By Anthropic

Canva

Auto-connect

Search, create, autofill, and export Canva designs

By Canva

Slack

Auto-connect

Send messages, create canvases, and fetch Slack data

By Slack
