Cloudinary

Manage, transform, and deliver your images and videos

The Cloudinary MCP servers let you upload, manage, transform, and analyze your media assets.

Tools

  • upload-asset
  • asset-public_id-rename
  • download-asset
  • generate-archive
  • download-asset-backup
  • delete-asset
  • list-images
  • list-videos
  • list-files
  • get-asset-details
  • asset-update
  • list-tags
  • delete-derived-assets
  • get-usage-details
  • create-asset-relations
  • delete-asset-relations
  • move-folder
  • create-folder
  • delete-folder
  • search-folders
  • search-assets
  • visual-search-assets
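
An MCP client invokes tools like these by name. This minimal sketch shows roughly what such a request looks like, using the standard MCP JSON-RPC "tools/call" message shape. The tool names come from the list above. The helper build_tool_call is hypothetical. Check the input schema each server advertises for the real parameters.

```python
import json

# A few tool names taken from the list above.
KNOWN_TOOLS = {"get-asset-details", "search-assets", "list-images"}


def build_tool_call(request_id, name, arguments):
    """Hypothetical helper: serialize an MCP tools/call request as JSON."""
    # Reject names outside the known set before anything is sent.
    if name not in KNOWN_TOOLS:
        raise ValueError(f"unknown tool: {name}")
    return json.dumps({
        "jsonrpc": "2.0",
        "id": request_id,
        "method": "tools/call",
        "params": {"name": name, "arguments": arguments},
    })


# Fill in the arguments from the input schema the server advertises.
request = build_tool_call(1, "list-images", {})
print(request)
```

The sketch only builds the message and does not send it. A real client would typically discover tool names and schemas with a "tools/list" request rather than hard-coding them.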

Only use plugins from developers you trust. Anthropic does not control which tools developers make available and cannot verify that those tools will work as intended or that they won’t change.

Canva

Auto-connect

Search, create, autofill, and export Canva designs

By Canva

Figma

Auto-connect

Generate diagrams and better code from Figma context

By Figma

Frontend Design

Frontend design skill for UI/UX implementation

Skills · anthropics/claude-plugins-official

vidIQ

Research and create for YouTube, Instagram & TikTok

By vidIQ

Adobe

Design, combine, and edit with Adobe pro tools

By Adobe Inc.

Design

Accelerate design workflows from exploration to pixel-perfect specs: critique, design system management, UX writing, accessibility audits, research synthesis, and dev handoff.

Skills · anthropics/knowledge-work-plugins
