Cloverleaf

Bring Cloverleaf's personality insights into Claude to understand how you and your colleagues work together, and get coaching grounded in real assessment data, not generic advice.

Cloverleaf turns the personality and strengths assessments your team has already taken, including DISC, 16 Types, Enneagram, and Motivating Values, into coaching you can use in the moment, right inside Claude.

Connect your Cloverleaf account and ask about the people you work with: "How do I work best with Dana?", "Help me prep for my 1:1 with my manager," or "How should I give this feedback?" Claude looks up colleagues in your organization, pulls their assessment-based insights, and responds with specific, behavior-based guidance instead of generic advice.

Key features:

• Search your organization and open any colleague's personality and coaching profile

• See the relationship dynamics among two to four people for a specific situation, shown as an interactive card that covers where you align, where you may clash, and what each person needs

• Start an ongoing Cloverleaf coaching plan in one click, based on a topic from your conversation

• Get guidance grounded in validated assessment data, not stereotypes

Everything is permission-scoped: Claude only surfaces people and insights you're already allowed to see in Cloverleaf, and no conversation content is stored.

Requires a Cloverleaf account with completed assessments. Connecting takes seconds through a secure browser sign-in (OAuth), with no API keys to manage.

Tools

  • fetch
  • fetchUserPersonalityDynamicsPairs
  • renderCoachingFocus
  • renderRelationshipDynamics
  • search
  • startCoachingPlan

Only use plugins from developers you trust. Anthropic does not control which tools developers make available and cannot verify that they will work as intended or that they won’t change.

Gusto

Query and analyze your Gusto data

Human Resources

Streamline people operations: recruiting, onboarding, performance reviews, compensation analysis, and policy guidance. Maintain compliance and keep your team running smoothly.

Ashby

Search, analyze, and act on your recruiting data

Lattice

Lattice, wherever you work.

BambooHR

Look up employees, check time off, run reports, and manage goals and hiring

Deel

Manage your global workforce, right in Claude.
