Cloze MCP

Cloze Relationship Management

The Cloze MCP Server lets you securely access and act on your Cloze data. Whether you’re creating contacts, managing leads, prepping a listing, or launching a campaign, you can do it all through the server.

Tools

  • about_me
  • add_note
  • add_todo
  • full_content
  • person_add
  • person_change
  • person_count
  • person_find
  • person_find_steps
  • person_tags
  • person_views
  • project_add
  • project_change
  • project_count
  • project_find
  • project_find_steps
  • project_tags
  • project_views
  • save_draft
  • timeline
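
To show how a client might reach these tools, here is a minimal sketch, assuming the server follows the standard MCP convention of JSON-RPC 2.0 messages with the tools/list and tools/call methods. Only the tool names come from the list above. The helper functions are hypothetical, and authentication, session initialization, and transport are left out.

```python
import json

# Tool names copied from the listing.
CLOZE_TOOLS = {
    "about_me", "add_note", "add_todo", "full_content",
    "person_add", "person_change", "person_count", "person_find",
    "person_find_steps", "person_tags", "person_views",
    "project_add", "project_change", "project_count", "project_find",
    "project_find_steps", "project_tags", "project_views",
    "save_draft", "timeline",
}


def rpc_request(request_id, method, params=None):
    """Hypothetical helper: build a JSON-RPC 2.0 request object."""
    message = {"jsonrpc": "2.0", "id": request_id, "method": method}
    if params is not None:
        message["params"] = params
    return message


def tool_call(request_id, name, arguments):
    """Hypothetical helper: build a tools/call request for a listed tool."""
    if name not in CLOZE_TOOLS:
        raise ValueError(f"unknown tool: {name}")
    return rpc_request(
        request_id, "tools/call", {"name": name, "arguments": arguments}
    )


# Request that asks the server for its tools and their input schemas.
list_request = rpc_request(1, "tools/list")

# Arguments are left empty here; fill them in from the tool's input schema.
find_request = tool_call(2, "person_find", {})

print(json.dumps(list_request))
print(json.dumps(find_request))
```

In practice, the input schemas returned by tools/list should determine the real argument names, and that response is likely a better source of tool names than a hard-coded set, since the available tools can change.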

Only use plugins from developers you trust. Anthropic does not control which tools developers make available and cannot verify that they will work as intended or that they won’t change.

Other plugins

Shopify

Build, manage, and analyze your Shopify store

By Shopify

HubSpot

Auto-connect

CRM context for every answer, insight, and action

By HubSpot

monday.com

Auto-connect

monday.com project management & CRM for projects, tasks, portfolios, boards, workflows, milestones, dependencies, forms, dashboards, cross-project portfolio status, and critical paths.

By monday.com

[Retiring] Intuit QuickBooks

Retiring January 2027. Send QuickBooks invoices, estimates, and payment links; get reports, bills, customers, leads, payroll, benchmarks, and loans. Move to Intuit QuickBooks to keep working in Claude.

By Intuit QuickBooks

Apollo.io

Auto-connect

Find leads by hiring and funding signals, enrich contacts, and manage outreach sequences

By Apollo.io

Hostinger Connector

Manage your Hostinger services via Claude: deploy websites, launch eCommerce stores, configure domains and DNS, control virtual private servers (VPS), run email marketing campaigns, and manage your subscriptions.

By Hostinger
