Clutch.co

Find agencies, get quotes, and hire a trusted company for your next project

Clutch brings B2B service-provider discovery into Claude — helping you find, compare, and hire the right agencies and consultants with confidence. Access data on 430,000+ vetted companies across 150+ countries and 300K+ verified client reviews, spanning marketing, development, design, IT services, and more. Every profile is packed with detail: client reviews, verified ratings, pricing, services offered, and location.

Tools

  • get_service_provider_reviews
  • recommend_service_providers
  • send_message_to_provider
  • get_provider_info
  • instant_vendor_quotes

Only use plugins from developers you trust. Anthropic does not control which tools developers make available and cannot verify that they will work as intended or that they won’t change.

HubSpot

Auto-connect

CRM context for every answer, insight, and action

By HubSpot

Wispr Flow

Auto-connect

Your meetings, notes, and tasks from Wispr Flow, now available as native context for Claude.

By Wispr Flow

Notion

Auto-connect

Connect your Notion workspace to search, update, and power workflows across tools

By Notion

Atlassian

Auto-connect

Search, read, and update Jira, Confluence, Bitbucket, Loom, and other Atlassian apps with your existing Atlassian permissions.

By Atlassian

Linear

Auto-connect

Manage issues, projects, and team workflows in Linear

By Linear (Linear Orbit, Inc.)

Granola

Auto-connect

The AI notepad for meetings, now in Claude. Ask about your notes, transcripts, and meeting context.

By Granola
