CMO Studio

Put apps online from Claude Code, Cursor or any AI agent: hosting (Node.js, Python, .NET, static), Postgres databases, file storage and transactional email in one place. The agent does the work over MCP; you approve the deletes.

What’s included

  • CMO Studio: Connects to studio.cmopartners.co

  • cmo-studio: Use when the user wants to put an app, website or bot online or asks where to host it: deploying a Flask, Django, FastAPI, Node.js or Python project, running a Telegram bot 24/7, GDPR-ready hosting, m…

Small Business

Pre-built workflows to help you run and grow your small business. Supports most of the tools you already use. You approve every step that touches money or customers. Install it, then ask Claude to help you get onboarded.

Microsoft 365

Access SharePoint, OneDrive, Outlook, and Teams directly in Claude

Slack

Auto-connect

Send messages, create canvases, and fetch Slack data

Notion

Auto-connect

Connect your Notion workspace to search, update, and power workflows across tools

Supabase

Auto-connect

Manage databases, authentication, and storage

ClickUp

Auto-connect

Project management and collaboration for teams and agents
