CMS Coverage

Access the CMS Coverage Database

The CMS Coverage Connector gives Claude access to Medicare Part B coverage policies from the CMS Coverage Database, including National Coverage Determinations (NCDs) and Local Coverage Determinations (LCDs).

This server may return data governed by third-party license agreements, including those available here: https://api.coverage.cms.gov/v1/metadata/license-agreement/. By connecting to this server, you understand and agree to abide by any applicable agreements.

Tools

  • get_contractors
  • get_ncd
  • sad_exclusion_list
  • search_articles
  • search_lcds
  • search_nca_cals
  • search_ncds
  • whats_new_national
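
The listing names the tools but not their inputs. As a rough illustration, the sketch below builds the messages a client might send to discover and call one of them, assuming the server speaks the Model Context Protocol (MCP), which uses the JSON-RPC 2.0 methods `tools/list` and `tools/call`. The tool names come from the list above. The helper functions and the search term are hypothetical, and `<ARGUMENT_NAME>` is a placeholder.

```python
import json

# Tool names copied from the connector listing.
TOOLS = {
    "get_contractors",
    "get_ncd",
    "sad_exclusion_list",
    "search_articles",
    "search_lcds",
    "search_nca_cals",
    "search_ncds",
    "whats_new_national",
}


def build_list_request(request_id):
    """Hypothetical helper: serialize an MCP tools/list request (MCP is assumed)."""
    return json.dumps({"jsonrpc": "2.0", "id": request_id, "method": "tools/list"})


def build_call_request(request_id, name, arguments):
    """Hypothetical helper: serialize an MCP tools/call request (MCP is assumed)."""
    # Reject names that are not in the listing before building the message.
    if name not in TOOLS:
        raise ValueError(f"unknown tool: {name}")
    return json.dumps({
        "jsonrpc": "2.0",
        "id": request_id,
        "method": "tools/call",
        "params": {"name": name, "arguments": arguments},
    })


list_request = build_list_request(1)
# Replace <ARGUMENT_NAME> with a name from the tool's input schema.
call_request = build_call_request(2, "search_ncds", {"<ARGUMENT_NAME>": "glucose monitor"})
print(list_request)
print(call_request)
```

The sketch only serializes messages and sends nothing. Under MCP, the `tools/list` response includes an input schema for each tool, which would be the place to look up the real argument names.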

Other plugins

Vercel

Analyze, debug, and manage projects and deployments

By Vercel

PubMed

Search biomedical literature from PubMed

By Anthropic

Context7

Up-to-date docs for LLMs and AI code editors

By Context7

Stripe

Payment processing and financial infrastructure tools

By Stripe

Microsoft Learn

Search trusted Microsoft docs to power your development

By Microsoft

Clinical Trials

Access ClinicalTrials.gov data

By Anthropic
