中央社新聞 CNA TAIWAN NEWS

Bring CNA's trusted news into your AI | Taiwan CNA news, sourced answers

This connector lets Claude query CNA’s proprietary database directly, so its answers can be traced back to the original news articles.

The data comes from more than four million news releases, more than forty thousand world yearbook entries, and more than three million news photos, as well as publicly available third-party information such as government bulletins and fact-checking reports.

Requires an active account: you must sign up for a subscription plan before use.

Tools

  • cna-news-latest-category
  • cna-news-latest-newslist
  • cna-news-qsearch
  • cna-news-single
  • cna-photo-search
  • cna-video-news-search
  • cna-newscast-search
  • cna-video-footage-search
  • cna-translation-lookup
  • cna-word-map
  • fact-check-guide
  • fact-check-publish
  • fact-check-review
  • o-info-search
  • render-brief
  • render-knowledge-graph
  • render-newspaper
  • render-timeline

Only use plugins from developers you trust. Anthropic does not control which tools developers make available and cannot verify that they will work as intended or that they won’t change.
