Cobrief

Search European procurement data and manage your tender pipeline.

What’s included

Cobrief (Connector): connects to mcp.cobrief.com

Small Business

Pre-built workflows to help you run and grow your small business. Supports most of the tools you already use. You approve every step that touches money or customers. Install it, then ask Claude to help you get onboarded.

Atlassian

Auto-connect

Search, read and update Jira, Confluence, Bitbucket, Loom and other Atlassian apps with your existing Atlassian permissions.

HubSpot

Auto-connect

CRM context for every answer, insight, and action.

Linear

Auto-connect

Manage issues, projects, and team workflows in Linear.

Asana

Auto-connect

Connect to Asana to coordinate tasks, projects, and goals.

ClickUp

Auto-connect

Project management and collaboration for teams and agents.
