CockroachDB

CockroachDB plugin for Claude Code: explore schemas, write SQL, debug queries, and manage clusters

Connect Claude Code directly to your CockroachDB clusters for hands-on database work. This plugin provides three core MCP tools (execute SQL, list schemas, and list tables) that let you explore database structure, run queries, and manage data without leaving your coding session. It also includes a specialized DBA agent with deep knowledge of CockroachDB's distributed SQL internals, which can diagnose performance issues, review schema designs, analyze query plans, and plan multi-region deployments.

The plugin ships with 22+ structured skills across 9 operational domains: onboarding and migrations (MOLT fetch, replicator, and verify), observability and diagnostics (range distribution analysis, statement and transaction fingerprint profiling, live SQL activity triage), operations and lifecycle (cluster provisioning, maintenance, upgrades, health reviews), and security and governance (audit logging, TLS certificates, SSO/SCIM, CMEK encryption, compliance documentation). Built-in safety hooks validate SQL before execution and check SQL files after edits to prevent destructive operations and catch anti-patterns.

How to use: Install with "claude plugin install cockroachdb", then set your connection environment variables (COCKROACHDB_HOST, COCKROACHDB_PORT, COCKROACHDB_USER, COCKROACHDB_PASSWORD, COCKROACHDB_DATABASE).

Try prompts like: "List all tables in my database and describe their schemas", "Write an optimized query to find the top 10 customers by order volume", "Analyze the EXPLAIN plan for this slow query and suggest indexes", "Review my schema for write hotspot risks", or "Help me plan a multi-region deployment for this cluster".

Use the DBA agent for autonomous deep-dive diagnostics with prompts like "Diagnose why this query is slow" or "Check my cluster health and recommend improvements".
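
To confirm that the five connection variables are set before you start a session, a small check along these lines may help. It is a sketch: the connection_url helper, the sample values, and the sslmode=verify-full setting are assumptions, and the plugin may combine the variables differently. It relies on CockroachDB accepting PostgreSQL-style connection URLs.

```python
from urllib.parse import quote

REQUIRED = [
    "COCKROACHDB_HOST",
    "COCKROACHDB_PORT",
    "COCKROACHDB_USER",
    "COCKROACHDB_PASSWORD",
    "COCKROACHDB_DATABASE",
]


def connection_url(env):
    """Hypothetical helper: validate the variables and build a connection URL."""
    missing = [name for name in REQUIRED if not env.get(name)]
    if missing:
        raise ValueError("missing: " + ", ".join(missing))
    # Percent-encode credentials so characters such as @ or / do not break the URL.
    user = quote(env["COCKROACHDB_USER"], safe="")
    password = quote(env["COCKROACHDB_PASSWORD"], safe="")
    host, port = env["COCKROACHDB_HOST"], env["COCKROACHDB_PORT"]
    database = env["COCKROACHDB_DATABASE"]
    # sslmode=verify-full is an assumption for a TLS-secured cluster.
    return f"postgresql://{user}:{password}@{host}:{port}/{database}?sslmode=verify-full"


# Placeholder values for illustration only.
sample = {
    "COCKROACHDB_HOST": "localhost",
    "COCKROACHDB_PORT": "26257",
    "COCKROACHDB_USER": "app_user",
    "COCKROACHDB_PASSWORD": "p@ss",
    "COCKROACHDB_DATABASE": "defaultdb",
}
url = connection_url(sample)
print(url)
# prints postgresql://app_user:p%40ss@localhost:26257/defaultdb?sslmode=verify-full
```

To check your real shell environment, pass os.environ instead of the sample dictionary, and avoid printing the result, since it contains the password.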

Other plugins

Frontend Design

Frontend design skill for UI/UX implementation

Superpowers

Core skills library for Claude Code: TDD, debugging, collaboration patterns, and proven techniques

Code Review

Automated code review for pull requests using multiple specialized agents with confidence-based scoring

Context7

Upstash Context7 MCP server for up-to-date documentation lookup. Connects to Context7's hosted remote MCP server (https://mcp.context7.com/mcp), with no local Node.js or npx required, to pull version-specific documentation and code examples directly from source repositories into your LLM context. Authenticate with Context7 when prompted.

Code Simplifier

Agent that simplifies and refines code for clarity, consistency, and maintainability while preserving functionality

Playwright

Browser automation and end-to-end testing MCP server by Microsoft. Enables Claude to interact with web pages, take screenshots, fill forms, click elements, and perform automated browser testing workflows.