CoCounsel Legal

CoCounsel Legal delivers comprehensive Westlaw Deep Research reports with inline, linked citations to Westlaw and Practical Law sources.

What’s included

  • cocounsel-legal:deep-research
    Use this skill whenever a user specifically requests legal research or Westlaw Deep Research, asks for CoCounsel Legal or cocounsel legal support, or asks a question that requires explaining, analyzin…

Vercel

Auto-connect

Analyze, debug, and manage projects and deployments

Context7

Up-to-date docs for LLMs and AI code editors

Small Business

Pre-built workflows to help you run and grow your small business. Supports most of the tools you already use. You approve every step that touches money or customers. Install it, then ask Claude to help you get onboarded.

Stripe

Payment processing and financial infrastructure tools

IP Legal

Runs first-pass trademark clearance and freedom-to-operate triage, screens invention disclosures for initial patentability, drafts and triages cease-and-desist letters and DMCA takedowns (send and respond), checks open source compliance, reviews IP clauses, and tracks registrations and renewal deadlines.

Litigation Legal

Manages the litigation portfolio (matters, deadlines, holds, demands, outside counsel) and does the work: claim charts (patent and civil), chronologies, deposition prep, privilege logs, and brief drafting. Adapts to how you practice litigation: in-house, at a firm, or solo.
