CoCounsel Legal

Thomson Reuters CoCounsel Legal, in Claude

CoCounsel Legal delivers fiduciary-grade agentic AI, built on the authority of Westlaw and the guidance of Practical Law.

To use the CoCounsel Legal connector, you must have a CoCounsel Legal license and a Thomson Reuters Account, and you must have switched to the next generation of CoCounsel.

The connector is offered as a pilot and may be modified, suspended, or withdrawn at any time, in whole or in part, without notice.

Connector use is governed by your organization’s agreement with Thomson Reuters for CoCounsel Legal (“Agreement”) and the terms on this page (“Usage Terms”). Thomson Reuters content, and any output containing it, that you access through the connector remains Thomson Reuters content and stays subject to the Agreement and Usage Terms. Connecting through the connector does not give you any additional rights to Thomson Reuters content, and you may use it only for your organization’s ordinary internal business purposes.

You must not, whether directly or through any tool, agent, model, or interface (including a Model Context Protocol (MCP) connection):

(i) provide or make Thomson Reuters content available to another Professional AI Tool (meaning a third-party application or service whose primary purpose is to perform legal, audit, tax, compliance, or accounting research, analysis, drafting, summarization, automation, or similar tasks using artificial intelligence); or

(ii) use Thomson Reuters content to train, fine-tune, or improve any AI or machine-learning model, or as a knowledge base, index, embeddings store, or retrieval or inference source for any AI system (including for retrieval-augmented generation).

You are responsible for configuring your connected environment so that Thomson Reuters content is not routed or exposed to any such tool, including by not relying on any “always allow” or “auto-approve” setting that would permit it.
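
One way to picture that configuration is a routing gate that checks where a piece of output came from before passing it on. The following is a minimal sketch, assuming your environment can record which tools contributed to each output and can classify each destination. The five tool names come from this page; the destination categories, the `route_decision` function, and its return values are hypothetical and are not part of the connector or of Claude.

```python
# Tool names listed for the connector on this page.
COCOUNSEL_TOOLS = frozenset({
    "start_cocounsel_chat",
    "ask_cocounsel",
    "upload_file",
    "list_cocounsel_files",
    "get_cocounsel_output",
})

# Hypothetical destination categories mirroring restrictions (i) and (ii).
BLOCKED_DESTINATIONS = frozenset({
    "professional_ai_tool",  # restriction (i)
    "model_training",        # restriction (ii): train, fine-tune, improve
    "retrieval_index",       # restriction (ii): knowledge base, embeddings, RAG
})


def route_decision(source_tools: set[str], destination: str) -> str:
    """Hypothetical gate returning 'allow', 'deny', or 'ask_user'.

    source_tools holds every tool that contributed to the output, so a
    derived output is treated the same way as the content it came from.
    """
    if COCOUNSEL_TOOLS.isdisjoint(source_tools):
        return "allow"  # no connector tool contributed to this output
    if destination in BLOCKED_DESTINATIONS:
        return "deny"  # blocked outright, with no approval prompt
    return "ask_user"  # connector output is never approved automatically
```

In this sketch, output that passed through a connector tool never returns "allow", so a destination the gate does not recognize falls back to a manual check rather than an "always allow" rule.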

By installing, enabling, or using the connector, you accept these terms for your organization; if not, do not use it.

Tools

  • start_cocounsel_chat
  • ask_cocounsel
  • upload_file
  • list_cocounsel_files
  • get_cocounsel_output

Only use plugins from developers you trust. Anthropic does not control which tools developers make available and cannot verify that they will work as intended or that they won’t change.
