Codacy

Codacy skills for Claude Code: query issues, enrich code reviews, and configure Codacy for your project.

What’s included

  • codacy-analysis-cli: Uses the Codacy Analysis CLI to run local static analysis on repositories or specific files. Handles installation, initialization, dependency management, dry-runs, and analysis with JSON output. Use w…
  • codacy-cloud-cli: Uses the Codacy Cloud CLI to query repositories, issues, security findings, pull requests, tools, and patterns on Codacy Cloud. Use whenever the user mentions Codacy, asks about code quality metrics,…
  • codacy-code-review: Enriches pull request code reviews with Codacy data (quality issues, security findings, coverage, and duplication). Use whenever the user asks to review a PR, check what a pull request introduced, ver…
  • configure-codacy: Tailors Codacy configuration to a project by discovering its stack, enabling the right tools and patterns, running analysis, and intelligently reducing noise: disabling irrelevant or noisy patterns,…
  • configure-codacy-cloud: Tunes an existing Codacy Cloud repository's configuration directly on the cloud, without local analysis, by importing the current config, suggesting higher-signal tools and patterns, reanalyzing, and…
  • setup-coverage: Sets up test coverage reporting in a repository and configures upload to Codacy. Detects testing frameworks, CI/CD pipelines, and coverage gaps, then adds the missing pieces to generate and upload cov…

Supabase

Auto-connect

Manage databases, authentication, and storage

Superpowers

Core skills library for Claude Code: TDD, debugging, collaboration patterns, and proven techniques

Vercel

Auto-connect

Analyze, debug, and manage projects and deployments

Cloudflare

Build websites and applications, and manage your Cloudflare account

Playwright

Browser automation and end-to-end testing MCP server by Microsoft. Enables Claude to interact with web pages, take screenshots, fill forms, click elements, and perform automated browser testing workflows.

Datadog

Auto-connect

Debug and resolve issues using Datadog telemetry
