Code Modernization

Guided modernization for any legacy codebase. Start with /modernize to get an assessment, an interactive map, the business rules mined from the code, and a plan for you to approve. Then proceed with an upgrade, a rewrite, or a rebuild, backed by independent proof that the new code behaves like the old. Includes security hardening, a one-page report, specialist agents, and an optional live progress pane (early access).

  • Installs: 5,860

Modernize legacy codebases (COBOL, legacy Java/C++, monolith web apps) with a structured assess / map / extract-rules / reimagine / transform / harden workflow and specialist review agents
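
One common way to check that new code behaves like the old is differential testing: run both versions on the same inputs and report every disagreement. The following is a minimal sketch of that idea, not the plugin's own verification method, which this listing does not describe. The names legacy_interest, modern_interest, and find_mismatches, and the interest rule itself, are hypothetical.

```python
import random
from decimal import ROUND_DOWN, Decimal
from typing import Callable, Iterable


def legacy_interest(cents: int, rate_bp: int) -> int:
    """Hypothetical legacy rule: integer floor division, rate in basis points."""
    return cents * rate_bp // 10_000


def modern_interest(cents: int, rate_bp: int) -> int:
    """Hypothetical rewrite: Decimal arithmetic, truncated toward zero."""
    amount = Decimal(cents) * Decimal(rate_bp) / Decimal(10_000)
    return int(amount.quantize(Decimal("1"), rounding=ROUND_DOWN))


def find_mismatches(
    old: Callable[..., int],
    new: Callable[..., int],
    cases: Iterable[tuple],
) -> list:
    """Hypothetical helper: return (args, old, new) for every disagreement."""
    mismatches = []
    for args in cases:
        expected, actual = old(*args), new(*args)
        if expected != actual:
            mismatches.append((args, expected, actual))
    return mismatches


# A fixed seed keeps the generated cases reproducible between runs.
rng = random.Random(0)
positive_cases = [
    (rng.randrange(10**9), rng.randrange(2_000)) for _ in range(1_000)
]

# For non-negative inputs, flooring and truncating give the same result.
print(find_mismatches(legacy_interest, modern_interest, positive_cases))  # []

# A negative balance exposes the difference: -1.5 floors to -2, truncates to -1.
print(find_mismatches(legacy_interest, modern_interest, [(-150, 100)]))
# [((-150, 100), -2, -1)]
```

The check is only as strong as its inputs: the 1,000 random non-negative cases all agree, and only the hand-picked negative balance reveals the change in rounding behavior.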

Other plugins

Frontend Design

Frontend design skill for UI/UX implementation

Superpowers

Core skills library for Claude Code: TDD, debugging, collaboration patterns, and proven techniques

Code Review

Automated code review for pull requests using multiple specialized agents with confidence-based scoring

Context7

Upstash Context7 MCP server for up-to-date documentation lookup. Connects to Context7's hosted remote MCP server (https://mcp.context7.com/mcp) to pull version-specific documentation and code examples directly from source repositories into your LLM context. No local Node.js or npx is required. Authenticate with Context7 when prompted.

Code Simplifier

Agent that simplifies and refines code for clarity, consistency, and maintainability while preserving functionality

Playwright

Microsoft's MCP server for browser automation and end-to-end testing. Lets Claude interact with web pages, take screenshots, fill forms, click elements, and run automated browser testing workflows.