Code Review

Automated code review for pull requests using multiple specialized agents with confidence-based scoring

  • Installs: 438,525

Automates pull request code review with specialized agents working in parallel. Five independent reviewers each examine your changes from a different angle: CLAUDE.md compliance, bug detection, git history context, comments on previous PRs, and code comment verification. Each finding receives a confidence score from 0 to 100, and only high-confidence issues (default threshold: 80) are posted as comments, which cuts down on false positives and review noise.
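The review-then-filter flow can be pictured with a minimal Python sketch. It is not the plugin's code: the Finding type, the two toy reviewers (standing in for the five agents), their scores, and the use of a thread pool are all hypothetical. Only the 0 to 100 scale and the default threshold of 80 come from the description above; treating a score of exactly 80 as passing is an assumption.

```python
from concurrent.futures import ThreadPoolExecutor
from dataclasses import dataclass
from typing import Callable

DEFAULT_THRESHOLD = 80  # default stated in the plugin description


@dataclass(frozen=True)
class Finding:  # hypothetical structure, for illustration only
    reviewer: str
    message: str
    confidence: int  # 0 to 100


Reviewer = Callable[[str], list[Finding]]


def bug_reviewer(diff: str) -> list[Finding]:
    """Hypothetical stand-in for the bug detection agent."""
    if "except:" in diff:
        return [Finding("bugs", "Bare except hides errors", 90)]
    return []


def comment_reviewer(diff: str) -> list[Finding]:
    """Hypothetical stand-in for the code comment agent."""
    if "TODO" in diff:
        return [Finding("comments", "TODO may be stale", 40)]
    return []


def review(diff: str, reviewers: list[Reviewer],
           threshold: int = DEFAULT_THRESHOLD) -> list[Finding]:
    # Run every reviewer concurrently on the same diff.
    with ThreadPoolExecutor(max_workers=max(1, len(reviewers))) as pool:
        batches = list(pool.map(lambda reviewer: reviewer(diff), reviewers))
    # Assumption: a score equal to the threshold is kept.
    return [f for batch in batches for f in batch if f.confidence >= threshold]


diff = "+    except:\n+        pass  # TODO handle this\n"
to_post = review(diff, [bug_reviewer, comment_reviewer])
print([f.message for f in to_post])  # ['Bare except hides errors']
```

Both toy reviewers report something, but only the finding scored 90 clears the threshold; the one scored 40 is dropped before anything is posted.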

The plugin skips PRs that don't need review: closed, draft, automated, and already-reviewed pull requests. Each comment links directly to the code in question on GitHub, using the full commit SHA and a line range.
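A small sketch of the skip rules and the link format, assuming each PR's state is already available as four booleans. The PullRequest type, its field names, both helper functions, and the owner, repository, path, and SHA values are hypothetical. The URL follows GitHub's permalink shape (blob/SHA/path#Lstart-Lend), and the check assumes a 40-character SHA-1 commit hash.

```python
import re
from dataclasses import dataclass


@dataclass(frozen=True)
class PullRequest:  # hypothetical fields mirroring the four skip cases
    closed: bool = False
    draft: bool = False
    automated: bool = False
    already_reviewed: bool = False


def needs_review(pr: PullRequest) -> bool:
    """Return False if any one of the skip conditions applies."""
    return not (pr.closed or pr.draft or pr.automated or pr.already_reviewed)


def permalink(owner: str, repo: str, sha: str, path: str,
              start: int, end: int) -> str:
    """Build a GitHub link to lines start..end of a file at one commit."""
    # Assumption: a full SHA is 40 lowercase hex characters.
    if not re.fullmatch(r"[0-9a-f]{40}", sha):
        raise ValueError("expected a full 40-character commit SHA")
    return f"https://github.com/{owner}/{repo}/blob/{sha}/{path}#L{start}-L{end}"


sha = "a1" * 20  # placeholder SHA, not a real commit
link = permalink("example-org", "example-repo", sha, "src/app.py", 10, 14)

print(needs_review(PullRequest(draft=True)))  # False
print(needs_review(PullRequest()))  # True
print(link)
```

Linking to a commit SHA instead of a branch name keeps the link pointing at the reviewed lines even after new commits land on the branch.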

How to use: Run /code-review on any PR branch to start the review. The plugin analyzes your changes, scores potential issues, and posts actionable feedback directly to GitHub. To change the confidence threshold or the focus areas (security, performance, accessibility), edit the command configuration.
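To get a feel for how the confidence threshold works, here is a rough model in Python. It does not show the plugin's configuration format. The select function and the sample findings are made up for illustration.

```python
# Hypothetical findings as (confidence, message) tuples.
FINDINGS = [
    (95, "Query built from unescaped input"),
    (85, "Database call inside a loop"),
    (70, "Image is missing alt text"),
]


def select(findings, threshold=80):
    """Return messages that meet the threshold."""
    return [
        message
        for confidence, message in findings
        if confidence >= threshold
    ]


default_run = select(FINDINGS)                        # the findings scored 95 and 85
lower_bar = select(FINDINGS, threshold=60)            # all three findings

print(len(default_run), len(lower_bar))  # 2 3
```

Under this model, lowering the threshold surfaces more findings at the cost of more noise. Focus areas are customized by editing commands/code-review.md to add or modify agent tasks.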

Other plugins

Frontend Design

Frontend design skill for UI/UX implementation

Superpowers

Core skills library for Claude Code: TDD, debugging, collaboration patterns, and proven techniques

Context7

Upstash Context7 MCP server for up-to-date documentation lookup. Connects to Context7's hosted remote MCP server (https://mcp.context7.com/mcp) to pull version-specific documentation and code examples directly from source repositories into your LLM context. No local Node.js or npx is required. Authenticate with Context7 when prompted.

Code Simplifier

Agent that simplifies and refines code for clarity, consistency, and maintainability while preserving functionality

Playwright

Browser automation and end-to-end testing MCP server by Microsoft. Lets Claude interact with web pages, take screenshots, fill forms, click elements, and run automated browser tests.

GitHub

Official GitHub MCP server for repository management. Create issues, manage pull requests, review code, search repositories, and interact with GitHub's full API directly from Claude Code.