Code Simplifier

Agent that simplifies and refines code for clarity, consistency, and maintainability while preserving functionality

  • Installs: 346,763

Code Simplifier is an autonomous agent that refines your code for clarity, consistency, and maintainability. It focuses on recently modified code, making targeted improvements while preserving the original behavior.
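
To make "preserving behavior" concrete, here is a minimal sketch of one way you might check a simplification yourself: run the old and new versions of a function on the same inputs and collect any disagreements. The shipping rule, its thresholds, and all names (shippingCostBefore, shippingCostAfter, findMismatches) are hypothetical, and this is not a description of how the agent verifies its own edits.

```typescript
// Hypothetical example: all names, prices, and thresholds are assumptions.
type ShippingFn = (total: number, isMember: boolean) => number;
type OrderCase = [number, boolean];

// Before: nested branches that assign to a mutable variable.
function shippingCostBefore(total: number, isMember: boolean): number {
  let cost = 0;
  if (total < 50) {
    if (isMember) {
      cost = 3;
    } else {
      cost = 6;
    }
  } else {
    cost = 0;
  }
  return cost;
}

// After: same condition, one level of nesting, no mutable variable.
function shippingCostAfter(total: number, isMember: boolean): number {
  if (total < 50) {
    return isMember ? 3 : 6;
  }
  return 0;
}

// Returns every input on which the two versions disagree.
function findMismatches(
  before: ShippingFn,
  after: ShippingFn,
  cases: OrderCase[],
): OrderCase[] {
  return cases.filter(
    ([total, isMember]) => before(total, isMember) !== after(total, isMember),
  );
}

// Typical values, both sides of the boundary, and NaN as an edge case.
const orderCases: OrderCase[] = [
  [0, true],
  [49.99, false],
  [50, true],
  [120, false],
  [NaN, true],
];

const mismatches = findMismatches(shippingCostBefore, shippingCostAfter, orderCases);
console.log(mismatches.length); // prints 0
```

The rewrite keeps the original total < 50 test on purpose. Flipping it to an early return on total >= 50 looks equivalent but changes the result for NaN, because both comparisons are false for NaN. Sampled inputs can reveal such differences, but they cannot prove that none exist.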

The agent follows established coding standards, including ES modules, function declarations with explicit returns, and React best practices. It reduces nesting depth, eliminates redundant code, improves variable and function names, and replaces nested ternaries with clearer conditional structures such as switch statements.
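
A minimal sketch of the nested-ternary rewrite might look like the following. The JobState type, its labels, and both function names are hypothetical, "explicit returns" is assumed here to mean a declared return type plus return statements, and the agent's actual output may differ.

```typescript
// Hypothetical example: the type, labels, and function names are assumptions.
type JobState = "queued" | "running" | "failed" | "done";

// Before: arrow function, terse names, implicit return, nested ternaries.
const lbl = (s: JobState) =>
  s === "queued"
    ? "Waiting"
    : s === "running"
      ? "In progress"
      : s === "failed"
        ? "Error"
        : "Complete";

// After: function declaration, descriptive names, declared return type
// (assumed reading of "explicit returns"), and one branch per case.
function getJobStateLabel(state: JobState): string {
  switch (state) {
    case "queued":
      return "Waiting";
    case "running":
      return "In progress";
    case "failed":
      return "Error";
    default:
      // Mirrors the final else branch of the ternary chain.
      return "Complete";
  }
}

console.log(lbl("failed"), getJobStateLabel("failed")); // prints "Error Error"
```

Using default rather than case "done" keeps the catch-all behavior of the ternary chain, so an unexpected value at runtime still maps to "Complete".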

How to use: The agent works proactively on your recently modified code. You can also ask it to review specific files or code sections with prompts such as "simplify this component" or "refine the recently changed functions for clarity."
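
As a rough illustration of what a prompt like "refine the recently changed functions for clarity" could be aiming for, the sketch below removes redundant steps and improves naming. The CartItem shape, the sample data, and both function names are hypothetical, and the "after" version is hand-written rather than real agent output.

```typescript
// Hypothetical example: the interface, data, and function names are assumptions.
interface CartItem {
  price: number;
  quantity: number;
  inStock: boolean;
}

// Before: vague names, a temporary array, and a needless length check.
function calc(arr: CartItem[]): number {
  const tmp: CartItem[] = [];
  for (let i = 0; i < arr.length; i++) {
    if (arr[i].inStock === true) {
      tmp.push(arr[i]);
    }
  }
  let r = 0;
  if (tmp.length > 0) {
    for (let i = 0; i < tmp.length; i++) {
      r = r + tmp[i].price * tmp[i].quantity;
    }
  }
  return r;
}

// After: a single pass that sums price times quantity for in-stock items.
function sumInStockTotal(items: CartItem[]): number {
  let total = 0;
  for (const item of items) {
    if (item.inStock) {
      total += item.price * item.quantity;
    }
  }
  return total;
}

const cart: CartItem[] = [
  { price: 10, quantity: 2, inStock: true },
  { price: 5, quantity: 1, inStock: false },
  { price: 4, quantity: 3, inStock: true },
];

console.log(calc(cart), sumInStockTotal(cart)); // prints "32 32"
```

A rename like this only preserves behavior if every call site is updated too, so it is worth checking the diff before committing.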

Other plugins

Frontend Design

Frontend design skill for UI/UX implementation

Superpowers

Core skills library for Claude Code: TDD, debugging, collaboration patterns, and proven techniques

Code Review

Automated code review for pull requests using multiple specialized agents with confidence-based scoring

Context7

Upstash Context7 MCP server for up-to-date documentation lookup. Connects to Context7's hosted remote MCP server (https://mcp.context7.com/mcp) to pull version-specific documentation and code examples directly from source repositories into your LLM context. No local Node.js or npx is required. Authenticate with Context7 when prompted.

Playwright

Browser automation and end-to-end testing MCP server by Microsoft. Enables Claude to interact with web pages, take screenshots, fill forms, click elements, and perform automated browser testing workflows.

GitHub

Official GitHub MCP server for repository management. Create issues, manage pull requests, review code, search repositories, and interact with GitHub's full API directly from Claude Code.