CodeRabbit

AI code review in Claude Code, powered by CodeRabbit

  • Installs: 32,361

CodeRabbit brings AI-powered code review directly into Claude Code. It acts as an external reviewer, combining a specialized AI architecture with 40+ integrated static analyzers to provide a second perspective that catches bugs, security vulnerabilities, logic errors, and edge cases. The plugin performs context-aware analysis using abstract syntax tree (AST) parsing and code graph relationships, and it automatically incorporates your CLAUDE.md and project coding guidelines into reviews.
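
To show why AST parsing and a code graph add context, here is a minimal sketch using Python's standard ast module. It is not CodeRabbit's implementation: the eval rule, the simple call graph standing in for a code graph, the helper names (analyze, callers_of), and the sample source are all hypothetical.

```python
import ast


def analyze(source):
    """Hypothetical helper: return (findings, call_graph) for Python source."""
    findings = []
    call_graph = {}
    for func in ast.walk(ast.parse(source)):
        if not isinstance(func, ast.FunctionDef):
            continue
        callees = set()
        # Only direct calls by bare name are tracked; method calls are ignored.
        for node in ast.walk(func):
            if isinstance(node, ast.Call) and isinstance(node.func, ast.Name):
                callees.add(node.func.id)
                # Assumed example rule: flag any call to eval().
                if node.func.id == "eval":
                    findings.append((func.name, node.lineno, "call to eval"))
        call_graph[func.name] = callees
    return findings, call_graph


def callers_of(name, call_graph):
    """Hypothetical helper: list the functions that directly call `name`."""
    return sorted(caller for caller, callees in call_graph.items() if name in callees)


# Hypothetical code under review.
SAMPLE = """\
def parse(text):
    return eval(text)

def handler(request):
    return parse(request)
"""

findings, graph = analyze(SAMPLE)
print(findings)                    # [('parse', 2, 'call to eval')]
print(callers_of("parse", graph))  # ['handler']
```

The AST locates the risky call, and the graph shows that handler reaches it through parse, which a line-by-line diff would not reveal.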

Review results are grouped by severity level: Critical findings (security issues and bugs), Suggestions (code improvements), and Positive feedback (code strengths). When code generation instructions are available for a finding, the plugin can apply the recommended fix automatically.
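
One way to picture this structure is the sketch below, which groups findings by the three levels and selects those eligible for an automatic fix. The Finding record, its field names, the helpers, and the sample messages are assumptions for illustration, not CodeRabbit's output schema.

```python
from dataclasses import dataclass
from enum import IntEnum
from typing import Optional


class Severity(IntEnum):
    # Declared from most to least urgent; iteration follows this order.
    CRITICAL = 0    # security issues and bugs
    SUGGESTION = 1  # code improvements
    POSITIVE = 2    # code strengths


@dataclass(frozen=True)
class Finding:
    """Hypothetical record, not CodeRabbit's schema."""
    severity: Severity
    message: str
    fix_instructions: Optional[str] = None  # assumed field for code generation instructions


def group_by_severity(findings):
    """Bucket findings by level, keeping empty levels in the result."""
    groups = {level: [] for level in Severity}
    for finding in findings:
        groups[finding.severity].append(finding)
    return groups


def auto_fixable(findings):
    """Keep only the findings that carry fix instructions."""
    return [f for f in findings if f.fix_instructions is not None]


# Hypothetical review results.
review = [
    Finding(Severity.POSITIVE, "Clear function names"),
    Finding(Severity.CRITICAL, "SQL built by string concatenation", "Use a parameterized query"),
    Finding(Severity.SUGGESTION, "Extract the duplicated loop"),
]

for level, items in group_by_severity(review).items():
    print(level.name, [f.message for f in items])
print("Auto-fixable:", [f.message for f in auto_fixable(review)])
```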

How to use: Run /coderabbit:review to review your code changes. You can also ask in natural language: "Review my code", "Check for security issues", or "What's wrong with my changes?" The review command supports several scopes: all changes, only committed changes, only uncommitted changes, or a comparison against a specific branch such as main.

Prerequisites: Install and authenticate the CodeRabbit CLI before using the plugin. The plugin is free to use and works in any Git repository.
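
A minimal preflight sketch can check part of this setup: that the CLI is on your PATH and that you are inside a Git repository. The executable name coderabbit is an assumption, the preflight helper is hypothetical, and authentication is not checked.

```python
import shutil
import subprocess


def preflight(cli_name="coderabbit", cwd="."):
    """Hypothetical helper: return a list of setup problems (empty if none found)."""
    problems = []

    # Assumption: the CodeRabbit CLI installs an executable named `coderabbit`.
    if shutil.which(cli_name) is None:
        problems.append(f"{cli_name} is not on PATH; install the CodeRabbit CLI")

    if shutil.which("git") is None:
        problems.append("git is not on PATH")
    else:
        # Prints "true" when cwd is inside a Git working tree.
        result = subprocess.run(
            ["git", "rev-parse", "--is-inside-work-tree"],
            cwd=cwd,
            capture_output=True,
            text=True,
        )
        if result.stdout.strip() != "true":
            problems.append("not inside a Git working tree")

    return problems


for problem in preflight():
    print("Fix before running /coderabbit:review:", problem)
```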

Other plugins

Frontend Design

Frontend design skill for UI/UX implementation

Superpowers

Core skills library for Claude Code: TDD, debugging, collaboration patterns, and proven techniques

Code Review

Automated code review for pull requests using multiple specialized agents with confidence-based scoring

Context7

Upstash Context7 MCP server for up-to-date documentation lookup. Connects to Context7's hosted remote MCP server (https://mcp.context7.com/mcp) to pull version-specific documentation and code examples directly from source repositories into your LLM context. No local Node.js or npx is required. Authenticate with Context7 when prompted.

Code Simplifier

Agent that simplifies and refines code for clarity, consistency, and maintainability while preserving functionality

Playwright

Browser automation and end-to-end testing MCP server by Microsoft. Enables Claude to interact with web pages, take screenshots, fill forms, click elements, and perform automated browser testing workflows.