Codesign

CoDesign gives AI agents like Claude Code, Codex and PI a real design engine that produces editable designs, not flat images. Bring in what you have: InDesign, Photoshop, PowerPoint and PDF files stay editable. It exports print-ready PDFs (CMYK, bleed) and videos. Every design opens in a built-in editor for manual fixes. It runs on your machine and needs no account.

What’s included

  • Codesign: Runs on your computer

  • animate: Use when an existing CoDesign design should move ("animate this", "make it move", "turn this post/poster/carousel into a video", "motion version", "make a loop of this"). Turns a still single- or mult…
  • api: Authoritative TypeScript signatures for the CE.SDK CreativeEngine. Use this skill whenever you need the exact signature, parameter types, or return type of an `engine.*` method, especially before cal…
  • brand: Use when applying a brand kit / brand style to an existing CoDesign / CE.SDK design: a rules-governed restyle (recolor + refont + logo + treatment by role), not a free-form style change; when a resty…
  • create: Use when the user asks to create / generate / make a NEW design from a prompt: a deck or slides, poster, flyer, social post, business card, a video (animated post, reel, clip with music or voiceover)…
  • formats: Canvas-format reference for CoDesign designs, one file per screen/print format (ig-post, ig-square, ig-story, tiktok, yt-shorts, widescreen, linkedin-post, x-post, youtube-thumbnail, deck, poster, fl…
  • guide: Look up CE.SDK Node.js reference docs, guides, and configuration pages: prose explanations, recipes, and concept docs for everything the engine can do (text, fills, colors, export, video, templates,…

Adobe

Design, combine, and edit with Adobe pro tools

Canva

Search, create, autofill, and export Canva designs

Figma

Generate diagrams and better code from Figma context

Frontend Design

Frontend design skill for UI/UX implementation

Design

Accelerate design workflows: critique, design system management, UX writing, accessibility audits, research synthesis, and dev handoff. From exploration to pixel-perfect specs.

Small Business

Pre-built workflows to help you run and grow your small business. Supports most of the tools you already use. You approve every step that touches money or customers. Install it, then ask Claude to help you get onboarded.
