Codetenet

A comprehensive, language-agnostic software engineering skill that guides AI coding agents through architecture, implementation, debugging, refactoring, security, performance, testing, and code reviews using established engineering principles and laws.

  • Developer tier: Verified (verified plugins come from developers whose identity Anthropic has verified)
  • Made by: Kasadara Technology Solutions
  • Categories: Engineering, Code

What’s included

software-engineering (Skill): Review or improve software engineering decisions and code quality using established principles and laws. Use when the user requests architecture evaluation, implementation planning, code review, debug…

Other plugins

Superpowers

Core skills library for Claude Code: TDD, debugging, collaboration patterns, and proven techniques

Supabase

Auto-connect

Manage databases, authentication, and storage

Cloudflare

Build websites and applications, and manage your Cloudflare account

Playwright

Microsoft's MCP server for browser automation and end-to-end testing. Enables Claude to interact with web pages, take screenshots, fill forms, click elements, and run automated browser testing workflows.

Atlassian

Auto-connect

Search, read and update Jira, Confluence, Bitbucket, Loom and other Atlassian apps with your existing Atlassian permissions.

Figma

Auto-connect

Generate diagrams and better code from Figma context
