CodeWords

Build AI agents and automations by chatting

CodeWords lets you build, deploy, and run automation workflows and websites directly from a conversation. Describe what you want to automate or build, and CodeWords handles the rest: writing the code, connecting your services, deploying to the cloud, and scheduling runs. Build full-stack web apps deployed to your own URL, or backend automations that connect to Slack, Gmail, Notion, and hundreds of other services.

Tools

  • consult_docs
  • search_templates
  • edit_service
  • deploy_service
  • validate_service
  • run_code
  • get_workflow_requests
  • get_workflow_logs
  • get_workflow_output
  • cancel_workflow
  • list_user_secrets
  • get_user_secret
  • set_user_secret
  • delete_user_secret
  • run_workflow
  • view_service_code
  • list_service_implementations
  • set_active_implementation
  • list_user_services
  • todo_write

Only use plugins from developers you trust. Anthropic does not control which tools developers make available and cannot verify that they will work as intended or that they won’t change.

Other plugins

Lovable

Auto-connect

Build, iterate, inspect, and deploy Lovable apps

By Lovable

Supabase

Auto-connect

Manage databases, authentication, and storage

By Supabase

Netlify

Create, deploy, manage, and secure websites on Netlify

By Netlify

Figma

Auto-connect

Generate diagrams and better code from Figma context

By Figma

Shopify

Build, manage, and analyze your Shopify store

By Shopify

ElevenLabs

Manage your ElevenAgents voice agents in your chat

By ElevenLabs
