CodSpeed

  • Made by CodSpeed
  • Installs: 902

CodSpeed is the all-in-one performance testing toolkit. Dive into benchmarking results, flamegraphs, and performance comparisons. Through the CodSpeed MCP server, give Claude granular profiling context so it can pinpoint bottlenecks and autonomously iterate on performance.

Google Drive

Search, read, and upload files instantly

Gmail

Draft replies, summarize threads, and search your inbox

Google Calendar

Manage your schedule and coordinate meetings effortlessly

Microsoft 365

Access SharePoint, OneDrive, Outlook, and Teams directly in Claude

Canva

Auto-connect

Search, create, autofill, and export Canva designs

Slack

Auto-connect

Send messages, create canvases, and fetch Slack data
