Coefficient SuperAgent

The data agent built for everyone. Ask about your company's data and get answers the way your data team would give them, with the lineage to prove it.

Coefficient SuperAgent is the data agent built for everyone. It answers questions about your business data, such as pipeline, revenue and customers, using the systems your company already runs on. It shows the results as charts, dashboards and data tables right in Claude.

Make your company fluent in numbers. Ask a question in plain language, such as "What was new pipeline by region last quarter?", and SuperAgent answers it the way your data team would.

Your business context in every answer. SuperAgent learns your systems, metrics, business rules and fiscal calendar. Your data team can review and certify that context, so every answer reflects how your business actually operates.
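
To see why the fiscal calendar matters, consider how "last quarter" turns into a date range. This is a minimal sketch, not SuperAgent's implementation. It assumes quarters of three whole months (not a 4-4-5 calendar), and the function name, parameters and dates are hypothetical.

```python
from datetime import date, timedelta


def last_fiscal_quarter(today: date, fy_start_month: int) -> tuple[date, date]:
    """Hypothetical helper: first and last day of the previous fiscal quarter.

    Assumption: each quarter is three whole calendar months.
    """
    # Months elapsed since the current fiscal quarter began (0, 1 or 2).
    months_into_quarter = (today.month - fy_start_month) % 3
    # A running month index makes year boundaries simple to cross.
    current = today.year * 12 + (today.month - 1) - months_into_quarter

    def first_of(index: int) -> date:
        return date(index // 12, index % 12 + 1, 1)

    return first_of(current - 3), first_of(current) - timedelta(days=1)


asked_on = date(2025, 4, 15)  # illustrative date
january_fy = last_fiscal_quarter(asked_on, fy_start_month=1)
february_fy = last_fiscal_quarter(asked_on, fy_start_month=2)
print(*january_fy)   # 2025-01-01 2025-03-31
print(*february_fy)  # 2024-11-01 2025-01-31
```

The same question, asked on the same day, covers different months depending on when the fiscal year starts.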

Analysis you can trust. For every answer, SuperAgent shows which source data it queried and which filters and calculations it applied. Open the rows behind an answer in a sortable, searchable data table and check the numbers yourself.
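
Checking an answer comes down to reapplying the stated filter and calculation to the underlying rows. Here is a rough sketch for a question about new pipeline by region, assuming the filter is a creation-date range and the calculation is a sum. The column names and values are made up for illustration and do not reflect SuperAgent's output format.

```python
from collections import defaultdict
from datetime import date

# Hypothetical rows; column names and amounts are illustrative only.
rows = [
    {"region": "EMEA", "created": date(2025, 1, 20), "amount": 40_000},
    {"region": "EMEA", "created": date(2025, 3, 2), "amount": 25_000},
    {"region": "AMER", "created": date(2025, 2, 11), "amount": 60_000},
    {"region": "AMER", "created": date(2024, 12, 30), "amount": 15_000},
]


def pipeline_by_region(rows, start: date, end: date) -> dict[str, int]:
    """Hypothetical check: sum amounts per region within [start, end]."""
    totals = defaultdict(int)
    for row in rows:
        if start <= row["created"] <= end:  # the filter (assumed inclusive)
            totals[row["region"]] += row["amount"]  # the calculation
    return dict(totals)


totals = pipeline_by_region(rows, date(2025, 1, 1), date(2025, 3, 31))
print(totals)  # {'EMEA': 65000, 'AMER': 60000}
```

The December row falls outside the date range, so it is excluded from the AMER total. A mismatch with the reported figure would point to a difference in the filter, the calculation or the rows themselves.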

Charts and dashboards in the chat. See charts in Claude, and open your dashboards with working filters. Run your team's Playbooks for recurring work. Share an answer or chart in Slack or by email; Claude asks you to confirm before sending.

Enterprise-ready. SuperAgent connects only to the systems your admin approves, such as Salesforce, HubSpot, NetSuite, QuickBooks, Snowflake, Databricks and Tableau. It enforces source-level access for every user and keeps an audit log of every question and answer. Compliance: SOC 2 Type II.
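
One way to picture these controls is as two checks (admin approval, then per-user access) plus a log entry. The sketch below is a simplified model, not SuperAgent's actual design. The users, grants, log fields and function names are hypothetical.

```python
# Hypothetical configuration, for illustration only.
APPROVED_SOURCES = {"Salesforce", "Snowflake"}  # set by an admin
USER_GRANTS = {"ana": {"Salesforce"}, "ben": {"Salesforce", "Snowflake"}}
audit_log: list[dict] = []


def ask(user: str, source: str, question: str, run_query):
    """Hypothetical gate: query only if the source is approved and granted."""
    allowed = source in APPROVED_SOURCES and source in USER_GRANTS.get(user, set())
    answer = run_query(question) if allowed else None
    # Keep an audit log of every question and answer.
    audit_log.append({
        "user": user,
        "source": source,
        "question": question,
        "answer": answer,
    })
    return answer


def stub_query(question: str) -> str:
    """Stand-in for a real query against a connected source."""
    return f"result for: {question}"


granted = ask("ana", "Salesforce", "New pipeline by region?", stub_query)
denied = ask("ana", "Snowflake", "Revenue by customer?", stub_query)
print(granted)  # result for: New pipeline by region?
print(denied)   # None
```

In this model, admin approval alone is not enough: Snowflake is approved, but the second request is still denied because that user has no access to it.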

To get started, sign in with your work account. Your workspace needs at least one connected data source; if it has none, SuperAgent can give you the link to connect one.

Tools

  • coeff_connect_data_source
  • coeff_describe_data_source
  • coeff_fetch
  • coeff_find_send_targets
  • coeff_get_playbook
  • coeff_get_task
  • coeff_list_conversations
  • coeff_list_dashboards
  • coeff_list_data_sources
  • coeff_list_playbooks
  • coeff_list_tasks
  • coeff_open_dashboard
  • coeff_poll
  • coeff_query
  • coeff_respond
  • coeff_run_playbook
  • coeff_run_task
  • coeff_send
  • coeff_show_chart
  • coeff_show_data_table

Only use plugins from developers you trust. Anthropic does not control which tools developers make available and cannot verify that they will work as intended or that they won’t change.

Other plugins

Notion

Auto-connect

Connect your Notion workspace to search, update, and power workflows across tools.

HubSpot

Auto-connect

CRM context for every answer, insight, and action.

Small Business

Pre-built workflows to help you run and grow your small business. Supports most of the tools you already use. You approve every step that touches money or customers. Install it, then ask Claude to help you get set up.

Wispr Flow

Auto-connect

Your meetings, notes, and tasks from Wispr Flow, now available as native context for Claude.

Atlassian

Auto-connect

Search, read and update Jira, Confluence, Bitbucket, Loom and other Atlassian apps with your existing Atlassian permissions.

Supabase

Auto-connect

Manage databases, authentication, and storage.
