Cognee Memory

Cognee knowledge graph memory for Claude Code, with session-aware storage, auto-routing recall, and persistent learning across sessions. Supports local mode and Cognee Cloud.

What’s included

  • cognee-code: Index a code repository into Cognee's code graph and query it deterministically (callers, impact analysis, paths, endpoints). Use for structural code questions, "index this repo", and checking what a…
  • cognee-digest: A multi-day digest of the user's own coding-agent sessions: sessions per day and project, most-edited files, and every lesson Cognee distilled into the knowledge graph in that window. Use only when t…
  • cognee-forget: Forget data stored in Cognee memory. Use when the user asks to forget, delete, or remove something from memory (e.g. "forget what we talked about tennis", "delete that from memory"). Finds the documen…
  • cognee-remember: Store data permanently in the Cognee knowledge graph. Accepts a data category (user, project, or agent) to tag the data with the correct node_set for filtered retrieval.
  • cognee-search: Search Cognee memory. Session memory is automatically searched on every prompt via hooks. Use this skill explicitly for permanent knowledge graph search, filtered category search, or when you need mor…
  • cognee-standup: A standup or status update, per project, built from the coding-agent sessions Cognee recorded (prompts, tool calls, edited files, what was left open). Use only when the user explicitly asks for a stan…
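
A minimal sketch of deterministic queries over a call graph stored as (caller, callee) pairs: one finds direct callers, and one finds every transitive caller with a breadth-first search. The edge list, the function names, and the callers and impact helpers are hypothetical and are not Cognee's API.

```python
from collections import defaultdict, deque

# Hypothetical call graph: each pair means "caller calls callee".
CALLS = [
    ("handle_request", "validate"),
    ("handle_request", "save_user"),
    ("import_csv", "save_user"),
    ("save_user", "write_row"),
]


def callers(edges, target):
    """Hypothetical helper: direct callers of target, sorted."""
    return sorted({src for src, dst in edges if dst == target})


def impact(edges, target):
    """Hypothetical helper: every function that reaches target through calls."""
    # Reverse the edges so the search walks from callee to caller.
    reverse = defaultdict(set)
    for src, dst in edges:
        reverse[dst].add(src)

    seen = {target}  # Prevents endless loops on recursive call cycles.
    queue = deque([target])
    while queue:
        for caller in reverse[queue.popleft()]:
            if caller not in seen:
                seen.add(caller)
                queue.append(caller)
    return sorted(seen - {target})


print(callers(CALLS, "save_user"))  # ['handle_request', 'import_csv']
print(impact(CALLS, "write_row"))   # ['handle_request', 'import_csv', 'save_user']
```

The traversal involves no ranking or sampling and the results are sorted, so the same graph always yields the same answer.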

  • cognee-recall: Searches Cognee memory (the permanent knowledge graph, and an indexed repository's code graph) to retrieve relevant context. Can filter by data category (user, project, agent). Memory is auto-recalled…
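
Category filtering works because cognee-remember tags data at write time and cognee-recall can restrict results to that tag at read time. A minimal sketch, with a case-insensitive substring match standing in for the knowledge graph search. The Memory class, its remember and recall methods, and the sample entries are hypothetical and are not Cognee's API.

```python
from dataclasses import dataclass, field
from typing import Optional

CATEGORIES = {"user", "project", "agent"}


@dataclass
class Memory:
    """Hypothetical in-memory store of (tag, text) pairs."""
    items: list = field(default_factory=list)

    def remember(self, text: str, category: str) -> None:
        if category not in CATEGORIES:
            raise ValueError(f"unknown category: {category}")
        self.items.append((category, text))

    def recall(self, query: str, category: Optional[str] = None) -> list:
        # Substring matching is a stand-in for graph search.
        needle = query.lower()
        return [
            text
            for tag, text in self.items
            if needle in text.lower()
            and (category is None or tag == category)
        ]


memory = Memory()
memory.remember("Prefers short tests", "user")            # hypothetical entry
memory.remember("Tests live in the spec folder", "project")  # hypothetical entry

print(memory.recall("tests"))             # both entries, no filter applied
print(memory.recall("tests", "project"))  # ['Tests live in the spec folder']
```

Rejecting unknown categories at write time keeps a mistyped tag from hiding data from later filtered searches.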

  • PostToolUse: Runs after a tool call
  • PreCompact: Runs before a conversation is compacted
  • PreToolUse: Runs before a tool call
  • SessionEnd: Runs when a session ends
  • SessionStart: Runs when a session starts
  • Stop: Runs when Claude finishes responding
  • StopFailure
  • UserPromptSubmit: Runs when a prompt is submitted