Cognito Forms

Create forms, analyze submissions, and download files

Create forms and manage your data without leaving Claude. Describe the form you need and build it instantly, then query submissions, retrieve files and documents, and update entries as responses come in. Whether you're setting up a new intake form, checking on pending applications, or retrieving a signed document, your form data is available when you need it.

Available on Pro, Team, and Enterprise plans. Setting up the connector requires Administrator access in your Cognito Forms organization.

Tools

  • get_document
  • get_entry
  • get_entry_views
  • get_file
  • get_form_schema
  • get_forms
  • manage_entry
  • provide_mcp_server_feedback
  • set_form_availability
  • get_entries_in_view

Only use plugins from developers you trust. Anthropic does not control which tools developers make available and cannot verify that they will work as intended or that they won’t change.

Other plugins

Google Drive

Search, read, and upload files instantly

By Google

Microsoft 365

Access SharePoint, OneDrive, Outlook, and Teams directly in Claude

By Anthropic

Slack

Auto-connect

Send messages, create canvases, and fetch Slack data

By Slack

Notion

Auto-connect

Connect your Notion workspace to search, update, and power workflows across tools

By Notion

Atlassian

Auto-connect

Search, read, and update Jira, Confluence, Bitbucket, Loom, and other Atlassian apps with your existing Atlassian permissions

By Atlassian

Linear

Auto-connect

Manage issues, projects, and team workflows in Linear

By Linear (Linear Orbit, Inc.)
