Coinbase

View Coinbase balances, orders, and market data

The Coinbase connector lets you view your Coinbase account in Claude. You can check balances, portfolios, past orders, and fees, and look up products and market prices. Access is read-only; to preview or place trades, use the Coinbase app.

Tools

  • coinbase_agent_controls_get
  • coinbase_balance
  • coinbase_fees
  • coinbase_orders_fills
  • coinbase_orders_get
  • coinbase_orders_list
  • coinbase_portfolios_get
  • coinbase_portfolios_list
  • coinbase_products_best_bid_ask
  • coinbase_products_book
  • coinbase_products_candles
  • coinbase_products_get
  • coinbase_products_list
  • coinbase_products_ticker
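
The tool names appear to follow a prefix, resource, action pattern. The sketch below groups them by resource to show how they line up with balances, portfolios, orders, fees, and products. It assumes the first word after "coinbase_" names the resource, which is inferred from the names alone. The helper group_tools is hypothetical and is not part of the connector.

```python
from collections import defaultdict

PREFIX = "coinbase_"

# Tool names copied from the list above.
TOOLS = [
    "coinbase_agent_controls_get",
    "coinbase_balance",
    "coinbase_fees",
    "coinbase_orders_fills",
    "coinbase_orders_get",
    "coinbase_orders_list",
    "coinbase_portfolios_get",
    "coinbase_portfolios_list",
    "coinbase_products_best_bid_ask",
    "coinbase_products_book",
    "coinbase_products_candles",
    "coinbase_products_get",
    "coinbase_products_list",
    "coinbase_products_ticker",
]


def group_tools(names):
    """Hypothetical helper: group tool names by their assumed resource word."""
    groups = defaultdict(list)
    for name in names:
        # Assumption: the first word after the prefix is the resource.
        resource = name[len(PREFIX):].split("_", 1)[0]
        groups[resource].append(name)
    return dict(groups)


groups = group_tools(TOOLS)
counts = {resource: len(names) for resource, names in groups.items()}
print(counts)
# {'agent': 1, 'balance': 1, 'fees': 1, 'orders': 3, 'portfolios': 2, 'products': 6}
```

Under this reading, product and price lookups account for 6 of the 14 tools.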

Only use plugins from developers you trust. Anthropic does not control which tools developers make available and cannot verify that they will work as intended or that they won’t change.
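
Because the available tools can change, one way to notice a change is to compare a list you reviewed earlier with the list offered now. This is a minimal sketch, assuming you can obtain both lists as plain tool names. The helper diff_tools and the name coinbase_example_new_tool are hypothetical.

```python
def diff_tools(reviewed, offered):
    """Hypothetical helper: report tool names added or removed since review."""
    reviewed, offered = set(reviewed), set(offered)
    return {
        "added": sorted(offered - reviewed),    # offered now, not reviewed before
        "removed": sorted(reviewed - offered),  # reviewed before, no longer offered
    }


# A subset of the listed tools, standing in for a previously reviewed list.
reviewed = ["coinbase_balance", "coinbase_fees", "coinbase_orders_list"]

# Assumption: a made-up later list; coinbase_example_new_tool is not a real tool.
offered = ["coinbase_balance", "coinbase_orders_list", "coinbase_example_new_tool"]

changes = diff_tools(reviewed, offered)
print(changes)
# {'added': ['coinbase_example_new_tool'], 'removed': ['coinbase_fees']}
```

A name comparison only catches added or removed tools. It cannot detect a tool whose behavior changes while its name stays the same.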
