Coinbase

Read-only Coinbase MCP access to market data, authorized balances and holdings, and order history.

What’s included

  • coinbase: Find the right Coinbase product and load its workflows. Start here for Coinbase setup, product selection, or requests that could use more than one product. Product-specific skills handle connections,…
  • coinbase-mcp: Connect hosted Coinbase MCP through native OAuth, verify access, and use the tools exposed by the selected client for market data, portfolios, orders, and other supported workflows. Use for MCP authen…

Small Business

Pre-built workflows to help you run and grow your small business. Supports most of the tools you already use. You approve every step that touches money or customers. Install it, then ask Claude to help you get onboarded.

Stripe

Payment processing and financial infrastructure tools.

[Retiring] Intuit QuickBooks

Retiring January 2027. Send QuickBooks invoices, estimates, and payment links; get reports, bills, customers, leads, payroll, benchmarks, and loans. Move to Intuit QuickBooks to keep working in Claude.

Equibles

Stock research on live market data: prices, options, financials, filings with line citations, earnings calls, 13F and insider ownership, screens, and valuations, with every figure dated and sourced.

LSEG

Price bonds, analyze yield curves, evaluate FX carry trades, value options, and build macro dashboards using LSEG financial data and analytics.

Interactive Brokers (IBKR)

Trade, invest, analyze, and manage across global markets.
