CoinDesk

Access Live & Historical Crypto Data and Indices

The CoinDesk Data & Indices Connector provides real-time and historical digital asset market data powered by institutional-grade infrastructure. It covers regulated indices, benchmarks, spot prices, futures, and options data across leading exchanges, including funding rates, open interest, orderbook depth, and trade history. It is built for traders, analysts, and researchers who need comprehensive, cross-market digital asset intelligence through natural-language queries.

Tools

  • fetch_spot_instruments
  • fetch_spot_tick
  • fetch_spot_ohlcv
  • fetch_spot_orderbook
  • fetch_spot_trades
  • fetch_spot_toplist
  • fetch_index_tick
  • fetch_index_ohlcv
  • fetch_futures_instruments
  • fetch_futures_tick
  • fetch_futures_ohlcv
  • fetch_futures_oi_tick
  • fetch_futures_oi_ohlcv
  • fetch_futures_fr_tick
  • fetch_futures_fr_ohlcv
  • fetch_futures_orderbook
  • fetch_futures_trades
  • fetch_options_instruments
  • fetch_options_tick
  • fetch_options_ohlcv
  • fetch_options_oi_tick
  • fetch_options_oi_ohlcv
  • fetch_options_orderbook
  • fetch_news
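
The tool names above appear to follow a fetch_<market>_<dataset> pattern, where oi and fr most likely stand for open interest and funding rate, and ohlcv for open, high, low, close, and volume. The following is a minimal sketch of how a client might decode those names and wrap one in a request, assuming the connector is called through the Model Context Protocol (MCP) tools/call method. The helpers split_tool_name and build_call are hypothetical. The listing does not document any tool parameters, so the request leaves the arguments empty.

```python
import json


def split_tool_name(name):
    """Hypothetical helper: split fetch_<market>_<dataset> into its parts."""
    prefix, _, rest = name.partition("_")
    if prefix != "fetch" or not rest:
        raise ValueError(f"unexpected tool name: {name}")
    market, _, dataset = rest.partition("_")
    # Names such as fetch_news have no dataset part, so dataset becomes None.
    return market, dataset or None


def build_call(name, arguments, request_id=1):
    """Hypothetical helper: build a JSON-RPC 2.0 tools/call request.

    Assumption: the connector accepts MCP-style tools/call messages.
    """
    split_tool_name(name)  # reject names that do not fit the pattern
    return {
        "jsonrpc": "2.0",
        "id": request_id,
        "method": "tools/call",
        "params": {"name": name, "arguments": arguments},
    }


print(split_tool_name("fetch_futures_oi_ohlcv"))  # ('futures', 'oi_ohlcv')
print(split_tool_name("fetch_news"))  # ('news', None)

# The listing does not document tool parameters, so the arguments are left empty.
request = build_call(
    "fetch_spot_tick",
    {},
)
print(json.dumps(request, indent=2))
```

The sketch only builds the message and sends nothing. A real client would first read each tool's input schema from the server's tools/list response rather than guess argument names.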

Only use plugins from developers you trust. Anthropic does not control which tools developers make available and cannot verify that they will work as intended or that they won’t change.

Intuit QuickBooks

Categorize bank transactions, reconcile accounts, send invoices, and run reports with QuickBooks in Claude.

By Intuit QuickBooks

Intuit Accountant Suite

Beta

Categorize, reconcile, close, and report on QuickBooks client books. Built for accounting and bookkeeping firms.

By Intuit QuickBooks

Bigdata.com

Financial news, SEC filings, earnings call transcripts, fundamentals, sentiment, market data and stock research for AI, with every answer cited. The sources that move markets.

By RavenPack

PitchBook Premium

PitchBook data, embedded in the way you work.

By PitchBook

Pennylane

Ask Claude about your Pennylane data (read-only): invoices, bank transactions, ledger, financial statements, and VAT.

By Pennylane

AnythingMCP

Connect Claude to SAP, weclapp, DATEV, Odoo, Etsy, Shopware, Billbee, Sendcloud, Deutsche Bahn, Telegram, Bundesbank, and 180+ business APIs, or turn any REST, SOAP, GraphQL, or SQL API into MCP tools.

By helpcode.ai
