CoinGecko

Live crypto prices, charts, trends, and sector rankings, powered by CoinGecko.

The CoinGecko connector brings live crypto market data into Claude. Get real-time prices, market cap, trading volume, and rank for 20,000+ coins, then chart price history over any date range or look up what a coin traded at on a specific past day. Track the overall market with a global snapshot, see which sectors and narratives (such as DeFi) are leading, and spot today’s trending coins, top gainers, and top losers. Compare 2–4 coins side by side on price, market cap, fully diluted valuation (FDV), and performance, pull project fundamentals, and catch up on crypto news globally or for a single coin.
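
To show how the comparison metrics relate, here is a minimal sketch of a side-by-side comparison of 2–4 coins. It assumes market cap is price times circulating supply, FDV is price times total supply (some data providers use maximum supply instead), and performance is the percent change from an earlier price. The Coin record, its fields, the compare helper, and the sample numbers are all hypothetical; they are not the connector's response format or real market data.

```python
from dataclasses import dataclass


@dataclass(frozen=True)
class Coin:
    """Hypothetical record; not the connector's actual response schema."""
    name: str
    price: float               # current price
    past_price: float          # price at the start of the comparison window
    circulating_supply: float  # units currently in circulation
    total_supply: float        # assumed basis for FDV (max supply is an alternative)


def compare(coins: list[Coin]) -> dict[str, dict[str, float]]:
    """Hypothetical helper: return price, market cap, FDV, and % change per coin."""
    if not 2 <= len(coins) <= 4:
        raise ValueError("compare between 2 and 4 coins")
    return {
        coin.name: {
            "price": coin.price,
            "market_cap": coin.price * coin.circulating_supply,
            "fdv": coin.price * coin.total_supply,
            "change_pct": (coin.price / coin.past_price - 1) * 100,
        }
        for coin in coins
    }


# Made-up coins and values, for illustration only.
table = compare([
    Coin("COIN_A", price=5.0, past_price=4.0, circulating_supply=1000, total_supply=4000),
    Coin("COIN_B", price=3.0, past_price=4.0, circulating_supply=2000, total_supply=2000),
])
for name, metrics in table.items():
    print(name, metrics)
```

In this made-up data, COIN_A has the smaller market cap (5,000 versus 6,000) but the larger FDV (20,000 versus 6,000), because only a quarter of its supply is circulating. That gap is why the two figures are worth viewing together.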

Tools

  • compare-coins
  • get-categories
  • get-coin-history
  • get-coin-info
  • get-coin-market-chart
  • get-coin-markets
  • get-crypto-news
  • get-global-market
  • get-top-gainers-losers
  • get-trending
  • search-coingecko
  • send_feedback
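
Claude calls these tools on your behalf, but it can help to see what such a call might look like. This is a minimal sketch, assuming the connector is exposed over the Model Context Protocol (MCP), where a tool is invoked with a JSON-RPC 2.0 "tools/call" request. The tool names come from the list above; the build_tool_call helper is hypothetical, and the arguments are left empty.

```python
import json

# Tool names as listed for the connector.
TOOLS = frozenset({
    "compare-coins", "get-categories", "get-coin-history", "get-coin-info",
    "get-coin-market-chart", "get-coin-markets", "get-crypto-news",
    "get-global-market", "get-top-gainers-losers", "get-trending",
    "search-coingecko", "send_feedback",
})


def build_tool_call(request_id: int, name: str, arguments: dict) -> str:
    """Hypothetical helper: serialize an MCP-style tools/call request (MCP is assumed)."""
    if name not in TOOLS:
        raise ValueError(f"unknown tool: {name}")
    return json.dumps({
        "jsonrpc": "2.0",
        "id": request_id,
        "method": "tools/call",
        "params": {"name": name, "arguments": arguments},
    })


# The arguments are left empty; fill them in from the server's "tools/list" response.
request = build_tool_call(1, "compare-coins", {})
print(request)
```

Under the MCP assumption, a client would read each tool's actual arguments from the server's "tools/list" response rather than hard-coding them.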

Only use plugins from developers you trust. Anthropic does not control which tools developers make available and cannot verify that they will work as intended or that they won’t change.

Other plugins

Interactive Brokers (IBKR)

Trade, invest, analyze, and manage global markets

By Interactive Brokers

Era Context

Manage your personal finances using Claude

By Tinwell Labs Inc, DBA Era

Crypto.com

Real-time prices, orders, charts, and more for crypto

By Crypto.com

PocketSmith Complete Access

Search and categorise transactions, track your budgets and analyse spending trends, forecast your net worth and monitor your cashflow! Work with your live PocketSmith data in plain language.

By PocketSmith Ltd

Intuit Credit Karma

Credit score factors & insights

By Intuit Credit Karma

Webull

Your Global Multi-Asset Trading & Analysis Powerhouse

By Webull
