CoinMarketCap

Real-time crypto market and on-chain data analysis

CoinMarketCap MCP provides tools for cryptocurrency market analysis:

  • Market data: real-time price quotes, global market metrics including the Fear and Greed Index, and BTC/ETH dominance.
  • Technical analysis: moving averages, MACD, RSI, and Fibonacci levels.
  • News and events: the latest crypto news, trending narratives, and upcoming macro events.
  • On-chain metrics: address distribution, whale tracking, and transaction fees.
  • Derivatives data: open interest, funding rates, and liquidation volumes.

Powered by CoinMarketCap, the world's most-referenced cryptocurrency data platform.
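
To make the technical-analysis terms concrete, here is a minimal sketch of the textbook versions of these indicators. It is not CoinMarketCap's implementation. The function names, the default periods (12/26/9 for MACD, 14 for RSI), the EMA seeding, Wilder smoothing for RSI, and the Fibonacci ratios are common conventions assumed for illustration.

```python
# Textbook indicator definitions. All names and defaults are illustrative
# assumptions, not the plugin's actual settings.

def sma(values, n):
    """Simple moving average: one output per full window of n values."""
    return [sum(values[i - n + 1:i + 1]) / n for i in range(n - 1, len(values))]


def ema(values, n):
    """Exponential moving average with alpha = 2 / (n + 1)."""
    alpha = 2 / (n + 1)
    out = [values[0]]  # assumption: seed with the first value
    for v in values[1:]:
        out.append(alpha * v + (1 - alpha) * out[-1])
    return out


def macd(closes, fast=12, slow=26, signal=9):
    """Return the MACD line, its signal line, and the histogram."""
    line = [f - s for f, s in zip(ema(closes, fast), ema(closes, slow))]
    sig = ema(line, signal)
    hist = [m - s for m, s in zip(line, sig)]
    return line, sig, hist


def rsi(closes, n=14):
    """Latest RSI value (0 to 100) using Wilder smoothing."""
    changes = [b - a for a, b in zip(closes, closes[1:])]
    if len(changes) < n:
        raise ValueError("need at least n + 1 closing prices")
    # Seed with plain averages over the first n price changes.
    avg_gain = sum(max(c, 0) for c in changes[:n]) / n
    avg_loss = sum(max(-c, 0) for c in changes[:n]) / n
    # Smooth each later change into the running averages.
    for c in changes[n:]:
        avg_gain = (avg_gain * (n - 1) + max(c, 0)) / n
        avg_loss = (avg_loss * (n - 1) + max(-c, 0)) / n
    if avg_loss == 0:
        return 100.0  # assumption: report the maximum when there are no losses
    return 100 - 100 / (1 + avg_gain / avg_loss)


def fib_retracements(low, high):
    """Price levels retraced down from high toward low, keyed by ratio."""
    ratios = (0.236, 0.382, 0.5, 0.618, 0.786)
    return {r: high - r * (high - low) for r in ratios}
```

For a swing from 100 to 200, the 0.5 retracement falls at 150. Values from different data providers can differ slightly because of choices such as EMA seeding and candle interval.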

Tools

  • execute_skill
  • find_skill
  • get_crypto_info
  • get_crypto_latest_news
  • get_crypto_marketcap_technical_analysis
  • get_crypto_metrics
  • get_crypto_quotes_latest
  • get_crypto_technical_analysis
  • get_global_crypto_derivatives_metrics
  • get_global_metrics_latest
  • get_upcoming_macro_events
  • search_crypto_info
  • search_cryptos
  • trending_crypto_narratives
  • daily_market_overview
  • us_equity_upcoming_event_calendar
  • perp_contract_analysis
  • btc_deep_analysis
  • altcoin_deep_analysis
  • altcoin_price_move_attribution
  • majors_deep_analysis
  • btc_price_move_attribution

Only use plugins from developers you trust. Anthropic does not control which tools developers make available and cannot verify that they will work as intended or that they won’t change.

Intuit QuickBooks

Categorize bank transactions, reconcile accounts, send invoices, and run reports with QuickBooks in Claude.

By Intuit QuickBooks

Intuit Accountant Suite

Beta

Categorize, reconcile, close, and report on QuickBooks client books. Built for accounting and bookkeeping firms.

By Intuit QuickBooks

Polywhaler

Whale trades, trade scores and Smart Money rankings for Polymarket and Kalshi, so Claude can research prediction market flow for you.

By Polywhaler

Pennylane

Ask Claude about your Pennylane data (read-only): invoices, bank transactions, ledger, financial statements, and VAT.

By Pennylane

AnythingMCP

Connect Claude to SAP, weclapp, DATEV, Odoo, Etsy, Shopware, Billbee, Sendcloud, Deutsche Bahn, Telegram, Bundesbank, and 180+ business APIs, or turn any REST, SOAP, GraphQL, or SQL API into MCP tools.

By helpcode.ai

Gemini

Connect AI assistants to live crypto markets, prediction markets, and your trading accounts, all through our secure read-only plugin.

By Gemini Space Station, LLC
