Coinversa Pulse

Live crypto, stock, gold and oil trading data from Hyperliquid: see what the best traders and whales are doing on Bitcoin, ETH, the S&P 500 and more.

See what the best traders are doing right now across Bitcoin, Ethereum, Solana and hundreds of other crypto markets, plus equities (S&P 500, Tesla, Nvidia, Apple), gold and oil, all traded on Hyperliquid.

Ask Claude things like:

- Are the best traders long or short Bitcoin right now?

- Where are the big liquidation clusters on ETH?

- What are top traders and whales doing on the S&P 500?

- Is gold crowded? Is open interest building into this move?

- Profile any wallet: PnL, win rate, biggest wins and losses, drawdown.

- Who are the most profitable traders this month?
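
To make the wallet-profile prompt above concrete, here is a minimal sketch of how PnL, win rate, biggest win and loss, and drawdown could be derived from a wallet's closed trades. It is not Coinversa's implementation: the names WalletProfile and profile_wallet are hypothetical, the sample trades are made up, and measuring drawdown as the largest peak-to-trough drop in cumulative PnL is an assumption.

```python
from dataclasses import dataclass


@dataclass
class WalletProfile:  # hypothetical container, not a Coinversa type
    total_pnl: float
    win_rate: float
    biggest_win: float
    biggest_loss: float
    max_drawdown: float


def profile_wallet(trade_pnls: list[float]) -> WalletProfile:
    """Hypothetical helper: summarize realized PnL per closed trade, oldest first."""
    if not trade_pnls:
        raise ValueError("need at least one closed trade")

    cumulative = peak = max_drawdown = 0.0
    for pnl in trade_pnls:
        cumulative += pnl
        peak = max(peak, cumulative)
        # Assumption: drawdown is the drop from the running peak of cumulative PnL.
        max_drawdown = max(max_drawdown, peak - cumulative)

    wins = sum(1 for pnl in trade_pnls if pnl > 0)
    return WalletProfile(
        total_pnl=cumulative,
        win_rate=wins / len(trade_pnls),
        biggest_win=max(max(trade_pnls), 0.0),   # 0 if the wallet never won
        biggest_loss=min(min(trade_pnls), 0.0),  # 0 if the wallet never lost
        max_drawdown=max_drawdown,
    )


# Made-up trades, for illustration only.
example = profile_wallet([500.0, -200.0, 300.0, -700.0, 400.0])
print(example)
```

In this sample the wallet wins 60% of its trades and ends 300 ahead, yet at one point sits 700 below its peak, which is why drawdown is worth reading alongside win rate.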

Coinversa Pulse tracks every Hyperliquid wallet and groups traders by track record, from smart money and whales to "exit liquidity", so you can see who is positioned where, not just the price. It covers live positions, liquidations, open interest, funding, order-book depth, full trading history with PnL, and HIP-4 prediction and outcome markets.

For builders: the same data is available over a REST API and live WebSocket streams, along with revenue and user analytics for builder DEXs.

Over 100 tools, all read-only: Coinversa never places trades, never touches funds and never asks for wallet keys. Market data and analytics only, not investment advice.

Requires a free Coinversa account: sign in when you connect. New accounts get a 14-day Pro trial.

Tools

  • builder_cohorts
  • builder_fills
  • builder_journey
  • builder_leaderboard
  • builder_lifecycle
  • builder_orders
  • builder_overlap
  • builder_profile
  • builder_retention
  • builder_traders
  • hip4_cross_product_overlap
  • hip4_daily_volume
  • hip4_most_active
  • hip4_outcome
  • hip4_outcome_recent_trades
  • hip4_outcome_summary
  • hip4_outcomes
  • hip4_perp_position_context
  • hip4_questions
  • hip4_recent_settlements
  • hip4_top_traders
  • hip4_trader_outcomes
  • list_asset
  • list_assets

Only use plugins from developers you trust. Anthropic does not control which tools developers make available and cannot verify that they will work as intended or that they won’t change.
