Colibird

Skills that let Claude Code use Colibird's LMCP connector to read your Mail, Calendar, Teams, OneDrive, files, and Office documents on your Mac or Windows PC, and to draft replies for you to send. Requires the LMCP app.

Other plugins

Frontend Design

Frontend design skill for UI/UX implementation.

Superpowers

Core skills library for Claude Code: test-driven development (TDD), debugging, collaboration patterns, and proven techniques.

Code Review

Automated code review for pull requests, using multiple specialized agents and confidence-based scoring.
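
One way confidence-based scoring could work is sketched here: merge duplicate findings from several agents, then report only those at or above a cutoff. This is a minimal sketch, not the plugin's implementation. The 0 to 100 scale and the default threshold of 80 match the plugin's; the Finding fields, the agent names, and the sample findings are hypothetical.

```python
from dataclasses import dataclass


@dataclass(frozen=True)
class Finding:
    """Hypothetical shape of one issue reported by a review agent."""
    agent: str
    path: str
    line: int
    message: str
    confidence: int  # scale: 0 to 100


def filter_findings(findings, threshold=80):
    """Merge duplicates, drop low-confidence findings, sort highest first.

    The default threshold of 80 matches the plugin's default.
    """
    best = {}
    for finding in findings:
        key = (finding.path, finding.line, finding.message)
        # When agents report the same issue, keep the most confident report.
        if key not in best or finding.confidence > best[key].confidence:
            best[key] = finding
    kept = [f for f in best.values() if f.confidence >= threshold]
    return sorted(kept, key=lambda f: f.confidence, reverse=True)


# Hypothetical sample input from three made-up agents.
sample = [
    Finding("bugs", "app.py", 10, "possible None access", 70),
    Finding("history", "app.py", 10, "possible None access", 90),
    Finding("style", "app.py", 22, "long line", 40),
    Finding("bugs", "db.py", 5, "unclosed connection", 85),
]

for item in filter_findings(sample):
    print(f"{item.path}:{item.line} [{item.confidence}] {item.message}")
```

Merging before filtering lets one confident agent carry an issue that another agent scored below the cutoff.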

Context7

Upstash Context7 MCP server for up-to-date documentation lookup. Connects to Context7's hosted remote MCP server (https://mcp.context7.com/mcp) to pull version-specific documentation and code examples directly from source repositories into your LLM context. No local Node.js or npx is required. Authenticate with Context7 when prompted.
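
A remote server needs no local runtime because the client only has to know its URL, with no command to launch. This minimal sketch builds such an entry, assuming a client config with an "mcpServers" map whose entries take "type" and "url" keys. Only the URL comes from the listing; the key names, the "context7" label, and the remote_server helper are assumptions, so check your client's config format.

```python
import json


def remote_server(url):
    """Hypothetical helper: describe a hosted MCP server by its URL alone."""
    # Assumed keys: "type" selects the HTTP transport, "url" is the endpoint.
    return {"type": "http", "url": url}


# Assumed top-level layout; "context7" is an arbitrary label.
config = {
    "mcpServers": {
        "context7": remote_server("https://mcp.context7.com/mcp"),
    }
}

print(json.dumps(config, indent=2))
```

The entry holds no credentials, which fits authenticating when prompted.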

Code Simplifier

Agent that simplifies and refines code for clarity, consistency, and maintainability while preserving functionality.
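
As a rough illustration of a behavior-preserving simplification, this sketch flattens nested conditionals into one comprehension and checks that both versions agree. It is a hand-written example, not output from the agent; the function names and sample records are hypothetical.

```python
def active_names_before(users):
    """Hypothetical original: nested conditionals and a manual accumulator."""
    result = []
    for user in users:
        if user["active"] is True:
            if user["name"] != "":
                result.append(user["name"])
    return result


def active_names_after(users):
    """Simplified form; assumes "active" is a bool and "name" is a str."""
    return [user["name"] for user in users if user["active"] and user["name"]]


# Hypothetical records covering the active, inactive, and empty-name cases.
users = [
    {"name": "Ada", "active": True},
    {"name": "Bob", "active": False},
    {"name": "", "active": True},
]

# Preserving functionality means both versions return the same result.
print(active_names_before(users) == active_names_after(users))
```

The two versions match only under the stated type assumptions: a truthy non-bool value for "active" would pass the second filter but not the first.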

Playwright

Microsoft's MCP server for browser automation and end-to-end testing. Lets Claude interact with web pages, take screenshots, fill forms, click elements, and run automated browser tests.
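
An MCP client invokes server tools through JSON-RPC 2.0 "tools/call" requests, so a browser workflow becomes a sequence of such messages. This minimal sketch only builds the messages and does not connect to a server. The tool names, their arguments, the tool_call helper, and the example URL are assumptions; a client can read the real names from the server's "tools/list" response.

```python
import itertools
import json

# Each JSON-RPC request needs its own id so replies can be matched to it.
_ids = itertools.count(1)


def tool_call(name, arguments):
    """Hypothetical helper: build one MCP "tools/call" request."""
    return {
        "jsonrpc": "2.0",
        "id": next(_ids),
        "method": "tools/call",
        "params": {"name": name, "arguments": arguments},
    }


# Assumed tool names and arguments: open a page, then capture it.
workflow = [
    tool_call("browser_navigate", {"url": "https://example.com"}),
    tool_call("browser_take_screenshot", {}),
]

# Print one JSON message per line.
for request in workflow:
    print(json.dumps(request))
```

A real session would first complete the MCP initialization handshake and would normally check each reply before sending the next step.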