Collibra

Context and control for AI.

Collibra's MCP server connects AI assistants to your enterprise data intelligence platform. Discover and search data assets and business glossary terms using natural language, explore upstream and downstream technical lineage, retrieve semantic context for tables and columns, and manage data classifications. Create, edit, and enrich assets of any type, work with data contracts, and trace business terms back to their underlying physical data. The server is governance-aware and built for data stewards, analysts, and engineers.

Tools

  • add_data_classification_match
  • create_assessment
  • create_asset
  • discover_business_glossary
  • discover_data_assets
  • edit_assessment
  • edit_asset
  • get_assessment
  • get_asset_details
  • get_business_term_data
  • get_column_semantics
  • get_lineage_downstream
  • get_lineage_entity
  • get_lineage_transformation
  • get_lineage_upstream
  • get_measure_data
  • get_table_semantics
  • init_data_contract
  • list_asset_types
  • list_data_contract
  • prepare_create_asset
  • pull_data_contract_manifest
  • push_data_contract_manifest
  • remove_data_classification_match

Only use plugins from developers you trust. Anthropic does not control which tools developers make available and cannot verify that they will work as intended or that they won’t change.

Other plugins

Google Cloud BigQuery

BigQuery: Advanced analytical insights for agents

By Google

Notion

Auto-connect

Connect your Notion workspace to search, update, and power workflows across tools

By Notion

Supabase

Auto-connect

Manage databases, authentication, and storage

By Supabase

Airtable

Bring your structured data to Claude

By Airtable

Cloudflare

Build websites and applications, and manage your Cloudflare account

By Cloudflare

Lovable

Auto-connect

Build, iterate, inspect, and deploy Lovable apps

By Lovable
