Color Palette Generator

Get up to eight colors that fit together, starting from a single color or an idea. Claude explains what each color is for and shows the palette, with hex codes, on a house, in a room, or on a website, brand sheet, or wedding invitation.

  • Developer tier: Verified. Verified plugins come from developers whose identity Anthropic has verified.
  • Made by Pagespool

What’s included

  • Pagespool for pastel: Connects to api.pagespool.com

  • color-palette-generator: Use when someone asks which colors go together or what color something should be, such as what goes with a green sofa or with navy blue at a wedding, what color to paint the walls, the front door, the…

Other plugins

Canva

Auto-connect

Search, create, autofill, and export Canva designs

Figma

Auto-connect

Generate diagrams and better code from Figma context

Frontend Design

Frontend design skill for UI/UX implementation

vidIQ

Research and create for YouTube, Instagram & TikTok

Adobe

Design, combine, and edit with Adobe pro tools

Design

Accelerate design workflows from exploration to pixel-perfect specs: critique, design system management, UX writing, accessibility audits, research synthesis, and dev handoff.
