Colorize Photos

Bring black-and-white photos from your MegaScenes library back to color: family photos, old portraits, weddings, and places, keeping the same composition and the same people.

What’s included

  • Megascenes Colorize Photos: Connects to megascenes.com

  • colorize-photos: Use whenever the person asks for a colorized photo, or for things like "colorize old photos", "colorize black and white photos", or "photo colorizer". Delivers it as a finished file with Colorize Photos by M…

Other plugins

Canva

Auto-connect

Search, create, autofill, and export Canva designs

Figma

Auto-connect

Generate diagrams and better code from Figma context

Frontend Design

Frontend design skill for UI/UX implementation

vidIQ

Research and create for YouTube, Instagram & TikTok

Adobe

Design, combine, and edit with Adobe pro tools

Design

Accelerate design workflows from exploration to pixel-perfect specs: critique, design system management, UX writing, accessibility audits, research synthesis, and dev handoff.
