Commerce Layer Metrics

Commerce Layer Metrics MCP server

The Metrics Local MCP Server exposes a set of tools for interacting with the Commerce Layer [Metrics API](https://docs.commercelayer.io/metrics), letting you extract almost any kind of data from your organization's order, return, or cart history.

Tools

  • orders-breakdown
  • orders-date-breakdown
  • orders-search
  • orders-stats
  • carts-breakdown
  • carts-date-breakdown
  • carts-search
  • carts-stats
  • returns-breakdown
  • returns-date-breakdown
  • returns-search
  • returns-stats
  • fbt
  • best-selling-products-by-market
  • customers_that_bought_a_specific_product
  • frequently-bought-together-products
  • last-carts-with-a-specific-product-from-a-specific-market
  • latest-archived-orders
  • latest-placed-orders-from-customers-with-specific-email-domains
  • number-of-products-per-order-by-country
  • orders-associated-with-a-specific-promotion
  • orders-by-bundle
  • orders-by-currency
  • orders-by-day
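
The first twelve tools above follow a resource plus query type naming pattern. The sketch below shows one way a client might build the JSON-RPC messages to discover and call them, using the Model Context Protocol's `tools/list` and `tools/call` methods. It writes one JSON message per line, the format that MCP's stdio transport uses. The helper names and the `hypothetical_field` argument are illustrative placeholders, not this server's actual schema.

```python
import json

# Resources and query types taken from the tool list above.
RESOURCES = ("orders", "carts", "returns")
QUERY_TYPES = ("breakdown", "date-breakdown", "search", "stats")


def tool_name(resource: str, query_type: str) -> str:
    """Hypothetical helper: build a name such as 'orders-stats'."""
    if resource not in RESOURCES or query_type not in QUERY_TYPES:
        raise ValueError(f"no such tool: {resource}-{query_type}")
    return f"{resource}-{query_type}"


def encode(request_id: int, method: str, params: dict) -> str:
    """Hypothetical helper: serialize one JSON-RPC 2.0 request as a single line."""
    message = {"jsonrpc": "2.0", "id": request_id, "method": method, "params": params}
    # In MCP's stdio transport, messages are newline-delimited.
    return json.dumps(message) + "\n"


# Ask the server which tools it offers and which arguments each accepts.
list_request = encode(1, "tools/list", {})

# Call one tool. The argument is a placeholder, not a real field.
call_request = encode(
    2,
    "tools/call",
    {
        "name": tool_name("orders", "breakdown"),
        "arguments": {"hypothetical_field": "example"},
    },
)

print(list_request, end="")
print(call_request, end="")
```

The `tools/list` response should include an `inputSchema` for each tool, which is the place to find the real argument names before calling it.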

Only use plugins from developers you trust. Anthropic does not control which tools developers make available and cannot verify that they will work as intended or that they won’t change.
