Commercial Legal

Reviews vendor agreements, NDAs, and SaaS subscriptions against your sales-side or purchasing-side playbook, tracks renewals and cancel-by deadlines so they aren't missed, routes escalations to the right approver, and translates reviews into summaries business stakeholders will actually read.

What’s included

  • amendment-history: Trace how a contract has changed across its base agreement and all amendments, either as a summary of all changes over time or as a provision trace for a specific clause. Use when the user says "what chan…
  • cold-start-interview: Run the cold-start interview to learn your commercial contracts practice and write your team practice profile. Use on first use of the plugin, when `~/.claude/plugins/config/claude-for-legal/commercia…
  • customize: Guided customization of your commercial contracts practice profile. Change one thing without re-running the whole cold-start interview. Adjust risk posture, escalation contacts, playbook positions, N…
  • escalation-flagger: Route a contract issue to the right approver per the escalation matrix in `~/.claude/plugins/config/claude-for-legal/commercial-legal/CLAUDE.md`, and draft the ask. Use when the user says "who needs t…
  • matter-workspace: Manage matter workspaces with new, list, switch, close, or detach (practice-level). Use when a multi-client practitioner needs to create a matter, switch the active matter, list matters, archive a matter…
  • nda-review: Reference for fast triage of inbound NDAs into GREEN / YELLOW / RED so the team only spends lawyer time on the ones that need it. Built for sales and BD to self-serve before pinging legal. Loaded by /com…
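
To make the "provision trace" idea behind amendment-history concrete, here is a minimal sketch, not the plugin's implementation. It assumes clause text has already been extracted and keyed by a stable clause identifier. `ContractDocument`, `trace_provision`, and the sample contract data are all hypothetical.

```python
from dataclasses import dataclass
from datetime import date


@dataclass
class ContractDocument:
    """Hypothetical model of a base agreement or an amendment."""
    name: str
    effective: date
    clauses: dict[str, str]  # assumption: clause id -> text set by this document


def trace_provision(documents, clause_id):
    """Return (effective date, document name, text) for each change to one clause."""
    history = []
    # Walk the documents chronologically so later amendments follow earlier text.
    for doc in sorted(documents, key=lambda d: d.effective):
        text = doc.clauses.get(clause_id)
        if text is None:
            continue  # this document does not touch the clause
        # Record the first version, then only versions whose text differs.
        if not history or history[-1][2] != text:
            history.append((doc.effective, doc.name, text))
    return history


# Hypothetical sample data, deliberately out of date order.
contract = [
    ContractDocument("Amendment 2", date(2024, 1, 1), {"payment": "Net 45"}),
    ContractDocument("Base agreement", date(2022, 1, 1),
                     {"payment": "Net 30", "term": "12 months"}),
    ContractDocument("Amendment 1", date(2023, 1, 1), {"term": "24 months"}),
]

for effective, name, text in trace_provision(contract, "payment"):
    print(effective, name, text)
```

Real amendments may renumber or delete clauses, which this sketch does not model.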

  • deal-debrief: Weekly agent that surfaces recently signed agreements containing playbook deviations and prompts the attorney to log context while memory is fresh. Runs weekly by default (Monday morning). Also runs o…
  • playbook-monitor: Data-triggered agent that watches the deviation log and proposes playbook updates when a clause position has been deviated from enough times to suggest the playbook is out of step with practice. Defau…
  • renewal-watcher: Scheduled agent that checks the renewal register and posts what's coming up. Runs weekly by default. Posts to the channel named in `~/.claude/plugins/config/claude-for-legal/commercial-legal/CLAUDE.md…
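
The checks described for playbook-monitor and renewal-watcher could look roughly like the sketch here, which is an illustration rather than the agents' actual logic. It assumes a plain count threshold for deviations and a cancel-by date equal to the renewal date minus a notice period in calendar days. The function names, record fields, threshold, look-ahead window, and sample data are all hypothetical.

```python
from collections import Counter
from datetime import date, timedelta


def clauses_to_revisit(deviation_log, threshold):
    """Hypothetical helper: clauses deviated from at least `threshold` times."""
    counts = Counter(entry["clause"] for entry in deviation_log)
    return sorted(clause for clause, n in counts.items() if n >= threshold)


def upcoming_cancel_by(register, today, window_days):
    """Hypothetical helper: cancel-by deadlines inside the look-ahead window."""
    horizon = today + timedelta(days=window_days)
    upcoming = []
    for entry in register:
        # Assumption: notice periods are counted in calendar days.
        cancel_by = entry["renews_on"] - timedelta(days=entry["notice_days"])
        if today <= cancel_by <= horizon:
            upcoming.append((cancel_by, entry["vendor"]))
    return sorted(upcoming)  # earliest deadline first


# Hypothetical sample data; field names are assumptions.
deviation_log = [
    {"clause": "liability cap"},
    {"clause": "liability cap"},
    {"clause": "governing law"},
    {"clause": "liability cap"},
]
register = [
    {"vendor": "Vendor A", "renews_on": date(2025, 3, 31), "notice_days": 30},
    {"vendor": "Vendor B", "renews_on": date(2025, 6, 30), "notice_days": 60},
]

print(clauses_to_revisit(deviation_log, threshold=3))
print(upcoming_cancel_by(register, today=date(2025, 2, 24), window_days=14))
```

Filtering on the cancel-by date rather than the renewal date matters because, under this model, the chance to cancel closes before the contract renews.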

Atlassian

Auto-connect

Search, read and update Jira, Confluence, Bitbucket, Loom and other Atlassian apps with your existing Atlassian permissions.

Linear

Auto-connect

Manage issues, projects & team workflows in Linear.

ClickUp

Auto-connect

Project management & collaboration for teams & agents.

monday.com

Auto-connect

monday.com project management & CRM for projects, tasks, portfolios, boards, workflows, milestones, dependencies, forms, dashboards, cross-project portfolio status, and critical paths.

Small Business

Pre-built small business workflows to help you run and grow your business. Supports a majority of the tools you already use. You approve every step that touches money or customers. Install and then ask Claude to help you get onboarded.

Google Drive

Search, read, and upload files instantly.
