Commit Commands

Streamline your git workflow with simple commands for committing, pushing, and creating pull requests

  • Installs: 171,244

This plugin automates common git operations: committing, pushing, and creating pull requests. It uses AI to generate commit messages that match your repository's existing style conventions.
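
To make "style conventions" concrete, here is a minimal sketch that checks whether recent commit subjects (for example, the output of git log -n 10 --format=%s) follow a Conventional Commits style prefix. The plugin relies on AI for this; the regular expression below is a swapped-in heuristic, and the function name, the 50% threshold, and the sample subjects are all assumptions for illustration.

```python
import re

# Assumption: a Conventional Commits style prefix, e.g. "feat:" or "fix(api)!:".
CONVENTIONAL = re.compile(r"^[a-z]+(\([^)]+\))?!?: \S")


def uses_conventional_commits(subjects, threshold=0.5):
    """Hypothetical helper: True if more than `threshold` of subjects match."""
    if not subjects:
        return False  # no history, so no convention to follow
    matches = sum(1 for subject in subjects if CONVENTIONAL.match(subject))
    return matches / len(subjects) > threshold


# Made-up commit subjects standing in for real history.
recent = ["feat(cli): add dry-run flag", "fix: handle empty diff", "Update README"]
print(uses_conventional_commits(recent))  # True (2 of 3 subjects match)
```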

Key features:

  • Automatic analysis of staged and unstaged changes
  • Commit messages generated from the style of recent commit history
  • PR descriptions with a summary and a test plan checklist
  • Protection against accidentally committing sensitive files such as .env
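
The change analysis and the sensitive-file check can be sketched by parsing git status --porcelain, where each line holds an index status, a working-tree status, and a path. This is an illustration rather than the plugin's code: the classify helper and the sample output belong to this example only, and quoted paths with special characters are not handled.

```python
from fnmatch import fnmatchcase
from pathlib import PurePosixPath

SENSITIVE = [".env"]


def classify(porcelain):
    """Hypothetical helper: split porcelain output into three path lists."""
    staged, unstaged, blocked = [], [], []
    for line in porcelain.splitlines():
        index, worktree, path = line[0], line[1], line[3:]
        path = path.split(" -> ")[-1]  # for renames, keep the new path
        name = PurePosixPath(path).name
        if any(fnmatchcase(name, pattern) for pattern in SENSITIVE):
            blocked.append(path)  # set aside so it is never committed
            continue
        if index not in " ?":
            staged.append(path)
        if worktree != " ":  # includes untracked files ("??")
            unstaged.append(path)
    return staged, unstaged, blocked


# Made-up status output: one staged file, one modified file, one untracked secret.
sample = "M  src/app.py\n M README.md\n?? .env\n"
print(classify(sample))  # (['src/app.py'], ['README.md'], ['.env'])
```

Passing --untracked-files=all to git status lists files inside untracked directories individually, so a nested .env is not hidden behind its directory name.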

How to use:

  • /commit stages your changes and creates a commit with an AI-generated message.
  • /commit-push-pr commits, pushes to a feature branch, and creates a pull request in one step.
  • /clean_gone removes local branches whose counterparts have been deleted from the remote repository.
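
As a rough picture of what a cleanup like /clean_gone involves, the sketch below prunes stale remote-tracking refs and then finds local branches whose upstream git reports as [gone]. It is one possible approach, not the plugin's implementation; the function names, the dry-run default, and the sample listing are assumptions.

```python
import subprocess

REF_FORMAT = "%(refname:short) %(upstream:track)"


def gone_branches(listing):
    """Hypothetical helper: names of branches whose upstream is marked [gone]."""
    gone = []
    for line in listing.splitlines():
        name, _, track = line.partition(" ")  # branch names cannot contain spaces
        if track.strip() == "[gone]":
            gone.append(name)
    return gone


def clean_gone(dry_run=True):
    """Hypothetical helper: list gone branches, deleting them if dry_run is False."""
    subprocess.run(["git", "fetch", "--prune"], check=True)
    listing = subprocess.run(
        ["git", "for-each-ref", f"--format={REF_FORMAT}", "refs/heads"],
        check=True, capture_output=True, text=True,
    ).stdout
    branches = gone_branches(listing)
    if not dry_run:
        for name in branches:
            # -d refuses to delete branches that are not fully merged.
            subprocess.run(["git", "branch", "-d", name])
    return branches


# Made-up for-each-ref output.
sample = "main \nfeature/login [gone]\nfeature/api [ahead 2]\n"
print(gone_branches(sample))  # ['feature/login']
```

Using -d instead of -D trades completeness for safety: a branch that was squash-merged may be refused and left for manual review.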

Requirements:

  • Git must be installed and configured.
  • The GitHub CLI (gh) must be installed and authenticated to create PRs.
  • Your repository must have a remote named origin.
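
One way to confirm these requirements before running the commands is a small preflight script, run from inside the repository. This is a minimal sketch, assuming "configured" means that user.name and user.email are set; the helper names are hypothetical and the script is not part of the plugin.

```python
import subprocess

# Each check passes when its command exits with status 0.
CHECKS = {
    "git is installed": ["git", "--version"],
    # Assumption: "configured" means an author identity is set.
    "git user.name is set": ["git", "config", "user.name"],
    "git user.email is set": ["git", "config", "user.email"],
    "origin remote exists": ["git", "remote", "get-url", "origin"],
    "gh is authenticated": ["gh", "auth", "status"],
}


def succeeds(cmd):
    """Hypothetical helper: True if the command exists and exits with status 0."""
    try:
        return subprocess.run(cmd, capture_output=True).returncode == 0
    except FileNotFoundError:
        return False  # the executable is not on PATH


def failed_checks(run=succeeds):
    """Hypothetical helper: labels of the checks that did not pass."""
    return [label for label, cmd in CHECKS.items() if not run(cmd)]


if __name__ == "__main__":
    for label in failed_checks():
        print(f"Not satisfied: {label}")
```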

Other plugins

Frontend Design

Frontend design skill for UI/UX implementation

Superpowers

Core skills library for Claude Code: TDD, debugging, collaboration patterns, and proven techniques

Code Review

Automated code review for pull requests using multiple specialized agents with confidence-based scoring

Context7

Upstash Context7 MCP server for up-to-date documentation lookup. Connects to Context7's hosted remote MCP server (https://mcp.context7.com/mcp) to pull version-specific documentation and code examples directly from source repositories into your LLM context. No local Node.js or npx is required. Authenticate with Context7 when prompted.

Code Simplifier

Agent that simplifies and refines code for clarity, consistency, and maintainability while preserving functionality

Playwright

Browser automation and end-to-end testing MCP server by Microsoft. Lets Claude interact with web pages, take screenshots, fill forms, click elements, and run automated browser tests.