Common Room

Turn Common Room into your go-to-market (GTM) copilot. Research accounts and contacts, prep for calls with attendee profiles and talking points, and draft personalized outreach across email, LinkedIn, and phone. Build targeted prospect lists, generate weekly briefings for every upcoming call, and create strategic account plans. Every output is grounded in real product usage, engagement, and intent signals, so it reflects what's actually happening in your accounts.

Call Prep:
Pull together a company snapshot, attendee profiles, recent signals, and talking points before any meeting.

Account & Contact Research:
Look up any account or contact and get a clear picture: buying signals, activity history, scores, CRM data, and enrichment from RoomieAI and Spark.

Compose Outreach:
Draft emails, call scripts, and LinkedIn messages grounded in a contact's real activity and signals.

Prospecting:
Build prospect lists by industry, size, location, or signal activity to find net-new companies or surface warm contacts in existing accounts.

Weekly Prep Brief:
Generate a briefing for every external call in the next seven days, covering company context, attendee profiles, signal highlights, and recommended objectives.

Other plugins

Frontend Design

Frontend design skill for UI/UX implementation

Superpowers

Core skills library for Claude Code: TDD, debugging, collaboration patterns, and proven techniques

Code Review

Automated code review for pull requests using multiple specialized agents with confidence-based scoring

Context7

Upstash Context7 MCP server for up-to-date documentation lookup. Connects to Context7's hosted remote MCP server (https://mcp.context7.com/mcp) to pull version-specific documentation and code examples directly from source repositories into your LLM context. No local Node.js or npx is required. Authenticate with Context7 when prompted.

Code Simplifier

Agent that simplifies and refines code for clarity, consistency, and maintainability while preserving functionality

Playwright

Browser automation and end-to-end testing MCP server by Microsoft. Enables Claude to interact with web pages, take screenshots, fill forms, click elements, and perform automated browser testing workflows.