Common Room

Your GTM Copilot

Bring complete buyer intelligence directly into Claude, and act on it. Research accounts and contacts, surface buying signals, and browse activity history, all through natural language. Build prospect lists of net-new companies by industry, size, tech stack, or location. Filter and sort contacts by segment, role, lead score, or website visits.

Enroll contacts in sequences or campaigns, add them to call lists, or export them to your CRM, then check the result for every contact. Report on your team's activity and tie it to pipeline. Every result draws its context, prioritization, and revenue opportunity directly from your CRM fields, scores, enrichment, and signals, so you always know what's actually happening in your accounts.
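
In practice you ask for this in natural language, but the filter, sort, enroll, and check flow can be sketched in code. This is a minimal sketch on made-up data, not Common Room's API: the Contact fields, the sample records, and the shortlist, enroll_all, and fake_enroll helpers are all hypothetical.

```python
from dataclasses import dataclass


# Hypothetical record shape; not Common Room's actual schema.
@dataclass(frozen=True)
class Contact:
    email: str
    segment: str
    role: str
    lead_score: int


def shortlist(contacts, segment, roles, min_score):
    """Hypothetical helper: keep matching contacts, highest lead score first."""
    matches = [
        c for c in contacts
        if c.segment == segment and c.role in roles and c.lead_score >= min_score
    ]
    return sorted(matches, key=lambda c: c.lead_score, reverse=True)


def enroll_all(contacts, enroll):
    """Hypothetical helper: try every contact and record one outcome each."""
    results = {}
    for contact in contacts:
        try:
            enroll(contact)
            results[contact.email] = "enrolled"
        except RuntimeError as err:
            # A failure is recorded without stopping the remaining enrollments.
            results[contact.email] = f"failed: {err}"
    return results


def fake_enroll(contact):
    """Hypothetical stand-in for the real enrollment step."""
    if contact.email == "cy@example.com":
        raise RuntimeError("already in a sequence")


# Made-up sample data for illustration only.
contacts = [
    Contact("ann@example.com", "enterprise", "VP Sales", 72),
    Contact("bo@example.com", "smb", "VP Sales", 95),
    Contact("cy@example.com", "enterprise", "CRO", 88),
    Contact("di@example.com", "enterprise", "CRO", 40),
]

picked = shortlist(contacts, "enterprise", {"VP Sales", "CRO"}, min_score=60)
results = enroll_all(picked, fake_enroll)
for email, status in results.items():
    print(email, status)
```

Keeping one outcome per contact, rather than a single pass or fail for the batch, is what lets you see which contacts still need attention.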

Tools

  • commonroom_get_catalog
  • commonroom_list_objects
  • commonroom_create_object
  • commonroom_update_object
  • commonroom_submit_feedback
  • commonroom_create_segment
  • commonroom_update_segment
  • commonroom_list_action_destinations
  • commonroom_get_message_drafts
  • commonroom_enroll_in_sequence
  • commonroom_push_contacts
  • commonroom_list_action_logs
  • commonroom_list_workflows
  • commonroom_query_analytics

Only use plugins from developers you trust. Anthropic does not control which tools developers make available and cannot verify that they will work as intended or that they won’t change.

HubSpot

Auto-connect

CRM context for every answer, insight, and action

By HubSpot

Shopify

Build, manage, and analyze your Shopify store

By Shopify

monday.com

Auto-connect

Project management and CRM covering projects, tasks, portfolios, boards, workflows, milestones, dependencies, forms, dashboards, cross-project portfolio status, and critical paths.

By monday.com

Small Business

Pre-built workflows to help you run and grow your small business. Supports most of the tools you already use. You approve every step that touches money or customers. Install it, then ask Claude to help you get set up.

Skills · anthropics/knowledge-work-plugins

[Retiring] Intuit QuickBooks

Retiring January 2027. Send QuickBooks invoices, estimates, and payment links; get reports, bills, customers, leads, payroll, benchmarks, and loans. Move to Intuit QuickBooks to keep working in Claude.

By Intuit QuickBooks

Apollo.io

Auto-connect

Find leads by hiring and funding signals, enrich contacts, and manage outreach sequences

By Apollo.io
