Community Funding NZ

Search 380+ New Zealand community grant funders, with deadlines, priorities and application questions, so your AI can find funders and draft applications.

Community Funding NZ, by All Too Human, gives your AI direct access to a free database of more than 380 New Zealand community grant funders: councils, community trusts, gaming trusts, foundations and government programmes.

For each funder, the database records what it funds and where, who is eligible, typical amounts, the funder's own priorities and preferred language, common mistakes that get applications declined, required documents and, in many cases, the actual application form questions. Funding rounds, with their opening and closing dates, are included where we have them.

Three built-in prompts guide the common jobs: find funders for a project, prepare an application by working through the funder's own questions, and draft the application in the funder's language. Or just ask in plain English and let your AI call the tools it needs.

Feedback tools let you report how an application went, suggest a funder we are missing, or flag a detail that is wrong. A person reviews every submission before anything in the database changes.

There is no login and no cost. The data is kept up to date by our own crawler and reviewed by All Too Human, a small technology company in Motueka, Te Tauihu, that builds tools for iwi, community groups and local businesses. Deadlines and criteria can change, so always confirm them on the funder's own website before applying.

Tools

  • flag_funder_detail
  • get_funder
  • list_filters
  • report_outcome
  • rounds_closing_soon
  • rounds_opening_soon
  • search_funders
  • suggest_funder

Only use plugins from developers you trust. Anthropic does not control which tools developers make available and cannot verify that they will work as intended or that they won’t change.
