LMTY Skills

Open-source AI skills for company and market research: look up any company, track how your market and competitors are moving, prepare for competitive deals, and see what people say about you in public. Connect LMTY to access public company profiles, your tracked competitors, and market history.

Other plugins

Frontend Design

Frontend design skill for implementing UI/UX.

Superpowers

Core skills library for Claude Code: test-driven development (TDD), debugging, collaboration patterns, and proven techniques.

Code Review

Automated code review for pull requests, using multiple specialized agents and confidence-based scoring.
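
One way to picture confidence-based scoring is as a filter over the findings that several agents report. This is a minimal sketch, not the plugin's code: the Finding type, the filter_findings helper, and the sample findings are all hypothetical. The 0-100 scale and the default threshold of 80 match the plugin's.

```python
from dataclasses import dataclass


@dataclass(frozen=True)
class Finding:
    """Hypothetical record for one issue reported by one review agent."""
    agent: str
    location: str
    message: str
    confidence: int  # scale: 0-100


def filter_findings(findings, threshold=80):  # default threshold: 80
    """Drop findings below the confidence threshold."""
    kept = [f for f in findings if f.confidence >= threshold]
    # Most confident findings come first.
    return sorted(kept, key=lambda f: f.confidence, reverse=True)


# Hypothetical sample findings, for illustration only.
sample = [
    Finding("bugs", "app.py:10", "possible None dereference", 70),
    Finding("history", "app.py:10", "possible None dereference", 90),
    Finding("style", "app.py:22", "inconsistent naming", 40),
    Finding("bugs", "db.py:5", "unclosed connection", 85),
]

for item in filter_findings(sample):
    print(item.location, item.message, item.confidence)
```

Raising the threshold trades coverage for fewer false positives in the review comments.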

Context7

Upstash Context7 MCP server for up-to-date documentation lookup. Connects to Context7's hosted remote MCP server (https://mcp.context7.com/mcp) to pull version-specific documentation and code examples directly from source repositories into your LLM context. No local Node.js or npx is required. Authenticate with Context7 when prompted.
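
Because the server is hosted, a client entry can point at a URL instead of a local command to launch. The sketch here builds such an entry as JSON. Only the URL comes from the listing; the remote_mcp_config helper and the "context7" entry name are hypothetical, and the "mcpServers", "type", and "url" keys are assumptions about the client's config format.

```python
import json


def remote_mcp_config(name, url):
    """Hypothetical helper: build a config entry for a remote MCP server."""
    # Assumed schema: the key names may differ between MCP clients.
    # There is no "command" key, since nothing runs locally.
    return {"mcpServers": {name: {"type": "http", "url": url}}}


# The entry name "context7" is an arbitrary label; the URL is the hosted endpoint.
config = remote_mcp_config("context7", "https://mcp.context7.com/mcp")
print(json.dumps(config, indent=2))
```

The entry holds no credentials, on the assumption that authentication happens through the Context7 prompt.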

Code Simplifier

Agent that simplifies and refines code for clarity, consistency, and maintainability while preserving its functionality.

Playwright

Microsoft's MCP server for browser automation and end-to-end testing. Enables Claude to interact with web pages, take screenshots, fill forms, click elements, and run automated browser testing workflows.