Competitor Shop Tracker for Etsy

Track competitor shops on Etsy: save shops to follow, see their public sales, reviews and listing counts, look at their most viewed listings, and find tags your own listing does not use yet.

What’s included

  • Makebox: Connects to mcp.makebox.ai

  • compare-etsy-shops: Compare an Etsy shop with one or more competitors by public figures, most viewed listings, prices and categories. Use when a seller asks to analyze a shop, compare shops, find competitors in their nic…
  • compare-prices: Compare the seller's price with the prices of top Etsy listings for the same kind of product. Use when a seller asks what others charge, whether their price is too high or too low, or wants a price ra…
  • find-tag-gaps: Find tags that top Etsy listings share and the seller's own listing does not use. Use when a seller asks what tags competitors use, which tags are missing, or wants to compare tags with top listings f…
  • follow-competitor-shops: Save Etsy shops to follow, show the followed shops with their latest public figures, or stop following one. Use when a seller wants to track, monitor or watch a competitor shop, or asks what changed a…
  • study-one-listing: Look closely at one public Etsy listing (title, tags, price, details and options) and say what the seller can learn without copying. Use when a seller sends a competitor's listing link or asks why a l…
  • top-shops-in-category: Show the leading Etsy shops of a category by sales, reviews or listings. Use when a seller asks who sells most in a category, wants top Etsy shops or best sellers in a niche, or looks for shops to fol…
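
One way to picture the kind of check compare-prices describes is to place the seller's price against the middle half of competitor prices. This is a minimal sketch, not the plugin's actual method: the function name place_price, the use of quartiles as the "typical" range, and the sample prices are all assumptions for illustration, and every price is assumed to be in the same currency.

```python
import statistics


def place_price(own_price, competitor_prices):
    """Hypothetical helper: compare a price with competitor quartiles."""
    # Assumption: the range from the first to the third quartile
    # counts as the "typical" range. Needs at least two prices.
    low, median, high = statistics.quantiles(competitor_prices, n=4)
    if own_price < low:
        position = "below"
    elif own_price > high:
        position = "above"
    else:
        position = "within"
    return {"low": low, "median": median, "high": high, "position": position}


# Made-up prices for the same kind of product.
sample_prices = [18, 20, 22, 24, 26, 28, 30]
print(place_price(32, sample_prices))
# {'low': 20.0, 'median': 24.0, 'high': 28.0, 'position': 'above'}
```

Quartiles are used here instead of the minimum and maximum so that one unusually cheap or expensive listing does not stretch the range.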
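
The idea behind find-tag-gaps (tags that top listings share and the seller's listing lacks) can be sketched as a count followed by a filter. This is an illustration only, not the plugin's code: the function name find_tag_gaps, the min_listings threshold, the case-insensitive matching, and the sample tags are assumptions.

```python
from collections import Counter


def find_tag_gaps(own_tags, top_listings, min_listings=2):
    """Hypothetical helper: return (tag, listing count) pairs the seller lacks."""
    # Assumption: tags match regardless of case and surrounding spaces.
    own = {tag.strip().lower() for tag in own_tags}
    counts = Counter()
    for tags in top_listings:
        # A set ensures each listing counts a tag at most once.
        counts.update({tag.strip().lower() for tag in tags})
    # Assumption: a tag is "shared" if min_listings or more listings use it.
    gaps = [(tag, n) for tag, n in counts.items()
            if n >= min_listings and tag not in own]
    # Most widely shared tags first, ties in alphabetical order.
    return sorted(gaps, key=lambda pair: (-pair[1], pair[0]))


# Made-up tags for one seller listing and three top listings.
own_tags = ["ceramic mug", "handmade"]
top_listings = [
    ["Ceramic Mug", "coffee gift", "stoneware"],
    ["coffee gift", "handmade", "stoneware"],
    ["coffee gift", "tea cup"],
]
print(find_tag_gaps(own_tags, top_listings))
# [('coffee gift', 3), ('stoneware', 2)]
```

The threshold drops tags that only one competitor uses, such as "tea cup" in this sample.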
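
Watching followed shops over time, as follow-competitor-shops describes, could be done by comparing two snapshots of public figures. A minimal sketch, assuming snapshots are stored as dictionaries keyed by shop name; the function name diff_snapshots, the field names, the shop names, and the numbers are all hypothetical and do not reflect how the plugin stores data.

```python
# Assumption: these three public figures are recorded for every shop.
FIELDS = ("sales", "reviews", "listings")


def diff_snapshots(before, after):
    """Hypothetical helper: report nonzero changes per followed shop."""
    changes = {}
    for shop, latest in after.items():
        earlier = before.get(shop)
        if earlier is None:
            continue  # newly followed shop, nothing to compare against
        delta = {field: latest[field] - earlier[field] for field in FIELDS}
        delta = {field: d for field, d in delta.items() if d != 0}
        if delta:
            changes[shop] = delta
    return changes


# Made-up shops and figures.
before = {
    "ShopA": {"sales": 100, "reviews": 40, "listings": 12},
    "ShopB": {"sales": 50, "reviews": 10, "listings": 8},
}
after = {
    "ShopA": {"sales": 115, "reviews": 42, "listings": 12},
    "ShopB": {"sales": 50, "reviews": 10, "listings": 8},
    "ShopC": {"sales": 7, "reviews": 1, "listings": 3},
}
print(diff_snapshots(before, after))
# {'ShopA': {'sales': 15, 'reviews': 2}}
```

Shops with no change and shops without an earlier snapshot are left out, so the result lists only what moved.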