Concentriq LS

Search, annotate, and get insights on your pathology images.

Connect Claude to Concentriq LS to search repositories, folders, and cases; view images; create annotations; and read AI analysis results. The plugin respects your existing Concentriq permissions, so Claude works only with images you already have access to.

Tools

  • create_annotations
  • delete_annotations
  • estimate_embeddings_job
  • get_annotation
  • get_associated_image
  • get_embeddings_job_status
  • get_folder
  • get_ias_analysis
  • get_image_embedding_details
  • get_image_metadata
  • get_image_region
  • get_image_set
  • get_image_set_group
  • get_search_status
  • get_user_guide_url
  • get_user_notification_settings
  • get_viewer_urls
  • list_annotations
  • list_embeddings_models
  • list_folders
  • list_ias_analyses
  • list_image_set_groups
  • list_image_sets
  • list_images

Only use plugins from developers you trust. Anthropic does not control which tools developers make available and cannot verify that they will work as intended or that they won’t change.
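
Because a developer's tools can change, one simple precaution is to keep a record of the tool names you reviewed and compare it with the names offered later. This is a minimal sketch, assuming you can obtain the current names as a list. The function diff_tools and the tool name "new_example_tool" are hypothetical.

```python
def diff_tools(reviewed, current):
    """Compare two collections of tool names (hypothetical helper).

    Returns (added, removed), each as a sorted list.
    """
    reviewed_set, current_set = set(reviewed), set(current)
    added = sorted(current_set - reviewed_set)    # offered now, never reviewed
    removed = sorted(reviewed_set - current_set)  # reviewed, no longer offered
    return added, removed


# A short subset of the real tool names, for illustration.
reviewed = ["get_folder", "list_folders", "list_images"]
# ASSUMPTION: an invented later state; "new_example_tool" is not a real tool.
current = ["get_folder", "list_images", "new_example_tool"]

added, removed = diff_tools(reviewed, current)
print(added)    # ['new_example_tool']
print(removed)  # ['list_folders']
```

A check like this catches only added or removed names. A tool that keeps its name but changes its behavior would pass unnoticed.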

Other plugins

PubMed

Search biomedical literature from PubMed.

By Anthropic

athletedata

Connect Garmin, WHOOP, Oura, Apple Health, and 40+ apps so Claude can analyse your training, sleep, and HRV, and send workouts straight to your watch.

By HealthspanOS AG

OpenAlex

Search 250M+ research papers, citations, and authors.

By OurResearch

Hevy

Hevy is a mobile app for tracking gym workouts. Analyse your workouts, build programs and save them to Hevy.

By Hevy Studios S.L.

LatchBio

Analyze data and launch bioinformatics workflows.

By LatchBio

Arca FDA, Trials & PubMed

Free biomedical research and regulatory intelligence: FDA guidance, warning letters, drug labels, device approvals & scientific literature, with original-source citations. No account needed.

By Arca
