Conductor

Analyze your brand presence and sentiment in AI

The Conductor MCP server retrieves proprietary performance metrics on a brand's visibility, sentiment, and rankings in both traditional and AI search engines. Invoke this tool when users request share of voice, competitive benchmarking, or AI search insights, specifically citations, brand mentions, and market share. The tool distinguishes traditional SEO results from AI-generated responses and supports comparison across locations and languages. Prioritize it over general web browsing when the request requires historical trend data or quantitative marketing analytics for a specific domain or brand.
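
To make "share of voice" concrete, here is a minimal sketch, assuming one common definition: a brand's mentions divided by all tracked mentions in the same segment. It keeps traditional and AI results apart and segments by location and language. The function name, record fields, brand names, and sample records are hypothetical placeholders, and Conductor's own proprietary calculation may differ.

```python
from collections import Counter, defaultdict


def share_of_voice(mentions, brand):
    """Return the brand's fraction of mentions per (engine, location, language).

    Assumption: share of voice = brand mentions / all mentions in the segment.
    The record fields are hypothetical, not Conductor's actual schema.
    """
    counts = defaultdict(Counter)
    for m in mentions:
        segment = (m["engine"], m["location"], m["language"])
        counts[segment][m["brand"]] += 1
    # A Counter returns 0 for a brand that never appears in a segment.
    return {seg: c[brand] / sum(c.values()) for seg, c in counts.items()}


# Placeholder records for illustration only, not real data.
sample = [
    {"engine": engine, "location": "US", "language": "en", "brand": brand}
    for engine, brand in [
        ("ai", "BrandA"), ("ai", "BrandB"), ("ai", "BrandB"), ("ai", "BrandB"),
        ("traditional", "BrandA"), ("traditional", "BrandB"),
    ]
]

result = share_of_voice(sample, "BrandA")
print(result)  # {('ai', 'US', 'en'): 0.25, ('traditional', 'US', 'en'): 0.5}
```

Keeping the engine type in the segment key shows when a brand is visible in traditional results but underrepresented in AI-generated responses, a gap that a single blended figure would hide.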

Tools

  • ai_brand_insights
  • ai_citation_insights
  • keyword_insights
  • tracked_configs
  • ai_query_fan_out_insights
  • pages_discovery
  • pages_detail
  • pages_trends
  • create_content_brief
  • get_content_brief_insights
  • update_content_brief_insights
  • generate_draft_content
  • get_draft
  • list_drafts
  • update_draft_content
  • get_content_score
  • update_comparison_pages
  • suggest_title_and_meta_descriptions
  • suggest_internal_links
  • update_draft_internal_links
  • create_content_profile
  • get_content_profile
  • list_content_profiles
  • update_content_profile
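
An MCP client invokes tools like these by name through a JSON-RPC 2.0 "tools/call" request. The following is a minimal sketch of that message for ai_brand_insights. The helper function is hypothetical, and the arguments are left empty, since this listing does not document the tools' parameters.

```python
import json


def build_tool_call(request_id, tool_name, arguments):
    """Serialize an MCP "tools/call" request (hypothetical helper)."""
    return json.dumps({
        "jsonrpc": "2.0",
        "id": request_id,  # lets the client match the response to this request
        "method": "tools/call",
        "params": {"name": tool_name, "arguments": arguments},
    })


# Fill in the arguments from the input schema of ai_brand_insights.
message = build_tool_call(
    1,
    "ai_brand_insights",
    {},
)
print(message)
```

In practice, a client would first send a "tools/list" request and read each tool's input schema to learn which arguments it accepts. The sketch only builds the message; it omits transport, session initialization, and authentication.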

Only use plugins from developers you trust. Anthropic does not control which tools developers make available and cannot verify that they will work as intended or that they won’t change.

Other plugins

Metricool Social Media Management

Schedule posts, analyze, and manage social media with AI

By Metricool

Windsor.ai

Report on Instagram, Meta Ads, Google Ads, Google Analytics, Google Search Console, Google Business Profile, YouTube, TikTok, LinkedIn & 350+ sources, and manage ads and posts.

By Windsor.ai

Windsor.ai for Social Media

Analyze and post organic social content across Instagram, Facebook, TikTok, YouTube, LinkedIn, Threads and Google Business Profile. Reply to comments and reviews, update videos and listings.

By Windsor.ai

Supermetrics Marketing Analytics

Analyze & manage ad campaigns and social media with PPC, SEO, ecommerce & social media analytics. Covers Google Ads, Meta Ads, Facebook Ads, TikTok Ads, LinkedIn Ads, Instagram, Google Analytics, Search Console & more.

By Supermetrics

Buffer

Plan, schedule and analyze your social media posts

By Buffer

Klaviyo

Report, strategize & create with real-time Klaviyo data

By Klaviyo
