Confidence

Access Confidence feature flags, experiments, and migration tools directly from Claude Code.

Manage Spotify Confidence feature flags, experiments, and A/B tests directly from your editor. The plugin connects to the Confidence platform via Model Context Protocol (MCP) servers, giving you tools to create, list, update, resolve, target, and archive feature flags. You can also search the Confidence documentation and SDK integration guides without leaving your workflow.
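
To make those six flag operations concrete, here is a minimal in-memory sketch of one way they could fit together. The Flag and FlagStore classes, the rule format, the first-match-wins resolution order, and the flag and variant names are all hypothetical; this is not the Confidence data model or the plugin's MCP tool interface.

```python
from dataclasses import dataclass, field


@dataclass
class Flag:
    """Hypothetical flag record; not the Confidence schema."""
    name: str
    default: str
    # Each rule is an (attribute, value, variant) tuple (assumed format).
    rules: list = field(default_factory=list)
    archived: bool = False


class FlagStore:
    """Hypothetical toy store illustrating the flag lifecycle."""

    def __init__(self):
        self.flags = {}

    def create(self, name, default):
        self.flags[name] = Flag(name, default)

    def list_active(self):
        # Archived flags stay in the store but are left out of the listing.
        return sorted(f.name for f in self.flags.values() if not f.archived)

    def update(self, name, default):
        self.flags[name].default = default

    def target(self, name, attribute, value, variant):
        # Serve `variant` when the context's `attribute` equals `value`.
        self.flags[name].rules.append((attribute, value, variant))

    def resolve(self, name, context):
        # Assumption: the first matching rule wins, else use the default.
        flag = self.flags[name]
        for attribute, value, variant in flag.rules:
            if context.get(attribute) == value:
                return variant
        return flag.default

    def archive(self, name):
        self.flags[name].archived = True


store = FlagStore()
store.create("new-checkout", default="control")
store.target("new-checkout", "segment", "beta", "treatment")
print(store.resolve("new-checkout", {"segment": "beta"}))     # prints treatment
print(store.resolve("new-checkout", {"segment": "general"}))  # prints control
```

In this sketch, targeting changes the stored rules, while resolving only reads them to pick a variant for a given user context.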

Migrate feature flags from other platforms with dedicated migration skills for PostHog, Eppo, Statsig, and Optimizely. Each migration follows a three-step workflow (plan flags, plan code changes, then execute), so you can review every step before committing. The plugin also provides guided onboarding for new Confidence accounts, including user invitations, SDK client setup, and data warehouse configuration for Snowflake, BigQuery, Databricks, and Redshift.
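
The three-step migration workflow can be sketched as two planning phases, each gated by a review, followed by execution. Every function name, plan string, and file path below is hypothetical; the sketch shows the general review-before-commit pattern, not how the migration skills are implemented.

```python
def plan_flags(source_flags):
    # Hypothetical step 1: describe the flags to create; change nothing yet.
    return [f"create flag {name}" for name in source_flags]


def plan_code_changes(call_sites):
    # Hypothetical step 2: describe the files to edit; change nothing yet.
    return [f"update SDK calls in {path}" for path in call_sites]


def migrate(source_flags, call_sites, approve, apply):
    """Return True if both plans were approved and executed."""
    flag_plan = plan_flags(source_flags)
    if not approve("flags", flag_plan):
        return False

    code_plan = plan_code_changes(call_sites)
    if not approve("code", code_plan):
        return False

    # Hypothetical step 3: side effects happen only after both approvals.
    for action in flag_plan + code_plan:
        apply(action)
    return True


# Hypothetical inputs: the reviewer accepts the flag plan, rejects the code plan.
applied = []
done = migrate(
    ["new-checkout"],
    ["src/checkout.py"],
    approve=lambda step, plan: step == "flags",
    apply=applied.append,
)
print(done, applied)  # prints False []
```

Because both planning steps are free of side effects here, rejecting either plan leaves everything unchanged.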

How to use: Ask Claude to work with your feature flags in plain language, for example "create a feature flag for the new checkout flow", "list all active flags", or "resolve flag values for user segment X". For migrations, run the slash command for your source platform: /confidence:migrate-posthog, /confidence:migrate-statsig, /confidence:migrate-eppo, or /confidence:migrate-optimizely. To set up a new Confidence account, run /confidence:onboard-confidence and follow the setup wizard.
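
If you prefer to start a session from a terminal, this minimal sketch picks the migration command for a source platform and formats a shell line for it. The slash commands come from this listing; the helper names are hypothetical, and it is an assumption that your claude CLI accepts a prompt or slash command as its first argument.

```python
import shlex

# Slash commands as given in the plugin listing.
MIGRATION_COMMANDS = {
    "posthog": "/confidence:migrate-posthog",
    "statsig": "/confidence:migrate-statsig",
    "eppo": "/confidence:migrate-eppo",
    "optimizely": "/confidence:migrate-optimizely",
}


def migration_command(platform):
    """Hypothetical helper: look up the command, ignoring case."""
    key = platform.lower()
    if key not in MIGRATION_COMMANDS:
        raise ValueError(f"no migration skill listed for {platform!r}")
    return MIGRATION_COMMANDS[key]


def shell_line(prompt):
    """Hypothetical helper: build a quoted shell line without running it."""
    # Assumption: the `claude` CLI takes an initial prompt as its argument.
    return shlex.join(["claude", prompt])


print(shell_line(migration_command("PostHog")))
# prints: claude /confidence:migrate-posthog
print(shell_line("list all active flags"))
# prints: claude 'list all active flags'
```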

Other plugins

Frontend Design

Frontend design skill for UI/UX implementation

Superpowers

Core skills library for Claude Code: TDD, debugging, collaboration patterns, and proven techniques

Code Review

Automated code review for pull requests using multiple specialized agents with confidence-based scoring

Context7

Upstash Context7 MCP server for up-to-date documentation lookup. Connects to Context7's hosted remote MCP server (https://mcp.context7.com/mcp) to pull version-specific documentation and code examples directly from source repositories into your LLM context. No local Node.js or npx is required. Authenticate with Context7 when prompted.

Code Simplifier

Agent that simplifies and refines code for clarity, consistency, and maintainability while preserving functionality

Playwright

Browser automation and end-to-end testing MCP server by Microsoft. Enables Claude to interact with web pages, take screenshots, fill forms, click elements, and run automated browser tests.
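
Two of the plugins listed above wrap MCP servers, and a short config sketch shows why the hosted Context7 server needs no local Node.js. Only the Context7 URL comes from this listing; the mcpServers layout, the server keys, and the npx launch line for Playwright are assumptions about a typical manual MCP client configuration, not the plugins' actual files.

```python
import json

# Assumed MCP client config layout; check your client's documentation.
config = {
    "mcpServers": {
        # Remote server: the client only needs a URL to connect to.
        "context7": {"type": "http", "url": "https://mcp.context7.com/mcp"},
        # Local server (assumed launch line): the client starts a process.
        "playwright": {"command": "npx", "args": ["@playwright/mcp@latest"]},
    }
}


def launches_local_process(server):
    """Hypothetical helper: True if the entry names a command to run."""
    return "command" in server


print(json.dumps(config, indent=2))
for name, server in config["mcpServers"].items():
    print(name, "local" if launches_local_process(server) else "remote")
```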