Confident AI Client

Skills for programmatically managing Confident AI organizations, projects, members, roles, governance policies, and API keys with the Confident AI Admin SDK (confidentai).

Other plugins

Frontend Design

Frontend design skill for implementing user interfaces and user experiences (UI/UX).

Superpowers

Core skills library for Claude Code: test-driven development (TDD), debugging, collaboration patterns, and proven techniques.

Code Review

Automated pull request review that uses multiple specialized agents and confidence-based scoring.
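
As a rough illustration of what confidence-based scoring across several agents could look like, the sketch below merges duplicate findings and keeps only high-confidence ones. It is not the plugin's implementation: the Finding type, the agent names, and the deduplication rule are all hypothetical. The 0 to 100 scale and the default threshold of 80 match the plugin's.

```python
from dataclasses import dataclass


@dataclass(frozen=True)
class Finding:
    """Hypothetical record for one issue reported by one review agent."""
    agent: str
    location: str
    message: str
    confidence: int  # 0 to 100 confidence scale


THRESHOLD = 80  # the plugin's default threshold


def filter_findings(findings, threshold=THRESHOLD):
    """Hypothetical helper: deduplicate, drop low scores, sort by score."""
    best = {}
    for finding in findings:
        # This sketch's rule: same location and message means the same issue.
        key = (finding.location, finding.message)
        if key not in best or finding.confidence > best[key].confidence:
            best[key] = finding
    kept = [f for f in best.values() if f.confidence >= threshold]
    return sorted(kept, key=lambda f: f.confidence, reverse=True)


# Made-up sample input from three hypothetical agents.
reports = [
    Finding("bugs", "app.py:10", "possible None dereference", 70),
    Finding("security", "app.py:10", "possible None dereference", 90),
    Finding("style", "app.py:22", "long function", 40),
    Finding("security", "db.py:5", "unparameterized SQL", 95),
]

result = filter_findings(reports)
for item in result:
    print(item.confidence, item.location, item.message)
# 95 db.py:5 unparameterized SQL
# 90 app.py:10 possible None dereference
```

Raising the threshold trades coverage for fewer low-value comments on the pull request.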

Context7

Upstash Context7 MCP server for up-to-date documentation lookup. Connects to Context7's hosted remote MCP server (https://mcp.context7.com/mcp) to pull version-specific documentation and code examples directly from source repositories into your LLM context. No local Node.js or npx is required. Authenticate with Context7 when prompted.
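
To show why nothing needs to run locally, here is a minimal sketch that builds a client configuration entry for a remote MCP server. Only the URL comes from the description above; the "mcpServers", "type", and "url" keys and the "context7" entry name are assumptions about the client's format, so check your MCP client's documentation before relying on them.

```python
import json

# The endpoint given in the plugin description.
CONTEXT7_URL = "https://mcp.context7.com/mcp"

# Assumed config layout: key names vary between MCP clients.
config = {
    "mcpServers": {
        "context7": {        # hypothetical entry name
            "type": "http",  # assumed label for a remote transport
            "url": CONTEXT7_URL,
        }
    }
}

# Serialize to JSON; no credentials are stored here, since
# authentication is expected to happen when the client prompts.
config_json = json.dumps(config, indent=2)
print(config_json)
```

The entry holds an address rather than a command to launch, so the client connects over the network instead of starting a local Node.js process.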

Code Simplifier

Agent that simplifies and refines code for clarity, consistency, and maintainability while preserving functionality.

Playwright

Microsoft's MCP server for browser automation and end-to-end testing. Enables Claude to interact with web pages, take screenshots, fill forms, click elements, and run automated browser testing workflows.