Configure Memory

Portable memory you own, across your AI assistants

Configure is a single memory that follows you from one AI assistant to another. Bring your memories and preferences over from ChatGPT and other assistants, and Claude knows how you like to work from your first conversation.

Ask Claude what's in your Configure profile and it shows you. When you want help that depends on something you saved, Claude can search for it. Tell Claude to remember something, or a few things at once, and it saves them. Change your mind, and Claude can delete a memory it saved.

Configure receives only what those actions send: the facts you ask Claude to save, the words Claude searches for, and the memories you ask it to delete. Configure never receives your conversations or Claude's own memory. Memories from other assistants are imported when you set up your account on configure.dev, not through Claude.
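
One way to picture that boundary is as an allowlist, where each action carries one kind of data and everything else stays behind. This is a minimal sketch of the idea, not how Claude or Configure is built. The action names, the field names, the sample values and the outgoing_payload helper are all hypothetical.

```python
# Hypothetical allowlist: these action and field names are assumptions,
# not Configure's real schema.
ALLOWED_FIELDS = {
    "save": {"facts"},
    "search": {"query"},
    "delete": {"memory_ids"},
}


def outgoing_payload(action, context):
    """Hypothetical helper: keep only the fields allowed for this action."""
    allowed = ALLOWED_FIELDS[action]
    return {key: value for key, value in context.items() if key in allowed}


# Made-up sample data standing in for what is available during a chat.
context = {
    "query": "code style",
    "conversation": ["Can you tidy up this script?"],
    "assistant_memory": ["Working on a data cleanup task"],
}

# The conversation and the assistant's own memory are not on any allowlist,
# so they are left out of the payload.
payload = outgoing_payload("search", context)
print(payload)  # {'query': 'code style'}
```

With an allowlist, a new kind of data is withheld by default until someone adds it to the list on purpose.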

You can see, edit or delete anything in your profile, or disconnect Claude, at configure.dev. Keep passwords, payment and health details, government IDs and other people's private information out of it.

Tools

  • configure_profile_read
  • configure_profile_search
  • configure_profile_remember
  • configure_profile_remember_many
  • configure_profile_forget
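
To show how these five tools might fit together, here is a toy in-memory profile with one method per tool. It is a sketch, not Configure's API. The ToyProfile and Memory classes, all parameters and return values, the substring search and the sample memories are hypothetical.

```python
from dataclasses import dataclass
from itertools import count


@dataclass
class Memory:
    # Hypothetical record shape; the real fields are not documented here.
    id: int
    text: str
    source: str  # which assistant the memory came from


class ToyProfile:
    """Hypothetical stand-in for a Configure profile."""

    def __init__(self, imported=()):
        self._ids = count(1)
        self._memories = {}
        # Imports from other assistants happen at setup, not through Claude.
        for source, text in imported:
            self._add(text, source)

    def _add(self, text, source):
        memory = Memory(next(self._ids), text, source)
        self._memories[memory.id] = memory
        return memory.id

    def read(self):
        # Stands in for configure_profile_read: list everything saved.
        return [m.text for m in self._memories.values()]

    def search(self, query):
        # Stands in for configure_profile_search.
        # This toy uses case-insensitive substring matching.
        needle = query.casefold()
        return [m.text for m in self._memories.values()
                if needle in m.text.casefold()]

    def remember(self, text):
        # Stands in for configure_profile_remember: save one fact.
        return self._add(text, "claude")

    def remember_many(self, texts):
        # Stands in for configure_profile_remember_many: save several facts.
        return [self.remember(text) for text in texts]

    def forget(self, memory_id):
        # Stands in for configure_profile_forget.
        memory = self._memories.get(memory_id)
        if memory is None:
            return False
        del self._memories[memory_id]
        return True


# Made-up sample memories; the imported one gets id 1.
profile = ToyProfile(imported=[("chatgpt", "Prefers metric units")])
saved_ids = profile.remember_many(
    ["Writes in British English", "Uses Python for scripts"]
)
hits = profile.search("python")
deleted_saved = profile.forget(saved_ids[0])

print(hits)            # ['Uses Python for scripts']
print(deleted_saved)   # True
print(profile.read())  # ['Prefers metric units', 'Uses Python for scripts']
```

In this sketch Claude deletes a memory it saved. At configure.dev, you can delete anything in your profile.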

Only use plugins from developers you trust. Anthropic does not control which tools developers make available and cannot verify that they will work as intended or that they won’t change.

Other plugins

Wispr Flow

Auto-connect

Your meetings, notes, and tasks from Wispr Flow, now native context for Claude.

By Wispr Flow

Notion

Auto-connect

Connect your Notion workspace to search, update, and power workflows across tools.

By Notion

Atlassian

Auto-connect

Search, read and update Jira, Confluence, Bitbucket, Loom and other Atlassian apps with your existing Atlassian permissions.

By Atlassian

HubSpot

Auto-connect

CRM context for every answer, insight, and action.

By HubSpot

Linear

Auto-connect

Manage issues, projects, and team workflows in Linear.

By Linear (Linear Orbit, Inc.)

Granola

Auto-connect

The AI notepad for meetings, now in Claude. Ask about your notes, transcripts and meeting context.

By Granola
