Conquest MCP Server

Conquest’s verifiable AI financial advice engine in Claude: create plans, review client goals, and apply SAM strategies right where you work.

Connect Conquest to Claude to pull up a client’s plan, check progress toward their goals, and explore strategies from Strategic Advice Manager® (SAM) without switching context. SAM, Conquest’s AI expert system, does the math, so every number stays explainable and auditable. The result is faster meeting prep, more robust plans, and deeper client conversations.

Tools

  • apply_strategy
  • create_plan
  • get_conquest_context
  • get_plan_authoring_context
  • get_plan_authoring_current_data
  • get_plan_authoring_entity_instructions
  • get_plan_data
  • get_plan_goals
  • get_plan_insights
  • get_plan_kpis
  • get_plan_portfolios
  • get_plan_projected_values
  • get_plan_strategies
  • get_service_health
  • get_strategy_annotations
  • get_strategy_suggestions
  • list_plans
  • search_plans
  • set_strategy_enabled
  • update_plan
  • update_strategy_settings

Only use plugins from developers you trust. Anthropic does not control which tools developers make available and cannot verify that they will work as intended or that they won’t change.
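
Because the available tools can change, one option is to compare what the server currently advertises against the list you reviewed. The sketch below does that by name only. The `review_tools` helper and the `archive_plan` tool are hypothetical.

```python
# Tool names from the Tools list on this page.
REVIEWED = {
    "apply_strategy", "create_plan", "get_conquest_context",
    "get_plan_authoring_context", "get_plan_authoring_current_data",
    "get_plan_authoring_entity_instructions", "get_plan_data",
    "get_plan_goals", "get_plan_insights", "get_plan_kpis",
    "get_plan_portfolios", "get_plan_projected_values",
    "get_plan_strategies", "get_service_health",
    "get_strategy_annotations", "get_strategy_suggestions",
    "list_plans", "search_plans", "set_strategy_enabled",
    "update_plan", "update_strategy_settings",
}


def review_tools(advertised: set) -> dict:
    """Hypothetical helper: report name changes."""
    return {
        "added": sorted(advertised - REVIEWED),
        "removed": sorted(REVIEWED - advertised),
    }


# Simulate a server that gained one hypothetical tool.
report = review_tools(REVIEWED | {"archive_plan"})
print(report["added"])  # ['archive_plan']
```

A name comparison catches added and removed tools, but it cannot detect a tool whose behavior changed under the same name.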

Other plugins

Intuit QuickBooks

Categorize bank transactions, reconcile accounts, send invoices, and run reports with QuickBooks in Claude.

By Intuit QuickBooks

Intuit Accountant Suite

Beta

Categorize, reconcile, close, and report on QuickBooks client books. Built for accounting and bookkeeping firms.

By Intuit QuickBooks

Pennylane

Ask Claude about your Pennylane data (read-only): invoices, bank transactions, ledger, financial statements, and VAT.

By Pennylane

AnythingMCP

Connect Claude to SAP, weclapp, DATEV, Odoo, Etsy, Shopware, Billbee, Sendcloud, Deutsche Bahn, Telegram, Bundesbank, and 180+ business APIs, or turn any REST, SOAP, GraphQL, or SQL API into MCP tools.

By helpcode.ai

Gemini

Connect AI assistants to live crypto markets, prediction markets, and your trading accounts, all through our secure read-only plugin.

By Gemini Space Station, LLC

etoro

etoro: where our collective intelligence meets your Claude.

By etoro
