Consensus

Consensus MCP server for AI-powered search across peer-reviewed scientific research papers

What’s included

Consensus

Explore scientific research

Superpowers

Core skills library for Claude Code: TDD, debugging, collaboration patterns, and proven techniques

ElevenLabs

Manage your ElevenAgents voice agents in your chat

PubMed

Search biomedical literature from PubMed

Firecrawl

Search and extract web data

monday.com (Auto-connect)

Project management and CRM on monday.com, covering projects, tasks, portfolios, boards, workflows, milestones, dependencies, forms, dashboards, cross-project portfolio status, and critical paths
