Consensus

Explore scientific research

Consensus connects Claude to peer-reviewed scientific literature. Ask a research question in plain language, and Consensus searches more than 400 million academic papers from Semantic Scholar, OpenAlex, and PubMed. It returns the most relevant studies so answers can cite the research behind them.

Use Consensus to:

- Find studies on scientific, medical, health, and social-science questions

- Narrow results by publication year, study design (such as randomized controlled trials, meta-analyses, and systematic reviews), or field of study, or limit them to human studies

- Review paper details such as authors, journal, year, citation count, abstract, and DOI when available

- Ground summaries, literature reviews, and evidence tables in citable sources, with a link to each paper on consensus.app
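
The narrowing and evidence-table steps in this list could be sketched locally as follows. This is a minimal illustration, not the Consensus API: the `Paper` record, its field names, the helpers `filter_papers` and `evidence_table`, and the sample records are all hypothetical, and sorting by citation count is an assumed choice.

```python
from dataclasses import dataclass
from typing import Optional


@dataclass(frozen=True)
class Paper:
    # Hypothetical record; these field names are assumptions.
    title: str
    year: int
    study_design: str
    human_study: bool
    citations: int
    doi: Optional[str] = None  # A DOI is not always available.


def filter_papers(papers, min_year=None, designs=None, human_only=False):
    """Hypothetical helper: keep papers that pass every filter that is set."""
    return [
        p for p in papers
        if (min_year is None or p.year >= min_year)
        and (designs is None or p.study_design in designs)
        and (not human_only or p.human_study)
    ]


def evidence_table(papers):
    """Hypothetical helper: pipe-separated rows, most-cited first (assumed order)."""
    rows = [("Title", "Year", "Design", "Citations", "DOI")]
    for p in sorted(papers, key=lambda paper: paper.citations, reverse=True):
        rows.append(
            (p.title, str(p.year), p.study_design, str(p.citations), p.doi or "n/a")
        )
    return "\n".join(" | ".join(row) for row in rows)


# Placeholder records for illustration only, not real studies.
papers = [
    Paper("Placeholder A", 2021, "meta-analysis", True, 40),
    Paper("Placeholder B", 2015, "randomized controlled trial", True, 120),
    Paper("Placeholder C", 2022, "randomized controlled trial", True, 90, "DOI-PLACEHOLDER"),
    Paper("Placeholder D", 2023, "randomized controlled trial", False, 10),
]

selected = filter_papers(
    papers,
    min_year=2020,
    designs={"meta-analysis", "randomized controlled trial"},
    human_only=True,
)
print(evidence_table(selected))
```

Each filter is optional, so leaving one unset simply skips that check, and a missing DOI appears as "n/a" rather than dropping the row.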

Consensus is built for students, researchers, clinicians, educators, and anyone who wants answers grounded in published research.

Tools

  • search
  • create_thread
  • add_to_thread
  • get_thread
  • find_threads
  • get_full_text
  • get_references
  • get_citations

Only use plugins from developers you trust. Anthropic does not control which tools developers make available and cannot verify that they will work as intended or that they won’t change.

PubMed

Search biomedical literature from PubMed

By Anthropic

Firecrawl

Search and extract web data

By Firecrawl

SciSpace

Search 280M+ research papers for literature reviews, then build evidence tables with AI columns for methods, results, limitations, and datasets

By SciSpace

alphaXiv

Fast search and full-text access for arXiv preprints

By alphaXiv

Scite

Evidence-based answers grounded in research

By Scite

Wiley Scholar Gateway

Enhance responses with scholarly research and citations

By John Wiley & Sons Inc.
