Constant Contact

Chat. Preview. Send.

Go from an email idea to a polished, ready-to-send campaign with the Constant Contact app. Describe the email you want, and the app will generate the HTML and render a live preview. Not quite right? Give feedback in chat, make edits, and preview again until it's exactly what you want. When you're ready to send, connect an existing Constant Contact account or create a new one to import your email and reach your audience.
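
That describe, preview, and revise cycle is essentially a loop that ends when you approve the draft. Here is a minimal sketch of it, assuming hypothetical helpers (`generate_html`, `refine_email`, and a `review` callback). None of them are part of the Constant Contact app, and the real app may track revisions differently.

```python
from html import escape


def generate_html(brief, notes):
    # Hypothetical stand-in for the app's HTML generation: the brief
    # becomes a heading and each piece of feedback becomes a paragraph.
    body = "".join(f"<p>{escape(note)}</p>" for note in notes)
    return f"<h1>{escape(brief)}</h1>{body}"


def refine_email(brief, review):
    # Hypothetical loop: regenerate the draft until it is approved.
    notes = []
    while True:
        html = generate_html(brief, notes)
        # Assumption: review() shows the preview and returns feedback
        # text, or None once the draft is approved.
        feedback = review(html)
        if feedback is None:
            return html
        notes.append(feedback)


# Scripted reviewer: one round of feedback, then approval.
replies = iter(["Add a discount line", None])
final_html = refine_email("Spring sale", lambda html: next(replies))
print(final_html)  # <h1>Spring sale</h1><p>Add a discount line</p>
```

In this sketch all earlier feedback is kept and reapplied on each pass, so a later revision does not discard an earlier one.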

Tools

  • check_campaign_schedule_readiness
  • get_campaign_html_preview
  • public_render_subject_line_score
  • getPhysicalAddress
  • putPhysicalAddress
  • addPhysicalAddress
  • retrieveEmailAddresses
  • addAccountEmailAddress
  • createList
  • putList
  • bulkImportContactsJSON
  • createEmailCampaignUsingPOST
  • renameEmailCampaignUsingPATCH
  • updateEmailCampaignActivityUsingPUT

Only use plugins from developers you trust. Anthropic does not control which tools developers make available and cannot verify that they will work as intended or that they won’t change.

Other plugins

Gmail

Draft replies, summarize threads, and search your inbox

By Google

Microsoft 365

Access SharePoint, OneDrive, Outlook, and Teams directly in Claude

By Anthropic

Slack

Auto-connect

Send messages, create canvases, and fetch Slack data

By Slack

Shopify

Build, manage, and analyze your Shopify store

By Shopify

HubSpot

Auto-connect

CRM context for every answer, insight, and action

By HubSpot

Metricool Social Media Management

Schedule posts, analyze, and manage social media with AI

By Metricool