Contact Manager for GoHighLevel

Keep your GoHighLevel contacts clean and easy to use, right from the chat: find people and segments, view a full contact card, spot duplicates and empty fields, add new contacts, and change tags or fields for many people at once, with the changes shown for your approval first. You get all MakeBox tools for GoHighLevel, not only the contact tools: more than 700 actions for conversations, calendars, deals, workflows, invoices, emails, social posts, AI agents and more. One MakeBox plan covers all the tools and all MakeBox plugins for GoHighLevel.
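
To give a feel for what spotting duplicates and empty fields can involve, here is a minimal sketch in Python. It is not MakeBox's code, and the listing does not say how the plugin matches contacts. The matching rule (same email ignoring case, or same phone digits), the field names, the helper functions and the sample contacts are all assumptions made for illustration.

```python
import re
from collections import defaultdict

# Assumption: hypothetical field names, not the GoHighLevel schema.
REQUIRED = ("name", "email", "phone", "city", "owner")


def find_duplicates(contacts):
    """Group contact ids that share a normalized email or phone (assumed rule)."""
    groups = defaultdict(list)
    for contact in contacts:
        email = (contact.get("email") or "").strip().lower()
        phone = re.sub(r"\D", "", contact.get("phone") or "")  # keep digits only
        for field, key in (("email", email), ("phone", phone)):
            if key:  # blank values never count as a match
                groups[(field, key)].append(contact["id"])
    # The key records why the contacts look like the same person.
    return {key: ids for key, ids in groups.items() if len(ids) > 1}


def find_empty_fields(contacts):
    """Map each contact id to the required fields that are missing or blank."""
    report = {}
    for contact in contacts:
        missing = [f for f in REQUIRED if not (contact.get(f) or "").strip()]
        if missing:
            report[contact["id"]] = missing
    return report


# Made-up sample data.
contacts = [
    {"id": "c1", "name": "Ana Ruiz", "email": "ana@example.com",
     "phone": "555-0100", "city": "Austin", "owner": "sam"},
    {"id": "c2", "name": "Ana R.", "email": " Ana@Example.com",
     "phone": "", "city": "Austin", "owner": ""},
    {"id": "c3", "name": "Lee Park", "email": "",
     "phone": "555 0199", "city": "", "owner": "sam"},
]

print(find_duplicates(contacts))    # {('email', 'ana@example.com'): ['c1', 'c2']}
print(find_empty_fields(contacts))  # {'c2': ['phone', 'owner'], 'c3': ['email', 'city']}
```

Keeping the matched field in the result makes each duplicate group easy to explain. Comparing digits alone would miss the same number saved with and without a country code.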

  • Developer tier: Verified. Verified plugins come from developers whose identity Anthropic has verified.
  • Made by MakeBox AI

What’s included

  • Makebox Ghl: Connects to mcp.makebox.ai

  • add-contacts: Add one new GoHighLevel contact or a small pasted list, for example from a business card, an email or notes, after checking for people who already exist. Use when someone says add, create or save a co…
  • change-many-contacts: Add or remove tags and change fields such as owner, city or source for one or many GoHighLevel contacts. Old and new values are shown first, and changes are made after approval. Use when someone wants to tag or untag peo…
  • contact-card: Show everything about one GoHighLevel contact on one page (details, tags, owner, notes, tasks, visits, deals and last message) and add a note after approval. Use when someone asks for everything abo…
  • fill-empty-fields: Find GoHighLevel contacts with missing or broken data (no email, phone, name, city or owner) and, after approval, fill in the values the person provides. Use when someone asks who has no email or phone, how…
  • find-contacts: Search GoHighLevel contacts by name, phone, email, tag, city, source, owner, date or your own fields, and build segments with a count. Use when someone asks who or which contacts match something, want…
  • find-duplicates: Find duplicate GoHighLevel contacts, explain why they look like the same person, suggest which one to keep, and tag the others after approval. Use when someone asks about duplicates, doubles, the same…
  • more-gohighlevel-tools: Read or change any part of GoHighLevel other than contacts, and show everything MakeBox can do there. Use when no other installed skill fits, always before the first tool call, also for a short comple…
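
Several of these skills write data only after approval, and change-many-contacts shows old and new values first. That preview-then-approve pattern might look roughly like the sketch below. It works on in-memory records instead of calling GoHighLevel, and the function names, fields, sample data and the stale-value check are assumptions, not the plugin's implementation.

```python
# Assumption: hypothetical helpers on plain dicts, not a MakeBox or GoHighLevel API.


def preview_changes(contacts, updates):
    """List (id, field, old, new) for every value that would actually change."""
    return [
        (contact["id"], field, contact.get(field), new)
        for contact in contacts
        for field, new in updates.items()
        if contact.get(field) != new
    ]


def apply_changes(contacts, changes, approved):
    """Write the previewed changes only if approved; return how many were written."""
    if not approved:
        return 0
    by_id = {contact["id"]: contact for contact in contacts}
    applied = 0
    for contact_id, field, old, new in changes:
        # Assumed safeguard: skip values edited since the preview was shown.
        if by_id[contact_id].get(field) == old:
            by_id[contact_id][field] = new
            applied += 1
    return applied


# Made-up sample data: reassign both contacts to owner "kim".
people = [{"id": "p1", "owner": "sam"}, {"id": "p2", "owner": "kim"}]
plan = preview_changes(people, {"owner": "kim"})

for contact_id, field, old, new in plan:
    print(f"{contact_id}: {field} {old} -> {new}")  # p1: owner sam -> kim

print(apply_changes(people, plan, approved=False))  # 0
print(apply_changes(people, plan, approved=True))   # 1
```

Applying the saved preview, rather than recomputing the update, means the only values written are ones the person saw and approved.
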

Other plugins

HubSpot

Auto-connect

CRM context for every answer, insight, and action

Shopify

Build, manage, and analyze your Shopify store

monday.com

Auto-connect

monday.com project management & CRM for projects, tasks, portfolios, boards, workflows, milestones, dependencies, forms, dashboards, cross-project portfolio status, and critical paths.

Small Business

Pre-built workflows to help you run and grow your small business. Supports most of the tools you already use. You approve every step that touches money or customers. Install it, then ask Claude to help you get onboarded.

Apollo.io

Auto-connect

Find leads by hiring and funding signals, enrich contacts, and manage outreach sequences

Salesforce - Beta

Sell, serve, and operate at scale with Salesforce.
