Content Studio

A studio for managing thought leadership content, with a visual editor, Claude Code skills, and utility scripts.

What’s included

  • analyze-performance: Analyze engagement patterns across published posts to identify what works. Use when asked to review performance, find successful patterns, or optimize future content.
  • brainstorm-linkedin: Generate LinkedIn post ideas from external sources (files, URLs, research). Use when the user provides source material (PDFs, URLs, articles) to brainstorm topics. NOT for writing or developing drafts…
  • brainstorm-opinion: Generate opinion piece ideas from recent LinkedIn posts (last 30 days). Use when asked to find opinion topics, brainstorm article ideas, or cross-pollinate content between LinkedIn and opinion pieces…
  • content-studio: Entry point for the TechWolf content-studio plugin. Use to understand the workflow, pick the right content skill, or start setup for a new author or repository.
  • setup-content-studio: Set up a new content studio for a person. Copies the plugin template and adapts it to the person's voice, themes, and content types through interactive discovery. Use when asked to create a content studi…
  • write-blog-post: Write or develop a blog post. Use for blog content: writing, drafting, developing ideas into drafts, or editing. Longer than a LinkedIn post (800-1200 words), with section structure.
  • write-linkedin-post: Write or develop a LinkedIn post. ALWAYS use for LinkedIn content: writing, drafting, developing ideas into drafts, or editing.
  • write-opinion: Write or develop an opinion piece (op-ed; "opiniestuk" in Dutch). Use when asked to write opinion articles, newspaper pieces, or similar long-form opinion content.

Gmail

Draft replies, summarize threads, and search your inbox

Microsoft 365

Access SharePoint, OneDrive, Outlook, and Teams directly in Claude

Slack

Auto-connect

Send messages, create canvases, and fetch Slack data

Notion

Auto-connect

Connect your Notion workspace to search, update, and power workflows across tools

PubMed

Search biomedical literature from PubMed

Granola

Auto-connect

The AI notepad for meetings, now in Claude. Ask about your notes, transcripts, and meeting context.
