Content Writer Skills - Automations.app

16 practical content-writing Agent Skills covering research briefs, article outlines, original blog drafts, tutorials, product and landing-page copy, case studies, evidence checks, substantive editing, SEO rewrites, repurposing, editorial calendars, accessibility, localization and content updates.

What’s included

  • content-accessibility-review: Review written and visual content for accessible wording, headings, descriptive links, equivalent text and understandable instructions without claiming formal compliance.
  • content-brief-builder: Turn a content request into a useful editorial brief with audience, objective, constraints, source needs, conversion intent and measurable acceptance criteria.
  • content-case-study-writer: Draft evidence-backed customer stories with permission-aware quotes, before/after scope, attribution and transparent limitations.
  • content-editorial-calendar: Build a useful, sustainable editorial calendar with content roles, audience needs, dependencies, review owners and measurement checkpoints.
  • content-editorial-revision: Revise existing drafts for argument, structure, clarity, tone and precision without silently changing factual meaning, author intent or approved legal wording.
  • content-fact-check: Audit claims, citations, calculations, quotations and scope in a draft; flag unsupported assertions without inventing missing evidence or silently approving publication.

Google Drive

Search, read, and upload files instantly

Microsoft 365

Access SharePoint, OneDrive, Outlook, and Teams directly in Claude

Slack

Auto-connect

Send messages, create canvases, and fetch Slack data

Notion

Auto-connect

Connect your Notion workspace to search and update it, and to power workflows across tools

Atlassian

Auto-connect

Search, read and update Jira, Confluence, Bitbucket, Loom and other Atlassian apps with your existing Atlassian permissions.

Vercel

Auto-connect

Analyze, debug, and manage projects and deployments
