Contenta Converter

Use Contenta Converter on your Windows PC from your AI agent: batch image conversion, resizing, effects, metadata, PDF albums, and slideshows for 100+ image formats. It runs locally on your files.

What’s included

  • Contenta Converter: Runs on your computer

  • contenta-image-processing: Convert, resize, watermark, and tag images with the Contenta Converter CLI (contenta). Use when the user asks to convert image formats (including camera RAW, HEIC, AVIF, JPEG XL, PSD, PDF), resize phot…

Other plugins

Adobe

Design, combine, and edit with Adobe pro tools

Small Business

Pre-built small business workflows to help you run and grow your business. Supports most of the tools you already use. You approve every step that touches money or customers. Install it, then ask Claude to help you get onboarded.

Miro

Access and create new content on Miro boards

Google Drive

Search, read, and upload files instantly

Microsoft 365

Access SharePoint, OneDrive, Outlook, and Teams directly in Claude

Canva

Auto-connect

Search, create, autofill, and export Canva designs
