# Contentful MCP

Manage your content from Claude.

## About the Contentful Remote MCP App

The Remote MCP App makes your Contentful spaces accessible to AI agents so they can perform content management operations. Once installed, the app gives space admins a simple dashboard to control exactly which Contentful tools are available to AI clients. For example, an admin can grant read-only access to a marketing team auditing content, or unlock write tools for developers building agentic workflows. Each space gets its own configuration.

## Features

### Per-Space MCP Permissions

Configure which tools are exposed to AI clients on an environment-by-environment basis, scoping access to only what each team or workflow needs.
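
One way to picture this scoping is as an allowlist keyed by space and environment. The sketch below is a mental model only, not the app's actual storage format. The space and environment names, the `PERMISSIONS` table, and both helper functions are hypothetical; only the tool names come from this listing.

```python
# Hypothetical model: (space, environment) -> tools exposed to AI clients.
# The space and environment names are made up for illustration.
PERMISSIONS: dict[tuple[str, str], frozenset[str]] = {
    ("marketing-site", "master"): frozenset(
        {"get_ai_action", "get_ai_action_invocation"}
    ),
    ("marketing-site", "sandbox"): frozenset(
        {"get_ai_action", "create_entry", "archive_entry"}
    ),
}


def exposed_tools(space: str, environment: str) -> frozenset[str]:
    """Return the allowlist for one environment (hypothetical helper)."""
    return PERMISSIONS[(space, environment)]


def is_allowed(space: str, environment: str, tool: str) -> bool:
    """Check a single tool against that environment's allowlist."""
    return tool in exposed_tools(space, environment)


print(is_allowed("marketing-site", "sandbox", "create_entry"))  # True
print(is_allowed("marketing-site", "master", "create_entry"))   # False
```

In this model, the same space can allow writes in a sandbox environment while keeping another environment read-only.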

### Granular Tool Control

Toggle individual tools on or off: restrict AI clients to read-only content queries, or enable write operations for agentic content pipelines.
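
As a rough sketch of how per-tool toggles might combine with a read-only starting point, the example below lists its read tools by name. The `ToolToggles` class and its methods are hypothetical; in practice the toggles are set in the app's dashboard.

```python
from dataclasses import dataclass, field

# The tools this example leaves on for read-only access.
READ_TOOLS = frozenset({"get_ai_action"})


@dataclass
class ToolToggles:
    """Hypothetical on/off state for the tools in one environment."""

    available: frozenset[str]
    enabled: set[str] = field(default_factory=set)

    def set_tool(self, name: str, on: bool) -> None:
        """Switch one tool on or off, rejecting unknown tool names."""
        if name not in self.available:
            raise ValueError(f"unknown tool: {name}")
        if on:
            self.enabled.add(name)
        else:
            self.enabled.discard(name)

    def read_only(self) -> None:
        """Enable every read tool and disable everything else."""
        self.enabled = {t for t in self.available if t in READ_TOOLS}


toggles = ToolToggles(
    frozenset({"get_ai_action", "create_entry", "delete_entry"})
)
toggles.read_only()                     # start from read-only access
toggles.set_tool("create_entry", True)  # opt in to a single write tool
print(sorted(toggles.enabled))          # ['create_entry', 'get_ai_action']
```

Starting from read-only and opting in to writes one at a time keeps destructive tools such as `delete_entry` off unless a workflow needs them.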

### Admin Dashboard

A simple, purpose-built UI for space administrators to review and update tool permissions without touching code.

## Requirements

This app must be installed in a Contentful environment before the Remote MCP server can be used within that environment.

## Tools

- `append_entry_field`
- `archive_asset`
- `archive_entry`
- `create_ai_action`
- `create_concept`
- `create_concept_scheme`
- `create_content_type`
- `create_entry`
- `create_environment`
- `create_locale`
- `create_tag`
- `create_upload_session`
- `delete_ai_action`
- `delete_asset`
- `delete_concept`
- `delete_concept_scheme`
- `delete_content_type`
- `delete_content_type_field`
- `delete_entry`
- `delete_environment`
- `delete_locale`
- `disable_content_type_field`
- `get_ai_action`
- `get_ai_action_invocation`
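
An MCP client invokes any of these tools by name with a JSON-RPC 2.0 `tools/call` request. The minimal sketch below only builds that message; it leaves out transport and authentication. The `tools_call` helper is hypothetical, and the argument name and its value are placeholders, since this listing does not give the tools' parameters.

```python
import json
from typing import Any


def tools_call(request_id: int, name: str, arguments: dict[str, Any]) -> str:
    """Serialize an MCP tools/call request (hypothetical helper)."""
    return json.dumps(
        {
            "jsonrpc": "2.0",
            "id": request_id,  # lets the client match the response to this call
            "method": "tools/call",
            "params": {"name": name, "arguments": arguments},
        }
    )


# Replace the placeholders with the tool's real arguments.
message = tools_call(1, "archive_entry", {"<argument-name>": "<value>"})
print(message)
```

A client would normally send `tools/list` first and read each tool's `inputSchema` to find the real argument names.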

Only use plugins from developers you trust. Anthropic does not control which tools developers make available and cannot verify that they will work as intended or that they won’t change.
