Contentsquare

Experience analytics platform for digital businesses

Quickly understand what your users are doing and why, directly from Claude. Contentsquare automatically captures every user action and analyzes it retroactively, with no tagging needed. Ask Claude natural-language questions about your analytics.
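
To make "retroactive, no tagging" concrete, here is a minimal sketch of the general idea: every action is recorded as a raw event, and a funnel is defined only afterward and evaluated against that history. The event format, the sample data, and the `funnel_counts` helper are all hypothetical and are not Contentsquare's data model or implementation.

```python
from collections import defaultdict

# Hypothetical raw events, in time order: (session_id, action, target).
# Nothing here was tagged in advance as a funnel step.
EVENTS = [
    ("s1", "view", "/product"),
    ("s1", "click", "#add-to-cart"),
    ("s1", "view", "/checkout"),
    ("s2", "view", "/product"),
    ("s2", "click", "#add-to-cart"),
    ("s3", "view", "/product"),
]


def funnel_counts(events, steps):
    """Hypothetical helper: count sessions that reached each step, in order."""
    progress = defaultdict(int)  # session_id -> number of steps completed
    for session, action, target in events:
        i = progress[session]
        # Advance only when the event matches the next expected step.
        if i < len(steps) and (action, target) == steps[i]:
            progress[session] = i + 1
    # A session reached step k if it completed more than k steps.
    return [sum(1 for p in progress.values() if p > k) for k in range(len(steps))]


# The funnel is defined after the events were captured.
STEPS = [("view", "/product"), ("click", "#add-to-cart"), ("view", "/checkout")]
print(funnel_counts(EVENTS, STEPS))  # prints [3, 2, 1]
```

Because the raw events are kept, a different list of steps can be evaluated against the same history without changing how the site is instrumented.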

Tools

  • submitMcpFeedback
  • computeSiteMetrics
  • getTopErrorsBySessionsWithErrors
  • getTopErrorsByImpactOnGoal
  • getTopErrorsByMissedOpportunity
  • getTopPageGroupsByLostConversions
  • getTopPagesBySessionsWithErrors
  • computeFunnel
  • computeImpact
  • computeJourney
  • computePageComparison
  • computePageGroupMetrics
  • getPageGroupsForMapping
  • list-projects
  • searchMappings
  • searchGoals
  • searchSegments
  • recommendMappings
  • recommendGoals
  • recommendPageGroups
  • recommendSegments

Only use plugins from developers you trust. Anthropic does not control which tools developers make available and cannot verify that they will work as intended or that they won’t change.

Supabase

Auto-connect

Manage databases, authentication, and storage

By Supabase

Vercel

Auto-connect

Analyze, debug, and manage projects and deployments

By Vercel

Datadog

Auto-connect

Debug and resolve issues using Datadog telemetry

By Datadog

Sentry

Search, query, and debug errors intelligently

By Sentry.io

PostHog

Auto-connect

Query, analyze, and manage your PostHog insights

By PostHog

Hostinger Connector

Manage your Hostinger services via Claude: deploy websites, launch eCommerce stores, configure domains and DNS, control virtual private servers (VPS), run email marketing campaigns, and manage your subscriptions.

By Hostinger
