Context7

Upstash Context7 MCP server for up-to-date documentation lookup. Connects to Context7's hosted remote MCP server (https://mcp.context7.com/mcp) to pull version-specific documentation and code examples directly from source repositories into your LLM context. No local Node.js or npx is required. Authenticate with Context7 when prompted.

  • Installs: 417,801

Context7 is an MCP (Model Context Protocol) server that delivers up-to-date, version-specific documentation and code examples directly into your prompts. It addresses a common problem with LLMs: outdated training data leads to hallucinated APIs and deprecated code patterns. Instead of leaving the model to rely on stale information, Context7 pulls current documentation straight from source repositories.
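Because the server is hosted, a client only needs its URL rather than a local command to launch. The minimal sketch below builds such a client entry. The URL comes from this listing, while the key names ("mcpServers", "type", "url"), the entry name "context7", and the helper function are assumptions based on a common MCP client config layout, so check your client's documentation for the exact shape.

```python
import json

# Hosted endpoint given in the listing.
CONTEXT7_URL = "https://mcp.context7.com/mcp"


def remote_server_config(name: str, url: str) -> dict:
    """Hypothetical helper: build a config entry for a remote MCP server."""
    # Assumption: the client expects "mcpServers" -> name -> {"type", "url"}.
    # There is no "command" key because nothing runs locally (no Node.js or npx).
    return {"mcpServers": {name: {"type": "http", "url": url}}}


# Assumption: "context7" is a label you choose for the entry.
config = remote_server_config("context7", CONTEXT7_URL)
print(json.dumps(config, indent=2))
```

The sketch stores no credentials in the entry, since you authenticate with Context7 when prompted.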

The plugin provides two main tools: resolve-library-id matches a library name to a Context7-compatible identifier, and query-docs retrieves documentation for that library. To target a specific version, mention it in your prompt.

How to use: Add "use context7" to any prompt that needs current documentation. For example:

  • "Create a Next.js middleware that checks for a valid JWT in cookies. use context7"
  • "Configure a Cloudflare Worker script to cache JSON API responses. use context7"

You can also name an exact library by its identifier, as in "use library /supabase/supabase for API and docs".
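If you generate prompts from a script, both phrasings amount to appending a suffix to the task. A minimal sketch, where the two suffixes come from this listing and the build_prompt helper and the Supabase task text are hypothetical:

```python
from typing import Optional


def build_prompt(task: str, library_id: Optional[str] = None) -> str:
    """Hypothetical helper: append a Context7 trigger phrase to a task."""
    if library_id is None:
        # General trigger, with no library named.
        suffix = "use context7"
    else:
        # Name one exact library by its identifier.
        suffix = f"use library {library_id} for API and docs"
    return f"{task.strip()} {suffix}"


general = build_prompt(
    "Configure a Cloudflare Worker script to cache JSON API responses.")
# Hypothetical task text, paired with the identifier from the listing.
pinned = build_prompt("Add email sign-in to my app.", "/supabase/supabase")

print(general)
print(pinned)
```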

Other plugins

Frontend Design

Frontend design skill for UI/UX implementation

Superpowers

Core skills library for Claude Code: TDD, debugging, collaboration patterns, and proven techniques

Code Review

Automated code review for pull requests using multiple specialized agents with confidence-based scoring

Code Simplifier

Agent that simplifies and refines code for clarity, consistency, and maintainability while preserving functionality

Playwright

Browser automation and end-to-end testing MCP server by Microsoft. Enables Claude to interact with web pages, take screenshots, fill forms, click elements, and perform automated browser testing workflows.

GitHub

Official GitHub MCP server for repository management. Create issues, manage pull requests, review code, search repositories, and interact with GitHub's full API directly from Claude Code.