Context7

Up-to-date docs for LLMs and AI code editors

Context7 fetches up-to-date code examples and documentation directly into your LLM's context. No tab-switching, no hallucinated APIs, no code generated from outdated docs.

Tools

  • resolve-library-id
  • query-docs

Only use plugins from developers you trust. Anthropic does not control which tools developers make available and cannot verify that they will work as intended or that they won’t change.

Vercel

Auto-connect

Analyze, debug, and manage projects and deployments

By Vercel

Microsoft Learn

Search trusted Microsoft docs to power your development

By Microsoft

Atlassian

Auto-connect

Search, read, and update Jira, Confluence, Bitbucket, Loom, and other Atlassian apps with your existing Atlassian permissions

By Atlassian

Supabase

Auto-connect

Manage databases, authentication, and storage

By Supabase

Linear

Auto-connect

Manage issues, projects, and team workflows in Linear

By Linear (Linear Orbit, Inc.)

Cloudflare

Build websites and applications, and manage your Cloudflare account

By Cloudflare
