Contract-Factory — Sociétés & SIREN

Official information on French companies (RNE)

Look up official data on French companies for free, sourced from the National Business Register (Registre National des Entreprises, RNE). Search for a company by name or SIREN, get its full profile (legal name, legal form, share capital, registered office, APE/NAF activity code, directors, active/struck-off status), list its establishments and their SIRET numbers, find every company a given person manages, and check whether a company name is already taken before incorporating. No sign-up and no account required. Data provided by Contract-Factory, a French company formation and management platform.
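
Since a search can start from either a name or a SIREN, a client may want to tell the two apart before sending a query. A SIREN has 9 digits ending in a Luhn check digit, and a SIRET has 14 digits, the first 9 of which are the company's SIREN. The sketch below uses those two properties to route an input. The function names and the "siren"/"name" labels are hypothetical, and this is client-side logic, not a description of how the plugin itself parses queries.

```python
def luhn_valid(digits: str) -> bool:
    """Return True if the digit string passes the Luhn checksum."""
    total = 0
    for i, ch in enumerate(reversed(digits)):
        d = int(ch)
        if i % 2 == 1:      # double every second digit, counting from the right
            d *= 2
            if d > 9:       # same as adding the two digits of the product
                d -= 9
        total += d
    return total % 10 == 0


def classify_query(text: str) -> tuple:
    """Hypothetical helper: decide whether to search by SIREN or by name."""
    compact = text.replace(" ", "")
    if compact.isascii() and compact.isdigit() and len(compact) in (9, 14):
        siren = compact[:9]  # a SIRET starts with its company's SIREN
        if luhn_valid(siren):
            return ("siren", siren)
    return ("name", text.strip())


# 123456782 is a made-up number chosen only because it passes the checksum.
print(classify_query("123 456 782"))       # ('siren', '123456782')
print(classify_query("Contract-Factory"))  # ('name', 'Contract-Factory')
```

Passing the checksum only means the number is well formed; whether a company with that SIREN exists still has to be checked against the RNE data.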

Tools

  • check_name_availability
  • get_company
  • get_dirigeant_companies
  • get_etablissements
  • search_company

Only use plugins from developers you trust. Anthropic does not control which tools developers make available and cannot verify that they will work as intended or that they won’t change.
