Control Chrome

Control Google Chrome browser tabs, windows, and navigation

This extension lets Claude manage tabs, navigate, read page content, and automate tasks in the Google Chrome browser. It controls the browser programmatically through Chrome's AppleScript API, which is available on macOS.
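
To show roughly what driving Chrome through AppleScript involves, here is a minimal sketch, assuming macOS and its built-in `osascript` command. The helper names (`applescript_quote`, `chrome_script`, `run_applescript`) and the example URL are hypothetical, and the extension itself may send its commands differently.

```python
import subprocess


def applescript_quote(text: str) -> str:
    """Hypothetical helper: wrap text in an AppleScript string literal."""
    # Escape backslashes first so the ones added for quotes are not doubled.
    escaped = text.replace("\\", "\\\\").replace('"', '\\"')
    return f'"{escaped}"'


def chrome_script(command: str) -> str:
    """Hypothetical helper: address a one-line command to Google Chrome."""
    return f'tell application "Google Chrome" to {command}'


def run_applescript(script: str) -> str:
    """Hypothetical helper: run a script and return its output.

    Assumes macOS, where osascript is installed. Raises
    subprocess.CalledProcessError if the script fails.
    """
    result = subprocess.run(
        ["osascript", "-e", script],
        capture_output=True,
        text=True,
        check=True,
    )
    return result.stdout.rstrip("\n")


# Build (but do not run) two scripts; the URL is a placeholder.
open_script = chrome_script(
    "open location " + applescript_quote("https://example.com")
)
url_script = chrome_script("get URL of active tab of front window")
```

On a Mac with a Chrome window open, `run_applescript(url_script)` should return the address of the active tab. macOS may first ask for permission to let the calling program control Chrome. Quoting every input matters because an unescaped double quote in a URL could otherwise end the string early and run as AppleScript.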

This extension is not affiliated with or endorsed by Google.

Tools

  • open_url
  • get_current_tab
  • list_tabs
  • close_tab
  • switch_to_tab
  • reload_tab
  • go_back
  • go_forward
  • execute_javascript
  • get_page_content

Only use plugins from developers you trust. Anthropic does not control which tools developers make available and cannot verify that they will work as intended or that they won’t change.

Other plugins

Google Drive

Search, read, and upload files instantly

By Google

Gmail

Draft replies, summarize threads, and search your inbox

By Google

Google Calendar

Manage your schedule and coordinate meetings effortlessly

By Google

Microsoft 365

Access SharePoint, OneDrive, Outlook, and Teams directly in Claude

By Anthropic

Canva

Auto-connect

Search, create, autofill, and export Canva designs

By Canva

Slack

Auto-connect

Send messages, create canvases, and fetch Slack data

By Slack
