Control your Mac

Execute AppleScript to automate tasks on macOS.

This tool runs AppleScript commands through `osascript`, the macOS command-line utility for executing scripts, so you can automate tasks on your Mac. Try asking Claude to control an application or change a system setting.
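
To give a sense of what such requests involve, here is a minimal sketch of AppleScript commands passed to `osascript` from a shell. It is not the plugin's implementation. The helpers `applescript_quote` and `run_applescript`, the dry-run fallback, and the sample values are all hypothetical.

```shell
#!/bin/sh

# Hypothetical helper: wrap text in an AppleScript string literal,
# escaping backslashes first and then double quotes.
applescript_quote() {
  printf '"%s"' "$(printf '%s' "$1" | sed -e 's/\\/\\\\/g' -e 's/"/\\"/g')"
}

# Hypothetical helper: run one line of AppleScript with osascript -e.
# If osascript is missing (not macOS), print the script instead.
run_applescript() {
  if command -v osascript >/dev/null 2>&1; then
    osascript -e "$1"
  else
    printf 'dry run: %s\n' "$1"
  fi
}

# Control an application: bring Finder to the front.
run_applescript 'tell application "Finder" to activate'

# Change a system setting: output volume on a 0-100 scale (30 is a sample value).
run_applescript 'set volume output volume 30'

# Embed arbitrary text in a script (sample message and title).
run_applescript "display notification $(applescript_quote 'Task "backup" finished') with title \"Demo\""
```

On a Mac these commands take effect immediately, and macOS may ask for permission the first time a script controls another application. Escaping matters because an unescaped double quote would end the string literal early, and the remaining text would be parsed as AppleScript code.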

Tools

  • osascript

Only use plugins from developers you trust. Anthropic does not control which tools developers make available and cannot verify that they will work as intended or that they won’t change.

Other plugins

Google Drive

Search, read, and upload files instantly

By Google

Gmail

Draft replies, summarize threads, and search your inbox

By Google

Google Calendar

Manage your schedule and coordinate meetings effortlessly

By Google

Microsoft 365

Access SharePoint, OneDrive, Outlook, and Teams directly in Claude

By Anthropic

Canva

Auto-connect

Search, create, autofill, and export Canva designs

By Canva

Slack

Auto-connect

Send messages, create canvases, and fetch Slack data

By Slack
