Control Plane

Deploy, scale, and debug cloud apps from one platform

Control Plane runs containerized apps across AWS, GCP, Azure, Oracle Cloud, and your own hardware as one platform. Describe an app and Claude writes, builds, and deploys it to a live HTTPS URL, or have Claude build one from your GitHub or GitLab repository. For an app that keeps records or files, or that signs users in, Claude plans the database, storage, and sign-in with you before writing any code. Give an app a custom domain, add PostgreSQL, MySQL, MariaDB, MongoDB, or Redis, and let it autoscale.

Diagnose failures from logs, events, metrics, and traces, then restart, roll back, or promote a workload. Compare used against reserved CPU and memory to find the over-provisioned workloads inflating your cloud bill.

Workloads reach AWS, GCP, and Azure through your registered cloud accounts without stored keys. You can also install services from the Template Catalog and export your setup to Terraform.

The connector acts only on the organizations you grant it access to when you connect. Secret values are generated by Control Plane or entered by you in the Control Plane Console, never in the chat.
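
The comparison of used against reserved CPU and memory comes down to a ratio per resource. Here is a minimal sketch of that check, not Control Plane's own logic. The Workload record, its field names and units, the 40% threshold, and the sample numbers are all assumptions made for illustration.

```python
from dataclasses import dataclass


@dataclass(frozen=True)
class Workload:
    # Hypothetical record, not a Control Plane schema.
    name: str
    cpu_used_m: float        # CPU used, in millicores
    cpu_reserved_m: float    # CPU reserved, in millicores
    mem_used_mib: float      # memory used, in MiB
    mem_reserved_mib: float  # memory reserved, in MiB


def utilization(used: float, reserved: float) -> float:
    """Return the fraction of a reservation that is actually used."""
    if reserved <= 0:
        raise ValueError("reserved must be positive")
    return used / reserved


def over_provisioned(workloads, threshold=0.4):
    """Return (name, cpu, memory) rows where both ratios are under threshold.

    The 0.4 default is an assumption chosen for this example.
    """
    flagged = []
    for w in workloads:
        cpu = utilization(w.cpu_used_m, w.cpu_reserved_m)
        mem = utilization(w.mem_used_mib, w.mem_reserved_mib)
        if max(cpu, mem) < threshold:
            flagged.append((w.name, cpu, mem))
    # Least-utilized workloads first, ranked by their busier resource.
    return sorted(flagged, key=lambda row: max(row[1], row[2]))


# Made-up sample numbers, for illustration only.
SAMPLE = [
    Workload("api", 450, 500, 400, 512),
    Workload("worker", 150, 500, 128, 512),
    Workload("reports", 100, 1000, 512, 2048),
    Workload("cache", 50, 500, 900, 1024),
]

for name, cpu, mem in over_provisioned(SAMPLE):
    print(f"{name}: cpu {cpu:.0%}, memory {mem:.0%}")
# reports: cpu 10%, memory 25%
# worker: cpu 30%, memory 25%
```

Requiring both ratios to be low is the conservative choice: cache is skipped because its memory is nearly full even though its CPU is mostly idle. Feeding in peak usage rather than average usage helps avoid flagging a workload that needs its headroom for bursts.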

Tools

  • add_database
  • allow_workload_access
  • browse_templates
  • build_image
  • create_app_files_upload_link
  • create_domain
  • create_gvc
  • create_identity
  • create_policy
  • create_secret
  • create_workload
  • delete_resource
  • deploy_app
  • deploy_sandbox
  • diagnose_workload
  • export_terraform
  • get_app_files
  • get_command
  • get_cpln_skill
  • get_image_build
  • get_installed_template
  • get_pricing
  • get_repository_files
  • get_resource

Only use plugins from developers you trust. Anthropic does not control which tools developers make available and cannot verify that they will work as intended or that they won’t change.
