Conversations & SMS for GoHighLevel

Open any GoHighLevel conversation in the chat: get a summary of the whole thread, reply by SMS, email or another channel, leave a comment for your team, use saved templates, schedule messages and export the messages from a given period. You get all MakeBox tools for GoHighLevel, not just the conversation tools: more than 700 actions for contacts, calendars, deals, workflows, invoices, emails, social posts, AI agents and more. One MakeBox plan covers all the tools and all MakeBox plugins for GoHighLevel.

What’s included

  • Makebox Ghl: Connects to mcp.makebox.ai

  • comment-for-team: Add an internal comment to a GoHighLevel conversation that only the team sees, optionally mentioning a colleague. Use when someone says tell the team, add an internal comment, tag or mention a c…
  • export-messages: Read all GoHighLevel messages from a given period and turn them into a table, numbers and topics for review. Use when someone asks to export or download messages, SMS or emails, how many texts were sent or re…
  • more-gohighlevel-tools: Read or change any part of GoHighLevel other than conversations, and show everything MakeBox can do there. Use when no other installed skill fits, always before the first tool call, also for a short c…
  • reply-in-conversation: Write a reply inside one GoHighLevel conversation by SMS, email, WhatsApp, Instagram, Facebook or live chat, using the whole thread as context, and send it after approval. Use when someone wants to answer one…
  • schedule-message: Schedule one GoHighLevel SMS or email for a later date and time, show which scheduled messages are pending for a person, and cancel them, after approval. Use when someone says send this tomorrow, on Monday o…
  • summarize-conversation: Summarize a whole GoHighLevel conversation with a customer across SMS, email, chat and calls: what they want, what was promised and what is still open. Use when someone asks to catch up on a message thread, f…
  • tidy-inbox: Mark one or many GoHighLevel conversations as read or unread and star or unstar them, after approval, without hiding messages that still need an answer. Use when someone says mark as read, show, clea…
  • use-message-templates: Find a saved GoHighLevel SMS or email template, fill it with the details of one customer, show the result and send it after approval. Use when someone asks which SMS templates or snippets they have, o…
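
Several of these skills act only after approval. As a minimal sketch of that pattern, the example below follows the use-message-templates steps: fill a template with one customer's details, show the draft, and send it only if it is approved. The {{name}} placeholder syntax, the function names and the approve and send callbacks are all hypothetical, not the MakeBox or GoHighLevel API.

```python
import re
from typing import Callable, Dict

# Assumed placeholder syntax, for illustration only: {{first_name}}
PLACEHOLDER = re.compile(r"\{\{\s*(\w+)\s*\}\}")


def fill_template(template: str, customer: Dict[str, str]) -> str:
    """Hypothetical helper: replace each placeholder with a customer detail."""
    missing = [name for name in PLACEHOLDER.findall(template) if not customer.get(name)]
    if missing:
        # Stop here so a half-filled message never becomes a draft.
        raise ValueError("missing customer details: " + ", ".join(missing))
    return PLACEHOLDER.sub(lambda match: customer[match.group(1)], template)


def send_after_approval(
    template: str,
    customer: Dict[str, str],
    approve: Callable[[str], bool],  # hypothetical: shows the draft, returns the decision
    send: Callable[[str], None],  # hypothetical: delivers the SMS or email
) -> bool:
    """Hypothetical helper: send the filled template only if the draft is approved."""
    draft = fill_template(template, customer)
    if not approve(draft):
        return False
    send(draft)
    return True


# Example with made-up data; a list stands in for the real channel.
outbox = []
send_after_approval(
    "Hi {{first_name}}, see you on {{day}}.",
    {"first_name": "Ana", "day": "Monday"},
    approve=lambda draft: True,
    send=outbox.append,
)
print(outbox)  # ['Hi Ana, see you on Monday.']
```

Because the draft is built before approval and passed to send unchanged, the customer receives exactly the text that was approved.
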