Convertfile

Convert an image, audio, or text file, and learn how any conversion works in the Convertfile app.

  • Developer tier: Verified. Verified plugins come from developers whose identity Anthropic has verified.
  • Made by system operator

What’s included

  • Convertfile: Connects to mcp.convertfile.io

  • convertfile-conversionsConvert a picture, a sound or a text file with Convertfile, and answer what a file format is and how a conversion goes: what it keeps and loses, the settings and whether it is free. Use when the perso…

Other plugins

Google Drive

Search, read, and upload files instantly

Microsoft 365

Access SharePoint, OneDrive, Outlook, and Teams directly in Claude

Slack

Auto-connect

Send messages, create canvases, and fetch Slack data

Notion

Auto-connect

Connect your Notion workspace to search, update, and power workflows across tools

Atlassian

Auto-connect

Search, read, and update Jira, Confluence, Bitbucket, Loom, and other Atlassian apps with your existing Atlassian permissions

Linear

Auto-connect

Manage issues, projects & team workflows in Linear
