Convex

  • Made by Convex
  • Installs: 1,365

Official Convex plugin for Claude Code with bundled Convex skills, the convex-expert subagent for code-writing, a runtime-error monitor, and MCP access for backend development, schema design, real-time features, auth, file storage, scheduled jobs, and AI agents.

Other plugins

Frontend Design

Frontend design skill for UI/UX implementation

Superpowers

Core skills library for Claude Code: TDD, debugging, collaboration patterns, and proven techniques

Code Review

Automated code review for pull requests using multiple specialized agents with confidence-based scoring

Context7

Upstash Context7 MCP server for up-to-date documentation lookup. Connects to Context7's hosted remote MCP server (https://mcp.context7.com/mcp) to pull version-specific documentation and code examples directly from source repositories into your LLM context. No local Node.js or npx is required. Authenticate with Context7 when prompted.

Code Simplifier

Agent that simplifies and refines code for clarity, consistency, and maintainability while preserving functionality

Playwright

Browser automation and end-to-end testing MCP server by Microsoft. Enables Claude to interact with web pages, take screenshots, fill forms, click elements, and perform automated browser testing workflows.