Convex Backend

  • Made by Convex
  • Installs: 208

Convex backend skill for building reactive, type-safe, production-grade backends. Helps Claude design schemas, server functions, auth, file storage, scheduled jobs, and real-time multiplayer features on Convex.

Google Drive

Search, read, and upload files instantly

Gmail

Draft replies, summarize threads, and search your inbox

Google Calendar

Manage your schedule and coordinate meetings effortlessly

Microsoft 365

Access SharePoint, OneDrive, Outlook, and Teams directly in Claude

Canva

Auto-connect

Search, create, autofill, and export Canva designs

Slack

Auto-connect

Send messages, create canvases, and fetch Slack data
