Conviso MCP Server

Read and write Conviso Platform data (companies, projects, issues, assets, tickets, requirements, applications, scans, supply chain, AI-pentest, threat modeling) from MCP clients.

This MCP server exposes the Conviso Platform to MCP clients through read tools and write tools.

The read tools cover companies, projects, issues, assets, tickets, requirements, applications, scan histories, SBOM/supply-chain components, AI-pentest artifacts and executions, and threat-model artifacts.

The write tools come in two forms: a generic allowlisted mutation engine (list/describe/execute) and curated shortcuts for the most common writes (change issue status; create vulnerabilities, projects, assets, or tickets; run DAST; trigger AI-pentest).

Tools

  • get_companies
  • get_company_info
  • get_issue
  • get_issues
  • get_top_vulnerabilities
  • get_projects
  • get_project
  • get_project_types
  • get_project_statuses
  • get_asset
  • get_assets
  • create_project_url
  • create_issue_url
  • get_mttr_over_time
  • get_overall_risk_score_history
  • get_today_date
  • get_tickets
  • get_ticket
  • get_requirements
  • get_requirement
  • get_project_requirements
  • get_applications
  • get_application
  • get_scan_histories
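
MCP clients invoke tools like these with JSON-RPC 2.0 messages: tools/list discovers the tools and their input schemas, and tools/call runs one by name. The following is a minimal sketch that only builds those messages, leaving out the transport and the initialization handshake. The helper functions are hypothetical, and the arguments for get_issues are left empty, since this listing does not give the tools' parameters.

```python
import json
from typing import Any


def list_tools_request(request_id: int) -> dict[str, Any]:
    """Hypothetical helper: build an MCP tools/list request."""
    return {"jsonrpc": "2.0", "id": request_id, "method": "tools/list"}


def call_tool_request(request_id: int, name: str,
                      arguments: dict[str, Any]) -> dict[str, Any]:
    """Hypothetical helper: build an MCP tools/call request for one tool."""
    return {
        "jsonrpc": "2.0",
        "id": request_id,
        "method": "tools/call",
        "params": {"name": name, "arguments": arguments},
    }


# Discover the tools first; each entry in the reply carries an inputSchema.
discover = list_tools_request(1)

# Arguments left empty: fill them in from the tool's inputSchema.
fetch_issues = call_tool_request(2, "get_issues", {})

for message in (discover, fetch_issues):
    print(json.dumps(message))
```

In practice, the argument names should come from the inputSchema that the server returns for each tool rather than being hard-coded.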

Only use plugins from developers you trust. Anthropic does not control which tools developers make available and cannot verify that they will work as intended or that they won’t change.
