Copilot Money

Your money, organized.

Copilot Money is a personal finance app for tracking spending, budgets, investments, and net worth in one place. We believe people should be able to see their own financial data wherever they choose, and this connector brings that data into Claude.

Once connected, you can ask questions and get answers pulled from your own Copilot Money data: how much you spent on dining last month, which subscriptions renewed this week, how you're tracking against your budget, or how your net worth is trending.

The connector is currently read-only. It can view your Copilot Money data but cannot change transactions, categories, or budgets.

Sign-in uses OAuth, the same secure standard our data aggregators use, so your Copilot Money credentials are never shared with the AI tool. Before connecting, we recommend reviewing the AI tool's privacy policy to understand how it may use your data.
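
To illustrate why OAuth keeps your password away from the AI tool, here is a minimal sketch of the first step of a standard OAuth 2.0 authorization code sign-in with PKCE. The URLs, client ID, and function names are placeholders, not Copilot Money's actual values.

```python
import base64
import hashlib
import secrets
from urllib.parse import urlencode

# Placeholders, not real Copilot Money values.
AUTHORIZE_URL = "https://auth.example.com/authorize"
CLIENT_ID = "example-client"
REDIRECT_URI = "https://client.example.com/callback"


def pkce_challenge(verifier: str) -> str:
    """Return the S256 challenge: unpadded base64url of SHA-256(verifier)."""
    digest = hashlib.sha256(verifier.encode("ascii")).digest()
    return base64.urlsafe_b64encode(digest).rstrip(b"=").decode("ascii")


def start_sign_in() -> tuple[str, str, str]:
    """Build the URL the user opens to log in on the provider's own page."""
    verifier = secrets.token_urlsafe(32)  # kept by the client for the token exchange
    state = secrets.token_urlsafe(16)     # compared on the callback to reject forged responses
    query = urlencode({
        "response_type": "code",
        "client_id": CLIENT_ID,
        "redirect_uri": REDIRECT_URI,
        "state": state,
        "code_challenge": pkce_challenge(verifier),
        "code_challenge_method": "S256",
    })
    return f"{AUTHORIZE_URL}?{query}", verifier, state


url, verifier, state = start_sign_in()
print(url)
```

In this flow the client never handles a username or password. You log in on the provider's page, and the client later trades the returned code and its verifier for an access token.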

The connector is included with your Copilot Money subscription at no extra cost.

Tools

  • get-account-balance-history
  • get-account-performance
  • get-accounts
  • get-categories
  • get-categories-aggregated-key-metrics
  • get-categories-monthly-spent
  • get-category-key-metrics
  • get-category-monthly-spent
  • get-goals
  • get-investment-aggregated-holdings
  • get-investment-allocation
  • get-investment-balance-history
  • get-investment-benchmark-performance
  • get-investment-benchmarks
  • get-investment-holding-price-history
  • get-investment-holdings
  • get-investment-performance
  • get-investment-top-movers
  • get-monthly-income
  • get-networth-history
  • get-recurring-aggregated-key-metrics
  • get-recurring-key-metrics
  • get-recurring-payments
  • get-recurrings
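
As a rough picture of how a client might invoke one of these tools, here is a minimal sketch of a Model Context Protocol request (JSON-RPC 2.0 with a tools/call method). The tool names come from the list above. The helper function and the prefix check are the example's own, and the arguments are left empty because each tool's parameters are not listed here.

```python
import json


def build_tool_call(name: str, request_id: int, arguments=None) -> str:
    """Example helper: serialize an MCP-style tools/call request."""
    # Every listed tool starts with "get-"; this illustrative check
    # rejects any name that does not follow that pattern.
    if not name.startswith("get-"):
        raise ValueError(f"not a read-only tool name: {name}")
    return json.dumps({
        "jsonrpc": "2.0",
        "id": request_id,
        "method": "tools/call",
        "params": {"name": name, "arguments": arguments or {}},
    })


request = build_tool_call("get-networth-history", request_id=1)
print(request)
```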

Only use plugins from developers you trust. Anthropic does not control which tools developers make available and cannot verify that they will work as intended or that they won’t change.
