Cora

Query all your customer data. Prep for every meeting. Run agents that do the work.

Connect Cora and bring your entire customer operation into Claude. Cora's Account Brain holds persistent memory across your CRM, support tickets, product usage, calls, and Slack, so every query is grounded in the whole customer relationship rather than one system's view of it.

Ask which accounts are at risk this quarter and what to do about them. Generate quarterly business review (QBR) summaries, prep docs, account briefs, and dashboards from live data. Update your CRM, send email and Slack messages, and assign tasks.

Then automate it. Build and schedule Cora agents that watch for signals and do the work themselves.

Tools

  • activate_skill
  • call_tool
  • list_custom_skills
  • load_custom_skill
  • search_tools
  • whoami

Only use plugins from developers you trust. Anthropic does not control which tools developers make available and cannot verify that they will work as intended or that they won’t change.

Other plugins

monday.com

Auto-connect

Project management & CRM for projects, tasks, portfolios, boards, workflows, milestones, dependencies, forms, dashboards, cross-project portfolio status, and critical paths

By monday.com

HubSpot

Auto-connect

CRM context for every answer, insight, and action

By HubSpot

ClickUp

Auto-connect

Project management & collaboration for teams & agents

By ClickUp

Gmail

Draft replies, summarize threads, & search your inbox

By Google

Microsoft 365

Access SharePoint, OneDrive, Outlook, and Teams directly in Claude

By Anthropic

Slack

Auto-connect

Send messages, create canvases, and fetch Slack data

By Slack
