Coralogix

Explore and debug your Coralogix observability data

Bring Coralogix into your AI workflow. Give Claude access to your logs, metrics, and traces so you can explore and debug issues in natural language: run queries, inspect incidents and alert details, and ground answers in the data your team already relies on. Spend less time jumping between tools and more time understanding what your telemetry is telling you.

Tools

  • get_alert_event_details_v1
  • read_dataprime_intro_docs_v1
  • get_logs_v1
  • get_traces_v1
  • get_schemas_v1
  • list_incidents_v1
  • get_incident_details_v1
  • metrics__list_v1
  • metrics__metric_details_v1
  • metrics__range_query_v1
  • read_metrics_guidelines_v1
  • read_rum_log_intro_docs_v1
  • read_rum_sdk_docs_v1
  • get_datetime
  • manage_alerts
  • manage_parsing_rules
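
To give a rough idea of what invoking one of these tools could look like, here is a minimal sketch, assuming the plugin exposes them over the Model Context Protocol (MCP), where a tool is invoked with a JSON-RPC 2.0 `tools/call` request. Only the tool names come from the list above. The helper `build_tool_call` is hypothetical; the real input schema for each tool is defined by the plugin.

```python
import json
from itertools import count

# A subset of the tool names listed above.
KNOWN_TOOLS = {
    "get_logs_v1",
    "get_traces_v1",
    "list_incidents_v1",
    "get_incident_details_v1",
    "get_datetime",
}

# Gives each request its own increasing JSON-RPC id.
_request_ids = count(1)


def build_tool_call(name, arguments=None):
    """Hypothetical helper: build (but do not send) an MCP tools/call request."""
    if name not in KNOWN_TOOLS:
        raise ValueError(f"unknown tool: {name}")
    return {
        "jsonrpc": "2.0",
        "id": next(_request_ids),
        "method": "tools/call",
        "params": {"name": name, "arguments": arguments or {}},
    }


# Arguments are left empty here; fill them in from the tool's input schema.
request = build_tool_call("get_logs_v1")
print(json.dumps(request, indent=2))
```

In normal use you would describe the problem in natural language and let Claude choose the tool and fill in its arguments; under the same MCP assumption, a client can read the real argument schemas from the server's `tools/list` response.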

Only use plugins from developers you trust. Anthropic does not control which tools developers make available and cannot verify that they will work as intended or that they won’t change.
