Corporate Legal

Runs M&A diligence at scale with cited tabular review, builds disclosure schedules and closing checklists, drafts board consents and minutes in house format, and tracks entity compliance deadlines across jurisdictions.

What’s included

  • ai-tool-handoff: Detects when Luminance, Kira, or a similar bulk-review tool is in use, hands off the high-volume clause extraction to it, and QAs its output per the trust level in `~/.claude/plugins/config/claude-for…
  • board-minutes: Drafts board or committee meeting minutes in your house format. Auto-detects upcoming board and committee meetings from your calendar, asks for the agenda and any slides or pre-read materials, and pro…
  • closing-checklist: Shows what's blocking close by maintaining the closing checklist with status, critical path, and days to close. Self-updating: ingests new items from diligence findings and schedule builds, tracks status, surfa…
  • cold-start-interview: House cold-start interview (request list + prior memo), or --new-deal for deal-specific context. Modular: identifies which practice areas apply (M&A, Board & Secretary, Public Company, Entity Manageme…
  • customize: Guided customization of your corporate practice profile, so you can change one thing without re-running the whole cold-start interview. Adjust risk posture, escalation contacts, active modules (M&A / Board / Pu…
  • deal-team-summary: Aggregates diligence findings into a deal team briefing at the right level of detail for the audience (an exec summary for leadership, a working summary for the team). Use when the user says "brief the deal team", "wh…

  • dataroom-watcher: Monitors the virtual data room (VDR) for new document uploads and posts closing checklist status on a schedule. Flags new uploads that match high-priority categories. Trigger: "what's new in the data room", "VDR updates…
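
The closing-checklist entry mentions a critical path and days to close without saying how they are derived. A minimal sketch of one common approach, assuming each checklist item has a remaining duration and a list of prerequisites: the critical path is the longest chain of remaining work through that dependency graph. The Item class, the critical_path function, the item names, and the durations are all hypothetical and are not taken from the plugin.

```python
from dataclasses import dataclass, field
from graphlib import TopologicalSorter  # standard library, Python 3.9+


@dataclass
class Item:
    """Hypothetical checklist item; the plugin's real schema is not shown."""
    days_left: int
    depends_on: list = field(default_factory=list)
    done: bool = False


def critical_path(items):
    """Return (open items on the longest dependency chain, days to close)."""
    if not items:
        return [], 0
    finish, prev = {}, {}
    graph = {name: item.depends_on for name, item in items.items()}
    # static_order() yields every prerequisite before the items that need it.
    for name in TopologicalSorter(graph).static_order():
        item = items[name]
        # The prerequisite that finishes last determines when this item starts.
        gate = max(item.depends_on, key=finish.__getitem__, default=None)
        start = finish[gate] if gate is not None else 0
        finish[name] = start + (0 if item.done else item.days_left)
        prev[name] = gate
    last = max(finish, key=finish.__getitem__)
    # Walk back along the gating prerequisites, keeping only open items.
    path, node = [], last
    while node is not None:
        if not items[node].done:
            path.append(node)
        node = prev[node]
    return path[::-1], finish[last]


# Hypothetical checklist with made-up durations, for illustration only.
checklist = {
    "diligence": Item(5, done=True),
    "disclosure-schedules": Item(4, ["diligence"]),
    "board-consent": Item(2, ["diligence"]),
    "third-party-consent": Item(10, ["diligence"]),
    "bring-down": Item(
        1, ["disclosure-schedules", "board-consent", "third-party-consent"]
    ),
}
blocking, days_to_close = critical_path(checklist)
print(blocking, days_to_close)  # ['third-party-consent', 'bring-down'] 11
```

Under these assumptions, finishing the board consent early would not move the closing date, because only items on the longest chain determine it.
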

Atlassian

Auto-connect

Search, read and update Jira, Confluence, Bitbucket, Loom and other Atlassian apps with your existing Atlassian permissions.

Linear

Auto-connect

Manage issues, projects, and team workflows in Linear.

ClickUp

Auto-connect

Project management and collaboration for teams and agents.

monday.com

Auto-connect

monday.com project management & CRM for projects, tasks, portfolios, boards, workflows, milestones, dependencies, forms, dashboards, cross-project portfolio status, and critical paths.

Small Business

Pre-built small business workflows to help you run and grow your business. Supports a majority of the tools you already use. You approve every step that touches money or customers. Install and then ask Claude to help you get onboarded.

Google Drive

Search, read, and upload files instantly.
