CorralData

Connect Claude to CorralData so it can query your data, build dashboards, and manage boards and data apps without leaving the conversation.

CorralData is a HIPAA-compliant AI analytics platform that unifies 600+ data sources, including electronic medical records (EMRs), CRMs, ad platforms, point-of-sale (POS) systems, and billing systems, into a single source of truth. This connector lets Claude read and write CorralData boards, datasets, and widgets. It can run and validate SQL, build and update dashboards and data apps, and manage filters and schemas, all in natural language via AskCorral.

Tools

  • execute_sql
  • get_query_context
  • search_tables
  • list_tables
  • list_schemas
  • describe_table
  • describe_tables
  • get_relationships
  • get_column_values
  • lint_sql
  • validate_widget_query
  • list_boards
  • get_board
  • create_board
  • update_board
  • duplicate_board
  • list_widgets
  • get_widget
  • create_widget
  • update_widget
  • bulk_update_widgets
  • list_board_filters
  • get_board_filter
  • create_board_filter

Only use plugins from developers you trust. Anthropic does not control which tools developers make available and cannot verify that they will work as intended or that they won’t change.

Other plugins

Google Cloud BigQuery

BigQuery: Advanced analytical insights for agents

By Google

Notion

Auto-connect

Connect your Notion workspace to search, update, and power workflows across tools

By Notion

Supabase

Auto-connect

Manage databases, authentication, and storage

By Supabase

PubMed

Search biomedical literature from PubMed

By Anthropic

Airtable

Bring your structured data to Claude

By Airtable

Cloudflare

Build websites and applications, and manage your Cloudflare account

By Cloudflare
