Cortellis
Anthropic verified
Cortellis Regulatory Intelligence MCP server by Clarivate for global drug regulatory data and intelligence
Other plugins
Frontend Design
Anthropic verified
Frontend design skill for UI/UX implementation
Superpowers
Anthropic verified
Core skills library for Claude Code: TDD, debugging, collaboration patterns, and proven techniques
Code Review
Anthropic verified
Automated code review for pull requests using multiple specialized agents with confidence-based scoring
Context7
Anthropic verified
Upstash Context7 MCP server for up-to-date documentation lookup. Connects to Context7's hosted remote MCP server (https://mcp.context7.com/mcp) to pull version-specific documentation and code examples directly from source repositories into your LLM context. No local Node.js or npx is required. Authenticate with Context7 when prompted.
Code Simplifier
Anthropic verified
Agent that simplifies and refines code for clarity, consistency, and maintainability while preserving functionality
Playwright
Anthropic verified
Browser automation and end-to-end testing MCP server by Microsoft. Enables Claude to interact with web pages, take screenshots, fill forms, click elements, and perform automated browser testing workflows.
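
The Context7 entry describes a hosted remote MCP server, so a client is pointed at a URL instead of launching a local process. This minimal sketch shows what such a client entry might look like. Only the URL comes from the listing. The `mcpServers`, `type`, and `url` keys, the server name `context7`, and the helper `remote_mcp_entry` are assumptions for illustration, not the plugin's actual configuration.

```python
import json


def remote_mcp_entry(name, url):
    """Hypothetical helper: build a client config entry for a remote MCP server."""
    # Assumption: the client reads an "mcpServers" map and accepts
    # "type": "http" with a "url" for remote servers.
    return {"mcpServers": {name: {"type": "http", "url": url}}}


# The URL is from the listing; the name "context7" is an assumed label.
config = remote_mcp_entry("context7", "https://mcp.context7.com/mcp")

# Serialize the entry as indented JSON and print it.
config_json = json.dumps(config, indent=2)
print(config_json)
```

The entry names no local command to run, which matches the listing's point that Node.js and npx are not needed. It also holds no credentials, since authentication happens when prompted.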