Cortellis CMC Intelligence

Trusted regulatory CMC insights, powered by Clarivate’s Cortellis CMC Intelligence.

The Cortellis CMC Intelligence MCP (Model Context Protocol) connector links Claude to Clarivate’s trusted, human-curated global regulatory content on chemistry, manufacturing, and controls (CMC), covering both pre- and post-approval requirements for small-molecule and biologic drug products. Users can ask questions in natural language and receive accurate, referenced answers supported by authoritative regulatory sources. They can also access their subscribed and licensed content and navigate complex guidance directly within Claude. Designed for life sciences and regulatory teams, the connector delivers fast, transparent, and compliant insights, helping users accelerate research, reduce manual effort, and make better-informed decisions.

Tools

  • Cortellis_CMC_Intelligence_Agent

Only use plugins from developers you trust. Anthropic does not control which tools developers make available and cannot verify that they will work as intended or that they won’t change.
