Cortellis Regulatory Intelligence

Trusted Regulatory Answers, by Insira

The Cortellis Regulatory MCP connects Claude to Insira's trusted, human-curated global regulatory content. Users can ask questions in natural language and receive accurate, referenced answers supported by authoritative regulatory sources. They can also access subscribed and licensed content, navigate complex guidance documents, and track regulatory changes directly within Claude. Designed for life sciences and regulatory teams, this connector delivers fast, transparent, and compliant insights that help users accelerate research, reduce manual effort, and make better-informed decisions.

Tools

  • Cortellis_Regulatory_Intelligence_Agent

Only use plugins from developers you trust. Anthropic does not control which tools developers make available and cannot verify that they will work as intended or that they won’t change.

Other plugins

Vercel

Analyze, debug, and manage projects and deployments

PubMed

Search biomedical literature from PubMed

Context7

Up-to-date docs for LLMs and AI code editors

Stripe

Payment processing and financial infrastructure tools

Clinical Trials

Access ClinicalTrials.gov data

ChEMBL

Access the ChEMBL Database
