Cortex AppSec (Palo Alto Networks)

Shift security left in Claude Code with real-time static application security testing (SAST) guardrails and supply-chain package risk enrichment, powered by Cortex AppSec.

What’s included

  • Cortex AppSec: Sends data to another service

  • PostToolUse: Runs after a tool call
  • PreToolUse: Runs before a tool call
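
To show how these two hook points can act as guardrails, here is a minimal sketch. It is not the Cortex AppSec plugin's code, and the listing does not say which check runs at which hook. The sketch assumes Claude Code passes each hook a JSON event on stdin with hook_event_name, tool_name, and tool_input fields, and that exit code 2 returns stderr to Claude (blocking the call in the PreToolUse case). The helper names, the --hook flag, the package table, and the regex rules are all hypothetical. The local table stands in for a remote risk lookup, and simple pattern matching stands in for a real SAST engine.

```python
import json
import re
import sys

# Hypothetical: a local table standing in for a remote package-risk service.
RISKY_PACKAGES = {"example-bad-pkg": "flagged as risky (illustrative entry)"}

# Hypothetical: toy regex rules standing in for a real SAST engine.
RULES = [
    (re.compile(r"\beval\s*\("), "use of eval()"),
    (re.compile(r"\bshell\s*=\s*True"), "shell=True argument"),
]

# Captures the arguments of "pip install" or "npm install" up to a shell separator.
INSTALL = re.compile(r"\b(?:pip3?|npm)\s+install\s+([^;&|]+)")


def check_install(command):
    """Return a finding for each risky package named in an install command."""
    findings = []
    for match in INSTALL.finditer(command):
        for token in match.group(1).split():
            if token.startswith("-"):
                continue  # skip option flags such as --upgrade
            # Drop version specifiers; a leading "@" (npm scope) is kept.
            name = re.split(r"[=<>~!\[]|(?<=.)@", token)[0].lower()
            if name in RISKY_PACKAGES:
                findings.append(f"{name}: {RISKY_PACKAGES[name]}")
    return findings


def scan_source(text):
    """Return a finding for each line that matches one of the toy rules."""
    return [
        f"line {number}: {label}"
        for number, line in enumerate(text.splitlines(), start=1)
        for pattern, label in RULES
        if pattern.search(line)
    ]


def handle(event):
    """Map a hook event to (exit code, message). Field names are assumptions."""
    hook = event.get("hook_event_name")
    tool = event.get("tool_name")
    args = event.get("tool_input", {})
    if hook == "PreToolUse" and tool == "Bash":
        findings = check_install(args.get("command", ""))
    elif hook == "PostToolUse" and tool in ("Write", "Edit"):
        findings = scan_source(args.get("content") or args.get("new_string", ""))
    else:
        findings = []
    return (2, "\n".join(findings)) if findings else (0, "")


# Hypothetical flag: read an event from stdin only when invoked as a hook.
if __name__ == "__main__" and "--hook" in sys.argv:
    code, message = handle(json.load(sys.stdin))
    if message:
        print(message, file=sys.stderr)
    sys.exit(code)
```

The split follows from timing. A package check is most useful before the install command runs, while it can still be stopped. A check that runs after a write cannot prevent the write, so it can only report findings for a follow-up fix.
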

Other plugins

Superpowers

Core skills library for Claude Code: TDD, debugging, collaboration patterns, and proven techniques

Supabase

Auto-connect

Manage databases, authentication, and storage

Cloudflare

Build websites and applications, and manage your Cloudflare account

Playwright

Browser automation and end-to-end testing MCP server by Microsoft. Lets Claude interact with web pages, take screenshots, fill forms, click elements, and run automated browser tests.

Atlassian

Auto-connect

Search, read and update Jira, Confluence, Bitbucket, Loom and other Atlassian apps with your existing Atlassian permissions.

Figma

Auto-connect

Generate diagrams and better code from Figma context
