CoSens

CoSens Memory and RSI: recall and save durable context, upload documents, and reuse Recipes learned from completed work.

What’s included

  • Cosens: Connects to rsi.cosens.ai

  • document: Upload authorized long files and documents to CoSens with document_upload so they become searchable memory.
  • recall: Retrieve durable project, user, and decision context from CoSens before substantial work.
  • remember: Save short preferences, decisions, conventions, and summaries that are confirmed as durable to CoSens with memory_write.
  • workflow: Use the CoSens RSI tools to reuse Recipes before a task and to learn reusable methods from completed work.
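
The document, recall, and remember entries above describe a store-then-retrieve pattern. Here is a minimal sketch of that pattern using a local stand-in. ToyMemory, its methods, the chunk size, and the keyword-overlap ranking are all hypothetical; they are not the CoSens API or the signatures of document_upload and memory_write.

```python
class ToyMemory:
    """Hypothetical in-memory stand-in, not the CoSens API."""

    def __init__(self):
        self._entries = []

    def remember(self, note, confirmed):
        # Keep a short note only if it has been confirmed as durable.
        if confirmed:
            self._entries.append(note)
        return confirmed

    def add_document(self, text, authorized, chunk_words=50):
        # Assumption: long text is split into fixed-size word chunks.
        if not authorized:
            return 0
        words = text.split()
        chunks = [
            " ".join(words[i:i + chunk_words])
            for i in range(0, len(words), chunk_words)
        ]
        self._entries.extend(chunks)
        return len(chunks)

    def recall(self, query):
        # Assumption: rank entries by how many query words they share.
        terms = set(query.lower().split())
        scored = [
            (len(terms & set(entry.lower().split())), entry)
            for entry in self._entries
        ]
        scored.sort(key=lambda pair: pair[0], reverse=True)
        return [entry for score, entry in scored if score > 0]


memory = ToyMemory()
memory.remember("Decision: use tabs in this repo", confirmed=True)
memory.remember("Maybe switch to spaces", confirmed=False)
print(memory.recall("tabs or spaces"))  # ['Decision: use tabs in this repo']
```

The unconfirmed note is never stored, so a later recall returns only the settled decision.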

  • PreCompact: Runs before a conversation is compacted
  • PreToolUse: Runs before a tool call
  • SessionStart: Runs when a session starts
  • Stop: Runs when Claude finishes responding
  • UserPromptSubmit: Runs when a prompt is submitted
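
The five events above say when something runs, not what CoSens does at each point. This sketch shows one way a handler could route them to memory actions. It assumes each event arrives as JSON with a hook_event_name field; the handle function and the action paired with each event are hypothetical.

```python
import json

# Hypothetical pairing of events to actions; only the event names are from the listing.
ACTIONS = {
    "SessionStart": "recall project context",
    "UserPromptSubmit": "recall context relevant to the prompt",
    "PreToolUse": "check the pending tool call",
    "PreCompact": "save a summary before compaction",
    "Stop": "save confirmed decisions",
}


def handle(payload_text):
    """Return the action for one event payload (hypothetical helper)."""
    # Assumption: the payload names its event in "hook_event_name".
    event = json.loads(payload_text).get("hook_event_name")
    # Unrecognized or missing events fall through to a no-op.
    return ACTIONS.get(event, "no action")


print(handle('{"hook_event_name": "SessionStart"}'))  # recall project context
```
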

Notion

Auto-connect

Connect your Notion workspace to search, update, and power workflows across tools

Zoom for Claude

Auto-connect

Search, recap, and act on your Zoom meetings

Google Drive

Search, read, and upload files instantly

Microsoft 365

Access SharePoint, OneDrive, Outlook, and Teams directly in Claude

Slack

Auto-connect

Send messages, create canvases, and fetch Slack data

Atlassian

Auto-connect

Search, read, and update Jira, Confluence, Bitbucket, Loom, and other Atlassian apps with your existing Atlassian permissions
