Cotality

Access Cotality’s property and location intelligence

Cotality’s MCP server provides access to property data and analytics for real estate, mortgage, insurance, lending, appraisal, and many other workflows. The available intelligence continues to expand.

With Cotality’s MCP server, you can look up ownership and property characteristics for specific addresses, pull climate risk scores for a portfolio, and check home price trends and forecasts for a given market, all from within Claude.

Contact support or the sales team for access.

Tools

  • at-get_property_analytics
  • at-get_property_climate_risk
  • at-get_property_roof_age
  • clip-find_property_by_address
  • clip-find_property_by_clip
  • hazard-get_building_data
  • hazard-get_crime_risk
  • hazard-get_earthquake_risk
  • hazard-get_fire_risk
  • hazard-get_flood_risk
  • hazard-get_geocode
  • hazard-get_hail_risk
  • hazard-get_lightning_risk
  • hazard-get_wind_risk
  • pd-get_property_characteristics
  • pr-get_home_price_index
  • pr-get_home_price_index_forecast
  • pr-get_listing_trends
  • pr-get_market_trends
  • pr-get_rental_trends
  • pv-get_property_value
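
An MCP client invokes a tool by sending a JSON-RPC 2.0 "tools/call" request that carries the tool’s name and arguments. The sketch below builds such a request for one of the tools above. The build_tool_call helper is hypothetical; the real argument names come from the input schema each tool reports through "tools/list".

```python
import json
from typing import Any


def build_tool_call(request_id: int, name: str, arguments: dict[str, Any]) -> str:
    """Hypothetical helper: serialize an MCP tools/call request as JSON-RPC 2.0."""
    request = {
        "jsonrpc": "2.0",
        "id": request_id,  # Lets the client match the response to this request.
        "method": "tools/call",
        "params": {"name": name, "arguments": arguments},
    }
    return json.dumps(request)


# The argument name and value are placeholders; use the tool's input schema.
message = build_tool_call(
    1, "clip-find_property_by_address", {"ARGUMENT_NAME": "ARGUMENT_VALUE"}
)
print(message)
```

The envelope stays the same for every tool in the list; only the id, name, and arguments change.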

Only use plugins from developers you trust. Anthropic does not control which tools developers make available and cannot verify that they will work as intended or that they won’t change.
