Coteach

Create classroom-ready K-12 math diagrams in Claude

Coteach helps K-12 math educators create classroom-ready diagrams directly in Claude. Describe the visual you need in plain language, and Coteach generates up to four separate math diagrams. Use it for lesson planning, worksheets, and practice problems, or to build visual scaffolds such as number lines, tape diagrams, arrays, area models, coordinate planes, and fraction models.

Tools

  • CreateDiagrams

Only use plugins from developers you trust. Anthropic does not control which tools developers make available and cannot verify that they will work as intended or that they won’t change.

Canva

Auto-connect

Search, create, autofill, and export Canva designs

By Canva

Figma

Auto-connect

Generate diagrams and better code from Figma context

By Figma

vidIQ

Research and create for YouTube, Instagram & TikTok

By vidIQ

Adobe

Design, combine, and edit with Adobe pro tools

By Adobe Inc.

Miro

Access and create new content on Miro boards

By Miro

HyperFrames by HeyGen

Edit videos and build motion effects, hooks, and captions with Claude

By HeyGen Technologies
