Cottages

Discover UK holiday cottages

Find cottages in the UK!

Tell us what you're looking for in your own words, and we'll show you what's available from over 18,000 quality-checked cottages across the UK. Need more information or want to check other options? Ask away! With clear pricing and verified reviews, we'll help you find the right cottage across coast and countryside, from romantic hideaways to big family stays.

Discover real availability, compare favourites, and book with confidence, all in one easy place.

Tools

  • search-cottages
  • send_feedback

Only use plugins from developers you trust. Anthropic does not control which tools developers make available and cannot verify that they will work as intended or that they won’t change.

Booking.com

Find hotels, homes and more

By Booking BV

Expedia

Plan travel: search flights and hotels with real-time prices and maps

By Expedia Group

Kiwi.com

Search flights in Claude

By Kiwi.com

AccuWeather®

Hyper-local forecasts & alerts

By AccuWeather Inc.

lastminute.com

Search, compare and book flights, dynamic packages (flight + hotel) and hotels across global airlines and hotel suppliers.

By lastminute.com

SlickTrip

Search flights, hotels and seats, then get alerted the moment a price drops.

By SlickTrip
