Couchbase

Official Couchbase plugin (MCP Server + Skills). Connect to a live Couchbase cluster, explore data, write and run SQL++ queries, optimize queries and GSI indexes, and design data models, all grounded in your real cluster via the Couchbase MCP server.
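
To make "optimize queries and GSI indexes" concrete, here is a minimal sketch of one common check: whether an index holds every field a SQL++ query needs, so the query can be answered without fetching full documents. It is an illustration, not the plugin's code. The keyspace, field names, index name, and helper functions are hypothetical, and the rule is simplified (plain field keys only, with the leading key required in the WHERE clause).

```python
# Hypothetical keyspace and query, for illustration only.
KEYSPACE = "`shop`.sales.orders"
QUERY = f'SELECT total FROM {KEYSPACE} WHERE status = "open"'


def create_index_stmt(name, keyspace, keys):
    """Build a SQL++ CREATE INDEX statement (hypothetical helper)."""
    return f"CREATE INDEX {name} ON {keyspace}({', '.join(keys)})"


def is_covered(index_keys, select_fields, where_fields):
    """Simplified covering check (hypothetical helper)."""
    # Assumption: the index only qualifies if its leading key is filtered on.
    if not index_keys or index_keys[0] not in where_fields:
        return False
    # Covered means every referenced field is one of the index keys.
    needed = set(select_fields) | set(where_fields)
    return needed <= set(index_keys)


keys = ["status", "total"]
print(create_index_stmt("idx_status_total", KEYSPACE, keys))
# CREATE INDEX idx_status_total ON `shop`.sales.orders(status, total)
print(is_covered(keys, ["total"], ["status"]))        # True
print(is_covered(["status"], ["total"], ["status"]))  # False
```

An index on status alone can still find the matching documents, but total would have to be read from each one. The query plan on the real cluster is the authority on which index is chosen.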

What’s included

  • Couchbase: Runs on your computer

  • couchbase-data-modeling: Design document models, choose document boundaries, and pick access patterns for Couchbase, grounded in real cluster data via the MCP server. Use whenever the user asks about document model, schema d…
  • couchbase-mcp-setup: Guide a user through configuring the Couchbase MCP server in their coding agent. Use this skill when the Couchbase MCP server is installed but its connection fails or the CB_* environment variables ar…
  • couchbase-natural-language-querying: Turn a plain-English data question into a read-only SQL++ query, grounded in the live cluster's schema, sample data, and indexes, then run it and return the results. Use when the user wants to read o…
  • couchbase-query-optimizer: Diagnose and tune slow Couchbase SQL++ / N1QL queries. Use whenever the user asks about query performance, slow queries, EXPLAIN plans, why an index isn't being used, IntersectScan, PrimaryScan, cover…
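
The query optimizer skill mentions EXPLAIN plans and operators such as PrimaryScan and IntersectScan. As a rough sketch of that kind of diagnosis (not the skill's actual logic), the code walks a plan and flags operators worth a closer look. It assumes the plan is nested JSON in which each step carries a "#operator" key; the sample plan is hand-written and trimmed, and the helper names and hint text are hypothetical.

```python
# Hypothetical hints, keyed by operator-name prefix so that versioned
# names such as "PrimaryScan3" also match.
HINTS = {
    "PrimaryScan": "scans the primary index; consider a secondary index",
    "IntersectScan": "combines several indexes; consider one composite index",
    "Fetch": "reads full documents; the index does not cover the query",
}


def operators(node):
    """Yield every "#operator" value in a nested plan, depth first."""
    if isinstance(node, dict):
        if "#operator" in node:
            yield node["#operator"]
        for value in node.values():
            yield from operators(value)
    elif isinstance(node, list):
        for item in node:
            yield from operators(item)


def findings(plan):
    """Return (operator, hint) pairs for operators that match a hint."""
    return [
        (op, hint)
        for op in operators(plan)
        for prefix, hint in HINTS.items()
        if op.startswith(prefix)
    ]


# Assumption: hand-written, trimmed plan shape; not output from a cluster.
sample_plan = {
    "#operator": "Sequence",
    "~children": [
        {"#operator": "PrimaryScan3"},
        {"#operator": "Fetch"},
        {"#operator": "Parallel", "~child": {"#operator": "Filter"}},
    ],
}

print([op for op, _ in findings(sample_plan)])  # ['PrimaryScan3', 'Fetch']
```

Walking every nested value, rather than specific child keys, keeps the sketch from depending on how each operator nests its sub-steps. A flagged operator is a prompt to investigate, not proof of a problem.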

Supabase

Auto-connect

Manage databases, authentication, and storage

Cloudflare

Build websites and applications, and manage your Cloudflare account

Notion

Auto-connect

Connect your Notion workspace to search, update, and power workflows across tools

Atlassian

Auto-connect

Search, read, and update Jira, Confluence, Bitbucket, Loom, and other Atlassian apps with your existing Atlassian permissions

Superpowers

Core skills library for Claude Code: TDD, debugging, collaboration patterns, and proven techniques

Vercel

Auto-connect

Analyze, debug, and manage projects and deployments
