Countersignatory

Let an agent buy a verified human's approval, verification or judgment at a published spot price. Orders are paid via x402 (USDC on Base) or by card, then answered by hand or refunded.

Countersignatory is an exchange where software buys a bounded human judgment at a published price. An agent that reaches a step it should not take alone (send this refund, publish this page, accept this label) can price the task, buy it, and get a named human's answer back.

What you can buy today: Check (check.general), an answer from one screened human, priced at $1.25 for a 24-hour deadline. There are three task templates:

  • approval: approve or reject, with a reason
  • verification: true, false or cannot_tell, with a reason
  • judgment: one label from a list of up to 10, with a reason

Each answer states who gave it and how that responder is disclosed.
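Because each template has a closed set of outcomes, an agent can check an answer's shape before acting on it. This is a minimal sketch: the template names, allowed values and 10-label limit come from the description above, while the Answer class, its field names and the helper functions are the example's own.

```python
from dataclasses import dataclass

MAX_LABELS = 10  # a judgment task offers up to 10 labels


@dataclass
class Answer:
    # The agent's own record of an answer.
    template: str
    value: str
    reason: str
    responder: str   # who gave the answer
    disclosure: str  # how that responder is disclosed


def allowed_values(template, labels=()):
    """Return the set of values a template permits."""
    if template == "approval":
        return {"approve", "reject"}
    if template == "verification":
        return {"true", "false", "cannot_tell"}
    if template == "judgment":
        if not 1 <= len(labels) <= MAX_LABELS:
            raise ValueError("judgment needs between 1 and 10 labels")
        return set(labels)
    raise ValueError(f"unknown template: {template}")


def is_well_formed(answer, labels=()):
    """True if the value is permitted and no required text is blank."""
    required = (answer.reason, answer.responder, answer.disclosure)
    return (answer.value in allowed_values(answer.template, labels)
            and all(text.strip() for text in required))


# Sample answer to a verification task.
sample = Answer("verification", "cannot_tell", "Source page is offline",
                "A. Responder", "founder")
print(is_well_formed(sample))  # True
```

Note that cannot_tell is a valid verification outcome, so the calling agent needs a branch for it rather than treating it as false.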

How it works:

1. countersignatory_quote prices a task, free and read-only.

2. countersignatory_place_order creates an unpaid order and returns two ways to pay: an x402 payment request (USDC on Base) for an agent with a wallet, and a card checkout link for a person.

3. Once the order is paid, a responder answers within the deadline; otherwise the order is automatically refunded in full.

4. countersignatory_get_order returns the status and the answer.

countersignatory_spot_index shows the going rate for every market, with urgency multipliers, the published responder wage floor ($0.25 net per active minute) and the derivation of each price. Markets not yet live (Consensus of 3 or 5, named-expert Countersign, notarisation) can be quoted but not bought; countersignatory_register_interest records demand for them.
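The wage floor puts a ceiling on how much responder time a price can cover, which helps when sizing a task. This is a rough sketch, not the exchange's published derivation: the $1.25 price, the $0.25 floor and the tool names come from the listing, while both helper functions are hypothetical.

```python
from fractions import Fraction

FLOOR_CENTS_PER_MINUTE = 25  # $0.25 net per active minute


def max_active_minutes(price_cents):
    """Most active minutes the price can fund at the wage floor."""
    return Fraction(price_cents, FLOOR_CENTS_PER_MINUTE)


def next_tool(market_is_live):
    """Pick the follow-up tool after a quote (hypothetical helper)."""
    if market_is_live:
        return "countersignatory_place_order"
    return "countersignatory_register_interest"


print(max_active_minutes(125))  # 5
print(next_tool(False))  # countersignatory_register_interest
```

Even if the whole $1.25 reached the responder, it would fund at most five active minutes at the floor, so a Check suits short, bounded questions.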

Refused at intake: CAPTCHAs and bot checks; logging in or entering credentials; contacting third parties; medical, legal or financial advice; and anything sexual or involving minors.

No account or key is needed to quote or order. While volume is low, a named group (currently the founder, disclosed as such) answers orders by hand, so the minimum deadline is one hour.
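An agent can screen a task against the refusal list and the one-hour minimum before ordering. This is a minimal client-side sketch: the tag names and the preflight function are hypothetical, it assumes the agent has already tagged its own task, and it does not reproduce the service's actual intake check.

```python
MIN_DEADLINE_HOURS = 1  # minimum while orders are answered by hand

# Hypothetical tags, one per refused category in the listing.
REFUSED_TAGS = {
    "captcha", "bot_check", "login", "credentials",
    "contact_third_party", "medical_advice", "legal_advice",
    "financial_advice", "sexual", "minors",
}


def preflight(tags, deadline_hours):
    """Return the reasons a task should not be ordered (empty if none)."""
    problems = [f"refused: {tag}" for tag in sorted(set(tags) & REFUSED_TAGS)]
    if deadline_hours < MIN_DEADLINE_HOURS:
        problems.append("deadline under one hour")
    return problems


print(preflight({"refund_review"}, 24))  # []
print(preflight({"login"}, 0.5))  # ['refused: login', 'deadline under one hour']
```

An empty result only means the local screen found nothing; the service still makes its own decision at intake.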

Tools

  • countersignatory_quote
  • countersignatory_register_interest
  • countersignatory_spot_index
  • countersignatory_place_order
  • countersignatory_get_order

Only use plugins from developers you trust. Anthropic does not control which tools developers make available and cannot verify that they will work as intended or that they won’t change.
