Coupler.io

Access business data from hundreds of sources

Connect Claude to your Coupler.io data flows to analyze multi-channel marketing, financial, sales, e-commerce, and other business data. Query marketing, sales, and finance metrics from hundreds of sources. Fetch raw data from platforms such as Google Ads, Facebook, HubSpot, and Salesforce and transform it into accurate, up-to-date information that supports faster, better-informed decisions.

Tools

  • get-data
  • get-schema
  • list-dataflows
  • get-dataflow

Only use plugins from developers you trust. Anthropic does not control which tools developers make available and cannot verify that they will work as intended or that they won’t change.

Other plugins

Supabase

Auto-connect

Manage databases, authentication, and storage

By Supabase

Vercel

Auto-connect

Analyze, debug, and manage projects and deployments

By Vercel

Zapier

Automate workflows across 10k+ apps. Run one-off actions, or build automations with triggers and actions for Facebook Lead Ads, Typeform, LinkedIn, Instagram, YouTube, Google Ads, Telegram, and webhooks.

By Zapier

Netlify

Create, deploy, manage, and secure websites on Netlify.

By Netlify

Lovable

Auto-connect

Build, iterate, inspect, and deploy Lovable apps

By Lovable

Hostinger Connector

Manage your Hostinger services via Claude: deploy websites, launch eCommerce stores, configure domains and DNS, control VPS servers, run email marketing campaigns, and manage your subscriptions.

By Hostinger
