Coupler.io

Connect data from hundreds of sources and apps to analyze it with Claude.

Key features:

* Access data via natural language: Analyze data without SQL or coding skills. Connect to hundreds of data flows and dashboards, and get answers by asking questions the way you'd ask a colleague.

* Always stay up to date: Coupler.io refreshes your data on the schedule you set, so Claude can deliver up-to-date reports and insights whenever you need them.

* Blend data across sources: Combine data from multiple sources and interact with it directly in your AI chat.

* Analyze big data with AI: Coupler.io MCP enables Claude to handle large datasets without limits, so you get complete insights without context window restrictions.

* Turn your data into dialogue: Analyze, explore, and automate insights directly in Claude.
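One common way to blend sources and stay within a context window is to join and aggregate the data where it is stored, then hand the model only a compact summary. Here is a minimal sketch of that general idea, not Coupler.io's actual implementation. SQLite as the store, the table and column names, the `blend_summary` helper, and all sample values are assumptions made up for illustration.

```python
import sqlite3

# Assumption: in-memory SQLite stands in for wherever the synced data lives.
conn = sqlite3.connect(":memory:")

# Hypothetical tables representing two different sources.
conn.execute("CREATE TABLE ad_spend (campaign TEXT, spend REAL)")
conn.execute("CREATE TABLE orders (campaign TEXT, revenue REAL)")

# Made-up sample rows: 1,500 spend rows and 1,100 order rows.
conn.executemany(
    "INSERT INTO ad_spend VALUES (?, ?)",
    [("spring", 10.0)] * 1000 + [("summer", 20.0)] * 500,
)
conn.executemany(
    "INSERT INTO orders VALUES (?, ?)",
    [("spring", 25.0)] * 800 + [("summer", 30.0)] * 300,
)


def blend_summary(db):
    """Hypothetical helper: return one (campaign, spend, revenue) row per campaign."""
    # Aggregate each source first so the join does not multiply rows.
    return db.execute(
        """
        SELECT s.campaign, s.total_spend, o.total_revenue
        FROM (SELECT campaign, SUM(spend) AS total_spend
              FROM ad_spend GROUP BY campaign) AS s
        JOIN (SELECT campaign, SUM(revenue) AS total_revenue
              FROM orders GROUP BY campaign) AS o
          ON s.campaign = o.campaign
        ORDER BY s.campaign
        """
    ).fetchall()


summary = blend_summary(conn)
print(summary)  # [('spring', 10000.0, 20000.0), ('summer', 10000.0, 9000.0)]
```

In this sketch, 2,600 raw rows collapse into two summary rows, and only those two would need to reach the chat.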

Tools

* get-data
* get-schema
* list-dataflows
* get-dataflow

Only use plugins from developers you trust. Anthropic does not control which tools developers make available and cannot verify that they will work as intended or that they won’t change.

View all plugins

Google Drive

Search, read, and upload files instantly

By Google

Gmail

Draft replies, summarize threads, and search your inbox

By Google

Google Calendar

Manage your schedule and coordinate meetings effortlessly

By Google

Microsoft 365

Access SharePoint, OneDrive, Outlook, and Teams directly in Claude

By Anthropic

Canva

Auto-connect

Search, create, autofill, and export Canva designs

By Canva

Slack

Auto-connect

Send messages, create canvases, and fetch Slack data

By Slack
