Coursera

Transform your prompts into active skill-building

Bring your organization's trusted Coursera catalog into your Claude conversations. The Coursera connector links Claude to your learning content so you can instantly find courses, short videos, hands-on projects, learning paths, and certificates.

Beyond search, the connector makes active learning part of your day by generating real-world practice scenarios, such as professional role plays, grounded in verified learning material. Put theory into practice in a safe environment and get structured feedback that helps you master skills faster, all without leaving the chat.

Tools

  • coursera_roleplay_practice
  • search_courses
  • search_videos
  • search_hands_on_learning
  • get_course_material
  • coursera_learning_canvas

Only use plugins from developers you trust. Anthropic does not control which tools developers make available and cannot verify that they will work as intended or that they won’t change.

Other plugins

Articulate

Build interactive training right from Claude

By Articulate

Brisk Teaching

Turn your ideas into interactive student activities, standards-aligned materials, and teaching resources

By Brisk Teaching

ClickFunnels

Connect Claude to ClickFunnels to view, create, and update your funnels, contacts, courses, and store data

By ClickFunnels

O’Reilly

Discover O’Reilly’s expert learning content

By O’Reilly Media

DataCamp

DataCamp catalog and team admin for your AI assistant

By DataCamp

Udemy Business

Search and explore skill-building resources

By Udemy, Inc.
