CourtListener

Legal research across millions of court records

Connects Claude to CourtListener, the Free Law Project's legal research platform, which provides access to millions of U.S. court opinions along with PACER dockets, judge profiles, oral arguments, and citation data. Use it to search case law across federal and state courts, retrieve full case metadata, extract legal citations and verify them against a canonical database, and set up alerts for new opinions or docket updates.

Built and operated by Free Law Project, a 501(c)(3) nonprofit dedicated to making the law broadly accessible. Suited for attorneys, legal researchers, journalists, academics, and pro se (self-represented) litigants who need fast, reliable access to primary legal sources.
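
To illustrate what extracting and verifying citations involves, here is a minimal sketch that finds volume-reporter-page citations in text and looks each one up in a reference table. It is not CourtListener's implementation or API: the regular expression, the CANONICAL dictionary, and the helpers find_citations and verify_citations are all hypothetical, and the small in-memory table stands in for the canonical database.

```python
import re

# Hypothetical stand-in for a canonical citation database,
# keyed by (volume, reporter, page).
CANONICAL = {
    ("347", "U.S.", "483"): "Brown v. Board of Education",
    ("384", "U.S.", "436"): "Miranda v. Arizona",
}

# Assumption: only three reporter abbreviations are recognized here.
CITATION = re.compile(r"\b(\d+)\s+(U\.S\.|F\.2d|F\.3d)\s+(\d+)\b")


def find_citations(text):
    """Hypothetical helper: return (volume, reporter, page) tuples in text."""
    return CITATION.findall(text)


def verify_citations(citations):
    """Hypothetical helper: map each citation to a case name, or None if unknown."""
    return {" ".join(cite): CANONICAL.get(cite) for cite in citations}


# "999 U.S. 999" is a deliberately made-up citation.
brief = "See Brown v. Board of Education, 347 U.S. 483 (1954); but see 999 U.S. 999."
results = verify_citations(find_citations(brief))

for cite, case_name in results.items():
    print(f"{cite}: {case_name or 'not found'}")
# 347 U.S. 483: Brown v. Board of Education
# 999 U.S. 999: not found
```

Keeping the two steps separate matters because a citation can be correctly formatted and still point to no real case; only the lookup catches that. Real citation parsing also has to handle many more reporters and short forms such as "Id.", which this sketch ignores.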

Tools

  • search
  • get_endpoint_schema
  • call_endpoint
  • get_endpoint_item
  • get_choices
  • get_counts
  • get_more_results
  • extract_citations
  • analyze_citations
  • resume_citation_analysis
  • create_search_alert
  • delete_search_alert
  • subscribe_to_docket_alert
  • unsubscribe_from_docket_alert

Only use plugins from developers you trust. Anthropic does not control which tools developers make available and cannot verify that they will work as intended or that they won’t change.

Other plugins

Vercel

Analyze, debug, and manage projects and deployments

By Vercel

Context7

Up-to-date docs for LLMs and AI code editors

By Context7

Stripe

Payment processing and financial infrastructure tools

By Stripe

Microsoft Learn

Search trusted Microsoft docs to power your development

By Microsoft

Legal Data Hunter

Search 23M+ legal docs in 160+ jurisdictions

By GoodLegal

Lawstronaut

52M+ verified legal records, sourced directly from official authorities

By Lawstronaut
