Courtroom5

Civil legal guidance for self-represented litigants

Courtroom5 provides legal guidance to the 80% of civil litigants who appear in court without an attorney. Three jurisdiction-aware tools cover serious civil matters across all 50 US states: a case intake assessment that identifies viable claims and first steps; a deadline calculator that returns precise procedural deadlines, and the consequences of missing them, by state and court level; and next-step guidance for users already in litigation. It is built for self-represented homeowners facing foreclosure, employees fired in retaliation, defendants in debt collection lawsuits, and others priced out of legal representation.

Tools

  • case_intake_assessment
  • deadline_calculator
  • next_step_guidance

Only use plugins from developers you trust. Anthropic does not control which tools developers make available and cannot verify that they will work as intended or that they won’t change.

Other plugins

Wispr Flow

Auto-connect

Your meetings, notes, and tasks from Wispr Flow, now available as native context for Claude.

By Wispr Flow

Notion

Auto-connect

Connect your Notion workspace to search it, update it, and power workflows across tools.

By Notion

Atlassian

Auto-connect

Search, read, and update Jira, Confluence, Bitbucket, Loom, and other Atlassian apps with your existing Atlassian permissions.

By Atlassian

HubSpot

Auto-connect

CRM context for every answer, insight, and action.

By HubSpot

Linear

Auto-connect

Manage issues, projects, and team workflows in Linear.

By Linear (Linear Orbit, Inc.)

Granola

Auto-connect

The AI notepad for meetings, now in Claude. Ask about your notes, transcripts, and meeting context.

By Granola
