Cowork Memory

Persistent memory across Cowork sessions. Automatically recalls past decisions, file changes, insights, and errors so you never lose context between sessions. Inspired by claude-mem, rebuilt natively for Cowork.

What’s included

  • cowork-mem: Persistent memory across Cowork sessions. Use this skill at the START of every session to recall what happened before, and throughout any session to save important context: decisions, file changes, i…
  • do: Execute a task using memory for context (the memory-aware task runner). Use when the user says "do X", "implement Y", "fix Z", "build this", "continue working on", "pick up where we left off", "keep g…
  • knowledge-agent: Answer questions using accumulated project memory as a knowledge base. Use when the user asks "why did we choose X", "what's our approach to Y", "what do we know about Z", "explain how our auth works"…
  • make-plan: Create a work plan using memory context from past sessions. Use when the user says "make a plan", "what should we do next", "plan this out", "give me a roadmap", "help me prioritize", "what's the next…
  • mem-search: Search persistent memory using keyword or semantic (TF-IDF) search. Use when the user asks "do we have any notes on X", "what do we know about Y", "did we decide anything about Z", "search memory for"…
  • smart-explore: Explore a project or codebase using memory as a guide. Use when the user says "explore this project", "understand the codebase", "give me an overview", "catch me up on this project", "what's the state…
  • timeline-report: Generate a chronological report of what happened across sessions. Use when the user asks "what have we done this week", "give me a history", "summarize what happened", "what changed recently", "show m…

  • PostToolUse: Runs after a tool call
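
The mem-search skill offers keyword and TF-IDF search. The general difference between the two techniques can be sketched as follows, with a keyword search that requires every query term and a TF-IDF search that ranks notes by cosine similarity with a smoothed IDF. The tokenizer, the weighting formula, the function names, and the sample notes belong to this sketch and are not the plugin's implementation.

```python
import math
import re
from collections import Counter


def tokenize(text):
    # Lowercase alphanumeric runs, no stemming.
    return re.findall(r"[a-z0-9]+", text.lower())


def keyword_search(query, notes):
    """Return notes that contain every query term."""
    terms = set(tokenize(query))
    return [n for n in notes if terms <= set(tokenize(n))]


def tfidf_search(query, notes):
    """Return (score, note) pairs, best match first."""
    docs = [Counter(tokenize(n)) for n in notes]
    # Document frequency: the number of notes each term appears in.
    df = Counter(term for doc in docs for term in doc)
    # Smoothed IDF: rarer terms get larger weights.
    idf = {t: math.log((1 + len(docs)) / (1 + c)) + 1 for t, c in df.items()}

    def weigh(counts):
        # Terms that never occur in any note are dropped.
        return {t: c * idf[t] for t, c in counts.items() if t in idf}

    def norm(vec):
        return math.sqrt(sum(w * w for w in vec.values()))

    q = weigh(Counter(tokenize(query)))
    ranked = []
    for note, doc in zip(notes, docs):
        d = weigh(doc)
        dot = sum(w * d.get(t, 0.0) for t, w in q.items())
        if dot > 0:  # skip notes that share no term with the query
            ranked.append((dot / (norm(q) * norm(d)), note))
    return sorted(ranked, reverse=True)


# Made-up sample notes.
notes = [
    "Decided to use JWT for auth tokens",
    "Fixed error in the database migration script",
    "Auth middleware moved to the api folder",
]

print(keyword_search("auth tokens", notes))
for score, note in tfidf_search("auth tokens", notes):
    print(f"{score:.2f}  {note}")
```

In this sketch, keyword search returns only the note that contains both terms, while TF-IDF search also returns the partial match and ranks it lower. TF-IDF still depends on shared terms, so it would not match a synonym.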

Other plugins

Notion

Auto-connect

Connect your Notion workspace to search, update, and power workflows across tools

Atlassian

Auto-connect

Search, read and update Jira, Confluence, Bitbucket, Loom and other Atlassian apps with your existing Atlassian permissions.

Superpowers

Core skills library for Claude Code: TDD, debugging, collaboration patterns, and proven techniques

Supabase

Auto-connect

Manage databases, authentication, and storage

Vercel

Auto-connect

Analyze, debug, and manage projects and deployments

Linear

Auto-connect

Manage issues, projects & team workflows in Linear
