Plugin Management

Create, customize, and manage plugins tailored to your organization's tools and workflows. Configure MCP servers, adjust plugin behavior, and adapt templates to match how your team works.

What’s included

  • cowork-plugin-customizer: Customize a Claude Code plugin for a specific organization's tools and workflows. Use when: customize plugin, set up plugin, configure plugin, tailor plugin, adjust plugin settings, customize plugin c…
  • create-cowork-plugin: Guide users through creating a new plugin from scratch in a cowork session. Use when users want to create a plugin, build a plugin, make a new plugin, develop a plugin, scaffold a plugin, start a plug…

Other plugins

Small Business

Pre-built small business workflows to help you run and grow your business. Supports most of the tools you already use. You approve every step that touches money or customers. Install it, then ask Claude to help you get onboarded.

Desktop Commander

MCP server for terminal commands, process management, and file operations across text, code, PDF, DOCX, Excel, images, and structured data.

Operations

Optimize business operations: vendor management, process documentation, change management, capacity planning, and compliance tracking. Keep your organization running efficiently.

Hookify

Easily create hooks to prevent unwanted behaviors by analyzing conversation patterns.

Enterprise Search

Search across all of your company's tools in one place. Find anything across email, chat, documents, and wikis without switching between apps.

Claude for Manufacturing

The manufacturing plugin. Skills for the work a plant actually runs on: joining exports and systems into one dataset, quoting make-to-order jobs from drawings, writing nonconformances and 8Ds, diagnosing breakdowns, and reporting the morning numbers. Works with Microsoft 365, Oracle NetSuite, Infor M3, and Autodesk Fusion once they are connected, reaches anything else through custom-connector, and runs on scheduled file exports when a system has no connector at all. Install and then ask Claude to
