Cowork Session Fixer

Fixes the 'RPC error: process with name already running' bug in Claude Cowork by detecting and clearing orphaned session processes. Works on Windows and macOS.
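
The listing does not show how the plugin finds orphaned processes, so this is only a minimal sketch of one way "detect and clear" could work, not the plugin's implementation. It assumes a session process counts as orphaned when its parent is gone: on macOS an orphan is reparented to PID 1 (launchd), while on Windows it keeps the ID of a parent that no longer exists. The names Proc, find_orphans, and clear, the process names, and the PIDs are all hypothetical.

```python
import os
import signal
from dataclasses import dataclass
from typing import Callable, Iterable, List, Sequence


@dataclass(frozen=True)
class Proc:
    """One row of a process table (hypothetical shape)."""
    pid: int
    ppid: int
    name: str


def find_orphans(table: Sequence[Proc], session_name: str) -> List[Proc]:
    """Return processes named session_name whose parent appears to be gone."""
    live_pids = {p.pid for p in table}
    # Assumption: "orphaned" means reparented to PID 1 (macOS) or
    # pointing at a parent PID missing from the table (Windows).
    return [
        p for p in table
        if p.name == session_name and (p.ppid == 1 or p.ppid not in live_pids)
    ]


def send_sigterm(pid: int) -> None:
    # On Windows, os.kill with SIGTERM terminates the process outright.
    os.kill(pid, signal.SIGTERM)


def clear(procs: Iterable[Proc],
          terminate: Callable[[int], None] = send_sigterm) -> List[int]:
    """Call terminate on each process; return the PIDs that raised no error."""
    cleared = []
    for p in procs:
        try:
            terminate(p.pid)
        except OSError:
            continue  # already exited, or permission denied
        cleared.append(p.pid)
    return cleared


# Hypothetical process table, for illustration only.
table = [
    Proc(1, 0, "launchd"),
    Proc(200, 1, "host-app"),
    Proc(301, 200, "session-a"),  # parent is alive, so it is kept
    Proc(302, 1, "session-a"),    # reparented to PID 1
    Proc(303, 999, "session-a"),  # parent is no longer in the table
]

# Dry run: the no-op terminate callback means nothing is actually killed.
cleared = clear(find_orphans(table, "session-a"), terminate=lambda pid: None)
print(cleared)  # [302, 303]
```

The parent check is a heuristic: processes that launchd starts on purpose also have parent PID 1, and Windows can reuse a dead parent's PID. Passing the terminate step in as a callback makes it easy to review the matches in a dry run before killing anything.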

What’s included

fix-stuck-session (Skill): Fixes the "RPC error: process with name already running" bug in Claude Cowork. Use this skill when the user reports: "process already running", "RPC error", "session won't load", "task didn't load pro…

Supabase

Auto-connect

Manage databases, authentication, and storage

Vercel

Auto-connect

Analyze, debug, and manage projects and deployments

Datadog

Auto-connect

Debug and resolve issues using Datadog telemetry

Sentry

Search, query, and debug errors intelligently

Atlassian

Auto-connect

Search, read, and update Jira, Confluence, Bitbucket, Loom, and other Atlassian apps with your existing Atlassian permissions

Superpowers

Core skills library for Claude Code: TDD, debugging, collaboration patterns, and proven techniques
