Craft

Notes & second brain

Create beautifully structured documents, manage tasks, and build a personal knowledge base, all directly from Claude. Give Claude a persistent workspace where it can save research, draft content, track to-dos, and organize everything into folders, so your best thinking lives beyond the conversation.

Tools

  • blocks_get
  • blocks_add
  • markdown_add
  • blocks_update
  • blocks_delete
  • blocks_move
  • blocks_revert
  • collections_list
  • collectionSchema_create
  • collectionSchema_get
  • collectionSchema_update
  • collectionItems_get
  • collectionItems_add
  • collectionItems_update
  • collectionItems_delete
  • tasks_get
  • tasks_add
  • tasks_update
  • tasks_delete
  • documents_list
  • documents_create
  • documents_move
  • documents_delete
  • folders_list
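
The tool names above appear to follow a resource_action pattern, which makes it easier to see what the plugin can read and what it can change. Here is a minimal sketch that groups them, assuming that the text after the last underscore names the action and that "get" and "list" do not modify data. Both points are inferred from the names alone. The helpers group_by_resource and looks_read_only are hypothetical and are not part of Craft.

```python
from collections import defaultdict

# Tool names copied from the listing.
TOOLS = [
    "blocks_get", "blocks_add", "markdown_add", "blocks_update",
    "blocks_delete", "blocks_move", "blocks_revert",
    "collections_list", "collectionSchema_create", "collectionSchema_get",
    "collectionSchema_update", "collectionItems_get", "collectionItems_add",
    "collectionItems_update", "collectionItems_delete",
    "tasks_get", "tasks_add", "tasks_update", "tasks_delete",
    "documents_list", "documents_create", "documents_move",
    "documents_delete", "folders_list",
]

# Assumption: these actions only read data (inferred from the names).
READ_ONLY_ACTIONS = {"get", "list"}


def group_by_resource(tools):
    """Hypothetical helper: map each resource prefix to its actions."""
    groups = defaultdict(list)
    for name in tools:
        # Assumption: the last underscore separates resource from action.
        resource, action = name.rsplit("_", 1)
        groups[resource].append(action)
    return dict(groups)


def looks_read_only(name):
    """Hypothetical helper: True if the action suffix suggests a read."""
    return name.rsplit("_", 1)[1] in READ_ONLY_ACTIONS


# Print one line per resource with the actions available on it.
for resource, actions in group_by_resource(TOOLS).items():
    print(f"{resource}: {', '.join(actions)}")
```

Under these assumptions, 7 of the 24 tools look read-only and the other 17 may change your workspace. A name is only a hint about behavior, so treat this split as a starting point for review.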

Only use plugins from developers you trust. Anthropic does not control which tools developers make available and cannot verify that they will work as intended or that they won’t change.

Notion

Auto-connect

Connect your Notion workspace to search it, update it, and power workflows across tools.

By Notion

Atlassian

Auto-connect

Search, read, and update Jira, Confluence, Bitbucket, Loom, and other Atlassian apps with your existing Atlassian permissions.

By Atlassian

Linear

Auto-connect

Manage issues, projects & team workflows in Linear.

By Linear (Linear Orbit, Inc.)

ClickUp

Auto-connect

Project management & collaboration for teams & agents.

By ClickUp

Zoom for Claude

Auto-connect

Search, recap, and act on your Zoom meetings.

By Zoom

monday.com

Auto-connect

monday.com project management & CRM, covering projects, tasks, portfolios, boards, workflows, milestones, dependencies, forms, dashboards, cross-project portfolio status, and critical paths.

By monday.com
