Craft.io

Manage your end-to-end product lifecycle, including backlog, product requirements documents (PRDs), customer feedback, roadmaps, and strategic objectives and key results (OKRs), with Claude connected directly to your Craft.io data.

Craft.io is a product management platform that gives Claude persistent, structured context about your product (work items, customer feedback, and strategic OKRs), so Claude can reason from high-level strategy down to granular execution in every conversation.

With the Craft.io Model Context Protocol (MCP) server, Claude works with full awareness of your product context: it can query and manage backlog items, draft PRDs grounded in real customer evidence, and prioritize work across workspaces and portfolios, all without you leaving your AI workflow.
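
To make the connection concrete, here is a minimal sketch of the kind of message an MCP client sends when Claude queries or updates a backlog. The JSON-RPC 2.0 envelope and the tools/call method come from the MCP specification, and the tool names list_items and create_item appear in the Tools list on this page. The tool_call helper is this example's own, and the arguments are placeholders.

```python
import json
from itertools import count

# Each JSON-RPC request gets its own id so responses can be matched to it.
_request_ids = count(1)


def tool_call(name: str, arguments: dict) -> dict:
    """Hypothetical helper: build an MCP tools/call request (JSON-RPC 2.0)."""
    return {
        "jsonrpc": "2.0",
        "id": next(_request_ids),
        "method": "tools/call",
        "params": {"name": name, "arguments": arguments},
    }


# Replace the placeholders with the arguments from each tool's inputSchema.
query = tool_call("list_items", {"<argument_name>": "<value>"})
create = tool_call("create_item", {"<argument_name>": "<value>"})

# Print the messages instead of sending them; transport and auth are omitted.
for message in (query, create):
    print(json.dumps(message))
```

A real client would first send tools/list and read each tool's inputSchema to learn the actual argument names.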

Capabilities include:

Backlog management: Create, update, and prioritize work items across all your workspaces, including their statuses, priorities, sprints, labels, and custom fields.

Specs: Draft PRDs and break them into user stories, informed by your feedback, OKRs, and existing work items.

Feedback triage: Submit, update, and analyze customer feedback to surface feature requests, cluster themes, and connect insights directly to work items.

Strategy: Align tactical work with high-level strategy by managing portfolios, initiatives, objectives, and key results.

Execution planning: Build data-driven roadmaps, plan sprints against team capacity, and map dependencies between items.
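
As a rough illustration of execution planning, the sketch below fills sprints greedily by priority while respecting team capacity and item dependencies. The greedy approach, the Item fields, the plan_sprints function, and the sample backlog are all hypothetical; this is not a description of how Craft.io or Claude actually schedules work. It assumes an item can start only after all of its dependencies finish in an earlier sprint.

```python
from dataclasses import dataclass
from graphlib import TopologicalSorter


@dataclass(frozen=True)
class Item:
    """Hypothetical work item; these fields are not Craft.io's data model."""
    key: str
    points: int
    priority: int  # lower number = more important
    depends_on: tuple[str, ...] = ()


def plan_sprints(items: list[Item], capacity: int) -> list[list[str]]:
    """Greedy plan; assumes every dependency is itself present in items."""
    if any(item.points > capacity for item in items):
        raise ValueError("an item exceeds sprint capacity; split it first")
    by_key = {item.key: item for item in items}
    sorter = TopologicalSorter({item.key: item.depends_on for item in items})
    sorter.prepare()  # raises CycleError on circular dependencies

    sprints: list[list[str]] = []
    ready: list[str] = []
    while sorter.is_active():
        # Add newly unblocked items to those deferred from earlier sprints.
        ready.extend(sorter.get_ready())
        ready.sort(key=lambda k: (by_key[k].priority, k))
        sprint, deferred, remaining = [], [], capacity
        for key in ready:
            if by_key[key].points <= remaining:
                sprint.append(key)
                remaining -= by_key[key].points
            else:
                deferred.append(key)
        sorter.done(*sprint)  # unblocks dependents for the next sprint
        sprints.append(sprint)
        ready = deferred
    return sprints


# Hypothetical sample backlog.
backlog = [
    Item("auth", 5, 1),
    Item("export", 3, 2),
    Item("billing", 5, 1, ("auth",)),
    Item("reports", 3, 3, ("export",)),
    Item("search", 3, 4),
]
plan = plan_sprints(backlog, capacity=8)
print(plan)  # [['auth', 'export'], ['billing', 'reports'], ['search']]
```

The search item has no dependencies but slips to the third sprint because higher-priority work uses up the capacity first.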

Tools

  • add_feedback_comment
  • add_item_comment
  • bulk_create_items
  • bulk_manage_feedback_connections
  • bulk_update_feedback_items
  • bulk_update_items
  • create_feedback
  • create_item
  • delete_item
  • get_feedback_item
  • get_item
  • get_portal_categories
  • get_portal_companies
  • get_portal_custom_fields
  • get_portal_forms
  • get_portal_importances
  • get_portfolio_fields
  • get_portfolio_item
  • get_portfolio_terminology
  • get_workspace_custom_fields
  • get_workspace_terminology
  • list_feedback_items
  • list_feedback_portals
  • list_items

Only use plugins from developers you trust. Anthropic does not control which tools developers make available and cannot verify that they will work as intended or that they won’t change.
