Create Listing for Etsy

Create an Etsy listing from a photo and a few facts: the title, 13 tags, description and category are saved as a draft for you to check. You can also add sizes, colours and personalization, copy one of your own listings, or write listing text for a Printify product.

What’s included

  • Makebox: Connects to mcp.makebox.ai

  • add-options-and-sizes: Set up options such as size, colour or style on an Etsy listing, with a price and stock for each combination. Use when a seller wants variations, sizes, colours or different prices in one listing.
  • add-personalization: Set up personalization fields on an Etsy listing: a name to engrave, a choice list or a photo upload, with clear instructions and an optional extra price. Use when a seller sells custom or personalize…
  • copy-a-listing: Make a new Etsy listing from one the seller already has, for a similar product, reusing its facts, photos, options and personalization with new text. Use when a seller wants to duplicate, clone or cop…
  • digital-listing: Create an Etsy listing for a digital download such as a printable, template, pattern, SVG or planner, with clear file details and no shipping. Use when the buyer receives files instead of a parcel, or…
  • listing-from-photo: Create a complete Etsy listing from a product photo or a few facts, with title, 13 tags, description and category, then save it as a draft after approval. Use when a seller wants to list a new physica…
  • missing-facts-check: Check which facts an Etsy listing still needs before it can be saved as a draft, and ask only for those. Use when a seller asks what is missing, what Etsy requires, why a draft could not be created, o…
  • printify-listing: Write an Etsy title, 13 tags and description for a Printify product and put them back on the product in Printify. Use when a seller works with Printify or print on demand and wants better listing text…