CREparser Deal Review

Review rent rolls, T12s (trailing 12-month operating statements), offering memoranda, loans, and leases for screening and due diligence, with every figure cited to its source page or cells. Lease abstraction is included, so CREparser Lease Abstraction is not needed alongside it.

What’s included

  • Creparser Deals: Connects to mcp.creparser.com

  • deal-review: Review commercial real estate deal documents with CREparser Deal Review (cre_* tools): abstract leases and loan agreements, review rent rolls and tie them out against leases, check T12 operating state…
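
To make the rent roll tie-out concrete, here is a minimal sketch of the general idea: compare each unit's rent on the rent roll with the rent in its lease, and keep the source page or cell attached to every figure. It does not call the cre_* tools and is not CREparser's implementation. The names Cited and tie_out, the matching by unit ID, the tolerance parameter, and all file names and figures are hypothetical assumptions for illustration.

```python
from dataclasses import dataclass
from decimal import Decimal


@dataclass(frozen=True)
class Cited:
    """Hypothetical type: a figure paired with the page or cell it came from."""
    value: Decimal
    source: str


def tie_out(rent_roll, leases, tolerance=Decimal("0.00")):
    """Hypothetical helper: return (unit, issue, sources) for each exception.

    Assumption: both inputs map a unit ID to a Cited monthly rent.
    """
    findings = []
    # Walk the union of unit IDs so gaps on either side are reported.
    for unit in sorted(rent_roll.keys() | leases.keys()):
        rr, lease = rent_roll.get(unit), leases.get(unit)
        if lease is None:
            findings.append((unit, "no lease on file", [rr.source]))
        elif rr is None:
            findings.append((unit, "missing from rent roll", [lease.source]))
        elif abs(rr.value - lease.value) > tolerance:
            # A positive difference means the rent roll exceeds the lease.
            diff = rr.value - lease.value
            findings.append((unit, f"rent differs by {diff}", [rr.source, lease.source]))
    return findings


# Placeholder data, invented purely for illustration.
rent_roll = {
    "101": Cited(Decimal("2500.00"), "rent_roll.xlsx!F2"),
    "102": Cited(Decimal("3100.00"), "rent_roll.xlsx!F3"),
    "103": Cited(Decimal("1800.00"), "rent_roll.xlsx!F4"),
}
leases = {
    "101": Cited(Decimal("2500.00"), "lease_101.pdf p.3"),
    "102": Cited(Decimal("3050.00"), "lease_102.pdf p.4"),
}

findings = tie_out(rent_roll, leases)
for unit, issue, sources in findings:
    print(f"{unit}: {issue} ({'; '.join(sources)})")
```

Carrying the source alongside each value means every exception can be traced back to a page or cell, and Decimal avoids false mismatches from binary floating-point rounding.
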

Google Drive

Search, read, and upload files instantly.

Microsoft 365

Access SharePoint, OneDrive, Outlook, and Teams directly in Claude.

Slack

Auto-connect

Send messages, create canvases, and fetch Slack data.

Notion

Auto-connect

Connect your Notion workspace to search and update it, and to power workflows across tools.

Atlassian

Auto-connect

Search, read, and update Jira, Confluence, Bitbucket, Loom, and other Atlassian apps with your existing Atlassian permissions.

Linear

Auto-connect

Manage issues, projects, and team workflows in Linear.
