CREparser Deal Review

Cited reviews of rent rolls, T12s, OMs, loans and leases

CREparser Deal Review reads the documents behind a commercial real estate deal: rent rolls and trailing twelve-month (T12) operating statements (PDF, Excel or CSV), offering memoranda (OMs), loan agreements and leases. Every figure links to the highlighted passage or spreadsheet cells it came from. Tie out each rent roll unit against its lease, check a T12's totals and net operating income (NOI) month by month, test an offering memorandum's claims against the property's own documents, and abstract a loan's terms, reserves and deadlines. Approve or flag each item, then export a PDF report, a spreadsheet or the highlighted source.
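
The month-by-month T12 check comes down to re-adding each month's line items and comparing the result with the stated figures. Here is a minimal sketch, assuming NOI is total income minus total operating expenses. The function name, data layout, $1 tolerance and dollar amounts are all hypothetical, and this is not the plugin's own code.

```python
from decimal import Decimal as D

# Assumption: differences of up to $1 are treated as rounding.
TOLERANCE = D("1.00")


def check_t12(months):
    """Hypothetical helper: list (month, field, stated, recomputed) mismatches."""
    flags = []
    for month, data in months.items():
        # Re-add the line items instead of trusting the stated subtotals.
        income = sum(data["income"].values(), D(0))
        expenses = sum(data["expenses"].values(), D(0))
        recomputed = {
            "total_income": income,
            "total_expenses": expenses,
            "noi": income - expenses,  # Assumption: NOI = income - operating expenses
        }
        for field, value in recomputed.items():
            stated = data["stated"][field]
            if abs(stated - value) > TOLERANCE:
                flags.append((month, field, stated, value))
    return flags


# Hypothetical figures for two months; February's stated NOI is off on purpose.
sample = {
    "Jan": {
        "income": {"rent": D(100000), "other": D(5000)},
        "expenses": {"taxes": D(20000), "repairs": D(15000)},
        "stated": {"total_income": D(105000), "total_expenses": D(35000), "noi": D(70000)},
    },
    "Feb": {
        "income": {"rent": D(101000), "other": D(4000)},
        "expenses": {"taxes": D(20000), "repairs": D(18000)},
        "stated": {"total_income": D(105000), "total_expenses": D(38000), "noi": D(70000)},
    },
}

for month, field, stated, value in check_t12(sample):
    print(f"{month} {field}: stated {stated}, recomputed {value}")
# prints: Feb noi: stated 70000, recomputed 67000
```

Decimal keeps the sums exact, so a flag points to a real gap in the statement rather than floating-point drift.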

It also checks estoppel certificates, common area maintenance (CAM) reconciliations and tenant ledgers against the leases they rely on, abstracts appraisals and tests their valuation arithmetic, and compares a letter of intent or term sheet with the signed lease. Consent sweeps across a portfolio identify which leases need the landlord's consent for an asset sale, merger or change of control.
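
Two of these checks are mostly arithmetic. The sketch here assumes a plain pro-rata CAM share by square footage (no caps, exclusions or gross-ups) and an appraisal valued by direct capitalization (NOI divided by cap rate). The function names, the 0.5% tolerance and all figures are hypothetical, and the plugin may work differently.

```python
from decimal import Decimal as D, ROUND_HALF_UP


def cam_balance(cam_pool, tenant_sf, total_sf, estimates_paid):
    """Hypothetical helper: amount the tenant owes (negative means a credit)."""
    # Assumption: the lease allocates CAM purely by share of square footage.
    share = (cam_pool * tenant_sf / total_sf).quantize(D("0.01"), rounding=ROUND_HALF_UP)
    return share - estimates_paid


def value_agrees(noi, cap_rate, concluded_value, tolerance=D("0.005")):
    """Hypothetical helper: does NOI / cap rate support the concluded value?"""
    implied = noi / cap_rate  # direct capitalization
    # Assumption: allow 0.5% of the implied value for rounding in the appraisal.
    return abs(concluded_value - implied) <= tolerance * implied


# 5,000 of 50,000 sq ft is 10% of a $240,000 pool, less $22,800 already paid.
print(cam_balance(D(240000), D(5000), D(50000), D(22800)))  # prints: 1200.00

# $650,000 at a 6.5% cap rate implies $10,000,000, so $10,400,000 fails the check.
print(value_agrees(D(650000), D("0.065"), D(10400000)))  # prints: False
```

If the landlord's reconciliation bills a different balance, the lease's CAM clause is the place to look for the cause.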

Tools

  • cre_account
  • cre_combine_pdfs
  • cre_delete
  • cre_open_upload
  • cre_prepare_upload
  • cre_read_document
  • cre_read_pages
  • cre_search_text
  • lease_save_template
  • lease_show_abstract
  • lease_validate_abstract
  • loan_show_abstract
  • loan_validate_abstract
  • om_show
  • om_validate
  • rentroll_show
  • rentroll_validate
  • t12_show
  • t12_validate
  • estoppel_validate
  • estoppel_show
  • cam_validate
  • cam_show
  • billing_validate

Only use plugins from developers you trust. Anthropic does not control which tools developers make available and cannot verify that they will work as intended or that they won’t change.
