CREparser Lease Abstraction

Abstract commercial real estate leases into key terms, rent schedules, critical dates and risk flags, with every term linked to its highlighted clause in the PDF.

What’s included

  • Creparser Leases: Connects to mcp.creparser.com

  • lease-abstraction: Abstract and review commercial real estate lease PDFs (and amendments) into key terms, rent schedules, critical dates, and risk flags, with every term cited to its highlighted clause, using CREparser…

Google Drive

Search, read, and upload files instantly

Microsoft 365

Access SharePoint, OneDrive, Outlook, and Teams directly in Claude

Slack

Auto-connect

Send messages, create canvases, and fetch Slack data

Notion

Auto-connect

Connect your Notion workspace to search, update, and power workflows across tools

Atlassian

Auto-connect

Search, read, and update Jira, Confluence, Bitbucket, Loom, and other Atlassian apps with your existing Atlassian permissions

Linear

Auto-connect

Manage issues, projects, and team workflows in Linear
