CREparser Lease Abstraction

Lease abstracts with every term linked to its highlighted clause

Attach a lease and get an abstract covering parties, premises, rent and escalations, expenses, deposit, renewal, termination, assignment, holdover and more. CREparser locates every quoted clause in the PDF and checks each figure and date before showing anything.
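To make that check concrete, here is a minimal sketch of one way to confirm that a quoted clause appears in the lease and contains the abstracted figure or date. It is not CREparser's implementation: the names normalize and check_term, the literal text matching and the sample pages are all hypothetical, and it assumes the PDF text has already been extracted page by page.

```python
import re


def normalize(text: str) -> str:
    """Collapse whitespace and lowercase so PDF line breaks do not block a match."""
    return re.sub(r"\s+", " ", text).strip().lower()


def check_term(pages: list[str], quote: str, value: str) -> dict:
    """Hypothetical check: locate the quote, then look for the value inside it."""
    needle = normalize(quote)
    # First page (1-indexed) whose text contains the quote, or None.
    page = next(
        (n for n, text in enumerate(pages, start=1) if needle in normalize(text)),
        None,
    )
    # The lookarounds stop "$5,000" from matching inside "$5,000,000".
    pattern = r"(?<!\w)(?<!\d[,.])" + re.escape(normalize(value)) + r"(?!\w|[,.]\d)"
    value_found = re.search(pattern, needle) is not None
    return {"page": page, "verified": page is not None and value_found}


# Hypothetical lease text, one string per page.
pages = [
    "This Lease is made between Landlord and Tenant.",
    "Tenant shall deposit\n$5,000 with Landlord as security.",
]
quote = "Tenant shall deposit $5,000 with Landlord"

print(check_term(pages, quote, "$5,000"))   # {'page': 2, 'verified': True}
print(check_term(pages, quote, "$50,000"))  # {'page': 2, 'verified': False}
```

Literal matching is deliberately strict: a clause that spans two pages, or an amount written out in words, would come back unverified rather than pass by mistake.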

It also checks a letter of intent (LOI) or term sheet against the signed lease, flagging every term that deviates and every right or obligation the lease adds that the LOI never mentioned. Across a portfolio, it runs consent sweeps that show which leases need the landlord's consent for an asset sale, merger or change of control, along with the clauses that decide it.
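Both checks can be pictured as lookups over terms that have already been abstracted. The sketch below assumes a simple dictionary representation; the functions compare_loi and consent_sweep, the term names and the sample data are hypothetical and do not reflect the plugin's own tools or schemas.

```python
def compare_loi(loi: dict[str, str], lease: dict[str, str]):
    """Hypothetical LOI check: return (deviations, additions)."""
    # LOI terms whose lease value differs; None means the lease omits the term.
    deviations = {
        term: (value, lease.get(term))
        for term, value in loi.items()
        if lease.get(term) != value
    }
    # Lease terms the LOI never mentioned.
    additions = {term: value for term, value in lease.items() if term not in loi}
    return deviations, additions


def consent_sweep(portfolio: dict[str, dict[str, str]], transaction: str):
    """Hypothetical sweep: map each lease needing consent to its deciding clause."""
    return {
        name: triggers[transaction]
        for name, triggers in portfolio.items()
        if transaction in triggers
    }


# Hypothetical abstracted terms.
loi = {"term": "5 years", "deposit": "$5,000"}
lease = {"term": "5 years", "deposit": "$7,500", "holdover": "150% of rent"}
deviations, additions = compare_loi(loi, lease)
print(deviations)  # {'deposit': ('$5,000', '$7,500')}
print(additions)   # {'holdover': '150% of rent'}

# Hypothetical portfolio: lease -> {transaction needing consent: clause}.
portfolio = {
    "Lease A": {"asset sale": "Section 12.1", "merger": "Section 12.3"},
    "Lease B": {"asset sale": "Section 9"},
}
print(consent_sweep(portfolio, "merger"))  # {'Lease A': 'Section 12.3'}
```

Keeping deviations and additions separate mirrors the two kinds of finding: a negotiated term that changed, and a term that was never negotiated in the LOI at all.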

Tools

  • lease_combine_pdfs
  • lease_delete
  • lease_open_upload
  • lease_prepare_upload
  • lease_read_pages
  • lease_read_pdf
  • lease_save_template
  • lease_search_text
  • lease_show_abstract
  • lease_validate_abstract
  • loi_validate
  • loi_show
  • consent_validate
  • consent_show
  • lease_account
  • lease_refresh_pdf_access
  • lease_save_review
  • lease_load_review
  • lease_export

Only use plugins from developers you trust. Anthropic does not control which tools developers make available and cannot verify that they will work as intended or that they won’t change.
