Crossbeam

Explore partner data and ecosystem insights in Claude

Connect your Claude workspace to Crossbeam and bring Ecosystem Intelligence into every AI workflow. The Crossbeam MCP (Model Context Protocol) Server lets Claude securely access your partner and account data, surfacing overlaps, partner activity, and warm paths directly in chat. Use it to enrich AI responses with real-time ecosystem context, prioritize accounts more effectively, and uncover co-sell opportunities without leaving your conversation.

Tools

  • find_new_accounts
  • find_overlapping_accounts_and_leads
  • find_overlapping_partners
  • find_partner_recommendations
  • find_partner_shared_contacts
  • get_account_context
  • get_ecosystem_activity
  • get_list_context
  • get_partner_context
  • get_partner_opportunity_context
  • get_partner_overlaps_shared_context
  • get_partner_suggestions
  • get_partner_wishlist
  • invite_wishlist_companies
  • open_wishlist_invite_picker
  • search_crossbeam_knowledge

Only use plugins from developers you trust. Anthropic does not control which tools developers make available and cannot verify that they will work as intended or that they won’t change.

Other plugins

HubSpot

Auto-connect

CRM context for every answer, insight, and action

By HubSpot

Apollo.io

Auto-connect

Find leads by hiring and funding signals, enrich contacts, and manage outreach sequences

By Apollo.io

Shopify

Build, manage, and analyze your Shopify store

By Shopify

monday.com

Auto-connect

Project management and CRM on monday.com, covering projects, tasks, portfolios, boards, workflows, milestones, dependencies, forms, dashboards, cross-project portfolio status, and critical paths.

By monday.com

[Retiring] Intuit QuickBooks

Retiring January 2027. Send QuickBooks invoices, estimates, and payment links; get reports, bills, customers, leads, payroll, benchmarks, and loans. Move to Intuit QuickBooks to keep working in Claude.

By Intuit QuickBooks

Salesforce - Beta

Sell, serve, and operate at scale with Salesforce.

By Salesforce
