Crossbeam Skills

Ready-made Claude Skills for partnership and go-to-market teams. These skills bring partner overlap, co-sell context, and ecosystem signals from Crossbeam into revenue workflows: co-sell plays, ecosystem-qualified prospecting, account briefs, pipeline prioritization, and partner outreach.

What’s included

  • crossbeam-api-guide: Routes any "how do I get Crossbeam data into X" question to the right access method (REST API, Webhooks/Signals, the MCP server, or the in-app AI Chat) and points to the exact docs, scopes, and endp…
  • crossbeam-co-sell-copilot: Helps a rep win, unblock, or break into an account by bringing in the right partner. Finds who can help, works out the specific co-sell play, and drafts the outreach that gets it moving. Works on a singl…
  • crossbeam-ecosystem-prospecting: Turns your partner ecosystem into a ranked, reasoned prospecting list that shows which prospects are worth working now, why each one qualifies, and the warm way in. Crosses your prospects against partners' customers and o…
  • ecosystem-informed-account-brief: Produces a structured account brief enriched with Crossbeam's ecosystem intelligence and signals (partner overlap, ecosystem relationships, and recent partner activity). Uses the sources the us…
  • ecosystem-informed-outreach-writer: Drafts rep-quality outbound emails and sequences of 1, 3, or 7 emails for any sales, partnerships, or GTM motion (cold, warm/intent, re-engagement, expansion, event follow-up, referral, partner angle, pos…
  • ecosystem-powered-pipeline-prioritization: Scans a configured list of accounts for Crossbeam ecosystem intelligence and signals (partner deal activity, overlap populations, and recent partner movements), then ranks accounts by signal strength…
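
The prospecting and pipeline-prioritization skills above describe two steps: crossing prospects against partners' customers, then ranking accounts by signal strength. Here is a minimal sketch of that idea, assuming a simple weighted sum as the score. The function names, signal names, weights, and sample data are all hypothetical; they are not Crossbeam's API or the skills' actual scoring logic.

```python
# Hypothetical weights (assumption): deal activity counts most, overlap least.
WEIGHTS = {"deal_activity": 3, "recent_movement": 2, "overlap": 1}


def find_overlaps(prospects, partner_customers):
    """Hypothetical helper: map each prospect to the partners who have it as a customer."""
    return {
        prospect: sorted(
            partner
            for partner, customers in partner_customers.items()
            if prospect in customers
        )
        for prospect in prospects
    }


def rank_accounts(overlaps, activity):
    """Hypothetical helper: return (account, score) pairs, strongest signal first."""
    scored = []
    for account, partners in overlaps.items():
        # Each overlapping partner counts as one overlap signal.
        counts = {"overlap": len(partners), **activity.get(account, {})}
        score = sum(WEIGHTS[kind] * count for kind, count in counts.items())
        scored.append((account, score))
    # Highest score first; ties are broken alphabetically for a stable order.
    return sorted(scored, key=lambda pair: (-pair[1], pair[0]))


# Made-up sample data, for illustration only.
prospects = ["acme.example", "globex.example", "initech.example"]
partner_customers = {
    "Partner A": {"acme.example"},
    "Partner B": {"acme.example", "globex.example"},
}
activity = {
    "acme.example": {"recent_movement": 1},
    "globex.example": {"deal_activity": 2},
}

overlaps = find_overlaps(prospects, partner_customers)
ranking = rank_accounts(overlaps, activity)
print(ranking)
# [('globex.example', 7), ('acme.example', 4), ('initech.example', 0)]
```

With these assumed weights, an account with active partner deals outranks one that simply overlaps with more partners, and the overlap map lists the partners who could offer a warm way in.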

HubSpot

Auto-connect

CRM context for every answer, insight, and action.

Small Business

Pre-built small business workflows to help you run and grow your business. Supports a majority of the tools you already use. You approve every step that touches money or customers. Install and then ask Claude to help you get onboarded.

monday.com

Auto-connect

monday.com project management & CRM for projects, tasks, portfolios, boards, workflows, milestones, dependencies, forms, dashboards, cross-project portfolio status, and critical paths.

Atlassian

Auto-connect

Search, read, and update Jira, Confluence, Bitbucket, Loom, and other Atlassian apps with your existing Atlassian permissions.

Shopify

Build, manage, and analyze your Shopify store.

Linear

Auto-connect

Manage issues, projects, and team workflows in Linear.
