Crossword Puzzle Maker

Ask Claude for a crossword based on a topic, a list of words or a person, and get a printable sheet with the grid and clues, plus the answers on the last page. It works for lessons, birthdays and language practice.

  • Developer tier: Verified. Verified plugins come from developers whose identity Anthropic has verified.
  • Made by Pagespool

What’s included

  • Pagespool for genxword: Connects to api.pagespool.com

  • crossword-puzzle-maker: Use when someone wants a crossword puzzle to print, from a list of words, a topic, a vocabulary unit or facts about a person, such as a worksheet for a class, practice for a language, a birthday, wedd…

Other plugins

Google Drive

Search, read, and upload files instantly

Microsoft 365

Access SharePoint, OneDrive, Outlook, and Teams directly in Claude

Slack

Auto-connect

Send messages, create canvases, and fetch Slack data

Notion

Auto-connect

Connect your Notion workspace to search, update, and power workflows across tools

Atlassian

Auto-connect

Search, read and update Jira, Confluence, Bitbucket, Loom and other Atlassian apps with your existing Atlassian permissions.

Linear

Auto-connect

Manage issues, projects, and team workflows in Linear
