CrowdSec

Operational skill for installing, configuring, operating, and debugging CrowdSec (cscli, LAPI/CAPI, hub, bouncers, WA...

This operational skill turns Claude into a hands-on CrowdSec operator. Install, configure, manage, and debug the CrowdSec Security Engine directly from your terminal across bare-metal/systemd, Docker, and Kubernetes environments. It covers the full operational lifecycle: installation and upgrades, hub collection management, bouncer deployment (iptables, nftables, nginx, traefik, caddy, haproxy, apache), WAF/AppSec setup, Console enrollment, LAPI/CAPI connectivity, and fail2ban migration.
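The same cscli subcommand has to be launched differently in each of the three environments. Here is a minimal sketch of that difference, not the skill's own code. The helper cscli_argv is hypothetical, and the container name, namespace, and pod name are assumed placeholders that you would replace with your own.

```python
import shlex


def cscli_argv(env, args, container="crowdsec", namespace="crowdsec",
               pod="crowdsec-lapi-pod"):
    """Hypothetical helper: build the argv that runs cscli in a given environment.

    Assumption: the default container, namespace, and pod names are placeholders.
    """
    if env == "systemd":
        # Host install: assume cscli is on PATH and needs root privileges.
        prefix = ["sudo"]
    elif env == "docker":
        # Run cscli inside the container that hosts the engine.
        prefix = ["docker", "exec", container]
    elif env == "kubernetes":
        # "--" separates kubectl's own flags from the in-pod command.
        prefix = ["kubectl", "exec", "-n", namespace, pod, "--"]
    else:
        raise ValueError(f"unknown environment: {env}")
    return prefix + ["cscli"] + list(args)


# Print (without running) the metrics command for each environment.
for env in ("systemd", "docker", "kubernetes"):
    print(shlex.join(cscli_argv(env, ["metrics"])))
```

Only the prefix changes, so a workflow can be written once as a list of cscli arguments and reused in all three environments.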

The skill automatically detects your environment, verifies that you're running an up-to-date version from the official repository, and routes each request to the right operational workflow. It asks for confirmation before destructive operations such as purging all decisions or changing firewall state. It also provides structured diagnostic steps for troubleshooting parsing failures, missing alerts, and blocking issues.
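One way to picture the confirmation step is a gate that checks each command before running it. This is a minimal sketch, not how the skill is implemented: is_destructive and guarded_run are hypothetical names, and the rule list is an assumed, incomplete sample covering a full decision purge and two firewall flushes.

```python
import shlex
import subprocess

# Assumption: a small illustrative sample of destructive commands, not a full list.
# Each rule is (program, tokens that must all appear among its arguments).
DESTRUCTIVE_RULES = [
    ("cscli", {"decisions", "delete", "--all"}),  # purge all decisions
    ("iptables", {"-F"}),                         # flush iptables rules
    ("nft", {"flush"}),                           # flush nftables state
]


def is_destructive(argv):
    """Hypothetical check: True if argv matches any rule above."""
    if argv and argv[0] == "sudo":
        argv = argv[1:]  # look past a plain leading sudo
    if not argv:
        return False
    program, tokens = argv[0], set(argv[1:])
    return any(program == p and required <= tokens
               for p, required in DESTRUCTIVE_RULES)


def guarded_run(argv, ask=input, run=subprocess.run):
    """Hypothetical gate: run argv, but require a typed "yes" if it is destructive.

    Returns None when the user declines.
    """
    if is_destructive(argv):
        answer = ask(f"Run '{shlex.join(argv)}'? Type yes to continue: ")
        if answer.strip().lower() != "yes":
            return None
    return run(argv, check=True)


# Demo with a scripted refusal, so no command is executed.
result = guarded_run(["cscli", "decisions", "delete", "--all"], ask=lambda _: "no")
print("declined" if result is None else "ran")
```

Anything other than an explicit "yes" is treated as a refusal, so an accidental Enter leaves decisions and firewall rules untouched.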

How to use: Describe what you need in natural language. Try prompts like "Install CrowdSec and set up the nginx bouncer", "Enroll my Kubernetes cluster in the CrowdSec Console", "Enable the WAF/AppSec component for my web app", "Why isn't CrowdSec detecting SSH brute-force attacks?", "Migrate my fail2ban setup to CrowdSec", or "Check CrowdSec health and show me current metrics".
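As a rough idea of what the health-check prompt could translate to, the sketch below runs a few read-only cscli commands. It assumes a host install, enough privileges to run cscli, and that a nonzero exit code signals a failed check. The choice of commands and the helper health_report are illustrative assumptions; the skill may run different steps.

```python
import shutil
import subprocess

# Assumption: an illustrative set of read-only checks, not the skill's own list.
CHECKS = {
    "LAPI": ["cscli", "lapi", "status"],
    "CAPI": ["cscli", "capi", "status"],
    "bouncers": ["cscli", "bouncers", "list"],
    "metrics": ["cscli", "metrics"],
}


def health_report(run=subprocess.run):
    """Hypothetical helper: map each check name to (passed, combined output)."""
    report = {}
    for name, argv in CHECKS.items():
        proc = run(argv, capture_output=True, text=True)
        # Assumption: exit code 0 means the check passed.
        report[name] = (proc.returncode == 0, proc.stdout + proc.stderr)
    return report


if __name__ == "__main__":
    if shutil.which("cscli") is None:
        print("cscli not found on PATH")
    else:
        for name, (passed, output) in health_report().items():
            print(f"[{'ok' if passed else 'FAIL'}] {name}\n{output}")
```

Every check runs even if an earlier one fails, which helps separate a CAPI connectivity problem from a local LAPI problem.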

Other plugins

Frontend Design

Frontend design skill for UI/UX implementation

Superpowers

Core skills library for Claude Code: TDD, debugging, collaboration patterns, and proven techniques

Code Review

Automated code review for pull requests using multiple specialized agents with confidence-based scoring

Context7

Upstash Context7 MCP server for up-to-date documentation lookup. Connects to Context7's hosted remote MCP server (https://mcp.context7.com/mcp) to pull version-specific documentation and code examples directly from source repositories into your LLM context. No local Node.js or npx required. Authenticate with Context7 when prompted.

Code Simplifier

Agent that simplifies and refines code for clarity, consistency, and maintainability while preserving functionality

Playwright

Browser automation and end-to-end testing MCP server by Microsoft. Enables Claude to interact with web pages, take screenshots, fill forms, click elements, and perform automated browser testing workflows.