CrowdStrike Falcon Foundry

CrowdStrike Falcon Foundry development skills for building cybersecurity applications on the Falcon platform. Covers UI development, collections, functions, workflows, API integration, security patterns, and debugging. Swagger 2.0 specs are automatically converted to OpenAPI 3.0 via npx swagger2openapi, which requires Node.js and makes a network call to the npm registry.
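
A minimal sketch of how such a conversion step could be wired up, assuming the spec is a JSON file and Node.js is installed. The function names are hypothetical, and the exact npx invocation (including the --yes and -o flags) is an assumption rather than the command the plugin is confirmed to run.

```python
import json
import subprocess
from pathlib import Path


def conversion_command(spec, src, dest):
    """Hypothetical helper: return the npx command for a Swagger 2.0 spec, else None."""
    # Swagger 2.0 documents declare a top-level "swagger": "2.0" field;
    # OpenAPI 3.x documents use an "openapi" field instead.
    if spec.get("swagger") != "2.0":
        return None
    # Assumed invocation: --yes skips the npx install prompt, -o names the output file.
    return ["npx", "--yes", "swagger2openapi", src, "-o", dest]


def ensure_openapi3(src, dest):
    """Hypothetical helper: return the path of a spec that is ready to import."""
    spec = json.loads(Path(src).read_text(encoding="utf-8"))
    command = conversion_command(spec, src, dest)
    if command is None:
        return src  # Not Swagger 2.0, so the file is used unchanged.
    subprocess.run(command, check=True)  # May download the package from the npm registry.
    return dest
```

Checking the version field first means npx, and therefore the network call, is only needed for Swagger 2.0 input.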

  • Installs: 1,273

Build Falcon Foundry apps from a natural language prompt. Describe what you want, and Claude scaffolds the entire app with the Foundry CLI, imports OpenAPI specs for API integrations, creates Falcon Fusion SOAR workflows in YAML, writes serverless Go or Python functions, builds React or Vue UI pages with the Falcon Shoelace design system, and models collection schemas. Ten specialized skills cover the full app lifecycle from scaffolding through deployment and end-to-end testing.

The plugin enforces platform-specific patterns that are difficult to learn from documentation alone. A CLI guard hook validates commands to prevent common failures, such as omitting the --no-prompt flag or manually creating directories that bypass the manifest. A skill router detects Foundry-related intent and loads the right skill before Claude starts working.

How to use: Describe the app you want to build. For example: "Create a Falcon Foundry app with an Okta API integration. Share its listUsers endpoint with Falcon Fusion SOAR. Create a workflow to list users on demand, and a UI extension that displays the results." Claude breaks the request into capabilities, scaffolds each one with the Foundry CLI, delegates implementation to the appropriate skill, validates the manifest, and deploys the app to the Falcon console. Each skill includes reference implementations from CrowdStrike's open-source sample apps.

The plugin also covers cross-cutting concerns: security patterns for OAuth scope hardening and input validation, systematic troubleshooting of deploy and manifest errors, and correct ways to call Falcon platform APIs from serverless functions using CrowdStrike's gofalcon and FalconPy SDKs.
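
As a minimal sketch of input validation combined with a FalconPy call, the example here looks up hosts by name. The helper names, the hostname pattern, the environment variable names, and the choice of the Hosts service are assumptions; authentication inside a deployed Foundry function may be set up differently.

```python
import os
import re

# Assumption: a conservative allow-list for hostnames (letters, digits, dots, hyphens).
HOSTNAME = re.compile(r"[A-Za-z0-9][A-Za-z0-9.-]{0,252}")


def make_client():
    """Hypothetical helper: build a FalconPy Hosts client from assumed env variables."""
    from falconpy import Hosts  # Imported lazily so validation works without the SDK.

    return Hosts(
        client_id=os.environ["FALCON_CLIENT_ID"],
        client_secret=os.environ["FALCON_CLIENT_SECRET"],
    )


def find_host_ids(hosts, hostname):
    """Hypothetical helper: return the IDs of hosts matching a validated hostname."""
    # Reject quotes and operators before the value is placed in a filter string.
    if not HOSTNAME.fullmatch(hostname):
        raise ValueError(f"invalid hostname: {hostname!r}")
    response = hosts.query_devices_by_filter(filter=f"hostname:'{hostname}'", limit=10)
    # FalconPy returns a dict, so the status code is checked explicitly.
    if response["status_code"] != 200:
        raise RuntimeError(response["body"].get("errors"))
    return response["body"]["resources"]
```

A call such as find_host_ids(make_client(), "web-01") only reads host data, so in the spirit of scope hardening the API client should need no more than read access to hosts.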

Other plugins

Frontend Design

Frontend design skill for UI/UX implementation

Superpowers

Core skills library for Claude Code: TDD, debugging, collaboration patterns, and proven techniques

Code Review

Automated code review for pull requests using multiple specialized agents with confidence-based scoring

Context7

Upstash Context7 MCP server for up-to-date documentation lookup. Connects to Context7's hosted remote MCP server (https://mcp.context7.com/mcp) to pull version-specific documentation and code examples directly from source repositories into your LLM context. No local Node.js or npx is required. Authenticate with Context7 when prompted.

Code Simplifier

Agent that simplifies and refines code for clarity, consistency, and maintainability while preserving functionality

Playwright

Browser automation and end-to-end testing MCP server by Microsoft. Enables Claude to interact with web pages, take screenshots, fill forms, click elements, and perform automated browser testing workflows.