CrowdStrike Falcon Fusion
CrowdStrike Falcon Fusion skills for authoring, deploying, and executing Fusion workflows. Includes live action discovery, YAML authoring with schema validation, workflow import and release, execution monitoring, and Falcon Next-Gen SIEM lookup files.
Build Falcon Fusion workflows from a natural-language prompt. Describe what you want to automate, and Claude discovers real action IDs from the live API, authors workflow YAML with the correct schema and CEL expressions, validates it against the Charlotte JSON schema, imports the workflow to your CID, releases it, and triggers execution. Five specialized skills cover the full lifecycle: orchestration, authoring, deployment, execution, and lookup file management.
The plugin enforces rules that prevent common failures. Action IDs are hex values discoverable only through a live API search, so the plugin never uses placeholders or guessed values. Every action gets a version constraint. YAML is validated locally before import, catching errors that would otherwise surface only at deploy time. A skill router hook detects workflow intent and loads the correct skill before Claude starts working.
How to use: Describe the workflow you want to build. For example: "Generate a Falcon Fusion workflow that will trigger from a Falcon Next-Gen SIEM detection. The workflow should hydrate the detection using an event query to get the full details of the detection. If a user, host, domain, url, file indicator, or ip indicator is found, enrich each in parallel using HTTP calls to VirusTotal or DomainTools. Summarize the enrichment across all the threat intelligence providers using an LLM completion action and then send an email formatted in HTML." Claude searches the action catalog for the right platform actions, resolves their IDs and parameters, authors the YAML with correct trigger configuration and CEL expressions, validates it, imports it to your CID, and releases it for execution. The plugin includes 25 production-grade example workflows from CrowdStrike's Content Library as reference implementations.
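
The data flow in the example prompt (check each indicator, enrich the ones present in parallel, then build an HTML email) can be sketched outside Fusion. This minimal sketch swaps in a Python thread pool for the workflow's parallel HTTP actions. The field names, function names, and fake_lookup stub are hypothetical, no VirusTotal or DomainTools call is made, and a fixed string stands in for the LLM summary.

```python
from concurrent.futures import ThreadPoolExecutor
from html import escape

# Assumed field names for a hydrated detection.
INDICATOR_FIELDS = ("user", "host", "domain", "url", "file", "ip")


def enrich_detection(detection, lookup):
    """Hypothetical helper: call lookup(kind, value) concurrently per indicator."""
    found = [(k, detection[k]) for k in INDICATOR_FIELDS if detection.get(k)]
    if not found:
        return []
    with ThreadPoolExecutor(max_workers=len(found)) as pool:
        # map() yields results in input order, regardless of finish order.
        verdicts = list(pool.map(lambda pair: lookup(*pair), found))
    return [(k, v, verdict) for (k, v), verdict in zip(found, verdicts)]


def render_email(summary, rows):
    """Hypothetical helper: build an HTML body with every value escaped."""
    items = "".join(
        f"<li>{escape(k)}: {escape(v)} ({escape(verdict)})</li>"
        for k, v, verdict in rows
    )
    return f"<p>{escape(summary)}</p><ul>{items}</ul>"


def fake_lookup(kind, value):
    """Stub standing in for an HTTP call to a threat intelligence provider."""
    return f"no {kind} hits"


detection = {"domain": "example.com", "ip": "203.0.113.7", "user": ""}
rows = enrich_detection(detection, fake_lookup)
body = render_email("Two indicators checked.", rows)
print(body)
```

Escaping matters here because indicator values such as URLs can be attacker-controlled and end up in the email body.
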
The plugin also covers related workflow features: HTTP actions that call external APIs (VirusTotal, Slack, PagerDuty) using credential config references, inline Python scripts that run directly in the workflow engine, schemaless event queries using CQL/FQL, loop and conditional patterns, and Falcon Next-Gen SIEM lookup files that enrich threat hunts via CQL match() queries.
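
Lookup file enrichment is essentially a join between events and a reference table. The minimal sketch below shows that idea in plain Python, assuming a CSV lookup file, exact matching, and that unmatched events are dropped. The column names, event fields, sample values, and helper functions are hypothetical, and the code approximates the concept rather than reproducing CQL match() or its options.

```python
import csv
import io

# Hypothetical lookup file using documentation-range IP addresses.
LOOKUP_CSV = """ip,threat_label
203.0.113.7,scanner
198.51.100.23,phishing
"""


def load_lookup(text, key_column):
    """Hypothetical helper: index CSV rows by one column (last duplicate wins)."""
    return {row[key_column]: row for row in csv.DictReader(io.StringIO(text))}


def enrich_events(events, lookup, event_field, key_column):
    """Hypothetical helper: yield matching events with lookup columns added."""
    for event in events:
        row = lookup.get(event.get(event_field))
        # Assumption: events without a matching row are dropped.
        if row is not None:
            extra = {k: v for k, v in row.items() if k != key_column}
            yield {**event, **extra}


events = [
    {"host": "ws-01", "remote_ip": "203.0.113.7"},
    {"host": "ws-02", "remote_ip": "192.0.2.10"},
]
lookup = load_lookup(LOOKUP_CSV, "ip")
matches = list(enrich_events(events, lookup, "remote_ip", "ip"))
print(matches)
# [{'host': 'ws-01', 'remote_ip': '203.0.113.7', 'threat_label': 'scanner'}]
```

Keeping indicators in a lookup file means the list can be updated without rewriting the query that uses it.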