Crunchbase

Access reliable company data, market signals, and forward-looking predictions to research organizations, compare performance, uncover emerging trends, and make faster, better-informed business decisions.

Trusted private market intelligence, right inside your conversation.

Crunchbase MCP (Model Context Protocol) brings private market data and predictive signals into the AI tools and agents you already use. It is built for investors, go-to-market teams, product builders, and anyone else who needs answers, not just search results.

Ask in plain English. No code or technical training required. Crunchbase works out the filters, fields, and connections you might not have known to ask for and returns a complete, sourced answer. Most other MCP servers offer only raw search and list data.

Supercharge your workflow. Identify high-growth companies, run diligence in seconds, and act on opportunities before other firms catch on. Or give your customers foresight into market movements directly in your product, without the engineering lift.

Build lists you can return to. Save companies as you find them. A search today becomes a pipeline you monitor over time.

Predictions you can act on. Get forecasts of what a company is likely to do next, such as funding, acquisition, IPO, growth, shutdown, or headcount cuts, plus an estimated current valuation. Every prediction carries a confidence tier, so you can rank an entire market by likelihood instead of reading profiles one at a time. Powered by 15M+ predictions refreshed weekly.

Why Crunchbase? It is the only dataset that combines the aggregated activity of 80M users, 1,000+ public sources, and 600K+ data team members, VC partners, and subject-matter experts.

Tools

  • cb_entity_autocomplete
  • cb_entity_get
  • cb_expert_build_search
  • cb_expert_query_answer
  • cb_expert_query_domain
  • cb_expert_resolve_entity
  • cb_expert_submit_feedback
  • cb_expert_submit_search_feedback
  • cb_knowledge_center
  • cb_list_add_entities
  • cb_list_create
  • cb_list_get
  • cb_list_query
  • cb_metering_get_state
  • cb_reference
  • cb_search_query
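
An MCP client normally invokes these tools for you, but a minimal sketch of the underlying JSON-RPC 2.0 messages shows how a tool name is used. `tools/list` and `tools/call` are standard MCP methods. The `mcp_request` helper is hypothetical, and the arguments are left empty, since this listing does not document tool parameters. The sketch only builds the messages; transport, authentication, and the initialization handshake are omitted.

```python
import itertools
import json

# Request ids must be unique so responses can be matched to requests.
_ids = itertools.count(1)


def mcp_request(method, params=None):
    """Hypothetical helper: build a JSON-RPC 2.0 request as a dict."""
    message = {"jsonrpc": "2.0", "id": next(_ids), "method": method}
    if params is not None:
        message["params"] = params
    return message


# Ask the server which tools it exposes.
list_request = mcp_request("tools/list")

# Call one tool by name. Fill in the arguments from the tool's inputSchema.
call_request = mcp_request(
    "tools/call",
    {"name": "cb_entity_autocomplete", "arguments": {}},
)

print(json.dumps(list_request))  # {"jsonrpc": "2.0", "id": 1, "method": "tools/list"}
print(json.dumps(call_request))
```

The `tools/list` response includes an `inputSchema` for each tool, which is the place to look up the real argument names.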

Only use plugins from developers you trust. Anthropic does not control which tools developers make available and cannot verify that they will work as intended or that they won’t change.
