Crustdata: B2B Contacts, Prospecting & Recruiting

People search and contact enrichment for sales prospecting, lead generation, recruiting and candidate sourcing: B2B contact data, company data, funding and job changes, looked up by CRM list or LinkedIn URL.

Search 1B+ people profiles and 60M+ companies, and get job postings, contact enrichment and job-change data, all by asking Claude.

Prospecting and leads: use 150+ filters (job title, seniority, industry, location, headcount, funding, technologies) to build lead lists of companies and decision-makers that fit your ideal customer profile. Count matches to size your market.
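
To make filtering and counting concrete, here is a minimal sketch of an ideal customer profile expressed as three filters, assuming a lead must pass all of them. The Lead record, its field names, the matches_icp helper and the sample rows are hypothetical illustrations, not Crustdata's schema, filter syntax or data.

```python
from dataclasses import dataclass


# Hypothetical record shape, not Crustdata's schema.
@dataclass(frozen=True)
class Lead:
    name: str
    seniority: str
    industry: str
    headcount: int


def matches_icp(lead, seniorities, industries, min_headcount, max_headcount):
    """Hypothetical helper: True only if the lead passes every filter."""
    return (
        lead.seniority in seniorities
        and lead.industry in industries
        and min_headcount <= lead.headcount <= max_headcount
    )


# Made-up sample rows for illustration only.
leads = [
    Lead("A", "VP", "software", 120),
    Lead("B", "Director", "software", 450),
    Lead("C", "Manager", "software", 200),  # fails the seniority filter
    Lead("D", "VP", "retail", 300),         # fails the industry filter
]

matches = [
    lead for lead in leads
    if matches_icp(lead, {"VP", "Director"}, {"software"}, 50, 500)
]
market_size = len(matches)  # the match count is the market-size estimate
print(market_size)  # 2
```

Loosening one filter at a time and recounting shows which criterion narrows the market most.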

Recruiting and candidate sourcing: find candidates by title, skills, work history, education and location; search alumni of a company or school; see who joined a company, who left and where they went.
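
One way to picture "who joined, who left and where they went" is to derive it from dated work history. This is a minimal sketch, assuming one role per person per company (so internal moves do not appear as joins or exits). The Role record, the joiners and leavers helpers and the sample data are hypothetical and do not describe how Crustdata computes job changes.

```python
from dataclasses import dataclass
from datetime import date
from typing import Optional


# Hypothetical record; assumes one role per person per company.
@dataclass(frozen=True)
class Role:
    person: str
    company: str
    start: date
    end: Optional[date]  # None means the role is current


def joiners(roles, company, since):
    """Hypothetical helper: people who started at company on or after since."""
    return sorted(r.person for r in roles if r.company == company and r.start >= since)


def leavers(roles, company, since):
    """Hypothetical helper: map each leaver to their next company, or None."""
    result = {}
    for r in roles:
        if r.company == company and r.end is not None and r.end >= since:
            later = [
                x for x in roles
                if x.person == r.person and x.company != company and x.start >= r.end
            ]
            # The earliest role starting on or after the exit date is the destination.
            nxt = min(later, key=lambda x: x.start, default=None)
            result[r.person] = nxt.company if nxt else None
    return result


# Made-up sample data for illustration only.
roles = [
    Role("A", "Acme", date(2020, 1, 1), date(2024, 3, 1)),
    Role("A", "Globex", date(2024, 4, 1), None),
    Role("B", "Acme", date(2024, 2, 1), None),
    Role("C", "Acme", date(2019, 5, 1), date(2024, 6, 1)),
]

since = date(2024, 1, 1)
print(joiners(roles, "Acme", since))  # ['B']
print(leavers(roles, "Acme", since))  # {'A': 'Globex', 'C': None}
```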

People and company enrichment: get work emails, phone numbers, full work history and education for people; get industry, headcount growth, funding rounds, investors, tech stack and web traffic for companies.
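
Enriched fields typically end up merged back into a CRM list. A minimal sketch of that merge, assuming rows are matched on LinkedIn URL, URLs include a scheme and can be compared case-insensitively, and existing CRM values win. The field names, helpers and sample values are hypothetical, not the plugin's output format.

```python
from urllib.parse import urlsplit


def normalize_url(url):
    """Hypothetical match key: lowercase host and path, without scheme,
    'www.', query string or trailing slash. Assumes the URL has a scheme."""
    parts = urlsplit(url.strip().lower())
    host = parts.netloc[4:] if parts.netloc.startswith("www.") else parts.netloc
    return host + parts.path.rstrip("/")


def merge_enrichment(crm_rows, enriched_rows):
    """Hypothetical helper: fill only missing or empty CRM fields."""
    by_key = {normalize_url(e["linkedin_url"]): e for e in enriched_rows}
    merged = []
    for row in crm_rows:
        extra = by_key.get(normalize_url(row["linkedin_url"]), {})
        gaps = {k: v for k, v in extra.items() if not row.get(k)}
        merged.append({**row, **gaps})  # new dict; the input row is unchanged
    return merged


# Made-up sample values with hypothetical field names.
crm = [{"linkedin_url": "https://www.linkedin.com/in/example-a/",
        "email": "", "phone": "555-0100"}]
enriched = [{"linkedin_url": "https://linkedin.com/in/Example-A",
             "email": "a@example.com", "phone": "555-0199"}]

result = merge_enrichment(crm, enriched)
print(result[0]["email"], result[0]["phone"])  # a@example.com 555-0100
```

Filling only the gaps avoids overwriting values your team has already verified.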

Job postings and hiring signals: search job listings by company, title, location and posting date, or pull a company's live openings.

More: search social posts and the web, read web pages, and set up watches that send new matches to a webhook, Slack or Google Chat.
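
The idea behind a watch can be sketched as "compare the latest results with what was already seen, and post only the difference". This sketch assumes each match has a stable id and that the destination accepts a JSON body with a text field. The helpers, the id and name fields and the URL are hypothetical; this is not Crustdata's watch implementation or payload format.

```python
import json
from urllib.request import Request


def new_matches(results, seen_ids):
    """Hypothetical helper: return unseen results and record their ids."""
    fresh = []
    for item in results:
        if item["id"] not in seen_ids:  # assumes a stable 'id' field
            seen_ids.add(item["id"])
            fresh.append(item)
    return fresh


def build_notification(url, matches):
    """Hypothetical helper: build (but do not send) a JSON POST request."""
    names = ", ".join(m["name"] for m in matches)
    # Assumed payload shape: a single 'text' field.
    body = json.dumps({"text": f"{len(matches)} new match(es): {names}"})
    return Request(url, data=body.encode("utf-8"),
                   headers={"Content-Type": "application/json"}, method="POST")


# Made-up sample data; id 1 was already reported in an earlier run.
seen = {1}
fresh = new_matches([{"id": 1, "name": "Acme"}, {"id": 2, "name": "Globex"}], seen)
request = build_notification("https://example.com/webhook", fresh)  # placeholder URL
print(request.data.decode("utf-8"))  # {"text": "1 new match(es): Globex"}
```

Passing the request to urllib.request.urlopen would send it, and the set of seen ids would need to persist between runs.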

Tools

  • crustdata_people_search_db_v2
  • crustdata_people_contact_enrich
  • crustdata_job_search
  • crustdata_company_search_db_v2
  • crustdata_people_enrich_v2
  • crustdata_people_search_live_v2
  • crustdata_company_enrich_v2
  • crustdata_batch_person_contact_enrich
  • crustdata_people_search_semantic
  • crustdata_people_search_researchers
  • crustdata_people_search_developers
  • crustdata_person_identify
  • crustdata_company_search_v2
  • crustdata_company_search_semantic
  • crustdata_company_identify_v2
  • crustdata_company_search_by_technology
  • crustdata_company_technographics
  • crustdata_job_search_live
  • crustdata_social_post_search
  • crustdata_social_posts_by_keyword_v2
  • crustdata_social_posts_v2
  • crustdata_get_twitter_posts
  • crustdata_employee_reviews
  • crustdata_github_enrich

Only use plugins from developers you trust. Anthropic does not control which tools developers make available and cannot verify that they will work as intended or that they won’t change.
