Crypto.com

Real time prices, orders, charts, and more for crypto

Real-time price quotes, order books, conversions, candlestick charts, and more for cryptocurrency tokens, from Crypto.com

Tools

  • get_trades
  • get_mark_price
  • get_instruments
  • get_instrument
  • get_index_price
  • Get_candlestick
  • Get_tickers
  • Get_ticker
  • Get_book

Only use plugins from developers you trust. Anthropic does not control which tools developers make available and cannot verify that they will work as intended or that they won’t change.

Interactive Brokers (IBKR)

Trade, invest, analyze, and manage global markets

By Interactive Brokers

CoinGecko

Live crypto prices, charts, trends, and sector rankings, powered by CoinGecko.

By Gecko Labs Pte Ltd

Era Context

Manage your personal finances using Claude

By Tinwell Labs Inc, DBA Era

PocketSmith Complete Access

Search and categorise transactions, track your budgets, analyse spending trends, forecast your net worth and monitor your cash flow! Work with your live PocketSmith data in plain language.

By PocketSmith Ltd

Intuit Credit Karma

Credit score factors & insights

By Intuit Credit Karma

Webull

Your Global Multi-Asset Trading & Analysis Powerhouse

By Webull
