C# LSP

C# language server for code intelligence

  • Installs: 43,741

This plugin integrates a C# language server with Claude Code to provide code intelligence for C# projects. It uses the Roslyn-based csharp-ls language server to offer code completion, real-time diagnostics, symbol navigation, hover documentation, and refactoring for .cs files.

Key features include automatic error detection and reporting, go-to-definition, find references, code formatting with .editorconfig support, and suggestions based on your project's context. The plugin supports .NET Core, .NET Framework, and multi-project solutions.
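As a rough illustration of the .editorconfig support, the sketch below writes a small formatting config to a solution's root directory. The helper name write_editorconfig is hypothetical and the values are example choices. The keys are standard EditorConfig and .NET code-style options.

```shell
#!/bin/sh
# Hypothetical helper: create a starter .editorconfig in the directory given as $1.
write_editorconfig() {
  target="$1/.editorconfig"

  # Never overwrite an existing configuration.
  if [ -e "$target" ]; then
    echo "$target already exists; leaving it unchanged" >&2
    return 0
  fi

  # The quoted delimiter stops the shell from expanding anything in the body.
  # The values are examples.
  cat > "$target" <<'EOF'
# Stop searching parent directories for other .editorconfig files.
root = true

[*.cs]
indent_style = space
indent_size = 4
# Put opening braces on their own line.
csharp_new_line_before_open_brace = all
# Sort System.* using directives ahead of the others.
dotnet_sort_system_directives_first = true
EOF
}
```

After sourcing the script, run write_editorconfig . from the solution root. Placing the file there lets every project in a multi-project solution share the same rules.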

How to use: Install the plugin and the csharp-ls language server (with dotnet tool install --global csharp-ls or brew install csharp-ls). Claude Code then provides C# support automatically: open a C# project and you get completions, inline diagnostics, and quick-fix suggestions as you work. Requires .NET SDK 6.0 or later.
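The server setup can be sketched as a short script that checks the SDK requirement before running the dotnet install command. The helper names has_supported_sdk and install_csharp_ls are hypothetical, and the check assumes that each line of dotnet --list-sdks output starts with a version number such as 8.0.100.

```shell
#!/bin/sh
# Hypothetical helper: succeed if any line on stdin has a major version >= 6.
# Assumption: lines look like "8.0.100 [/usr/share/dotnet/sdk]".
has_supported_sdk() {
  # Split on "." so $1 is the major version; "+ 0" forces a numeric comparison.
  awk -F. '$1 + 0 >= 6 { found = 1 } END { exit !found }'
}

# Hypothetical helper: install csharp-ls unless it is already available.
install_csharp_ls() {
  if command -v csharp-ls >/dev/null 2>&1; then
    echo "csharp-ls is already on PATH"
  elif dotnet --list-sdks 2>/dev/null | has_supported_sdk; then
    dotnet tool install --global csharp-ls
  else
    echo ".NET SDK 6.0 or later was not found" >&2
    return 1
  fi
}
```

Source the script and run install_csharp_ls. On Linux and macOS, dotnet places global tools in ~/.dotnet/tools by default, so that directory needs to be on PATH for the csharp-ls command to be found.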

Other plugins

Frontend Design

Frontend design skill for UI/UX implementation

Superpowers

Core skills library for Claude Code: TDD, debugging, collaboration patterns, and proven techniques

Code Review

Automated code review for pull requests using multiple specialized agents with confidence-based scoring

Context7

Upstash Context7 MCP server for up-to-date documentation lookup. Connects to Context7's hosted remote MCP server (https://mcp.context7.com/mcp) to pull version-specific documentation and code examples directly from source repositories into your LLM context. No local Node.js or npx is required. Authenticate with Context7 when prompted.

Code Simplifier

Agent that simplifies and refines code for clarity, consistency, and maintainability while preserving functionality

Playwright

Browser automation and end-to-end testing MCP server by Microsoft. Lets Claude interact with web pages, take screenshots, fill forms, click elements, and run automated browser tests.