Cube Software

Bring trusted Cube financial context into Claude. Analyze performance, model scenarios, and turn decisions into action, with your Cube permissions enforced on every request.

Cube is the agentic financial planning and analysis (FP&A) platform that helps finance teams shape what happens next. The Cube MCP (Model Context Protocol) server brings your financial data into Claude, where decisions happen. Claude works directly on your governed Cube data, so every answer and every change uses the same definitions, models, and numbers your team already trusts.

Understand what is happening:

- Explore your model: companies, chart of accounts, and dimensions like Department, Entity, Product, Time, and Scenario.

- Analyze performance: budget vs. actuals, forecast variance, opex by department, revenue and margin by product, headcount vs. plan, and cash burn.

- Trace to the source: drill from any number to the transactions behind it.
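To make these capabilities concrete, here is a minimal sketch of a budget vs. actuals comparison by department, plus a drill from one number to the transactions behind it. It does not call Cube: the sample figures, field names, and helper functions are all hypothetical, and the sign convention (actual minus budget) is an assumption.

```python
from collections import defaultdict

# Hypothetical sample data, not Cube's schema or real figures.
budget = {"Sales": 120_000, "Engineering": 300_000}
transactions = [
    {"id": "t1", "department": "Sales", "amount": 70_000},
    {"id": "t2", "department": "Sales", "amount": 62_000},
    {"id": "t3", "department": "Engineering", "amount": 285_000},
]


def variance_by_department(budget, transactions):
    """Hypothetical helper: actual minus budget per department.

    Assumed convention: for opex, a positive value means overspend.
    """
    actuals = defaultdict(int)
    for txn in transactions:
        actuals[txn["department"]] += txn["amount"]
    return {dept: actuals[dept] - planned for dept, planned in budget.items()}


def drill_down(transactions, department):
    """Hypothetical helper: the transactions that sum to one department's actuals."""
    return [txn for txn in transactions if txn["department"] == department]


variance = variance_by_department(budget, transactions)
print(variance)  # {'Sales': 12000, 'Engineering': -15000}
print([txn["id"] for txn in drill_down(transactions, "Sales")])  # ['t1', 't2']
```

In this sketch the variance and the drill-down read from the same transactions, so the detail rows always reconcile with the summary number.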

Evaluate what should change:

- Model scenarios: duplicate a scenario and test assumptions without touching the plan of record.

- Extend your model: create formulas, dimensions, and tags.
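The scenario workflow can be sketched as a copy-then-edit pattern: duplicate the plan, change an assumption on the copy, and recompute a formula. This is an illustration only, not how Cube stores scenarios; the fields, the numbers, the simplified burn formula, and both helpers are hypothetical.

```python
import copy

# Hypothetical plan of record with made-up assumptions.
plan_of_record = {
    "name": "Plan",
    "assumptions": {
        "headcount": 40,
        "monthly_cost_per_head": 10_000,
        "monthly_revenue": 350_000,
    },
}


def copy_scenario(scenario, name):
    """Hypothetical helper: an independent copy of a scenario under a new name."""
    duplicate = copy.deepcopy(scenario)  # deep copy so nested assumptions are not shared
    duplicate["name"] = name
    return duplicate


def monthly_burn(scenario):
    """Hypothetical, simplified formula: people cost minus revenue."""
    a = scenario["assumptions"]
    return a["headcount"] * a["monthly_cost_per_head"] - a["monthly_revenue"]


hiring_case = copy_scenario(plan_of_record, "Hire five more")
hiring_case["assumptions"]["headcount"] += 5

print(monthly_burn(plan_of_record))  # 50000
print(monthly_burn(hiring_case))     # 100000
```

The deep copy matters here: a shallow copy would share the nested assumptions, and editing the scenario would also change the plan of record.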

Tools

  • create_dashboard
  • create_dimension
  • create_formula
  • create_planning_table
  • create_tag
  • create_task
  • create_workflow
  • duplicate_scenario
  • get_change_history
  • get_chart_of_accounts
  • get_dashboard
  • get_dimension_children
  • get_drilldown_data
  • get_financial_slice_of_data
  • get_formula_syntax
  • get_planning_table_data
  • get_planning_table_schema_options
  • get_widget_settings_schema
  • initiate_import
  • list_companies
  • list_connections
  • list_dashboards
  • list_planning_tables
  • list_tags
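MCP clients reach tools like these through JSON-RPC 2.0 messages: tools/list discovers the tools and their input schemas, and tools/call invokes one by name. The minimal sketch below only builds those messages and sends nothing. The make_request helper is hypothetical, and your_tool is a placeholder, so fill in a tool name and its arguments from the schema the server returns.

```python
import itertools
import json

_ids = itertools.count(1)  # each JSON-RPC request carries its own id


def make_request(method, params=None):
    """Hypothetical helper: build a JSON-RPC 2.0 request as a dict."""
    request = {"jsonrpc": "2.0", "id": next(_ids), "method": method}
    if params is not None:
        request["params"] = params
    return request


# Ask the server which tools it exposes and what inputs they accept.
discover = make_request("tools/list")

# Placeholder: fill in a tool name and the arguments its input schema lists.
call = make_request("tools/call", {"name": "your_tool", "arguments": {}})

print(json.dumps(discover))
print(json.dumps(call))
```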

Only use plugins from developers you trust. Anthropic does not control which tools developers make available and cannot verify that they will work as intended or that they won’t change.
