Cube Solver

Get your mixed-up 3x3 puzzle cube solved. Send photos of the six sides or type in the colors, and Claude makes a sheet that shows every turn as a numbered picture with an arrow, plus how the front should look after every five turns.

What’s included

  • Pagespool for Dikcube: Connects to api.pagespool.com

  • cube-solverUse when someone has a mixed-up 3x3 puzzle cube, the toy with six colors that turns, and wants to get it solved, from photos of its sides, from the colors typed out, or from the turns that mixed it. A…
View all plugins

Canva

Auto-connect

Search, create, autofill, and export Canva designs

Figma

Auto-connect

Generate diagrams and better code from Figma context

Frontend Design

Frontend design skill for UI/UX implementation

vidIQ

Research and create for YouTube, Instagram & TikTok

Adobe

Design, combine, and edit with Adobe pro tools

Design

Accelerate design workflows: critique, design system management, UX writing, accessibility audits, research synthesis, and dev handoff. From exploration to pixel-perfect specs.
