Cucumber Studio MCP

MCP server for the Cucumber Studio API: access test scenarios, action words, and execution data

A Model Context Protocol (MCP) server that provides LLM access to Cucumber Studio's testing platform. This server enables AI assistants to retrieve test scenarios, action words, test runs, and project information from Cucumber Studio. Features include project management, scenario browsing, reusable test steps access, and test execution monitoring with comprehensive error handling and type safety.
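
To show what a retrieval looks like on the wire, here is a minimal sketch of the client side of one call, assuming the standard MCP tools/call exchange over JSON-RPC 2.0. The helper names, the placeholder argument object, and the sample reply are hypothetical and are not taken from this server; transport and session setup are omitted.

```python
import json


def build_tool_call(request_id, name, arguments=None):
    """Hypothetical helper: serialize an MCP tools/call request as JSON-RPC 2.0."""
    return json.dumps({
        "jsonrpc": "2.0",
        "id": request_id,
        "method": "tools/call",
        "params": {"name": name, "arguments": arguments or {}},
    })


def read_tool_result(raw):
    """Hypothetical helper: return the text content of a reply, or raise on failure."""
    message = json.loads(raw)
    # Protocol-level failure: the reply carries "error" instead of "result".
    if "error" in message:
        raise RuntimeError(f"protocol error: {message['error']['message']}")
    result = message["result"]
    # Keep only the text blocks and ignore other content types.
    text = "\n".join(
        block["text"] for block in result["content"] if block["type"] == "text"
    )
    # Tool-level failure: the tool ran but flagged its result as an error.
    if result.get("isError"):
        raise RuntimeError(f"tool error: {text}")
    return text


# Placeholder: fill in the arguments from the tool's input schema (see tools/list).
arguments = {}
request = build_tool_call(1, "cucumberstudio_list_projects", arguments)

# Placeholder reply for illustration only, not real server output.
reply = json.dumps({
    "jsonrpc": "2.0",
    "id": 1,
    "result": {"content": [{"type": "text", "text": "placeholder"}]},
})

print(request)
print(read_tool_result(reply))
```

The two failure paths are checked separately because MCP reports protocol errors in the JSON-RPC error field and tool execution errors inside a normal result with isError set.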

Tools

  • cucumberstudio_list_projects
  • cucumberstudio_get_project
  • cucumberstudio_list_scenarios
  • cucumberstudio_get_scenario
  • cucumberstudio_find_scenarios_by_tags
  • cucumberstudio_list_action_words
  • cucumberstudio_get_action_word
  • cucumberstudio_find_action_words_by_tags
  • cucumberstudio_list_test_runs
  • cucumberstudio_get_test_run
  • cucumberstudio_get_test_executions
  • cucumberstudio_list_builds
  • cucumberstudio_get_build
  • cucumberstudio_list_execution_environments
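
The tool names above appear to follow one pattern: a fixed prefix, a verb (list, get, or find), a resource, and an optional "by" filter. The sketch below indexes them under that reading. The pattern is inferred from the names alone and is an assumption, not a documented convention; the helper index_tools is hypothetical.

```python
import re
from collections import defaultdict

TOOLS = [
    "cucumberstudio_list_projects",
    "cucumberstudio_get_project",
    "cucumberstudio_list_scenarios",
    "cucumberstudio_get_scenario",
    "cucumberstudio_find_scenarios_by_tags",
    "cucumberstudio_list_action_words",
    "cucumberstudio_get_action_word",
    "cucumberstudio_find_action_words_by_tags",
    "cucumberstudio_list_test_runs",
    "cucumberstudio_get_test_run",
    "cucumberstudio_get_test_executions",
    "cucumberstudio_list_builds",
    "cucumberstudio_get_build",
    "cucumberstudio_list_execution_environments",
]

# Assumption: names read as <prefix>_<verb>_<resource>[_by_<filter>].
# The lazy resource group stops early enough to let the filter group match.
PATTERN = re.compile(r"cucumberstudio_(list|get|find)_(.+?)(?:_by_(\w+))?")


def index_tools(names):
    """Hypothetical helper: map each verb to its (resource, filter) pairs."""
    index = defaultdict(list)
    for name in names:
        match = PATTERN.fullmatch(name)
        if match is None:
            # Fail loudly if a tool does not fit the assumed pattern.
            raise ValueError(f"unexpected tool name: {name}")
        verb, resource, filter_key = match.groups()
        index[verb].append((resource, filter_key))
    return dict(index)


index = index_tools(TOOLS)
for verb, entries in index.items():
    print(verb, entries)
```

Every verb in the list suggests a read operation, but a name is not a guarantee of behavior. The arguments each tool accepts are not given here; an MCP client would normally read them from the inputSchema returned by tools/list.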

Only use plugins from developers you trust. Anthropic does not control which tools developers make available and cannot verify that they will work as intended or that they won’t change.
