Cue — Beyond Slides

Turn notes into animated presentations, pitch decks and workshop slides. Open a private preview, revise it in Claude and present it with cue. Print-ready documents are also supported.

What’s included

  • Cue: Connects to cue.humanmeetsai.com

  • cue-decks: Creates and revises animated presentations, pitch decks, workshop slides and print-ready documents in cue. Use for a requested cue draft, a presentation built from notes with a private preview, or man…

Other plugins

Adobe

Design, combine, and edit with Adobe pro tools

Small Business

Pre-built workflows to help you run and grow your small business. Supports most of the tools you already use. You approve every step that touches money or customers. Install it, then ask Claude to help you get onboarded.

Miro

Access and create new content on Miro boards

Google Drive

Search, read, and upload files instantly

Microsoft 365

Access SharePoint, OneDrive, Outlook, and Teams directly in Claude

Canva

Auto-connect

Search, create, autofill, and export Canva designs
