Customer.io

Connect Claude to Customer.io with the official Model Context Protocol (MCP) connector: build and analyze automations, segments, and profiles in Journeys; draft Design Studio emails; add the SDKs to your apps; and set up integrations with your data warehouse, CRM, and other tools. New to Customer.io? Create your account while you connect.

Other plugins

Frontend Design

Frontend design skill for UI/UX implementation

Superpowers

Core skills library for Claude Code: test-driven development (TDD), debugging, collaboration patterns, and other proven techniques

Code Review

Automated code review for pull requests, performed by multiple specialized agents with confidence-based scoring

Context7

Upstash Context7 MCP server for up-to-date documentation lookup. Connects to Context7's hosted remote MCP server (https://mcp.context7.com/mcp) to pull version-specific documentation and code examples directly from source repositories into your LLM context. No local Node.js or npx is required. Authenticate with Context7 when prompted.

Code Simplifier

Agent that simplifies and refines code for clarity, consistency, and maintainability while preserving functionality

Playwright

Browser automation and end-to-end testing MCP server by Microsoft. Lets Claude interact with web pages, take screenshots, fill forms, click elements, and run automated browser testing workflows.
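Context7 needs no local Node.js or npx because it is reached over a URL, whereas a local MCP server is started as a process on your machine. A minimal sketch of that difference follows. Only the Context7 URL comes from the listing above. The "mcpServers", "type", "url", "command", and "args" keys (modeled on Claude Code's .mcp.json layout), the Playwright launch command, and the two helper functions are assumptions; the plugins may configure their servers differently.

```python
import json


def remote_server(url):
    # Hypothetical helper: a hosted server is described by its endpoint alone.
    # Assumption: "type" and "url" are the key names the client expects.
    return {"type": "http", "url": url}


def local_server(command, *args):
    # Hypothetical helper: a local server is described by the process to launch.
    # Assumption: "command" and "args" are the key names the client expects.
    return {"command": command, "args": list(args)}


config = {
    # Assumption: servers are grouped under a top-level "mcpServers" key.
    "mcpServers": {
        # URL taken from the Context7 description; nothing runs locally.
        "context7": remote_server("https://mcp.context7.com/mcp"),
        # Assumption: Playwright's server is launched locally through npx.
        "playwright": local_server("npx", "@playwright/mcp@latest"),
    }
}

# Serialize the settings as indented JSON and print them.
config_json = json.dumps(config, indent=2)
print(config_json)
```

The remote entry holds no credentials in this sketch, since Context7 asks you to authenticate when prompted.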