Customer.io

Create automations, segments, and emails, analyze campaign performance, and manage customer data in your Customer.io workspace. New to Customer.io? Create your account while you connect.

Connect Claude to your Customer.io accounts and workspaces with read, write, and delete access through OAuth.

What Claude can do today:

• Build and edit automations (campaigns), broadcasts, and newsletters

• Create segments from plain-English audience definitions

• Inspect and update customer profiles and attributes

• Draft, QA, and publish emails in Design Studio

• Analyze deliveries, opens, clicks, and conversions; diagnose deliverability

• Set up integrations with your data warehouse, CRM, and other tools

• Add the Customer.io SDKs to your apps

Reads, writes, and deletes go through separate tools (cio_read_api, cio_write_api, cio_delete_api), so you can approve each kind of operation on its own. Skills kept current on the server (cio_skills_list, cio_skills_read) and schema lookup (cio_schema) guide Claude through complex work like automation wiring, segment conditions, and email design. That guidance is scoped to your account's plan.
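
To show why separate tools make separate approval possible, here is a minimal sketch in Python. Only the three tool names come from this listing. The dispatch function and its approve callback are hypothetical, and the sketch picks a tool without calling Customer.io.

```python
from typing import Callable

# Tool names are from the listing; each kind of operation has its own tool.
TOOL_FOR_KIND = {
    "read": "cio_read_api",
    "write": "cio_write_api",
    "delete": "cio_delete_api",
}


def dispatch(kind: str, approve: Callable[[str], bool]) -> str:
    """Hypothetical helper: return the tool for this kind if it is approved."""
    tool = TOOL_FOR_KIND[kind]  # raises KeyError for an unknown kind
    if not approve(tool):
        raise PermissionError(f"{tool} was not approved")
    return tool


def reads_only(tool: str) -> bool:
    """Hypothetical approval rule: allow reads, decline writes and deletes."""
    return tool == "cio_read_api"


print(dispatch("read", reads_only))  # prints cio_read_api
```

Because the decision is made per tool name, approving reads says nothing about writes or deletes.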

Safety is built in: before any write or delete, Claude names the account and workspace it will change and waits for your confirmation. The server refuses any call whose account and workspace names don't match. Writes can be previewed with a dry run first. In Claude's apps, every delete needs your approval, and that approval can't be set to "always allow."

Your Customer.io password never passes through Claude. You sign in with OAuth and choose accounts, workspaces, and permission scopes when you connect.

Try:

• "Analyze last month's welcome automation performance."

• "Build a segment of users inactive for 90 days."

• "Draft a re-engagement email and QA it."

• "Why did deliveries drop this week?"

Tools

  • cio_auth_status
  • cio_delete_api
  • cio_feedback
  • cio_prime
  • cio_read_api
  • cio_schema
  • cio_skills_list
  • cio_skills_read
  • cio_write_api

Only use plugins from developers you trust. Anthropic does not control which tools developers make available and cannot verify that they will work as intended or that they won’t change.
