Customer Support

Triage tickets, draft responses, escalate issues, and build your knowledge base. Research customer context and turn resolved issues into self-service content.

Customer Support turns Claude into a support co-pilot for your team. It triages incoming tickets with structured categorization and priority assessment, researches customer questions across multiple sources, and drafts professional responses tailored to the situation and channel.
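
To make "structured categorization and priority assessment" concrete, here is a minimal sketch of what a triage result might look like. The categories and priority labels (P1 to P4) are ones the plugin's triage skill uses. The field names, queues, and keyword rules are sample values, and simple keyword matching is swapped in purely for illustration; it is not how the plugin assesses tickets.

```python
from dataclasses import dataclass

# Sample rules: keywords -> (category, priority, queue).
# Rules are checked in order, so the most urgent one comes first.
RULES = [
    (("data loss",), ("data", "P1", "engineering")),
    (("error", "crash"), ("bug", "P2", "engineering")),
    (("invoice", "refund"), ("billing", "P3", "finance")),
]
# Sample fallback used when no keyword matches.
DEFAULT = ("how-to", "P4", "support")


@dataclass(frozen=True)
class TriageResult:
    """Hypothetical shape of a triaged ticket."""
    category: str
    priority: str
    queue: str


def triage(ticket_text: str) -> TriageResult:
    """Return the result for the first rule whose keyword appears in the text."""
    text = ticket_text.lower()  # case-insensitive matching
    for keywords, fields in RULES:
        if any(keyword in text for keyword in keywords):
            return TriageResult(*fields)
    return TriageResult(*DEFAULT)


print(triage("Export crashes with an error"))
# TriageResult(category='bug', priority='P2', queue='engineering')
```

Giving every ticket the same fields makes it straightforward to sort a queue by priority or route by category.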

When issues need engineering or product attention, the plugin packages escalations with full context, reproduction steps, and business impact. It can also turn resolved issues into knowledge base articles to reduce future ticket volume.
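
As a rough sketch, an escalation that bundles context, reproduction steps, and business impact could be modeled like this. The class name, field names, layout, and sample ticket are hypothetical and do not reflect the plugin's actual output format.

```python
from dataclasses import dataclass


@dataclass
class EscalationBrief:
    """Hypothetical escalation brief; all field names are assumptions."""
    title: str
    context: str
    repro_steps: list[str]
    business_impact: str

    def render(self) -> str:
        """Format the brief as plain text with numbered reproduction steps."""
        steps = [f"{i}. {step}" for i, step in enumerate(self.repro_steps, start=1)]
        return "\n".join([
            f"Escalation: {self.title}",
            f"Context: {self.context}",
            "Steps to reproduce:",
            *steps,
            f"Business impact: {self.business_impact}",
        ])


# Made-up sample ticket, for illustration only.
brief = EscalationBrief(
    title="CSV export fails",
    context="Customer reports the failure started after a settings change.",
    repro_steps=["Open the reports page", "Click Export"],
    business_impact="Blocks the customer's monthly reporting.",
)
print(brief.render())
```

Because every field is required, a brief cannot be created with a section left out, which saves engineering a round of follow-up questions.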

Use /triage to categorize and route tickets, /research to look up answers across your connected tools, /draft-response to write customer-facing replies, /escalate to build escalation briefs, and /kb-article to create self-service content from resolved cases.

Connect your support platform, CRM, knowledge base, and project tracker to give the plugin the fullest context, or provide context manually and use the built-in frameworks.

Other plugins

Slack

Slack AI tools for users and developers: interact with your workspace via the Slack MCP server and use skills to develop Slack apps.

Data

Write SQL, explore datasets, and generate insights faster. Build visualizations and dashboards, and turn raw data into clear stories for stakeholders.

Adobe

Bring together Adobe Creative Cloud tools for images, vectors, design, and video. Edit multiple assets at once, adapt them for different platforms, and complete multi-step creative workflows for polished results.

ZoomInfo

Search companies and contacts, enrich leads, find lookalikes, and get AI-ranked contact recommendations. Pre-built skills chain multiple ZoomInfo tools into complete B2B sales workflows.

Apollo

Prospect, enrich leads, load outreach sequences, and query sales analytics with Apollo.io through a one-click MCP server integration for Claude Code and Cowork.

BigQuery

Connect to BigQuery datasets, query them, and generate insights from your data.