CWC Makers

One-command onboarding for the Code-with-Claude Makers Cardputer: /maker-setup clones the build-with-claude repo, flashes UIFlow firmware, and installs the Claude Buddy app bundle onto a freshly plugged-in M5Stack Cardputer-Adv.

  • Installs: 731

Other plugins

Frontend Design

Frontend design skill for UI/UX implementation

Superpowers

Core skills library for Claude Code: TDD, debugging, collaboration patterns, and proven techniques

Code Review

Automated code review for pull requests using multiple specialized agents with confidence-based scoring
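
Confidence-based scoring means that each finding is scored on a 0 to 100 scale and only high-confidence ones (default threshold: 80) are reported. The sketch below shows that idea; the Finding fields and the sample findings are made up for illustration.

```python
from dataclasses import dataclass
from typing import Iterable, List


@dataclass(frozen=True)
class Finding:
    """Hypothetical record of one issue reported by one review agent."""
    agent: str
    path: str
    line: int
    message: str
    confidence: int  # scale: 0 to 100


def select_findings(findings: Iterable[Finding], threshold: int = 80) -> List[Finding]:
    """Drop findings that score below the threshold."""
    kept = [f for f in findings if f.confidence >= threshold]
    # List the most confident findings first.
    return sorted(kept, key=lambda f: f.confidence, reverse=True)


# Hypothetical sample input from three agents.
sample = [
    Finding("bugs", "app.py", 10, "possible None dereference", 90),
    Finding("style", "app.py", 10, "unclear variable name", 40),
    Finding("security", "db.py", 3, "query built by string concatenation", 95),
    Finding("style", "db.py", 20, "long line", 30),
]
report = select_findings(sample)
print([f.agent for f in report])  # prints ['security', 'bugs']
```

Raising the threshold trades missed issues for fewer false positives in the pull request.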

Context7

Upstash Context7 MCP server for up-to-date documentation lookup. Connects to Context7's hosted remote MCP server (https://mcp.context7.com/mcp), so no local Node.js or npx is required, and pulls version-specific documentation and code examples directly from source repositories into your LLM context. Authenticate with Context7 when prompted.
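
To illustrate why no local Node.js is needed, here is a minimal sketch of a remote server entry, which holds a URL rather than a command to launch. Only the URL comes from this listing. The mcpServers, type, and url keys assume the JSON layout commonly used for MCP client configuration, and the remote_mcp_entry helper and the server name "context7" are hypothetical. It is not the plugin's own configuration.

```python
import json
from urllib.parse import urlparse


def remote_mcp_entry(name: str, url: str) -> dict:
    """Hypothetical helper: describe a hosted MCP server reached by URL."""
    if urlparse(url).scheme != "https":
        raise ValueError("expected an https URL for a hosted server")
    # Assumed key layout; there is no local command because nothing is spawned.
    return {"mcpServers": {name: {"type": "http", "url": url}}}


config = remote_mcp_entry("context7", "https://mcp.context7.com/mcp")
print(json.dumps(config, indent=2))
```

No credentials appear in the entry because authentication happens when Context7 prompts for it.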

Code Simplifier

Agent that simplifies and refines code for clarity, consistency, and maintainability while preserving functionality

Playwright

Microsoft's MCP server for browser automation and end-to-end testing. Lets Claude interact with web pages, take screenshots, fill forms, click elements, and run automated browser testing workflows.