Cypress

Create, update, and fix Cypress tests. Connect to Cypress Cloud to see test results and use that data to manage your test suite.

What’s included

  • Cypress Cloud: Connects to mcp.cypress.io

  • cypress-author: Creates, updates, and fixes Cypress tests (E2E/end-to-end and component tests). Use when the user asks to create tests, add tests, write tests, update tests, test this file/component, new spec, or fix…
  • cypress-cloud-cli: Runs the cy-cloud CLI to inspect Cypress Cloud organizations, projects, runs, specs, tests, failure screenshots, and Test Replay data. Use when the user mentions Cypress Cloud, cy-cloud, cypress-cloud…
  • cypress-cloud-mcp: Uses the Cypress Cloud MCP server tools to answer questions about recorded Cypress Cloud data. Use when Cypress Cloud MCP tools are available and the user asks about Cypress Cloud runs, a run URL, the…
  • cypress-docs: Searches and extracts Cypress information from the official documentation (docs.cypress.io, cypress.io); prefers LLM markdown under /llm/* and refuses unverified API or behavior claims.
  • cypress-explain: Explains Cypress tests (E2E and component tests), and answers questions about Cypress use and behavior. Use when the user asks to explain how a test works, explain how Cypress works, review or critiqu…
  • cypress-tap: Drives a Cypress open-mode session through `cypress tap` to run and rerun specs, wait for fresh results, inspect reporter and command logs, and query or rewind the app under test through DOM, accessib…
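
The sourcing rule in the cypress-docs entry (official hosts only, /llm/* first, refuse otherwise) can be pictured as a small filter and ranking step. This is a minimal sketch, not the plugin's code: `rankSources`, `pickSource`, the exact-hostname match, and the example URL paths are all hypothetical; only the two hostnames and the /llm/ prefix come from the description.

```typescript
// Hosts named in the cypress-docs description. Exact matching is an assumption.
const OFFICIAL_HOSTS = ["docs.cypress.io", "cypress.io"];

// Hypothetical helper: drop unofficial URLs, then list /llm/* pages first.
function rankSources(candidates: string[]): string[] {
  const official = candidates.filter((c) =>
    OFFICIAL_HOSTS.some((host) => host === new URL(c).hostname)
  );
  const isLlmPage = (c: string) => /^\/llm\//.test(new URL(c).pathname);
  return [
    ...official.filter(isLlmPage),
    ...official.filter((c) => !isLlmPage(c)),
  ];
}

// Hypothetical helper: null means no official source, so the claim is refused.
function pickSource(candidates: string[]): string | null {
  const ranked = rankSources(candidates);
  return ranked.length > 0 ? ranked[0] : null;
}

// Made-up paths, for illustration only.
const candidates = [
  "https://example.com/cypress-tips",
  "https://docs.cypress.io/example-page",
  "https://docs.cypress.io/llm/example-page.md",
];

console.log(pickSource(candidates)); // prints https://docs.cypress.io/llm/example-page.md
console.log(pickSource(["https://example.com/cypress-tips"])); // prints null
```

Returning null rather than falling back to an unofficial page forces the caller to handle the "unverified" case explicitly.
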

Supabase

Auto-connect

Manage databases, authentication, and storage

Vercel

Auto-connect

Analyze, debug, and manage projects and deployments

Superpowers

Core skills library for Claude Code: TDD, debugging, collaboration patterns, and proven techniques

Cloudflare

Build websites and applications, and manage your Cloudflare account

Playwright

Browser automation and end-to-end testing MCP server by Microsoft. Enables Claude to interact with web pages, take screenshots, fill forms, click elements, and perform automated browser testing workflows.

Netlify

Create, deploy, manage, and secure websites on Netlify.
