D&B Digital Audiences

Discover the Right Audiences Faster

Dun & Bradstreet lets marketers and media teams search more than 80,000 audience segments from Dun & Bradstreet and our data partners directly within Claude. Use natural language to find relevant business and consumer audiences, explore targeting opportunities, and speed up campaign planning with trusted audience intelligence from Dun & Bradstreet and Eyeota, a Dun & Bradstreet Company.

Tools

  • atportal_taxonomy_search_download
  • atportal_taxonomy_search_download_status
  • atportal_taxonomy_search_request
  • atportal_taxonomy_search_status
  • atportal_user_profile

Only use plugins from developers you trust. Anthropic does not control which tools developers make available and cannot verify that they will work as intended or that they won’t change.

Other plugins

HubSpot

Auto-connect

CRM context for every answer, insight, and action

By HubSpot

Metricool Social Media Management

Use AI to schedule posts and to analyze and manage social media

By Metricool

Windsor.ai

Report on 350+ sources, including Instagram, Meta Ads, Google Ads, Google Analytics, Google Search Console, Google Business Profile, YouTube, TikTok, and LinkedIn, and manage ads and posts.

By Windsor.ai

Windsor.ai for Social Media

Analyze and post organic social content across Instagram, Facebook, TikTok, YouTube, LinkedIn, Threads, and Google Business Profile. Reply to comments and reviews, and update videos and listings.

By Windsor.ai

Apollo.io

Auto-connect

Find leads by hiring and funding signals, enrich contacts, and manage outreach sequences

By Apollo.io

Jotform

Create forms, surveys, and quizzes, and analyze submissions

By Jotform
