D&B Hoovers

Access trusted D&B intelligence, contacts, and signals to uncover opportunities and take the next best action.

D&B Hoovers brings trusted commercial intelligence directly into Claude, helping sales and revenue teams identify, prioritize, and act on buying signals. By combining company and contact intelligence from D&B Hoovers with buyer intent, website activity, trigger events, news, and contextual business insights, Claude can help users understand whom to engage, when to engage, and why now.

Use the connector to research accounts, identify decision makers, analyze buying signals, map corporate hierarchies, uncover industry and competitor insights, monitor business changes, and prepare for customer conversations. Trusted D&B intelligence, including company profiles, contacts, financials, news, trigger events, technologies in use, and website visitor intelligence, is available directly within Claude.

Built for prospecting, account planning, sales research, revenue operations, and solution engineering, D&B Hoovers helps teams move from signal to insight to action faster with AI-powered workflows and trusted commercial intelligence.

Tools

  • BomboraIntentTool
  • CompanyCompetitorTool
  • CompanySearchTool
  • CompanySummaryTool
  • CompanyWikiTool
  • ContactSearchTool
  • ContactTool
  • CorporateFamilyTool
  • DnBMatchTool
  • EmailGenerationTool
  • IDSearchTool
  • IndustryOverviewTool
  • ListReadTool
  • ListWriteTool
  • NewsAndTriggersTool
  • ProximityTool
  • ReportingTool
  • TechnologiesInUseTool
  • UCCFilingTool
  • VisitorIntelligenceTool
  • corporate_overview_link_tool
  • finance_geo_segment_report_link_tool
  • financial_health_report_link_tool
  • standardized_financial_reports_link_tool

Only use plugins from developers you trust. Anthropic does not control which tools developers make available and cannot verify that they will work as intended or that they won’t change.

HubSpot

CRM context for every answer, insight, and action

Metricool Social Media Management

Schedule posts, analyze, and manage social media with AI

Windsor.ai

Report on Instagram, Meta Ads, Google Ads, Google Analytics, Google Search Console, Google Business Profile, YouTube, TikTok, LinkedIn & 350+ sources, and manage ads and posts.

Windsor.ai for Social Media

Analyze and post organic social content across Instagram, Facebook, TikTok, YouTube, LinkedIn, Threads, and Google Business Profile. Reply to comments and reviews, and update videos and listings.

Jotform

Create forms, surveys, and quizzes, and analyze submissions

Tally

Create beautiful forms
