Daffy MCP

Check your Daffy fund, donations, and charities

Daffy is a donor-advised fund: one account for all your giving. Add cash, stock, or crypto; get your tax deduction when you contribute; invest the balance to grow tax-free; and give to any of more than 1.5 million US charities whenever you're ready.

With Daffy in Claude, your giving is one question away:

• Know where you stand. Ask for your balance, how much you can give right now, how your fund is invested, and how it has performed.

• See your giving history. Pull up donations by year or charity, review your contributions, and export a fund statement as CSV for tax time.

• Find the right charity. Search 1.5M+ US nonprofits by name or cause, or look one up by its Employer Identification Number (EIN), and get the charity's mission, location, website, and Daffy profile.

Everything runs through your existing Daffy account with your normal login. Read-only questions never change anything in your account.

You'll need a Daffy account (daffy.org). Available to Daffy members in the US.

Tools

  • cancel_donation
  • get_charity
  • get_fund_balance
  • get_portfolio
  • get_statement_csv
  • list_contributions
  • list_donations
  • search_charities
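
To show how an MCP client might invoke one of these tools, here is a minimal sketch that builds a standard MCP `tools/call` JSON-RPC request. The tool names come from the list above. The helper `build_tool_call` and the `confirmed` flag are the sketch's own.

```python
import json

# Tool names as listed for the Daffy MCP server.
DAFFY_TOOLS = {
    "cancel_donation", "get_charity", "get_fund_balance", "get_portfolio",
    "get_statement_csv", "list_contributions", "list_donations",
    "search_charities",
}

# Tools that this sketch only calls after the user confirms.
CONFIRM_FIRST = {"cancel_donation"}


def build_tool_call(request_id, name, arguments, confirmed=False):
    """Hypothetical helper: serialize an MCP tools/call request as JSON."""
    if name not in DAFFY_TOOLS:
        raise ValueError(f"unknown tool: {name}")
    # Refuse these tools unless the user has explicitly confirmed.
    if name in CONFIRM_FIRST and not confirmed:
        raise PermissionError(f"{name} needs user confirmation")
    return json.dumps({
        "jsonrpc": "2.0",
        "id": request_id,
        "method": "tools/call",
        "params": {"name": name, "arguments": arguments},
    })


request = build_tool_call(1, "get_fund_balance", {})
print(request)
```

A real client would read each tool's actual argument names from the server's `tools/list` response rather than hard-coding them.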

Only use plugins from developers you trust. Anthropic does not control which tools developers make available and cannot verify that they will work as intended or that they won’t change.
