Dagster+ MCP

Investigate issues and take action in your Dagster+ deployment from Claude.

Dagster+ MCP gives Claude access to run logs and Insights, helping you trace failures and spot trends. Based on what you find, you can materialize assets, launch or rerun work, and create alert policies directly from the conversation.

Tools

  • add_link_to_issue
  • create_issue
  • create_or_update_alert_policy
  • delete_alert_policy
  • get_alert_policies_as_document
  • get_alert_policies_for_job
  • get_alert_policy
  • get_alert_policy_notifications
  • get_asset
  • get_asset_location
  • get_asset_metrics
  • get_asset_selection_metrics
  • get_assets
  • get_assets_locations
  • get_deployment_info
  • get_deployment_metrics
  • get_job_metrics
  • get_run
  • get_run_alert_notifications
  • get_run_logs
  • launch_asset_run
  • launch_job_run
  • list_alert_policies
  • list_asset_checks
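
Judging by their names, these tools split into lookups (get_, list_) and actions that change something (add_, create_, delete_, launch_). Below is a minimal sketch of a confirmation check built on that split. The needs_confirmation function is hypothetical and is not part of Dagster+ MCP or Claude.

```python
# Prefixes of the tool names that look like lookups.
LOOKUP_PREFIXES = ("get_", "list_")


def needs_confirmation(tool_name: str) -> bool:
    """Hypothetical check: True unless the name looks like a lookup."""
    return not tool_name.startswith(LOOKUP_PREFIXES)


# A sample of tool names from the list above.
sample_tools = [
    "get_run_logs",
    "list_alert_policies",
    "launch_asset_run",
    "delete_alert_policy",
]

# Keep only the tools that should pause for a human decision.
to_confirm = [name for name in sample_tools if needs_confirmation(name)]
print(to_confirm)  # ['launch_asset_run', 'delete_alert_policy']
```

The check lists the lookup prefixes rather than the action ones, so a tool added later with an unfamiliar prefix asks for confirmation by default. A name is only a hint about behavior, so treat this as a convenience rather than a security boundary.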

Only use plugins from developers you trust. Anthropic does not control which tools developers make available and cannot verify that they will work as intended or that they won’t change.
