Daloopa

Financial analysis skills powered by Daloopa's institutional-grade data

What’s included

  • build-model: Build a multi-tab Excel financial model
  • bull-bear: Bull/bear/base case scenario framework for a given company
  • capital-allocation: Deep dive into capital deployment, buybacks, dividends, and shareholder yield
  • comp-sheet: Build an industry comp sheet Excel model with deep operational KPIs
  • comps: Trading comparables analysis with peer multiples and implied valuation
  • dcf: Discounted cash flow valuation with sensitivity analysis

Small Business

Pre-built workflows to help you run and grow your small business. Supports most of the tools you already use. You approve every step that touches money or customers. Install it, then ask Claude to help you get onboarded.

Stripe

Payment processing and financial infrastructure tools

Google Drive

Search, read, and upload files instantly

Microsoft 365

Access SharePoint, OneDrive, Outlook, and Teams directly in Claude

Slack

Auto-connect

Send messages, create canvases, and fetch Slack data

Notion

Auto-connect

Connect your Notion workspace to search, update, and power workflows across tools
