Daloopa

Fundamental financial data and KPIs with hyperlinks to sources

Daloopa supplies high-quality fundamental data sourced from SEC filings, investor presentations and other public financial documents, with each data point hyperlinked to its source document. It provides a zero-hallucination foundation for any quantitative financial analysis in Claude.

Tools

  • discover_companies
  • discover_company_series
  • get_company_fundamentals

Only use plugins from developers you trust. Anthropic does not control which tools developers make available and cannot verify that they will work as intended or that they won’t change.

Small Business

Pre-built workflows to help you run and grow your small business. Supports most of the tools you already use. You approve every step that touches money or customers. Install it, then ask Claude to help you get onboarded.

Skills · anthropics/knowledge-work-plugins

Stripe

Payment processing and financial infrastructure tools

By Stripe

[Retiring] Intuit QuickBooks

Retiring January 2027. Send QuickBooks invoices, estimates and payment links; get reports, bills, customers, leads, payroll, benchmarks and loans. Move to Intuit QuickBooks to keep working in Claude.

By Intuit QuickBooks

Bigdata.com

Financial news, SEC filings, earnings call transcripts, fundamentals, sentiment, market data and stock research for AI, with every answer cited. The sources that move markets.

By RavenPack

Intuit QuickBooks

Do your QuickBooks Online bookkeeping in Claude. New to QuickBooks? Create your company right in Claude and connect your bank to get started. Categorize and match transactions, reconcile accounts, and run reports such as P&L, balance sheet, cash flow, and A/R and A/P aging. Create and send invoices, estimates and payment links, and record bills, expenses and payments, always with a preview and your confirmation first. Switch between companies in one conversation.

Skills · By Intuit

PitchBook Premium

PitchBook data, embedded in the way you work.

By PitchBook
