Dart and Flutter

Official Claude plugin for Dart and Flutter. It installs the Flutter/Dart Skills and the Dart MCP server for building natively compiled, visually stunning applications for mobile, web, desktop, and embedded devices from a single codebase.

What’s included

  • Dart MCP Server: Runs on your computer

  • dart-add-unit-test: Write and organize unit tests for functions, methods, and classes using `package:test`. Use when creating new logic or fixing bugs to ensure code remains correct and regression-free.
  • dart-build-cli-app: Architectural patterns, entrypoint structure, exit codes, stream routing, and subprocess spawning for Dart command-line interface (CLI) applications. Use when building CLI tools, console utilities, sc…
  • dart-collect-coverage: Collect coverage using the `coverage` package and create an LCOV report.
  • dart-fix-runtime-errors: Use `get_runtime_errors` and `lsp` to fetch an active stack trace, locate the failing line, apply a fix, and verify the resolution via `hot_reload`.
  • dart-generate-test-mocks: Define and generate mock objects for external dependencies using `package:mockito` and `build_runner`. Use when unit testing classes that depend on complex external services like APIs or databases.
  • dart-migrate-to-checks-package: Replace uses of `expect` and similar functions from `package:matcher` with their `package:checks` equivalents.
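
To give a feel for the kind of code that dart-add-unit-test and dart-migrate-to-checks-package work on, here is a minimal sketch of the same two assertions written first with `expect` and matchers, then with `package:checks`. The function `percentOf` and the test names are hypothetical, the sketch assumes `test` and `checks` are dev dependencies, and it is not meant to reproduce what either skill generates.

```dart
// Assumption: `test` and `checks` are listed under dev_dependencies.
import 'package:checks/checks.dart';
import 'package:test/test.dart';

/// Hypothetical function under test: `part` as a whole-number percentage
/// of `total`, using truncating integer division.
int percentOf(int part, int total) {
  if (total <= 0) {
    throw ArgumentError.value(total, 'total', 'must be positive');
  }
  return (part * 100) ~/ total;
}

void main() {
  // Before migration: `expect` takes the actual value and a matcher.
  group('percentOf with expect', () {
    test('computes a percentage', () {
      expect(percentOf(1, 4), equals(25));
    });

    test('rejects a non-positive total', () {
      // Pass a closure so the matcher can observe the throw.
      expect(() => percentOf(1, 0), throwsArgumentError);
    });
  });

  // After migration: `check` wraps the value in a typed subject, and each
  // expectation becomes a method call on that subject.
  group('percentOf with checks', () {
    test('computes a percentage', () {
      check(percentOf(1, 4)).equals(25);
    });

    test('rejects a non-positive total', () {
      check(() => percentOf(1, 0)).throws<ArgumentError>();
    });
  });
}
```

Saved under `test/` with a name ending in `_test.dart`, the file should run with `dart test`. Both styles can coexist in one file during a migration; once no `expect` calls remain, importing `package:test/scaffolding.dart` instead of `package:test/test.dart` keeps `test` and `group` while leaving the matcher API out of scope.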

Atlassian

Auto-connect

Search, read and update Jira, Confluence, Bitbucket, Loom and other Atlassian apps with your existing Atlassian permissions.

Superpowers

Core skills library for Claude Code: test-driven development (TDD), debugging, collaboration patterns, and proven techniques

Supabase

Auto-connect

Manage databases, authentication, and storage

Linear

Auto-connect

Manage issues, projects, and team workflows in Linear

Cloudflare

Build websites and applications, and manage your Cloudflare account

Playwright

Browser automation and end-to-end testing MCP server by Microsoft. Enables Claude to interact with web pages, take screenshots, fill forms, click elements, and perform automated browser testing workflows.
