Darwinbox

Apply for leave, track attendance, manage hiring and onboarding, file expenses and more in Darwinbox, using your existing Darwinbox permissions.

Darwinbox’s MCP (Model Context Protocol) server gives Claude secure, permission-aware access to the Darwinbox HR platform across Leave, Attendance, Recruitment, Onboarding, Expenses, Helpdesk, Performance, Talent and Payroll self-service. Employees can check balances, apply for leave or work from home (WFH), regularize attendance, raise helpdesk tickets and pull payslips.

Managers can review team attendance, goals and reportees. Recruiters and HR teams can search candidates, move them through the pipeline, schedule interviews, submit feedback, trigger offers and run onboarding end to end.

Every action runs as the signed-in user with their existing Darwinbox role permissions, so people see and change only what they already can in Darwinbox. Write actions use a review-then-submit flow: Claude shows the details and asks for confirmation before anything is filed. The tools available to you depend on which modules your organization has enabled and how it has configured tool visibility for you.

Tools

  • darwinbox_activate_employee
  • darwinbox_active_employee_search
  • darwinbox_add_candidate_form
  • darwinbox_add_candidate_tags
  • darwinbox_add_edit_goals
  • darwinbox_add_expense_report_comment
  • darwinbox_add_unlinked_expenses_to_report
  • darwinbox_apply_assign_shift_weeklyoff
  • darwinbox_apply_leave_encashment
  • darwinbox_apply_optional_holiday
  • darwinbox_apply_outduty
  • darwinbox_apply_shift_change
  • darwinbox_apply_shift_change_regularize
  • darwinbox_apply_shift_swap
  • darwinbox_apply_short_leave
  • darwinbox_apply_weeklyoff_change
  • darwinbox_apply_work_from_home
  • darwinbox_are_shortlist_screen_enabled
  • darwinbox_assign_buddy
  • darwinbox_assign_manager
  • darwinbox_assign_onboarding_spoc
  • darwinbox_assign_recruiter
  • darwinbox_assign_verification
  • darwinbox_blacklist_candidates

Only use plugins from developers you trust. Anthropic does not control which tools developers make available and cannot verify that they will work as intended or that they won’t change.

Other plugins

ClickUp

Auto-connect

Project management & collaboration for teams & agents

By ClickUp

Wispr Flow

Auto-connect

Your meetings, notes, and tasks from Wispr Flow, now available as native context for Claude.

By Wispr Flow

Gmail

Draft replies, summarize threads, & search your inbox

By Google

Microsoft 365

Access SharePoint, OneDrive, Outlook, and Teams directly in Claude

By Anthropic

Slack

Auto-connect

Send messages, create canvases, and fetch Slack data

By Slack

Notion

Auto-connect

Connect your Notion workspace to search, update, and power workflows across tools

By Notion
