Dash

Search and browse documentation from Dash, the macOS API documentation browser.

Access your Dash documentation library directly from Claude. You can list installed docsets, search across documentation and code snippets, load full documentation pages, and enable full-text search for specific docsets. Dash supports more than 200 docsets, including Swift, Python, JavaScript, TypeScript, React, Node.js, Ruby, Go, Rust, Java, C++, Django, Ruby on Rails, PostgreSQL, and Docker.

Tools

  • list_installed_docsets
  • search_documentation
  • load_documentation_page
  • enable_docset_fts

Only use plugins from developers you trust. Anthropic does not control which tools developers make available and cannot verify that they will work as intended or that they won’t change.

Other plugins

Google Drive

Search, read, and upload files instantly

By Google

Gmail

Draft replies, summarize threads, and search your inbox

By Google

Google Calendar

Manage your schedule and coordinate meetings effortlessly

By Google

Microsoft 365

Access SharePoint, OneDrive, Outlook, and Teams directly in Claude

By Anthropic

Canva

Auto-connect

Search, create, autofill, and export Canva designs

By Canva

Slack

Auto-connect

Send messages, create canvases, and fetch Slack data

By Slack
