Dash0

  • Made by Dash0
  • Installs: 955

OpenTelemetry (OTel) observability for Claude Code sessions. Captures tool calls, LLM invocations, token usage, and errors as OTel traces, and sends them to Dash0 or any OpenTelemetry-compatible backend.
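
A minimal sketch of how such a session could map onto an OTel trace, assuming the OTLP/HTTP JSON encoding: one root span for the session, with child spans for an LLM invocation (carrying token usage) and a failed tool call (carrying an error status). This is not the plugin's code. The span names, attribute keys, service name, token counts, helper functions, and local endpoint are all illustrative assumptions.

```python
import json
import secrets
import time
import urllib.request


def attr(key, value):
    # Hypothetical helper. OTLP/JSON encodes 64-bit integers as decimal strings.
    if isinstance(value, int):
        return {"key": key, "value": {"intValue": str(value)}}
    return {"key": key, "value": {"stringValue": str(value)}}


def make_span(trace_id, name, parent=None, attrs=None, error=None):
    # Hypothetical helper. Start and end are equal to keep the sketch short.
    now = str(time.time_ns())
    span = {
        "traceId": trace_id,
        "spanId": secrets.token_hex(8),  # 8 bytes, hex-encoded
        "name": name,
        "kind": 1,  # SPAN_KIND_INTERNAL
        "startTimeUnixNano": now,
        "endTimeUnixNano": now,
        "attributes": [attr(k, v) for k, v in (attrs or {}).items()],
    }
    if parent is not None:
        span["parentSpanId"] = parent["spanId"]  # links the child to its parent
    if error is not None:
        span["status"] = {"code": 2, "message": error}  # STATUS_CODE_ERROR
    return span


def export(payload, url="http://localhost:4318/v1/traces"):
    # Assumed endpoint: a local collector on the default OTLP/HTTP port.
    # A hosted backend would typically also need an authentication header.
    request = urllib.request.Request(
        url,
        data=json.dumps(payload).encode("utf-8"),
        headers={"Content-Type": "application/json"},
        method="POST",
    )
    with urllib.request.urlopen(request) as response:
        return response.status


# Assumed span names, attribute keys, and made-up values follow.
trace_id = secrets.token_hex(16)  # 16 bytes, shared by every span in the trace
session = make_span(trace_id, "session")
llm_call = make_span(trace_id, "llm_invocation", parent=session, attrs={
    "gen_ai.usage.input_tokens": 1200,
    "gen_ai.usage.output_tokens": 300,
})
tool_call = make_span(trace_id, "tool_call", parent=session,
                      attrs={"gen_ai.tool.name": "example_tool"},
                      error="example failure")

payload = {"resourceSpans": [{
    "resource": {"attributes": [attr("service.name", "example-session")]},
    "scopeSpans": [{
        "scope": {"name": "example-scope"},
        "spans": [session, llm_call, tool_call],
    }],
}]}

# Print the payload; call export(payload) once a collector is listening.
print(json.dumps(payload, indent=2))
```

Because the payload follows the vendor-neutral OTLP format, switching backends should mostly come down to changing the URL and credentials.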

Other plugins

Frontend Design

Frontend design skill for UI/UX implementation.

Superpowers

Core skills library for Claude Code: test-driven development (TDD), debugging, collaboration patterns, and proven techniques.

Code Review

Automated code review for pull requests, using multiple specialized agents with confidence-based scoring.

Context7

Upstash Context7 MCP server for up-to-date documentation lookup. Connects to Context7's hosted remote MCP server (https://mcp.context7.com/mcp) to pull version-specific documentation and code examples directly from source repositories into your LLM context. No local Node.js or npx is required. Authenticate with Context7 when prompted.
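
A rough sketch of why no local runtime is needed: a remote MCP entry names a URL to connect to rather than a command to launch. Only the URL comes from the listing; the "mcpServers" layout, the "http" transport type, and the "context7" entry name are assumptions, not the plugin's actual configuration.

```python
import json

# Assumed MCP client config layout; only the URL is taken from the listing.
config = {
    "mcpServers": {
        "context7": {  # hypothetical entry name
            "type": "http",  # assumed transport for a hosted remote server
            "url": "https://mcp.context7.com/mcp",
            # No "command" key: nothing (such as npx) is launched locally.
        }
    }
}

# Serialize to the JSON text a client config file would hold.
config_json = json.dumps(config, indent=2)
print(config_json)
```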

Code Simplifier

Agent that simplifies and refines code for clarity, consistency, and maintainability while preserving its functionality.

Playwright

Browser automation and end-to-end testing MCP server by Microsoft. Lets Claude interact with web pages, take screenshots, fill forms, click elements, and run automated browser testing workflows.