Data

Write SQL, explore datasets, and generate insights faster. Build visualizations and dashboards, and turn raw data into clear stories for stakeholders.

Data turns Claude into a collaborative data analyst. Explore datasets, write optimized SQL for any dialect, build publication-quality visualizations, and create interactive dashboards, all in one plugin.

Connect your data warehouse (Snowflake, Databricks, BigQuery, or any SQL-compatible database) and Claude will query it directly, explore its schemas, and iterate on analyses end to end. Without a connection, paste SQL results or upload CSV or Excel files for analysis.
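To make the "inspect the schema, then query" loop concrete, here is a minimal sketch, assuming a small CSV file and an in-memory SQLite database in place of a warehouse. The sales table, its columns, and its values are hypothetical, and this is not the plugin's own implementation.

```python
import csv
import io
import sqlite3

# Hypothetical CSV contents standing in for an uploaded file.
CSV_TEXT = """region,amount
east,100
west,250
east,50
"""

# Assumption: in-memory SQLite stands in for a data warehouse.
conn = sqlite3.connect(":memory:")
conn.execute("CREATE TABLE sales (region TEXT, amount REAL)")

# Each CSV row is a dict, bound to the named placeholders by column name.
# The REAL column affinity converts numeric strings such as "100" to 100.0.
reader = csv.DictReader(io.StringIO(CSV_TEXT))
conn.executemany("INSERT INTO sales VALUES (:region, :amount)", reader)

# Step 1: explore the schema (fields 1 and 2 are column name and declared type).
schema = [(col[1], col[2]) for col in conn.execute("PRAGMA table_info(sales)")]

# Step 2: query the data using the columns found above.
totals = conn.execute(
    "SELECT region, SUM(amount) FROM sales GROUP BY region ORDER BY region"
).fetchall()

print(schema)  # [('region', 'TEXT'), ('amount', 'REAL')]
print(totals)  # [('east', 150.0), ('west', 250.0)]
```

The schema step is dialect-specific: PRAGMA table_info is SQLite syntax, while many other databases expose the same information through INFORMATION_SCHEMA views.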

Use /analyze for ad-hoc data questions, /explore-data to profile a dataset's shape and quality, /write-query for optimized SQL with best practices, /create-viz for Python visualizations, /build-dashboard for interactive HTML dashboards with filters and charts, and /validate to QA an analysis before sharing.
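As a rough illustration of what profiling a dataset's shape and quality can involve, the sketch below counts rows, exact duplicate rows, and missing and distinct values per column. The profile function, the choice of metrics, and the sample data are hypothetical; the report /explore-data produces may differ.

```python
import csv
import io

# Hypothetical sample data: one missing age and one duplicated row.
SAMPLE = """id,country,age
1,US,34
2,DE,
3,US,29
3,US,29
"""


def profile(rows):
    """Hypothetical helper: summarize shape and quality for a list of dict rows."""
    columns = list(rows[0]) if rows else []
    # Identical rows collapse in a set, so the difference counts the extra copies.
    unique_rows = {tuple(row.items()) for row in rows}
    report = {
        "rows": len(rows),
        "duplicate_rows": len(rows) - len(unique_rows),
        "columns": {},
    }
    for name in columns:
        # Assumption: an empty string (or None) means the value is missing.
        present = [row[name] for row in rows if row[name] not in ("", None)]
        report["columns"][name] = {
            "missing": len(rows) - len(present),
            "distinct": len(set(present)),
        }
    return report


report = profile(list(csv.DictReader(io.StringIO(SAMPLE))))
print(report["rows"], report["duplicate_rows"])  # 4 1
print(report["columns"]["age"])  # {'missing': 1, 'distinct': 2}
```

A column meant to be a key should have as many distinct values as there are rows; here id has 3 distinct values across 4 rows, which points to the duplicate.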

The plugin covers SQL best practices across dialects, statistical analysis, and data profiling. Its pre-delivery validation is designed to catch issues such as survivorship bias or incorrect aggregation before results reach stakeholders.
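Both issues are easy to reproduce on toy data. The following is a minimal sketch, assuming hypothetical orders, items, and customers tables in SQLite. It shows one common form of incorrect aggregation (a one-to-many join that double-counts) and one form of survivorship bias (averaging only customers who stayed). It illustrates the problems, not the plugin's actual checks.

```python
import sqlite3

# Hypothetical tables and values, chosen only to expose the two issues.
conn = sqlite3.connect(":memory:")
conn.executescript("""
CREATE TABLE orders (id INTEGER, amount INTEGER);
CREATE TABLE items (order_id INTEGER, sku TEXT);
CREATE TABLE customers (id INTEGER, spend INTEGER, churned INTEGER);
INSERT INTO orders VALUES (1, 100), (2, 50);
INSERT INTO items VALUES (1, 'a'), (1, 'b'), (2, 'c');
INSERT INTO customers VALUES (1, 100, 0), (2, 120, 0), (3, 20, 1), (4, 40, 1);
""")


def scalar(sql):
    """Hypothetical helper: run a query and return its single value."""
    return conn.execute(sql).fetchone()[0]


# Incorrect aggregation: order 1 has two items, so the join repeats its amount.
base_total = scalar("SELECT SUM(amount) FROM orders")
joined_total = scalar(
    "SELECT SUM(o.amount) FROM orders o JOIN items i ON i.order_id = o.id"
)

# One fix: collapse items to one row per order before joining.
fixed_total = scalar("""
SELECT SUM(o.amount)
FROM orders o
JOIN (SELECT order_id, COUNT(*) AS n_items FROM items GROUP BY order_id) i
  ON i.order_id = o.id
""")

# Survivorship bias: filtering out churned customers inflates average spend.
survivor_avg = scalar("SELECT AVG(spend) FROM customers WHERE churned = 0")
overall_avg = scalar("SELECT AVG(spend) FROM customers")

print(base_total, joined_total, fixed_total)  # 150 250 150
print(survivor_avg, overall_avg)  # 110.0 70.0
```

Reconciling a joined total against the base table's total, and a filtered metric against the full population, is a cheap way to spot both problems before sharing.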

Other plugins

Slack

Slack AI tools for users and developers: interact with your workspace via the Slack MCP server and use skills to develop Slack apps.

Adobe

Brings together Adobe Creative Cloud tools for images, vectors, design, and video. Edit multiple assets at once, adapt for different platforms, and complete multi-step creative workflows for polished results.

ZoomInfo

Search companies and contacts, enrich leads, find lookalikes, and get AI-ranked contact recommendations. Pre-built skills chain multiple ZoomInfo tools into complete B2B sales workflows.

Apollo

Prospect, enrich leads, load outreach sequences, and query sales analytics with Apollo.io, through a one-click MCP server integration for Claude Code and Cowork.

BigQuery

Connect to BigQuery, query your datasets, and generate insights from your data.

Dropbox

The Dropbox plugin connects your Dropbox files directly to Claude, so you can search and organize files, save generated content, and create sharing links without switching tools. It respects your existing Dropbox permissions, and Claude works only with files you already have access to.