Data Agent Kit Starter Pack

This plugin provides a specialized suite of skills for data engineers and database practitioners working on Google Cloud. It acts as an expert assistant: from your preferred coding agent, you can use natural language prompts to architect complex data pipelines, transform data with dbt, write Spark and BigQuery SQL notebooks, and orchestrate end-to-end workflows across the Google Cloud data ecosystem.

  • Installs: 2,308

Specialized suite of skills for data engineers on Google Cloud. Use it to architect data pipelines, transform data with dbt, write Spark and BigQuery SQL notebooks, and orchestrate end-to-end workflows across BigQuery, Spanner, BigLake, and Dataproc.

Other plugins

Frontend Design

Frontend design skill for UI/UX implementation

Superpowers

Core skills library for Claude Code: TDD, debugging, collaboration patterns, and proven techniques

Code Review

Automated code review for pull requests using multiple specialized agents with confidence-based scoring
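
With confidence-based scoring, each finding is scored on a 0 to 100 confidence scale and only high-confidence findings (default threshold: 80) are reported. The following is a minimal sketch of that idea, not the plugin's actual logic: the Finding type, the filter_findings helper, and the sample findings are all hypothetical.

```python
from dataclasses import dataclass


# Hypothetical record for one issue reported by a review agent.
@dataclass(frozen=True)
class Finding:
    agent: str
    message: str
    confidence: int  # scale: 0 (not confident) to 100 (absolutely certain)


def filter_findings(findings, threshold=80):
    """Keep findings at or above the threshold, most confident first."""
    kept = [f for f in findings if f.confidence >= threshold]
    return sorted(kept, key=lambda f: f.confidence, reverse=True)


# Illustrative input only; agent names and scores are made up.
sample = [
    Finding("style", "Variable name could be clearer", 40),
    Finding("bugs", "Possible off-by-one in loop bound", 85),
    Finding("security", "Unescaped input in SQL string", 92),
]

reported = filter_findings(sample)
for finding in reported:
    print(f"[{finding.confidence}] {finding.agent}: {finding.message}")
```

A higher cutoff produces fewer, more reliable comments at the cost of dropping some real issues.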

Context7

Upstash Context7 MCP server for up-to-date documentation lookup. Connects to Context7's hosted remote MCP server (https://mcp.context7.com/mcp) to pull version-specific documentation and code examples directly from source repositories into your LLM context. No local Node.js or npx is required. Authenticate with Context7 when prompted.
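
Because the server is hosted, a client only needs its URL rather than a local command to launch. As a rough sketch, the snippet here builds what such a client entry might look like. Only the URL comes from the description; the mcpServers, type, and url keys, the "http" value, and the entry name context7 are assumptions, so check your client's documentation for the exact schema.

```python
import json

# Endpoint taken from the plugin description.
CONTEXT7_URL = "https://mcp.context7.com/mcp"

# Assumed schema: key names, the "http" value, and the entry name
# "context7" may differ between MCP clients.
config = {
    "mcpServers": {
        "context7": {
            "type": "http",       # remote transport, so no local process is started
            "url": CONTEXT7_URL,
        }
    }
}

# Serialize the entry as indented JSON for a client config file.
config_json = json.dumps(config, indent=2)
print(config_json)
```

The sketch stores no credentials, since authentication happens when Context7 prompts for it.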

Code Simplifier

Agent that simplifies and refines code for clarity, consistency, and maintainability while preserving functionality

Playwright

Browser automation and end-to-end testing MCP server by Microsoft. Enables Claude to interact with web pages, take screenshots, fill forms, click elements, and perform automated browser testing workflows.