Data Engineering

Data engineering plugin: warehouse exploration, pipeline authoring, Airflow integration

This plugin brings warehouse exploration, pipeline authoring, and Apache Airflow management directly into your coding workflow. It provides over 30 specialized skills spanning DAG development, data analysis, dbt integration, data lineage tracing, and Airflow deployment, plus an MCP server with full access to the Airflow REST API. The integrated af CLI lets you list DAGs, trigger runs, diagnose failures, and manage connections on your Airflow instances from the terminal.
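
For a sense of what listing DAGs and triggering runs look like at the REST level, here is a minimal sketch that builds the two requests without sending them. It is not the plugin's MCP server or the af CLI. The /api/v2 paths, bearer-token auth, and request body are assumptions based on an Airflow 3 style API, and the base URL, token, DAG id, and helper names are hypothetical.

```python
import json
from urllib.parse import quote
from urllib.request import Request

# Assumption: Airflow 3 style /api/v2 paths on a hypothetical local instance.
BASE_URL = "http://localhost:8080/api/v2"


def list_dags_request(token: str) -> Request:
    """Hypothetical helper: build a GET request that lists DAGs."""
    return Request(
        f"{BASE_URL}/dags",
        headers={"Authorization": f"Bearer {token}"},  # assumed auth scheme
        method="GET",
    )


def trigger_run_request(token: str, dag_id: str, conf: dict) -> Request:
    """Hypothetical helper: build a POST request that triggers a DAG run."""
    # Assumed body shape: no explicit logical date, plus a run-level conf dict.
    body = json.dumps({"logical_date": None, "conf": conf}).encode("utf-8")
    safe_id = quote(dag_id, safe="")  # escape the id so it stays one path segment
    return Request(
        f"{BASE_URL}/dags/{safe_id}/dagRuns",
        data=body,
        headers={
            "Authorization": f"Bearer {token}",
            "Content-Type": "application/json",
        },
        method="POST",
    )


# Hypothetical token and DAG id; nothing is sent over the network here.
trigger = trigger_run_request("example-token", "etl_daily", {"full_refresh": True})
print(trigger.get_method(), trigger.full_url)
```

Passing either object to urllib.request.urlopen would send it. Check the path prefix and auth method against your Airflow version first, since they differ between 2.x and 3.x.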

Ask business questions in natural language and get answers from your data warehouse. You can also profile tables, check data freshness, and trace upstream or downstream lineage across your pipelines. The plugin caches the patterns and table-to-concept mappings it discovers, so repeated analysis gets faster over time.
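
Lineage tracing and freshness checks fit together naturally: walk the dependency graph, then look at when each table last loaded. The sketch below shows one way to do that with a breadth-first search over an in-memory graph. The search strategy is an assumption rather than the plugin's method, and the graph, timestamps, 24-hour threshold, function names, and every table name other than orders are hypothetical.

```python
from collections import deque
from datetime import datetime, timedelta, timezone

# Hypothetical lineage: each table maps to the tables it reads from.
LINEAGE = {
    "orders": ["stg_orders", "stg_customers"],
    "stg_orders": ["raw_orders"],
    "stg_customers": ["raw_customers"],
}


def upstream(table: str, graph: dict) -> list:
    """Return every table reachable from `table`, nearest first (breadth-first)."""
    seen, found, queue = {table}, [], deque([table])
    while queue:
        for neighbor in graph.get(queue.popleft(), []):
            if neighbor not in seen:  # skips shared parents and cycles
                seen.add(neighbor)
                found.append(neighbor)
                queue.append(neighbor)
    return found


def downstream(table: str, graph: dict) -> list:
    """Reverse every edge, then reuse the same traversal."""
    reversed_graph = {}
    for child, parents in graph.items():
        for parent in parents:
            reversed_graph.setdefault(parent, []).append(child)
    return upstream(table, reversed_graph)


def stale_upstream(table, graph, last_loaded, now, max_age):
    """List upstream tables older than max_age or with no recorded load time."""
    return [
        name
        for name in upstream(table, graph)
        if name not in last_loaded or now - last_loaded[name] > max_age
    ]


# Hypothetical load times and an assumed 24-hour freshness threshold.
now = datetime(2025, 1, 2, 12, tzinfo=timezone.utc)
last_loaded = {
    "stg_orders": now - timedelta(hours=2),
    "stg_customers": now - timedelta(hours=2),
    "raw_orders": now - timedelta(hours=3),
    "raw_customers": now - timedelta(hours=40),
}
stale = stale_upstream("orders", LINEAGE, last_loaded, now, timedelta(hours=24))
print(stale)  # ['raw_customers']
```

In this example orders is built from recently refreshed staging tables, yet one raw source is 40 hours old, which a check limited to its direct parents would miss.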

Author new Airflow DAGs through a guided Discover → Plan → Implement → Validate → Test → Iterate workflow, with built-in validation commands that catch errors before you deploy. Integrate dbt projects into Airflow using Astronomer Cosmos, with support for multiple execution modes and parsing strategies. Migrate pipelines from Airflow 2.x to 3.x with dedicated upgrade assistance.
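
As a rough picture of what a pre-deploy check for a 2.x to 3.x migration can look like, this sketch parses a DAG file without importing Airflow and flags a few older patterns. It is not the plugin's validation command. The replacement tables are a small, assumed subset to confirm against the Airflow upgrade guide, and the function name and sample DAG are hypothetical.

```python
import ast

# Assumed, incomplete mappings from Airflow 2 usage to Airflow 3 equivalents.
MOVED_MODULES = {
    "airflow.decorators": "airflow.sdk",
    "airflow.operators.bash": "airflow.providers.standard.operators.bash",
    "airflow.operators.python": "airflow.providers.standard.operators.python",
}
RENAMED_KWARGS = {"schedule_interval": "schedule"}


def find_airflow2_patterns(source: str) -> list:
    """Hypothetical check: return sorted (line, old, new) tuples for review."""
    findings = []
    for node in ast.walk(ast.parse(source)):  # ast.parse raises on bad syntax
        if isinstance(node, ast.ImportFrom) and node.module in MOVED_MODULES:
            findings.append((node.lineno, node.module, MOVED_MODULES[node.module]))
        elif isinstance(node, ast.keyword) and node.arg in RENAMED_KWARGS:
            # Matches the keyword in any call, not only in DAG constructors.
            findings.append((node.value.lineno, node.arg, RENAMED_KWARGS[node.arg]))
    return sorted(findings)


# Hypothetical Airflow 2 style DAG, held as text so it is parsed but never run.
SAMPLE_DAG = '''from airflow.decorators import dag
from airflow.operators.bash import BashOperator

@dag(schedule_interval="@hourly")
def hourly_ingest():
    BashOperator(task_id="extract", bash_command="echo extract")
'''

findings = find_airflow2_patterns(SAMPLE_DAG)
for line, old, new in findings:
    print(f"line {line}: replace {old} with {new}")
```

Static parsing is fast and needs no Airflow install, but it cannot catch runtime problems such as missing connections, so it complements the Test step rather than replacing it.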

How to use: Ask a question or give a command in plain language, for example:

"Create a new DAG that ingests data from S3 into Snowflake every hour"
"Why did my ETL pipeline fail last night?"
"Trace the upstream lineage of the orders table"
"How many active users signed up last month?"
"Profile the customers table and check freshness"
"Help me migrate this DAG from Airflow 2 to 3"
"Set up a dbt project with Cosmos in my Airflow environment"

Other plugins

Frontend Design

Frontend design skill for UI/UX implementation

Superpowers

Core skills library for Claude Code: TDD, debugging, collaboration patterns, and proven techniques

Code Review

Automated code review for pull requests using multiple specialized agents with confidence-based scoring

Context7

Upstash Context7 MCP server for up-to-date documentation lookup. Connects to Context7's hosted MCP server (https://mcp.context7.com/mcp) to pull version-specific documentation and code examples directly from source repositories into your LLM context. No local Node.js or npx is required. Authenticate with Context7 when prompted.

Code Simplifier

Agent that simplifies and refines code for clarity, consistency, and maintainability while preserving functionality

Playwright

Microsoft's MCP server for browser automation and end-to-end testing. Enables Claude to interact with web pages, take screenshots, fill forms, click elements, and run automated browser tests.