Data Studio Skills - Automations.app

Build and audit Google Data Studio (formerly Looker Studio) dashboards with skills for GA4, Search Console, Google Sheets, BigQuery, calculated fields, blends, filters, and secure report sharing.

What’s included

  • data-studio-bigquery-source: Plan a scoped BigQuery table, view, or custom query for Data Studio, then audit IAM and estimate query cost before using it.
  • data-studio-blend-and-join: Diagnose duplicated totals and missing rows in Data Studio blends by matching grain, keys, join type, and filters across sources.
  • data-studio-calculated-fields: Write and validate Data Studio calculated fields for KPIs, weighted ratios, CASE groups, and null-aware comparisons.
  • data-studio-controls-date-filters: Design Data Studio date ranges, dropdown filters, and viewer controls that affect the intended charts and sources.
  • data-studio-dashboard-brief: Plan a Data Studio or Looker Studio dashboard, choose KPIs, and specify a report layout for a real business decision.
  • data-studio-freshness-and-performance: Diagnose stale, slow, or quota-limited Data Studio reports by isolating source lag, caching, query cost, and chart load.
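
Two of the problems named in the list, duplicated totals in blends and weighted ratios, can be reproduced outside Data Studio. This is a minimal sketch in plain Python, not the plugin's method or Data Studio's blend engine. The sample rows, field names, and the helpers left_join, roll_up, and weighted_ratio are all hypothetical.

```python
from collections import defaultdict

KEYS = ("date", "campaign")  # hypothetical join keys

# Hypothetical data. Grain: one row per (date, campaign).
spend = [
    {"date": "d1", "campaign": "A", "cost": 100},
    {"date": "d1", "campaign": "B", "cost": 50},
]
# Hypothetical data. Finer grain: one row per (date, campaign, page).
traffic = [
    {"date": "d1", "campaign": "A", "page": "/x", "clicks": 10, "impressions": 100},
    {"date": "d1", "campaign": "A", "page": "/y", "clicks": 18, "impressions": 900},
]


def left_join(left, right, keys):
    """Hypothetical helper: keep every left row, repeated once per match."""
    index = defaultdict(list)
    for row in right:
        index[tuple(row[k] for k in keys)].append(row)
    joined = []
    for row in left:
        # An unmatched left row survives, without any right-hand fields.
        matches = index.get(tuple(row[k] for k in keys)) or [{}]
        joined.extend({**row, **match} for match in matches)
    return joined


def roll_up(rows, keys, metrics):
    """Hypothetical helper: sum metrics so there is one row per key."""
    totals = defaultdict(lambda: dict.fromkeys(metrics, 0))
    for row in rows:
        bucket = totals[tuple(row[k] for k in keys)]
        for metric in metrics:
            bucket[metric] += row[metric]
    return [{**dict(zip(keys, key)), **sums} for key, sums in totals.items()]


def weighted_ratio(rows, numerator, denominator):
    """Hypothetical helper: ratio of sums; None if the denominator is zero."""
    top = sum(row.get(numerator) or 0 for row in rows)  # missing counts as 0
    bottom = sum(row.get(denominator) or 0 for row in rows)
    return top / bottom if bottom else None


# Mismatched grain: campaign A matches two pages, so its cost counts twice.
naive = left_join(spend, traffic, KEYS)
naive_cost = sum(row["cost"] for row in naive)

# Matched grain: aggregate traffic to the join keys before joining.
matched = left_join(spend, roll_up(traffic, KEYS, ("clicks", "impressions")), KEYS)
matched_cost = sum(row["cost"] for row in matched)

# Averaging per-row ratios ignores how many impressions each row carries.
mean_ctr = sum(r["clicks"] / r["impressions"] for r in traffic) / len(traffic)
weighted_ctr = weighted_ratio(matched, "clicks", "impressions")

print(naive_cost, matched_cost)          # 250 150
print(round(mean_ctr, 3), weighted_ctr)  # 0.06 0.028
```

Join type accounts for the missing-row case: campaign B has no traffic rows, so the left join keeps its cost while an inner join would drop it.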

Other plugins

Small Business

Pre-built workflows to help you run and grow your small business. Supports most of the tools you already use. You approve every step that touches money or customers. Install it, then ask Claude to help you get onboarded.

Notion

Connect your Notion workspace to search it, update it, and power workflows across tools

Supabase

Manage databases, authentication, and storage

Cloudflare

Build websites and applications, and manage your Cloudflare account

Google Drive

Search, read, and upload files instantly

Microsoft 365

Access SharePoint, OneDrive, Outlook, and Teams directly in Claude
