Databases on AWS

Expert database guidance for the AWS database portfolio. Design schemas, execute queries, handle migrations, and choose the right database for your workload.

  • Developer tier: Verified (verified plugins come from developers whose identity Anthropic has verified)
  • Installs: 2,495

What’s included

  • Aurora DSQL: Runs on your computer
  • Awsknowledge: Connects to knowledge-mcp.global.api.aws
  • CloudWatch: Runs on your computer

  • dsql: Build with Aurora DSQL. Manage schemas, execute queries, handle migrations, diagnose query plans, diagnose cluster performance, load data, and develop applications with a serverless, distributed SQL…

  • PostToolUse: Runs after a tool call

Other plugins

Supabase

Auto-connect

Manage databases, authentication, and storage

Cloudflare

Build websites and applications, and manage your Cloudflare account

Notion

Auto-connect

Connect your Notion workspace to search, update, and power workflows across tools

Atlassian

Auto-connect

Search, read, and update Jira, Confluence, Bitbucket, Loom, and other Atlassian apps with your existing Atlassian permissions

Superpowers

Core skills library for Claude Code: TDD, debugging, collaboration patterns, and proven techniques

Vercel

Auto-connect

Analyze, debug, and manage projects and deployments
