Databricks

Databricks skills for the CLI, Apps, Lakebase, Model Serving, Lakeflow Jobs, Spark Declarative Pipelines, Declarative Automation Bundles (DABs), and classic-to-serverless migration.

What’s included

  • databricks-agent-bricks: Create Agent Bricks: Knowledge Assistants (KA) for document Q&A and Supervisor Agents for multi-agent orchestration (MAS).
  • databricks-ai-functions: Use Databricks built-in AI Functions (ai_classify, ai_extract, ai_summarize, ai_mask, ai_translate, ai_fix_grammar, ai_gen, ai_analyze_sentiment, ai_similarity, ai_parse_document, ai_prep_search, ai_q…
  • databricks-ai-runtime: Databricks AI Runtime, the `databricks air` CLI commands for submitting and managing GPU training workloads on Databricks serverless compute. Use for: writing and submitting `databricks air` workload…
  • databricks-aibi-dashboards: Create Databricks AI/BI dashboards. Must be used when creating, updating, or deploying Lakeview dashboards, because Databricks dashboards have a unique JSON structure. CRITICAL: You MUST test ALL SQL queries via…
  • databricks-app-design: Design the UX of data screens in custom-code Databricks Apps (AppKit/React), including KPI/overview pages, reports, charts, tables, and Genie/chat data assistants, mapped to concrete AppKit components. Use when…
  • databricks-apps: Build apps on the Databricks Apps platform. Use when asked to create data apps, analytics tools, or custom interactive visualizations. A plain "create a dashboard" request means a managed AI/BI (Lakeview)…
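
To give a feel for the AI Functions named in the databricks-ai-functions entry, here is a minimal sketch that builds a SQL query calling two of them. It assumes ai_classify accepts a text column plus an array of labels and ai_analyze_sentiment accepts a text column; check the current Databricks docs for exact signatures. The table, column, labels, and helper names are hypothetical, and this is not the skill's own code.

```python
def sql_string(value: str) -> str:
    """Hypothetical helper: quote a SQL string literal with backslash escapes."""
    escaped = value.replace("\\", "\\\\").replace("'", "\\'")
    return f"'{escaped}'"


def build_query(table: str, column: str, labels: list[str]) -> str:
    """Hypothetical helper: build a query that labels and scores each row."""
    # Assumption: table and column are trusted identifiers, so they are not quoted.
    label_array = ", ".join(sql_string(label) for label in labels)
    # Assumption: ai_classify(text, ARRAY(...)) and ai_analyze_sentiment(text).
    return (
        f"SELECT {column},\n"
        f"  ai_classify({column}, ARRAY({label_array})) AS category,\n"
        f"  ai_analyze_sentiment({column}) AS sentiment\n"
        f"FROM {table}"
    )


# Hypothetical table, column, and labels.
query = build_query("main.support.tickets", "body", ["billing", "outage", "other"])
print(query)
```

The resulting string could be run in a workspace where AI Functions are available, for example by passing it to `spark.sql` in a notebook.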

  • /doctor: Read-only Databricks health check: CLI, profiles, auth validity via one API call. Pass `full` to also check compute and recent job failures.
  • /setup: Set up Databricks CLI auth: install check, then an OAuth / PAT / service-principal profile (workspace or account-level), then verify.
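
The checks these two commands describe (CLI present, profiles readable, auth valid via one call) can be sketched as follows. This is not the plugin's implementation. It assumes profiles use the INI layout of `~/.databrickscfg`, guesses the auth type from which keys are set, and uses `databricks current-user me` as the single read-only call. The function names, hosts, and credentials are hypothetical.

```python
import configparser
import shutil
import subprocess


def auth_kind(profile: configparser.SectionProxy) -> str:
    """Hypothetical heuristic: guess the auth type from the keys present."""
    if "client_id" in profile and "client_secret" in profile:
        return "service-principal"
    if "token" in profile:
        return "pat"
    if profile.get("auth_type") == "databricks-cli":
        return "oauth"
    return "unknown"


def read_profiles(text: str) -> dict[str, str]:
    """Hypothetical helper: map each profile name to its guessed auth type."""
    # Rename the default section so [DEFAULT] is treated as an ordinary profile
    # instead of having its keys inherited by every other section.
    parser = configparser.ConfigParser(default_section="__unused__", interpolation=None)
    parser.read_string(text)
    return {name: auth_kind(parser[name]) for name in parser.sections()}


def auth_is_valid(name: str) -> bool:
    """Hypothetical helper: True if the CLI exists and one read-only call succeeds."""
    if shutil.which("databricks") is None:
        return False
    # Assumption: this call stands in for whatever request /doctor actually makes.
    result = subprocess.run(
        ["databricks", "current-user", "me", "--profile", name],
        capture_output=True,
        text=True,
    )
    return result.returncode == 0


# Hypothetical config contents with placeholder values.
SAMPLE = """
[DEFAULT]
host = https://example.cloud.databricks.com
token = placeholder

[dev]
host = https://example.cloud.databricks.com
auth_type = databricks-cli

[ci]
host = https://example.cloud.databricks.com
client_id = placeholder
client_secret = placeholder
"""

profiles = read_profiles(SAMPLE)
print(profiles)  # {'DEFAULT': 'pat', 'dev': 'oauth', 'ci': 'service-principal'}
```

Calling `auth_is_valid("dev")` would then test a real profile of that name. The call targets a workspace, so an account-level profile would likely need a different check.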

  • PostToolUse: Runs after a tool call
  • SessionStart: Runs when a session starts
  • UserPromptSubmit: Runs when a prompt is submitted
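
The listing names these three events but not what the plugin does on each. As a rough sketch, one script could route all three, assuming each event arrives as a JSON payload with a `hook_event_name` field plus event-specific fields such as `tool_name` and `prompt`. The handler name and messages are hypothetical.

```python
import json


def handle_event(raw: str) -> str:
    """Hypothetical router: return a short message for each hook event."""
    payload = json.loads(raw)
    # Assumption: the event name is carried in "hook_event_name".
    event = payload.get("hook_event_name")
    if event == "SessionStart":
        return "session started"
    if event == "UserPromptSubmit":
        # Assumption: the submitted text is carried in "prompt".
        return f"prompt received ({len(payload.get('prompt', ''))} chars)"
    if event == "PostToolUse":
        # Assumption: the finished tool is named in "tool_name".
        return f"tool finished: {payload.get('tool_name', 'unknown')}"
    return "ignored"


message = handle_event('{"hook_event_name": "PostToolUse", "tool_name": "Bash"}')
print(message)  # tool finished: Bash
```

In a real hook script the payload would likely come from standard input, for example `handle_event(sys.stdin.read())` after importing `sys`.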

Supabase

Auto-connect

Manage databases, authentication, and storage

Small Business

Pre-built small business workflows to help you run and grow your business. Supports a majority of the tools you already use. You approve every step that touches money or customers. Install and then ask Claude to help you get onboarded.

Cloudflare

Build websites and applications, and manage your Cloudflare account

Lovable

Auto-connect

Build, iterate, inspect, and deploy Lovable apps

Notion

Auto-connect

Connect your Notion workspace to search, update, and power workflows across tools

Figma

Auto-connect

Generate diagrams and better code from Figma context
