Databricks Genie

Ground your agent in Genie's trusted data insights.

The Databricks Genie connector exposes Genie as an agentic analytics tool over MCP. Claude sends a natural-language question; Genie searches your structured and unstructured enterprise data, writes SQL, and returns an answer grounded in the Genie ontology, with deep links back to the Databricks sources it cites. Unity Catalog permissions are always enforced, so users and agents can query only the data they're allowed to access.

Ask a question with view_ask or genie_ask, retrieve the response with genie_poll_response, and, if needed, fetch the full query result set with genie_get_query_result. Pass a conversation ID to ask follow-ups in the same context. Clients that support MCP Apps render an interactive View showing Genie's progress, visualizations, and results inline.

Tools

  • genie_ask
  • genie_poll_response
  • genie_get_query_result
  • genie_cancel_response
  • view_ask
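
An MCP client invokes any of these tools with a JSON-RPC 2.0 tools/call request that carries the tool name and an arguments object. A minimal sketch of building that message follows; the tool_call helper is the example's own code, not part of the connector.

```python
import itertools
import json
from typing import Any

# Tool names as listed for the connector.
GENIE_TOOLS = frozenset({
    "genie_ask",
    "genie_poll_response",
    "genie_get_query_result",
    "genie_cancel_response",
    "view_ask",
})

# Each JSON-RPC request gets its own ID so responses can be matched to it.
_request_ids = itertools.count(1)


def tool_call(name: str, arguments: dict[str, Any]) -> str:
    """Hypothetical helper: serialize an MCP tools/call request for a Genie tool."""
    if name not in GENIE_TOOLS:
        raise ValueError(f"unknown Genie tool: {name}")
    return json.dumps({
        "jsonrpc": "2.0",
        "id": next(_request_ids),
        "method": "tools/call",
        "params": {"name": name, "arguments": arguments},
    })


# Fill in the arguments that the tool's inputSchema defines.
arguments: dict[str, Any] = {}
message = tool_call("genie_ask", arguments)
```

In practice, a client would read each tool's inputSchema from the server's tools/list response rather than hard-coding argument names.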

Only use plugins from developers you trust. Anthropic does not control which tools developers make available and cannot verify that they will work as intended or that they won’t change.

Other plugins

Notion

Auto-connect

Connect your Notion workspace to search, update, and power workflows across tools

By Notion

Supabase

Auto-connect

Manage databases, authentication, and storage

By Supabase

Small Business

Pre-built workflows to help you run and grow your small business. Supports most of the tools you already use. You approve every step that touches money or customers. Install it, then ask Claude to help you get onboarded.

Skills · anthropics/knowledge-work-plugins

Airtable

Bring your structured data to Claude

By Airtable

Cloudflare

Build websites and applications, and manage your Cloudflare account

By Cloudflare

Lovable

Auto-connect

Build, iterate, inspect, and deploy Lovable apps

By Lovable
