DataCamp

DataCamp catalog and team admin for your AI assistant

Give your AI assistant direct access to DataCamp's full catalog of courses, tutorials, projects, and exercises. Search by keyword, look up any course or exercise by ID, or retrieve summaries on demand. No sign-in is required.

Authenticate to unlock team admin: manage groups, members, and assignments. Run live reports on progress, engagement, and adoption to track learning uptake across your organization.

Tools

  • add_member_to_group_assignment
  • add_team_member
  • approve_waitlist_entry
  • archive_custom_track
  • archive_group_assignment
  • create_custom_track
  • create_custom_track_external_resource
  • create_group_assignment
  • create_invite_link
  • create_team
  • delete_group_assignment
  • delete_team
  • deny_waitlist_entry
  • edit_custom_track
  • get_blog
  • get_certification
  • get_cheat_sheet
  • get_code_along
  • get_competition
  • get_course
  • get_custom_track
  • get_custom_track_enrollees
  • get_exercise
  • get_group

Only use plugins from developers you trust. Anthropic does not control which tools developers make available and cannot verify that they will work as intended or that they won’t change.
