Datadog

Use Datadog directly in Claude Code through a preconfigured Datadog MCP server. Query logs, metrics, traces, dashboards, and more through natural conversation. This plugin is in preview.

  • Installs: 15,678

Other plugins

Frontend Design

Frontend design skill for UI/UX implementation

Superpowers

Core skills library for Claude Code: TDD, debugging, collaboration patterns, and proven techniques

Code Review

Automated code review for pull requests using multiple specialized agents with confidence-based scoring

Context7

Upstash Context7 MCP server for up-to-date documentation lookup. Connects to Context7's hosted remote MCP server (https://mcp.context7.com/mcp) to pull version-specific documentation and code examples directly from source repositories into your LLM context. No local Node.js or npx is required. Authenticate with Context7 when prompted.
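
To show why a hosted server needs no local runtime, here is a minimal sketch that builds a client config entry pointing at the Context7 URL. The mcpServers, type, and url keys, the "context7" entry name, and the helper remote_mcp_entry are assumptions for illustration and may differ from the configuration the plugin actually ships.

```python
import json

# Hosted endpoint given in the Context7 description.
CONTEXT7_URL = "https://mcp.context7.com/mcp"


def remote_mcp_entry(name: str, url: str) -> dict:
    """Hypothetical helper: describe a remote MCP server reached over HTTP."""
    # Assumed layout: a transport type and a URL, with no local command to launch.
    return {"mcpServers": {name: {"type": "http", "url": url}}}


# "context7" is an assumed entry name.
config = remote_mcp_entry("context7", CONTEXT7_URL)
print(json.dumps(config, indent=2))
```

The entry holds only a URL rather than a command to run, so nothing is started locally. Credentials are left out of the sketch because authentication happens when prompted.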

Code Simplifier

Agent that simplifies and refines code for clarity, consistency, and maintainability while preserving functionality

Playwright

Browser automation and end-to-end testing MCP server by Microsoft. Enables Claude to interact with web pages, take screenshots, fill forms, click elements, and perform automated browser testing workflows.