Datadog

Debug and resolve issues using Datadog telemetry

Analyze, investigate, and act on your Datadog telemetry directly from Claude using natural language. Ask questions about your production applications. Identify, visualize, and remediate issues in your critical services. Run agentic loops to maintain a good observability and service management posture over time.

Tools

  • search_datadog_logs
  • analyze_datadog_logs
  • search_datadog_events
  • aggregate_events
  • get_datadog_metric
  • search_datadog_metrics
  • get_datadog_metric_context
  • search_datadog_monitors
  • get_datadog_trace
  • search_datadog_spans
  • aggregate_spans
  • search_datadog_incidents
  • get_datadog_incident
  • search_datadog_hosts
  • search_datadog_services
  • search_datadog_service_dependencies
  • search_datadog_dashboards
  • get_datadog_notebook
  • search_datadog_notebooks
  • create_datadog_notebook
  • edit_datadog_notebook
  • search_datadog_rum_events
  • aggregate_rum_events
  • submit_mcp_feedback
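
Judging by their names, most of these tools read telemetry (search_, get_, analyze_, aggregate_) and a few write something (create_, edit_, submit_), a distinction that matters when an agent runs in a loop. Here is a minimal sketch, assuming the tools are exposed over the Model Context Protocol (MCP), where a call is a JSON-RPC 2.0 "tools/call" request. Inferring read-only behavior from the name prefix is an assumption. The helper names are hypothetical and the arguments are left empty, so check each tool's published input schema for the real parameters.

```python
import json

# Assumption: tools with these prefixes only read data. This is inferred from
# the tool names, not from documented behavior.
READ_PREFIXES = ("search_", "get_", "analyze_", "aggregate_")


def is_read_only(tool_name):
    """Hypothetical helper: guess from its name whether a tool only reads."""
    return tool_name.startswith(READ_PREFIXES)


def build_tool_call(request_id, tool_name, arguments, approved=False):
    """Hypothetical helper: build an MCP tools/call request as a dict.

    Raises PermissionError for a tool that may write, unless approved is True.
    """
    if not is_read_only(tool_name) and not approved:
        raise PermissionError(f"{tool_name} may write data; approval required")
    return {
        "jsonrpc": "2.0",
        "id": request_id,
        "method": "tools/call",
        "params": {"name": tool_name, "arguments": arguments},
    }


# Fill in the arguments from the tool's published input schema.
request = build_tool_call(1, "search_datadog_logs", {})
print(json.dumps(request, indent=2))
```

Listing the read prefixes rather than the write prefixes means any tool with an unfamiliar prefix needs approval by default, which is the safer failure mode if the tool set changes.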

Only use plugins from developers you trust. Anthropic does not control which tools developers make available and cannot verify that they will work as intended or that they won’t change.

Other plugins

Supabase

Auto-connect

Manage databases, authentication, and storage

By Supabase

Vercel

Auto-connect

Analyze, debug, and manage projects and deployments

By Vercel

Cloudflare

Build websites and applications, and manage your Cloudflare account

By Cloudflare

Netlify

Create, deploy, manage, and secure websites on Netlify

By Netlify

Sentry

Search, query, and debug errors intelligently

By Sentry.io

Atlassian

Auto-connect

Search, read, and update content in Jira, Confluence, Bitbucket, Loom, and other Atlassian apps with your existing Atlassian permissions

By Atlassian
