Prophecy DataGPT

Governed data work for business teams, right in Claude

Your business context. Prophecy's governed data work. Answers you can check and rerun, in Claude.

You know which accounts matter, what "on track" means and where the numbers break. What slows you down is the data work behind the answer: pulling, cleaning and joining messy data across systems. Prophecy DataGPT does that work end to end, from raw data to finished analysis and reports, so you never leave the conversation.

Ask "Which regions are behind on pipeline this quarter?" and DataGPT pulls CRM exports and warehouse tables, cleans and matches records, applies your rules, and returns the answer with the visual workflow behind it. Inspect any step, open the code, or say what to change in plain language.
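
To make those steps concrete, here is a minimal sketch of the clean, match and apply-rules logic such a question might involve. It is not code generated by DataGPT. The field names, sample values, function names and the "90% of target" definition of on track are all hypothetical.

```python
from collections import defaultdict

# Hypothetical CRM export: names are messy and one amount is missing.
crm_export = [
    {"account": " Acme  Corp ", "amount": "120000"},
    {"account": "acme corp", "amount": "30000"},
    {"account": "Globex", "amount": "40000"},
    {"account": "Initech", "amount": ""},
]
# Hypothetical warehouse tables: account -> region, region -> target.
account_region = {"acme corp": "West", "globex": "East", "initech": "East"}
targets = {"West": 160000, "East": 100000}

# Assumed team rule: "on track" means at least 90% of target.
ON_TRACK_RATIO = 0.9


def clean_name(name):
    """Collapse whitespace and lowercase so records can be matched."""
    return " ".join(name.split()).lower()


def regions_behind(deals, regions, region_targets, ratio=ON_TRACK_RATIO):
    """Return (regions below the threshold, deals that could not be counted)."""
    pipeline = defaultdict(float)
    skipped = []
    for deal in deals:
        region = regions.get(clean_name(deal["account"]))
        if region is None or not deal["amount"].strip():
            skipped.append(deal)  # keep it visible instead of dropping it
            continue
        pipeline[region] += float(deal["amount"])
    behind = sorted(
        region for region, target in region_targets.items()
        if pipeline[region] < ratio * target
    )
    return behind, skipped


behind, skipped = regions_behind(crm_export, account_region, targets)
print(behind)  # ['East']
```

Returning the skipped deals alongside the answer keeps the number checkable: you can see what was left out of the total.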

For business teams:

  • Go from raw data to a trusted report in plain language, using your team's definitions
  • Turn messy, multi-tab Excel workbooks into clean tables on your data platform
  • Check any number: every answer comes with the workflow and code behind it
  • Rerun approved workflows on new data the same way every time, or schedule them
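
As a rough illustration of turning a multi-tab workbook into one clean table, the sketch below assumes the tabs have already been read into lists of text cells. The tab contents, header aliases and `tabs_to_table` helper are hypothetical and do not represent Prophecy's own implementation.

```python
from decimal import Decimal

# Hypothetical workbook: tab name -> rows, with the header in the first row.
workbook = {
    "Jan": [["Invoice #", "Amt"], ["A-1", "100.00"], ["", ""], ["Total", "100.00"]],
    "Feb": [["Amount ", "invoice id"], ["250.50", "A-2"]],
}

# Assumed mapping from the headers people typed to one standard name.
HEADER_ALIASES = {
    "invoice #": "invoice_id",
    "invoice id": "invoice_id",
    "amt": "amount",
    "amount": "amount",
}


def tabs_to_table(tabs):
    """Stack all tabs into one list of records with standard column names."""
    table = []
    for tab, rows in tabs.items():
        # An unknown header raises KeyError rather than being guessed at.
        header = [HEADER_ALIASES[cell.strip().lower()] for cell in rows[0]]
        for cells in rows[1:]:
            record = dict(zip(header, (cell.strip() for cell in cells)))
            if record["invoice_id"].lower() in ("", "total"):
                continue  # skip blank spacer rows and subtotal rows
            record["amount"] = Decimal(record["amount"])
            record["source_tab"] = tab  # remember where each row came from
            table.append(record)
    return table


table = tabs_to_table(workbook)
print([row["invoice_id"] for row in table])  # ['A-1', 'A-2']
```

Because the rules live in code, running the same function on next month's workbook applies the same cleanup.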

For data teams and IT:

  • Review and approve AI-built workflows, backed by open code in Git, instead of rebuilding them
  • Run everything on the Snowflake, Databricks or BigQuery platform you already own, with no separate engine
  • Keep business-built work governed: traceable to source, separated by team, with access by invite or domain
  • Grow a knowledge graph from your catalogs that learns from every approved workflow
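
One way to picture "traceable to source" is a walk up a lineage graph from a report to its raw inputs. This is a generic sketch, assuming lineage is stored as a map from each dataset to its direct inputs; the dataset names and `trace_sources` helper are hypothetical and say nothing about how Prophecy stores lineage.

```python
# Hypothetical lineage: dataset -> the datasets it is built from.
lineage = {
    "pipeline_report": ["deals_by_region", "targets"],
    "deals_by_region": ["crm_export", "warehouse_accounts"],
}


def trace_sources(dataset, upstream):
    """Depth-first walk that collects datasets with no recorded inputs."""
    sources, seen, stack = set(), set(), [dataset]
    while stack:
        current = stack.pop()
        if current in seen:
            continue  # shared inputs are visited only once
        seen.add(current)
        inputs = upstream.get(current, [])
        if inputs:
            stack.extend(inputs)
        else:
            sources.add(current)  # nothing upstream, so treat it as a source
    return sorted(sources)


print(trace_sources("pipeline_report", lineage))
# ['crm_export', 'targets', 'warehouse_accounts']
```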

About Prophecy: since 2017, Prophecy has built governed, code-backed data workflows for the world's largest enterprises. DataGPT brings that engine into the AI tools your teams already use.

Try asking:

"Reconcile this month's invoice export against payments in Snowflake and flag mismatches."

"Count anything within $1 as a match, rerun, and share the unmatched list with my AP manager."
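
The two prompts above describe a reconciliation followed by a rerun with a looser rule. A minimal sketch of that logic, assuming invoices and payments share an invoice ID and that "within $1" includes a difference of exactly $1, might look like this. The sample data and `unmatched` helper are hypothetical, not DataGPT output.

```python
from collections import defaultdict
from decimal import Decimal

# Hypothetical invoice export: invoice ID -> amount billed.
invoices = {
    "INV-1": Decimal("100.00"),
    "INV-2": Decimal("250.00"),
    "INV-3": Decimal("80.00"),
}
# Hypothetical payment rows: (invoice ID, amount paid).
payments = [
    ("INV-1", Decimal("100.00")),
    ("INV-2", Decimal("249.40")),
    ("INV-9", Decimal("15.00")),
]


def unmatched(billed, paid_rows, tolerance=Decimal("0")):
    """Return sorted IDs that are one-sided or differ by more than tolerance."""
    paid = defaultdict(Decimal)
    for invoice_id, amount in paid_rows:
        paid[invoice_id] += amount  # several payments may cover one invoice
    flagged = []
    for invoice_id in sorted(billed.keys() | paid.keys()):
        if invoice_id not in billed or invoice_id not in paid:
            flagged.append(invoice_id)  # present on only one side
        elif abs(billed[invoice_id] - paid[invoice_id]) > tolerance:
            flagged.append(invoice_id)  # assumption: the limit is inclusive
    return flagged


print(unmatched(invoices, payments))                # ['INV-2', 'INV-3', 'INV-9']
print(unmatched(invoices, payments, Decimal("1")))  # ['INV-3', 'INV-9']
```

Only the tolerance changes between the two runs. `Decimal` keeps cent amounts exact, which matters when a difference lands right at the $1 limit.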

Get started free: sign up for a Prophecy account when you connect. If your company manages connectors, your admin can add it for everyone.

Tools

  • prophecy_add_connection
  • prophecy_ai
  • prophecy_ai_wait
  • prophecy_analysis
  • prophecy_analysis_sources
  • prophecy_analyze_excel
  • prophecy_attach_fabric
  • prophecy_audit_chart
  • prophecy_branches
  • prophecy_create_analysis
  • prophecy_create_pipeline
  • prophecy_create_project
  • prophecy_create_tables_from_gem
  • prophecy_databox
  • prophecy_databox_copy
  • prophecy_databox_create_folder
  • prophecy_databox_delete
  • prophecy_databox_download_file
  • prophecy_databox_list
  • prophecy_databox_move
  • prophecy_databox_preview_file
  • prophecy_databox_search
  • prophecy_databox_upload_file
  • prophecy_delete_analysis

Only use plugins from developers you trust. Anthropic does not control which tools developers make available and cannot verify that they will work as intended or that they won’t change.
