DataGrail

Secure, production-ready AI orchestration for privacy

Automate privacy operations tasks, such as data subject reporting and syncing ticket status into other project tools, with agentic workflows in Claude, turning privacy into a connected, high-impact operational system. Built on a "No-Compromise" architecture, DataGrail ensures single-tenant isolation, human-governed actions, and zero training on customer data.
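A minimal sketch of a human-governed status sync, assuming tickets expose an ID and a status. The `Ticket` shape, the `plan_sync` and `apply_sync` helpers, the in-memory tracker, and the sample IDs are all hypothetical and are not DataGrail's API.

```python
from dataclasses import dataclass
from typing import Callable, Dict, List


@dataclass(frozen=True)
class Ticket:
    # Hypothetical shape: the real ticket fields are an assumption.
    ticket_id: str
    status: str


def plan_sync(tickets: List[Ticket], tracker: Dict[str, str]) -> List[Ticket]:
    """Hypothetical helper: list tickets whose tracker status is missing or stale."""
    return [t for t in tickets if tracker.get(t.ticket_id) != t.status]


def apply_sync(
    changes: List[Ticket],
    tracker: Dict[str, str],
    approve: Callable[[Ticket], bool],
) -> int:
    """Hypothetical helper: write only approved changes, return how many were written."""
    applied = 0
    for ticket in changes:
        if approve(ticket):
            tracker[ticket.ticket_id] = ticket.status
            applied += 1
    return applied


# Hypothetical sample data; the dict stands in for an external project tool.
tickets = [Ticket("T-1", "open"), Ticket("T-2", "closed"), Ticket("T-3", "closed")]
tracker = {"T-1": "open", "T-2": "open"}

changes = plan_sync(tickets, tracker)
# Stand-in for a human reviewer who approves only T-2.
applied = apply_sync(changes, tracker, approve=lambda t: t.ticket_id == "T-2")
print(tracker)  # {'T-1': 'open', 'T-2': 'closed'}
```

Keeping planning separate from applying lets a person review the proposed changes before anything is written.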

Tools

  • fetch_configured_integration_catalog
  • fetch_integration_catalog
  • fetch_integration_errors
  • fetch_cookies
  • fetch_tags
  • get_banner_status
  • get_consent_privacy_policies
  • get_consent_updates
  • get_privacy_request_center
  • get_request_policies
  • search_tickets
  • search_opt_outs
  • search_assessment_templates
  • search_assessments
  • search_inventory
  • search_risks
  • get_ticket_activity_log
  • submit_product_feedback
  • fetch_privacy_request_integration_stats
  • fetch_available_integrations
  • fetch_my_integrations
  • search_processing_activities
  • get_assessment_context
  • add_system

Only use plugins from developers you trust. Anthropic does not control which tools developers make available and cannot verify that they will work as intended or that they won’t change.

Atlassian

Auto-connect

Search, read and update Jira, Confluence, Bitbucket, Loom and other Atlassian apps with your existing Atlassian permissions.

HubSpot

Auto-connect

CRM context for every answer, insight, and action

Linear

Auto-connect

Manage issues, projects & team workflows in Linear

Asana

Auto-connect

Connect to Asana to coordinate tasks, projects, and goals

ClickUp

Auto-connect

Project management & collaboration for teams & agents

monday.com

Auto-connect

monday.com project management & CRM for projects, tasks, portfolios, boards, workflows, milestones, dependencies, forms, dashboards, cross-project portfolio status, and critical paths.
