DataHub

Connect AI agents to enterprise data & context

DataHub's MCP server gives AI agents the enterprise context they need to work with your data. Surface curated knowledge (runbooks, FAQs, business definitions, and vocabularies) so agents share the same understanding as your teams. Search across datasets, dashboards, and pipelines, then pull ownership, governance policies, quality signals, and documentation to understand each result. Trace lineage at the table and column level. Retrieve real SQL queries to see how data is actually used. Apply tags, glossary terms, owners, and descriptions at scale. DataHub is the context layer that makes AI agents enterprise-ready.
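
To picture what tracing lineage at the table and column level involves, here is a minimal sketch that walks a column-level lineage graph breadth-first and then rolls the result up to tables. The table names, column names, in-memory edge map, and helper functions are all hypothetical. This is one way to model the idea, not DataHub's implementation or response format.

```python
from collections import deque

# Hypothetical lineage data: each (table, column) pair maps to the
# columns it is directly derived from.
UPSTREAM = {
    ("revenue_report", "total"): [("orders_daily", "amount_sum")],
    ("orders_daily", "amount_sum"): [("orders_raw", "amount"), ("fx_rates", "rate")],
}


def trace_upstream(column, edges):
    """Hypothetical helper: return all upstream columns, nearest first."""
    seen = {column}  # guards against revisiting nodes and against cycles
    order = []
    queue = deque([column])
    while queue:
        for parent in edges.get(queue.popleft(), []):
            if parent not in seen:
                seen.add(parent)
                order.append(parent)
                queue.append(parent)
    return order


def upstream_tables(column, edges):
    """Hypothetical helper: collapse column lineage to sorted table names."""
    return sorted({table for table, _ in trace_upstream(column, edges)})


print(upstream_tables(("revenue_report", "total"), UPSTREAM))
# ['fx_rates', 'orders_daily', 'orders_raw']
```

In this model, table-level lineage can be derived from column-level edges, but not the other way around.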

Tools

  • accept_or_reject_proposals
  • add_owners
  • add_related_terms
  • add_structured_properties
  • add_tags
  • add_terms
  • compare_glossary_term_versions
  • create_glossary_term
  • create_glossary_term_version
  • draft_sql_for_tables
  • get_dataset_queries
  • get_entities
  • get_glossary_term_versions
  • get_lineage
  • get_lineage_paths_between
  • get_me
  • grep_documents
  • list_lifecycle_stages
  • list_pending_proposals
  • list_schema_fields
  • note_metadata_observation
  • propose_create_glossary_term
  • propose_lifecycle_stage
  • remove_domains

Only use plugins from developers you trust. Anthropic does not control which tools developers make available and cannot verify that they will work as intended or that they won’t change.

Supabase

Auto-connect

Manage databases, authentication, and storage

By Supabase

Vercel

Auto-connect

Analyze, debug, and manage projects and deployments

By Vercel

Lovable

Auto-connect

Build, iterate, inspect, and deploy Lovable apps

By Lovable

Google Cloud BigQuery

BigQuery: Advanced analytical insights for agents

By Google

Notion

Auto-connect

Connect your Notion workspace to search, update, and power workflows across tools

By Notion

Context7

Up-to-date docs for LLMs and AI code editors

By Context7
