DataHub Cloud

The DataHub Cloud plugin lets you search the catalog, trace lineage, check data quality, and write SQL grounded in real metadata via the DataHub Cloud MCP (Model Context Protocol) server.

What’s included

  • datahub-setup: Verify and troubleshoot the DataHub Cloud connection. Confirm the MCP server is reachable, authentication is working, and Claude can access the catalog. Use when the user wants to set up DataHub, tes…

Other plugins

Notion

Auto-connect

Connect your Notion workspace to search, update, and power workflows across tools

Supabase

Auto-connect

Manage databases, authentication, and storage

Vercel

Auto-connect

Analyze, debug, and manage projects and deployments

Context7

Up-to-date docs for LLMs and AI code editors

Cloudflare

Build websites and applications, and manage your Cloudflare account

Small Business

Pre-built workflows to help you run and grow your small business. Supports most of the tools you already use. You approve every step that touches money or customers. Install it, then ask Claude to help you get onboarded.
