DataHub Skills

A toolkit for developing and interacting with DataHub, with skills for connector planning, PR review, catalog search, metadata enrichment, lineage tracing, data quality management, and connection setup.

What’s included

Skills

  • datahub-connector-planning: Plans new DataHub connectors by classifying the source system, researching it using a dedicated agent or inline research, and generating a _PLANNING.md blueprint with entity mapping and architecture d…
  • datahub-connector-pr-review: Reviews DataHub connector implementations against 22 golden standards for compliance, code quality, silent failures, test coverage, type design, and merge readiness. Use when reviewing connector code,…
  • datahub-enrich: Use this skill when the user wants to add or update metadata in DataHub: descriptions, tags, glossary terms, ownership, deprecation, domains, data products, structured properties, documents, or field-…
  • datahub-evals: Use this skill to run DataHub's saved evals and report answers for judging. Triggers on: "run our evals", "run the eval suite", "run eval urn:li:eval:...", "how are our evals doing", "check for eval r…
  • datahub-lineage: Use this skill when the user wants to explore lineage, trace data dependencies, perform impact analysis, find root causes, map data pipelines, or understand how data flows between systems. Triggers on…
  • datahub-mfe-configure-app: Configure a DataHub instance to load and display a Micro Frontend (MFE) app. Use when the user wants to register an MFE with DataHub, add an MFE to the nav sidebar, set up MFE config for local dev or…

Commands

  • /catalog-enrich: Add or update metadata in DataHub (descriptions, tags, glossary terms, ownership)
  • /catalog-lineage: Explore lineage, trace data dependencies, and perform impact analysis
  • /catalog-quality: Manage data quality (assertions, incidents, and subscriptions)
  • /catalog-search: Search the DataHub catalog and answer questions about your data
  • /catalog-setup: Set up the DataHub connection, install the CLI, and configure authentication and default scopes
  • /connector-planning: Plan a new DataHub connector (research the source system, map entities, design the architecture, and create a planning document)
  • /connector-review: Review DataHub connector code for standards compliance and quality
  • /load-standards: Read all golden connector standard files and confirm they have been loaded

Agents

  • comment-resolution-checker: Use this agent when you need to verify whether a PR author has genuinely addressed previous review comments before re-review. This agent fetches review comments, classifies them by type (code change r…
  • connector-researcher: Research source systems for DataHub connector development. Gathers documentation, finds similar connectors, identifies entity mappings, and assesses implementation complexity. Returns structured findi…
  • connector-validator: Run provided validation scripts, analyze their output, and report results for DataHub connector verification steps. Handles extraction verification, capability checks, code quality gates, source conne…
  • metadata-searcher: Execute DataHub search, browse, and lineage operations, retrieve entity metadata, and return structured results. Used by the datahub-search and datahub-lineage skills to delegate catalog queries. …