Dataiku Headless
Anthropic verified
Connect your agent to Dataiku: inspect projects, datasets, recipes, ML, and agents with typed MCP tools, and drive Dataiku Cobuild to build project-level assets.
- Made by Dataiku
Other plugins
Frontend Design
Anthropic verified
Frontend design skill for UI/UX implementation
Superpowers
Anthropic verified
Core skills library for Claude Code: TDD, debugging, collaboration patterns, and proven techniques
Code Review
Anthropic verified
Automated code review for pull requests using multiple specialized agents with confidence-based scoring
Context7
Anthropic verified
Upstash Context7 MCP server for up-to-date documentation lookup. Connects to Context7's hosted remote MCP server (https://mcp.context7.com/mcp) to pull version-specific documentation and code examples directly from source repositories into your LLM context. No local Node.js or npx is required. Authenticate with Context7 when prompted.
Code Simplifier
Anthropic verified
Agent that simplifies and refines code for clarity, consistency, and maintainability while preserving functionality
Playwright
Anthropic verified
Browser automation and end-to-end testing MCP server by Microsoft. Enables Claude to interact with web pages, take screenshots, fill forms, click elements, and perform automated browser testing workflows.
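
To see why a hosted server such as Context7's needs no local Node.js or npx, here is a minimal sketch of a client configuration entry that points at a URL instead of launching a local process. Only the URL comes from the Context7 listing. The "mcpServers", "type", and "url" keys, the "http" transport value, the server name "context7", and the helper remote_server_config are assumptions for illustration, not the plugin's own configuration.

```python
import json

# URL given in the Context7 listing.
CONTEXT7_URL = "https://mcp.context7.com/mcp"


def remote_server_config(name: str, url: str) -> dict:
    """Hypothetical helper: build a config entry for a remote MCP server."""
    # Assumption: the client reads an "mcpServers" map whose remote entries
    # carry a transport "type" and a "url". There is no local command to run.
    return {"mcpServers": {name: {"type": "http", "url": url}}}


# "context7" is an assumed server name chosen for this example.
config = remote_server_config("context7", CONTEXT7_URL)
print(json.dumps(config, indent=2))
```

The sketch stores no credentials, since the listing says to authenticate with Context7 when prompted.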