Dataproc

Manage Dataproc clusters and jobs.

What’s included

Dataproc: a connector that runs on your computer.

Other plugins

Supabase

Auto-connect

Manage databases, authentication, and storage.

Vercel

Auto-connect

Analyze, debug, and manage projects and deployments.

Netlify

Create, deploy, manage, and secure websites on Netlify.

Cloudflare

Build websites and applications, and manage your Cloudflare account.

Datadog

Auto-connect

Debug and resolve issues using Datadog telemetry.

Atlassian

Auto-connect

Search, read, and update Jira, Confluence, Bitbucket, Loom, and other Atlassian apps with your existing Atlassian permissions.
