Datarails FinanceOS

Query and analyze your company's consolidated financial data from Datarails FinanceOS.

Datarails FinanceOS connects Claude to your company's consolidated financial data: actuals, budgets, forecasts, and business metrics. Ask questions in plain language and get answers grounded in your live finance tables. You can discover the business metrics your org has defined and check their health, filter and aggregate raw finance tables, profile data quality, look up FX rates and DR.GET Excel functions, and browse your company profile, filebox, and org structure.

It is built for FP&A teams, controllers, and CFOs who want their numbers at their fingertips. The connector is read-only: it never creates, modifies, or deletes financial data in Datarails.
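To make "filter and aggregate" concrete, here is a minimal sketch of the arithmetic behind a question like "how do actuals compare with budget by department?". It runs locally and does not call Datarails. The field names (scenario, department, currency, amount), the rows, the FX rates, and the helper functions are all hypothetical placeholders, not the connector's schema or real data.

```python
from collections import defaultdict

# Hypothetical rows and field names; real Datarails tables will differ.
ROWS = [
    {"scenario": "actual", "department": "Sales", "currency": "USD", "amount": 1200.0},
    {"scenario": "actual", "department": "Sales", "currency": "EUR", "amount": 400.0},
    {"scenario": "budget", "department": "Sales", "currency": "USD", "amount": 1500.0},
    {"scenario": "actual", "department": "R&D", "currency": "USD", "amount": 900.0},
    {"scenario": "budget", "department": "R&D", "currency": "EUR", "amount": 800.0},
]

# Made-up rates for illustration: USD per one unit of each currency.
RATES_TO_USD = {"USD": 1.0, "EUR": 1.25}


def total_by_department(rows, scenario):
    """Hypothetical helper: filter to one scenario, convert to USD, sum per department."""
    totals = defaultdict(float)
    for row in rows:
        if row["scenario"] == scenario:
            totals[row["department"]] += row["amount"] * RATES_TO_USD[row["currency"]]
    return dict(totals)


def variance(rows):
    """Hypothetical helper: actual minus budget in USD for each department."""
    actual = total_by_department(rows, "actual")
    budget = total_by_department(rows, "budget")
    departments = sorted(set(actual) | set(budget))
    # A department missing from one scenario counts as zero on that side.
    return {d: actual.get(d, 0.0) - budget.get(d, 0.0) for d in departments}


print(variance(ROWS))  # {'R&D': -100.0, 'Sales': 200.0}
```

Each row is converted before it is summed, because adding amounts in different currencies would give a meaningless total.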

Tools

  • get_aggregation_result_by_alias
  • get_aggregation_result_by_id
  • get_company_profile_sections
  • get_connector_status
  • get_currency_rates
  • get_data_by_alias
  • get_data_by_id
  • get_distinct_values_result_by_alias
  • get_distinct_values_result_by_id
  • get_fields_by_id
  • get_org_users
  • get_workflow_guide
  • list_aliased_fields
  • list_business_metrics
  • list_company_profile_sections
  • list_data_models
  • list_filebox
  • list_xl_functions
  • profile_categorical_fields
  • profile_numeric_fields
  • start_aggregation_by_alias
  • start_aggregation_by_id
  • start_distinct_values_by_alias
  • start_distinct_values_by_id

Only use plugins from developers you trust. Anthropic does not control which tools developers make available and cannot verify that they will work as intended or that they won’t change.

Other plugins

Stripe

Payment processing and financial infrastructure tools

By Stripe

[Retiring] Intuit QuickBooks

Retiring January 2027. Send QuickBooks invoices, estimates, and payment links; get reports, bills, customers, leads, payroll, benchmarks, and loans. Move to Intuit QuickBooks to keep working in Claude.

By Intuit QuickBooks

Xero

Access your Xero financials from any conversation

By Xero Limited

NetSuite

Connect Claude to NetSuite data for analysis & insights

By Oracle NetSuite

freee

Draft data, register it automatically, and analyze registered data across freee products

By freee K.K.

Ramp

Analyze spend and handle expenses, bills and approvals in Ramp

By Ramp
