DataRobot Agent Skills

DataRobot skills for AI/ML workflows — model training, deployment, predictions, feature engineering, monitoring, explainability, data preparation, App Framework CI/CD, and external agent monitoring.

What’s included

  • datarobot-agent-assist: Use when the user wants to design, build, code, simulate, or deploy an AI agent (not a predictive model) to DataRobot; mentions agent_spec.md, dr-assist, datarobot-agent-assist, dress rehearsal, swarm…
  • datarobot-agent-assist-build: Use when the user wants to design, build, code, or deploy an AI agent on DataRobot; mentions agent_spec.md, dress rehearsal, the DataRobot agent template, LangGraph, CrewAI, LlamaIndex, NAT, Base agen…
  • datarobot-agent-assist-simulate: Use when the user wants to adversarially test, evaluate, or harden an implemented AI agent before deployment; mentions swarm simulation, attack testing, persistence testing, evaluation criteria, or ev…
  • datarobot-agent-llm-selection: Use when the user wants to configure LLM integration for a DataRobot agent application. This skill helps change the LLM model, switch between the LLM integrations the project supports (LLM Gateway, a D…
  • datarobot-app-framework-cicd: Guidance for setting up CI/CD pipelines for DataRobot application templates using GitLab, GitHub Actions, and Pulumi for infrastructure as code. Use when setting up CI/CD pipelines, configuring deploy…
  • datarobot-data-preparation: Tools and guidance for data upload, dataset management, data validation, and preparing data for DataRobot projects. Use when uploading datasets, managing data, or validating data for DataRobot.