Datasite

Manage your M&A data room from Claude

Connect Claude to your Datasite virtual data room, the secure workspace that facilitates thousands of M&A deals each year. Set up folder structures, invite users, search documents, track buyer Q&A, and audit data room readiness, all through natural language. No workflow interruptions. No security trade-offs. Built for advisors, bankers, and corporate development teams, and backed by the enterprise security and permissioning every transaction demands.

Tools

  • acceptDisclaimer
  • createContent
  • getAccessControl
  • getMembers
  • getProjectOverview
  • getQAStatus
  • grantFeatureAccess
  • inviteUser
  • listFolderContents
  • listProjects
  • listSubscriptions
  • manageQuestion
  • manageRole
  • searchDocuments
  • setupProject
  • updateContent
  • updateMembership
  • updatePermissions
  • uploadContent

Only use plugins from developers you trust. Anthropic does not control which tools developers make available and cannot verify that they will work as intended or that they won’t change.

Google Drive

Search, read, and upload files instantly

By Google

Microsoft 365

Access SharePoint, OneDrive, Outlook, and Teams directly in Claude

By Anthropic

Slack

Auto-connect

Send messages, create canvases, and fetch Slack data

By Slack

Notion

Auto-connect

Connect your Notion workspace to search, update, and power workflows across tools

By Notion

Atlassian

Auto-connect

Search, read, and update Jira, Confluence, Bitbucket, Loom, and other Atlassian apps with your existing Atlassian permissions

By Atlassian

Linear

Auto-connect

Manage issues, projects, and team workflows in Linear

By Linear (Linear Orbit, Inc.)
