Microsoft Dataverse

Microsoft Dataverse plugin for coding agents, covering record CRUD, bulk data operations, advanced queries, schema and metadata, administration, security, environment management, and solution lifecycle through MCP, CLI, and SDK workflows.

  • Installs: 2,707

The Microsoft Dataverse plugin connects your AI coding agents to Microsoft Dataverse, the enterprise data platform behind Dynamics 365 and Power Platform. It uses the official Dataverse MCP server, the Dataverse CLI, the Python SDK, and the Power Platform (PAC) CLI so you can build tables and forms, import or generate data, query and analyze records, deploy solutions across environments, and manage your tenant. You do all of this in natural language, from initial setup to production deployment, without switching between separate tools and skills.
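
To make "deploy solutions across environments" concrete, here is a minimal sketch of the kind of PAC CLI calls such a deployment might involve: export from one environment, then import into another. It only builds and prints the commands. The function, solution name, and environment URLs are hypothetical, the flags are assumed to match a recent PAC CLI release (check `pac solution export --help`), and the plugin's actual command sequence may differ.

```python
import shlex


def promotion_commands(solution, source_env, target_env, zip_path):
    """Hypothetical helper: return the export and import commands as argv lists."""
    # Assumption: these flags match the installed PAC CLI version.
    export_cmd = [
        "pac", "solution", "export",
        "--name", solution,
        "--path", zip_path,
        "--environment", source_env,
    ]
    import_cmd = [
        "pac", "solution", "import",
        "--path", zip_path,
        "--environment", target_env,
    ]
    # Order matters: the zip file must exist before it can be imported.
    return [export_cmd, import_cmd]


# Hypothetical solution name and environment URLs.
commands = promotion_commands(
    "CustomerFeedback",
    "https://contoso-dev.crm.dynamics.com",
    "https://contoso-test.crm.dynamics.com",
    "CustomerFeedback.zip",
)
for argv in commands:
    print(shlex.join(argv))  # print a shell-safe version instead of running it
```

Keeping each command as an argument list means it could later be passed to `subprocess.run` without shell quoting problems, once an authenticated PAC profile exists.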

Specialized agent skills cover each part of the Dataverse workflow: schema authoring, record create, read, update, and delete (CRUD) operations, bulk data import, advanced queries and analytics, solution lifecycle management, environment administration, and security and access controls. The agent picks the tool for each task so you don't have to: MCP for simple reads and writes, the Python SDK for high-volume operations and analytics, the Dataverse CLI for data-plane commands and MCP proxying, and the PAC CLI for solution and tenant operations.
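
That division of labor can be written down as a small routing rule. The sketch below is only an illustration of the mapping, not the plugin's implementation: the `Task` type and the task kind names are the sketch's own.

```python
from dataclasses import dataclass
from enum import Enum


class Tool(Enum):
    MCP = "Dataverse MCP server"
    PYTHON_SDK = "Python SDK"
    DATAVERSE_CLI = "Dataverse CLI"
    PAC_CLI = "PAC CLI"


@dataclass(frozen=True)
class Task:
    """Hypothetical description of a request, as an agent might classify it."""
    kind: str
    high_volume: bool = False


def choose_tool(task: Task) -> Tool:
    """Map a task to the tool the description assigns to that kind of work."""
    if task.kind in {"solution", "tenant"}:
        return Tool.PAC_CLI
    if task.kind in {"data_plane_command", "mcp_proxy"}:
        return Tool.DATAVERSE_CLI
    if task.kind == "analytics":
        return Tool.PYTHON_SDK
    if task.kind in {"read", "write"}:
        # Straightforward reads and writes go through MCP; high-volume ones go through the SDK.
        if task.high_volume:
            return Tool.PYTHON_SDK
        return Tool.MCP
    raise ValueError(f"unknown task kind: {task.kind}")


print(choose_tool(Task("write")).value)                    # Dataverse MCP server
print(choose_tool(Task("write", high_volume=True)).value)  # Python SDK
print(choose_tool(Task("solution")).value)                 # PAC CLI
```

In this sketch, volume is the only factor that changes the answer for the same kind of task: updating one record and running a high-volume import are both writes, but they are routed to different tools.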

To get started, install the plugin and tell your agent to "Connect to Dataverse". This runs a one-time setup that installs the Dataverse CLI, handles authentication, and registers the MCP server. Once connected, describe your goal in plain English and the agent carries it out. Example prompts include:

  • "Show me my open deals over $100K closing this quarter"
  • "Import this CSV into the contacts table"
  • "Create a customer feedback table with name, rating, and comment columns"
  • "Pull the schema and pack it into a solution"
  • "Bulk delete activities older than 2024"
  • "Add a teammate to the sales team on the dev environment"

The plugin changes how you work with enterprise data by making Dataverse accessible, secure, and easy to operate for both developers and business users.

Other plugins

Frontend Design

Frontend design skill for UI/UX implementation

Superpowers

Core skills library for Claude Code: TDD, debugging, collaboration patterns, and proven techniques

Code Review

Automated code review for pull requests using multiple specialized agents with confidence-based scoring

Context7

Upstash Context7 MCP server for up-to-date documentation lookup. Connects to Context7's hosted remote MCP server (https://mcp.context7.com/mcp) to pull version-specific documentation and code examples directly from source repositories into your LLM context, with no local Node.js or npx required. Authenticate with Context7 when prompted.

Code Simplifier

Agent that simplifies and refines code for clarity, consistency, and maintainability while preserving functionality

Playwright

Browser automation and end-to-end testing MCP server by Microsoft. Enables Claude to interact with web pages, take screenshots, fill forms, click elements, and perform automated browser testing workflows.