Microsoft Dataverse

Query, create, update, and search your Dataverse data

Connect AI assistants to Microsoft Dataverse so they can query, create, update, delete, and search its data.

Tools

  • create_record
  • describe_table
  • list_tables
  • read_query
  • update_record
  • create_table
  • update_table
  • delete_table
  • delete_record
  • search
  • fetch
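
The tools above appear to fall into two groups: those that only read data and those that change it. Below is a minimal sketch of how a client might build a request for one of them, assuming the plugin is exposed over the Model Context Protocol (MCP), where tools are invoked with a JSON-RPC tools/call message. Only the tool names come from this listing. The grouping is inferred from those names, the build_call helper and its approved flag are hypothetical, and the empty argument object is a placeholder because this page does not give argument schemas.

```python
import json

# Tool names are from the listing. Assumption: the grouping is inferred from the names.
READ_ONLY = {"describe_table", "list_tables", "read_query", "search", "fetch"}
MUTATING = {
    "create_record", "update_record", "delete_record",
    "create_table", "update_table", "delete_table",
}


def build_call(request_id, tool, arguments, approved=False):
    """Hypothetical helper: return a JSON-RPC tools/call message as a string."""
    if tool not in READ_ONLY | MUTATING:
        raise ValueError(f"unknown tool: {tool}")
    # Refuse data-changing tools unless the caller passes explicit approval.
    if tool in MUTATING and not approved:
        raise PermissionError(f"{tool} changes data and needs approval")
    # Assumption: the plugin accepts MCP-style tools/call requests.
    return json.dumps({
        "jsonrpc": "2.0",
        "id": request_id,
        "method": "tools/call",
        "params": {"name": tool, "arguments": arguments},
    })


# Placeholder arguments: the real schema is not given on this page.
print(build_call(1, "list_tables", {}))
```

In this sketch, read-only calls go through directly, while a call such as delete_table raises an error until approved=True is passed.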

Only use plugins from developers you trust. Anthropic does not control which tools developers make available and cannot verify that they will work as intended or that they won’t change.
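
Because a plugin's tools can change, one possible precaution is to save the tool definitions you reviewed and compare them with what the plugin offers later. This is a rough sketch, assuming each definition is available as a dictionary with a name field. The diff_tools helper and the sample descriptions are hypothetical; only the tool names come from this listing.

```python
def diff_tools(reviewed, current):
    """Hypothetical helper: report added, removed, and changed tool definitions."""
    # Assumption: each definition is a dict with a unique "name" key.
    old = {tool["name"]: tool for tool in reviewed}
    new = {tool["name"]: tool for tool in current}
    return {
        "added": sorted(new.keys() - old.keys()),
        "removed": sorted(old.keys() - new.keys()),
        # Same name in both snapshots, but some field differs.
        "changed": sorted(n for n in old.keys() & new.keys() if old[n] != new[n]),
    }


# Hypothetical snapshots: the descriptions are illustrative only.
reviewed = [
    {"name": "list_tables", "description": "List tables"},
    {"name": "search", "description": "Search data"},
]
current = [
    {"name": "search", "description": "Search data and metadata"},
    {"name": "fetch", "description": "Fetch an item"},
]

print(diff_tools(reviewed, current))
# {'added': ['fetch'], 'removed': ['list_tables'], 'changed': ['search']}
```

A comparison like this only catches changes to the published definitions. A tool's behavior can still change while its definition stays the same.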

Other plugins

Notion

Auto-connect

Connect your Notion workspace to search, update, and power workflows across tools

By Notion

Supabase

Auto-connect

Manage databases, authentication, and storage

By Supabase

Small Business

Pre-built workflows to help you run and grow your small business. Supports most of the tools you already use. You approve every step that touches money or customers. Install it, then ask Claude to help you get onboarded.

Skills · anthropics/knowledge-work-plugins

Airtable

Bring your structured data to Claude

By Airtable

Cloudflare

Build websites and applications, and manage your Cloudflare account

By Cloudflare

Lovable

Auto-connect

Build, iterate, inspect, and deploy Lovable apps

By Lovable
