Day AI

Know everything about your prospects & customers with CRMx

Day AI is an AI-native CRM that transforms emails, chats, and meetings into richly structured CRM data, stored in an LLM-optimized format for seamless retrieval of deep, relevant context. Use this Connector to give Claude direct access to that customer data, enabling intelligent automation and decision-making grounded in real customer context.

Tools

  • open_sidebar
  • get_share_url
  • analyze_before_create_or_update
  • create_or_update_person_organization
  • create_or_update_opportunity
  • create_or_update_pipeline_stage
  • update_property_definition
  • read_crm_schema
  • read_object_history
  • search_related_objects
  • create_email_draft
  • send_email
  • create_page
  • update_page
  • create_view
  • keyword_search
  • create_action
  • get_assistant_actions
  • web_search
  • send_notification
  • dismiss_objects
  • update_assistant
  • create_custom_property
  • create_chart

Only use plugins from developers you trust. Anthropic does not control which tools developers make available and cannot verify that they will work as intended or that they won’t change.

Other plugins

HubSpot

Auto-connect

CRM context for every answer, insight, and action

Shopify

Build, manage, and analyze your Shopify store

monday.com

Auto-connect

monday.com project management & CRM for projects, tasks, portfolios, boards, workflows, milestones, dependencies, forms, dashboards, cross-project portfolio status, and critical paths.

Small Business

Pre-built small business workflows to help you run and grow your business. Supports most of the tools you already use. You approve every step that touches money or customers. Install it, then ask Claude to help you get onboarded.

[Retiring] Intuit QuickBooks

Retiring January 2027. Send QuickBooks invoices, estimates, and payment links; get reports, bills, customers, leads, payroll, benchmarks, and loans. Move to Intuit QuickBooks to keep working in Claude.

Apollo.io

Auto-connect

Find leads by hiring and funding signals, enrich contacts, and manage outreach sequences
