Dazzer

Dazzer for your AI: a memory that you and your team's AI tools read from and save to. The plugin connects your AI to Dazzer, where you sign in with your Dazzer account, and adds Dazzer's rules for using that memory as skills. It runs no hooks or scripts on your computer.

What’s included

  • Dazzer: Connects to graph.dazzer.io

  • capturing-what-settles: When work is captured into the memory: at each boundary where a decision, fact or correction settles, or a task finishes. It covers confirming what is already recorded, saving what is new, replacing w…
  • checking-before-answering: How Dazzer answers from what is recorded: one live answer per question, the whole picture for a topic, the record for a name. It covers anchoring each claim in a returned record and what an empty answ…
  • handing-over-documents: How a whole document reaches the memory and is read back. It covers handing over writing that was read with its description, sending a file or folder over the web, and reading one back quoted. It also…
  • keeping-your-place: How an agent's working place survives a reset, a compaction or a fresh session. Keeping that place is part of what the person installed Dazzer for. It covers resuming when work carries on from an earl…
  • saving-and-correcting: How a record is saved and changed: one live answer per claim, a correction that replaces rather than duplicates, and subjects that only gather. Every fact carries a quoted source and its connections.
  • talking-with-the-person: How output is written for its reader: the reader named first, the answer or next action leading, plain words sized to the need. It covers jargon and padding left out, and one clear recommendation once…
  • using-dazzer: The entrance to a Dazzer memory: the verbs that read, save, correct, confirm, forget and track the work. It covers checking before answering and saving what settles with its source. It also covers tak…
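
The saving rules described for these skills (one live answer per claim, a correction that replaces rather than duplicates, a quoted source on every fact) can be pictured as a small keyed store. What follows is a minimal in-memory sketch, not Dazzer's API or storage model: the names Record, Memory, save and check, the status strings and the sample claim are all hypothetical.

```python
from dataclasses import dataclass, field
from typing import Dict, Iterable, Optional, Set


@dataclass
class Record:
    """Hypothetical record shape; Dazzer's real schema is not shown here."""
    answer: str
    quote: str  # the quoted source backing this answer
    links: Set[str] = field(default_factory=set)  # connections to other subjects


class Memory:
    """Hypothetical store holding exactly one live answer per claim."""

    def __init__(self) -> None:
        self._live: Dict[str, Record] = {}

    def save(self, claim: str, answer: str, quote: str,
             links: Iterable[str] = ()) -> str:
        # A fact without a quoted source is refused.
        if not quote.strip():
            raise ValueError("every fact needs a quoted source")
        current = self._live.get(claim)
        if current is None:
            self._live[claim] = Record(answer, quote, set(links))
            return "saved"
        if current.answer == answer:
            # Same answer already recorded: confirm it and change nothing.
            return "confirmed"
        # Different answer: overwrite the live record instead of adding a second.
        self._live[claim] = Record(answer, quote, set(links))
        return "corrected"

    def check(self, claim: str) -> Optional[Record]:
        # None means nothing is recorded for this claim.
        return self._live.get(claim)


# Hypothetical usage: save a claim, confirm it, then correct it.
memory = Memory()
first = memory.save("release-day", "Tuesday", "We ship on Tuesday.", ["launch"])
second = memory.save("release-day", "Tuesday", "Still Tuesday.")
third = memory.save("release-day", "Thursday", "Moved to Thursday.", ["launch"])
print(first, second, third)  # saved confirmed corrected
```

Keying records by claim is one simple way to make duplicates impossible: a correction can only overwrite the entry that is already there.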

Other plugins

Notion

Auto-connect

Connect your Notion workspace to search, update, and power workflows across tools

Superpowers

Core skills library for Claude Code: TDD, debugging, collaboration patterns, and proven techniques

ElevenLabs

Manage your ElevenAgents voice agents in your chat

Granola

Auto-connect

The AI notepad for meetings, now in Claude. Ask about your notes, transcripts and meeting context.

Zoom for Claude

Auto-connect

Search, recap, and act on your Zoom meetings

monday.com

Auto-connect

monday.com project management & CRM for projects, tasks, portfolios, boards, workflows, milestones, dependencies, forms, dashboards, cross-project portfolio status, and critical paths.
