D&B Finance Analytics

Commercial credit decisioning and portfolio risk workflows for AI

Enable AI-powered credit decisioning, portfolio monitoring, and risk management workflows using trusted D&B data and analytics.

For inquiries, please contact anthropicleads@dnb.com

D&B Finance Analytics lets finance and credit teams verify businesses, evaluate financial and predictive risk, accelerate credit decisions, monitor portfolio health, and take action through AI assistants, agents, and enterprise applications. It combines trusted D&B business intelligence, financial risk insights, predictive analytics, and workflow capabilities so that organizations can bring credit and portfolio management processes directly into AI-driven workflows.

Anchored by the global-standard D‑U‑N‑S® Number and powered by the D&B Commercial Graph™, D&B Finance Analytics helps organizations reduce ambiguity, improve consistency, and make more confident commercial credit decisions at scale. Its portfolio management and workflow capabilities also let teams move from insight to action.
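
To illustrate why a shared identifier reduces ambiguity, here is a minimal sketch that groups exposure by the nine-digit D‑U‑N‑S Number instead of by company name. The normalize_duns helper, the records, the numbers, and the amounts are all hypothetical placeholders. They are not D&B data or part of any D&B API.

```python
import re
from collections import defaultdict


def normalize_duns(raw: str) -> str:
    """Hypothetical helper: drop hyphens and whitespace, then require nine digits."""
    digits = re.sub(r"[\s-]", "", raw)
    if not re.fullmatch(r"[0-9]{9}", digits):
        raise ValueError(f"not a nine-digit identifier: {raw!r}")
    return digits


# Hypothetical records: (identifier as entered, name as entered, exposure amount).
records = [
    ("00-000-0001", "Example Corp", 5000),
    ("000000001", "Example Corporation", 2500),  # same business, different spelling
    ("00-000-0002", "Example Corp", 1000),       # same name, different business
]

# Sum exposure per normalized identifier; the name is deliberately ignored.
exposure = defaultdict(int)
for duns, _name, amount in records:
    exposure[normalize_duns(duns)] += amount

print(dict(exposure))  # {'000000001': 7500, '000000002': 1000}
```

Grouping these records by name would split the first business in two and merge part of it with the second. The identifier stays a string so that leading zeros survive.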

Use D&B Finance Analytics to:

Evaluate credit recommendations:

"What is the recommended credit limit for [Company Name], and what factors contributed to that recommendation?"

Assess business risk:

"Summarize the financial risk, payment behavior, and predictive risk indicators for [Company Name]."

Monitor portfolio health:

"Which customers in my portfolio show elevated risk or signs of deterioration?"

Prioritize risk management activities:

"Which customers should I review first based on recent alerts, exposure, and risk changes?"

Analyze ownership and corporate linkage:

"Show the ownership structure and related entities for [Company Name]."

Take action on your portfolio:

"Create a folder named [Folder Name], move [Company Name] to the folder, and assign Alert Profile [Alert Profile Name] to the folder."

Note: Requires a D&B Finance Analytics license.
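
The example prompts above use bracketed placeholders such as [Company Name]. For teams reusing them from an agent or application, here is a minimal sketch that fills those placeholders before a prompt is sent. The fill_prompt helper and the company name "Example Corp" are hypothetical, and the sketch only builds text; it does not call the plugin.

```python
import re

# Matches a bracketed placeholder such as [Company Name] and captures its label.
PLACEHOLDER = re.compile(r"\[([^\[\]]+)\]")


def fill_prompt(template: str, values: dict[str, str]) -> str:
    """Hypothetical helper: replace every [Label] in template with values[Label]."""
    # Fail early rather than send a prompt that still contains a placeholder.
    missing = [label for label in PLACEHOLDER.findall(template) if label not in values]
    if missing:
        raise ValueError(f"missing values for: {', '.join(missing)}")
    return PLACEHOLDER.sub(lambda match: values[match.group(1)], template)


OWNERSHIP_PROMPT = "Show the ownership structure and related entities for [Company Name]."

# "Example Corp" is a hypothetical company name.
prompt = fill_prompt(OWNERSHIP_PROMPT, {"Company Name": "Example Corp"})
print(prompt)  # Show the ownership structure and related entities for Example Corp.
```

The folder prompt works the same way with three keys: "Folder Name", "Company Name", and "Alert Profile Name".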

Tools

  • fa_search_tool
  • get_company_ownership_tree
  • get_company_report
  • list_folders
  • manage_folder

Only use plugins from developers you trust. Anthropic does not control which tools developers make available and cannot verify that they will work as intended or that they won’t change.
