dbt

Explore, query, and build with dbt projects

Discover, query, run, and manage your dbt projects directly from Claude. Browse models, sources, and lineage; query metrics from the semantic layer; and trigger jobs on the dbt platform. With dbt as a native part of your AI workflow, you can understand your project, ship changes, and answer questions from your data faster, with full context and less friction.

Tools

  • execute_sql
  • text_to_sql
  • get_dimension_values
  • get_dimensions
  • get_entities
  • get_metrics_compiled_sql
  • list_metrics
  • list_saved_queries
  • query_metrics
  • get_all_macros
  • get_all_models
  • get_all_sources
  • get_exposure_details
  • get_exposures
  • get_lineage
  • get_macro_details
  • get_mart_models
  • get_model_children
  • get_model_details
  • get_model_health
  • get_model_parents
  • get_model_performance
  • get_related_models
  • get_seed_details
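
The tools are listed by name only, so their exact inputs and outputs are not shown here. Here is a minimal sketch of the distinction between a model's direct neighbors and a wider slice of the graph, with lineage modeled as a directed acyclic graph. The node names, the PARENTS table, and the helpers parents_of, children_of, and walk are all hypothetical stand-ins, not the plugin's API.

```python
from collections import deque

# Hypothetical project graph: each node maps to the nodes it selects from.
PARENTS = {
    "stg_orders": ["raw_orders"],
    "stg_customers": ["raw_customers"],
    "fct_orders": ["stg_orders", "stg_customers"],
    "revenue_report": ["fct_orders"],
}


def parents_of(node):
    """Hypothetical one-hop upstream lookup (direct dependencies only)."""
    return sorted(PARENTS.get(node, []))


def children_of(node):
    """Hypothetical one-hop downstream lookup (direct dependents only)."""
    return sorted(child for child, deps in PARENTS.items() if node in deps)


def walk(start, step):
    """Breadth-first search: every node reachable from start by repeating step."""
    seen = set()
    queue = deque([start])
    while queue:
        for neighbor in step(queue.popleft()):
            if neighbor not in seen:  # visit shared nodes only once
                seen.add(neighbor)
                queue.append(neighbor)
    return sorted(seen)


# Everything that could be affected by a change to raw_orders.
print(walk("raw_orders", children_of))
# ['fct_orders', 'revenue_report', 'stg_orders']

# Everything fct_orders depends on, directly or indirectly.
print(walk("fct_orders", parents_of))
# ['raw_customers', 'raw_orders', 'stg_customers', 'stg_orders']
```

Walking downstream answers "what might break if I change this?", while walking upstream answers "where does this data come from?"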

Only use plugins from developers you trust. Anthropic does not control which tools developers make available and cannot verify that they will work as intended or that they won’t change.

Other plugins

Supabase

Auto-connect

Manage databases, authentication, and storage

Lovable

Auto-connect

Build, iterate, inspect, and deploy Lovable apps

Cloudflare

Build websites and applications, and manage your Cloudflare account

Notion

Auto-connect

Connect your Notion workspace to search, update, and power workflows across tools

Figma

Auto-connect

Generate diagrams and better code from Figma context

Superpowers

Core skills library for Claude Code: TDD, debugging, collaboration patterns, and proven techniques
