dealpuffin

SaaS coupon marketplace for early adopters

Dealpuffin helps Claude find and claim real SaaS promo codes. It also helps founders list products, sync billing coupons (Stripe, Paddle, Polar), publish deals, attach verified proof points such as monthly recurring revenue (MRR) and uptime, and manage reviews. All of this runs through the Dealpuffin skill and its remote MCP (Model Context Protocol) server.

Tools

  • connect_coupon_provider
  • connect_proof_point
  • create_review
  • get_product
  • list_categories
  • list_my_coupons
  • list_wishes
  • publish_coupon
  • reveal_offer
  • search_offers
  • submit_feedback
  • submit_product
  • update_product
  • update_proof_config
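
To show roughly how a client would invoke these tools, here is a minimal sketch that builds MCP `tools/call` requests (JSON-RPC 2.0) for a search followed by a reveal. Only the tool names come from the list above. The helper `build_tool_call` is hypothetical, the arguments are left as placeholders, and the sketch only builds the messages without sending them.

```python
import itertools
import json

# Tool names as listed for the Dealpuffin plugin.
TOOLS = {
    "connect_coupon_provider", "connect_proof_point", "create_review",
    "get_product", "list_categories", "list_my_coupons", "list_wishes",
    "publish_coupon", "reveal_offer", "search_offers", "submit_feedback",
    "submit_product", "update_product", "update_proof_config",
}

# Each JSON-RPC request needs its own id so responses can be matched to it.
_ids = itertools.count(1)


def build_tool_call(name: str, arguments: dict) -> str:
    """Hypothetical helper: serialize an MCP tools/call request as JSON."""
    if name not in TOOLS:
        raise ValueError(f"unknown tool: {name}")
    return json.dumps({
        "jsonrpc": "2.0",
        "id": next(_ids),
        "method": "tools/call",
        "params": {"name": name, "arguments": arguments},
    })


# Replace the placeholders with the arguments from each tool's input schema.
search_request = build_tool_call("search_offers", {"<argument name>": "<value>"})
reveal_request = build_tool_call("reveal_offer", {"<argument name>": "<value>"})
print(search_request)
print(reveal_request)
```

The real argument names come from each tool's input schema, which an MCP server returns in response to a `tools/list` request.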

Only use plugins from developers you trust. Anthropic does not control which tools developers make available and cannot verify that they will work as intended or that they won’t change.

Other plugins

Wispr Flow

Auto-connect

Your meetings, notes, and tasks from Wispr Flow, now available as native context for Claude.

Notion

Auto-connect

Connect your Notion workspace to search and update it, and to power workflows across tools.

Atlassian

Auto-connect

Search, read, and update Jira, Confluence, Bitbucket, Loom, and other Atlassian apps with your existing Atlassian permissions.

Shopify

Build, manage, and analyze your Shopify store.

HubSpot

Auto-connect

CRM context for every answer, insight, and action.

Linear

Auto-connect

Manage issues, projects, and team workflows in Linear.
