Deel

Manage your global workforce, right in Claude.

Connect Claude to your Deel account and take action across your entire global workforce. Manage contracts, track payments, handle time off, run payroll calculations, and query your HRIS data, all in natural language. Ask questions, get instant answers, and make faster decisions securely. Whether you manage a team of 5 or 5,000, Deel brings your people data and workflows directly into Claude.

Tools

  • add_off_cycle_payment_for_contract
  • add_workflow_actions
  • add_workflow_trigger
  • amend_contract
  • calculate_employment_cost
  • calculate_employment_cost_for_multiple_countries
  • calculate_eor_versus_entity_hiring_costs
  • calculate_take_home_pay
  • cancel_time_off_request
  • check_visa_requirement
  • create_analytics_tile
  • create_a_new_contract
  • create_contract_for_eor
  • create_invoice_adjustment
  • create_time_off_request
  • create_worker_access_token
  • download_employee_compliance_document_template
  • download_submitted_compliance_document
  • get_adjustments
  • get_advance_eligibility_check
  • get_analytics_metadata_by_entity_name
  • get_contract_payment_dates
  • get_current_organization
  • get_custom_field_from_people_by_id

Only use plugins from developers you trust. Anthropic does not control which tools developers make available and cannot verify that they will work as intended or that they won’t change.

Other plugins

Stripe

Payment processing and financial infrastructure tools

By Stripe

[Retiring] Intuit QuickBooks

Retiring January 2027. Send QuickBooks invoices, estimates, and payment links; get reports, bills, customers, leads, payroll, benchmarks, and loans. Move to Intuit QuickBooks to keep working in Claude.

By Intuit QuickBooks

Gusto

Query and analyze your Gusto data

By Gusto

Remote

Connect any AI to your Remote employment infrastructure

By Remote Technology Services, Inc.

Xero

Access your Xero financials from any conversation

By Xero Limited

Hostinger Connector

Manage your Hostinger services via Claude: deploy websites, launch eCommerce stores, configure domains and DNS, control VPS instances, run email marketing campaigns, and manage your subscriptions.

By Hostinger
