Deepcalc
Anthropic verified
Read, check, and change spreadsheets in Deepcalc; every change waits on a branch for a person to review.
- Made by system operator
Other plugins
Frontend Design
Anthropic verified
Frontend design skill for UI/UX implementation
Superpowers
Anthropic verified
Core skills library for Claude Code: TDD, debugging, collaboration patterns, and proven techniques
Code Review
Anthropic verified
Automated code review for pull requests using multiple specialized agents with confidence-based scoring
Context7
Anthropic verified
Upstash Context7 MCP server for up-to-date documentation lookup. Connects to Context7's hosted remote MCP server (https://mcp.context7.com/mcp) to pull version-specific documentation and code examples directly from source repositories into your LLM context. No local Node.js or npx is required. Authenticate with Context7 when prompted.
Code Simplifier
Anthropic verified
Agent that simplifies and refines code for clarity, consistency, and maintainability while preserving functionality
Playwright
Anthropic verified
Browser automation and end-to-end testing MCP server by Microsoft. Enables Claude to interact with web pages, take screenshots, fill forms, click elements, and perform automated browser testing workflows.
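
The Context7 entry above describes a hosted server reached by URL rather than a process launched locally. A minimal sketch of what a client-side entry for such a server might look like, assuming an MCP client that reads a JSON file with an "mcpServers" map: only the URL comes from the listing, while the key names ("mcpServers", "type", "url"), the "http" value, the server label "context7", and the helper remote_mcp_config are assumptions for illustration and may differ from the plugin's actual configuration.

```python
import json

# URL taken from the Context7 listing.
CONTEXT7_URL = "https://mcp.context7.com/mcp"


def remote_mcp_config(name: str, url: str) -> dict:
    """Hypothetical helper: describe one remote MCP server by its URL."""
    # Assumption: these key names and the "http" transport value match
    # the client's config schema; check the client's documentation.
    return {"mcpServers": {name: {"type": "http", "url": url}}}


# "context7" is an assumed label for the server entry.
config = remote_mcp_config("context7", CONTEXT7_URL)
print(json.dumps(config, indent=2))
```

The entry holds a URL and no launch command, which is consistent with the listing's note that no local Node.js or npx is needed. It also holds no credentials, since the listing says authentication happens when prompted.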