DeepEval

Skills for adding DeepEval evaluations, tracing, datasets, Confident AI reports, and iterative improvement loops to AI applications.
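
As a rough illustration of how evaluations, datasets, and an improvement loop fit together, here is a minimal standard-library sketch. It does not use DeepEval's API: `Case`, `keyword_recall`, `pass_rate`, `improve`, the 0.5 threshold, and the toy dataset are all hypothetical, and keyword recall is swapped in for whatever metrics a real evaluation would use.

```python
from dataclasses import dataclass
from typing import Callable

# Every name below is hypothetical; none of it is DeepEval's API.
App = Callable[[str], str]


@dataclass(frozen=True)
class Case:
    """One dataset entry: an input and the answer we expect."""
    prompt: str
    expected: str


def keyword_recall(output: str, expected: str) -> float:
    """Toy metric: share of expected words that appear in the output."""
    wanted = set(expected.lower().split())
    found = wanted & set(output.lower().split())
    return len(found) / len(wanted) if wanted else 1.0


def pass_rate(app: App, dataset: list[Case], threshold: float = 0.5) -> float:
    """Fraction of cases whose score meets the (assumed) threshold."""
    passed = sum(
        keyword_recall(app(case.prompt), case.expected) >= threshold
        for case in dataset
    )
    return passed / len(dataset)


def improve(candidates: dict[str, App], dataset: list[Case], target: float = 1.0):
    """Evaluate app versions in order, keep the best, stop at the target."""
    best_name, best_rate = None, -1.0
    for name, app in candidates.items():
        rate = pass_rate(app, dataset)
        if rate > best_rate:
            best_name, best_rate = name, rate
        if best_rate >= target:
            break
    return best_name, best_rate


# Toy dataset and two stand-in app versions (no LLM calls).
dataset = [Case("capital of France", "Paris"), Case("capital of Japan", "Tokyo")]
answers = {"capital of France": "Paris", "capital of Japan": "Tokyo"}
candidates = {"v1": lambda prompt: "Paris", "v2": lambda prompt: answers[prompt]}

result = improve(candidates, dataset)
print(result)  # ('v2', 1.0)
```

Holding the dataset and metric fixed across versions is what makes the pass rates comparable from one iteration to the next.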

What’s included

  • deepeval: DeepEval evaluation workflow for AI agents and LLM applications. TRIGGER when the user wants to evaluate or improve an AI agent, tool-using workflow, multi-turn chatbot, RAG pipeline, or LLM app; add…
  • deepeval-otel: Export raw OpenTelemetry traces from an AI application to Confident AI's Observatory. TRIGGER when the user wants to send OpenTelemetry or OTLP traces/spans from an LLM app, agent, RAG pipeline, or ch…
  • deepeval-tracing: Instrument an AI application with DeepEval's native tracing so its behavior is visible in Confident AI. TRIGGER when the user wants to add DeepEval tracing or @observe to an LLM app, agent, RAG pipeli…
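
To give a sense of what the two tracing skills deal with, the sketch below records nested spans with a decorator and packs them into an OTLP/JSON-shaped payload. It is a standard-library stand-in, not DeepEval's `@observe` or the OpenTelemetry SDK: `traced`, `to_otlp_json`, the pipeline functions, and the service name are hypothetical, only a minimal subset of span fields is filled in, and nothing is sent to Confident AI.

```python
import contextvars
import functools
import json
import secrets
import time

# Hypothetical tracer for illustration; not DeepEval's @observe.
_current_span = contextvars.ContextVar("current_span", default=None)
finished_spans = []


def traced(fn):
    """Record one span per call, nested under the caller's span if any."""
    @functools.wraps(fn)
    def wrapper(*args, **kwargs):
        parent = _current_span.get()
        span = {
            # Children reuse the parent's 16-byte trace ID (hex-encoded).
            "traceId": parent["traceId"] if parent else secrets.token_hex(16),
            "spanId": secrets.token_hex(8),  # 8-byte span ID
            "name": fn.__name__,
            "startTimeUnixNano": str(time.time_ns()),
        }
        if parent:
            span["parentSpanId"] = parent["spanId"]
        token = _current_span.set(span)
        try:
            return fn(*args, **kwargs)
        finally:
            # Close the span even if the call raised.
            span["endTimeUnixNano"] = str(time.time_ns())
            _current_span.reset(token)
            finished_spans.append(span)
    return wrapper


def to_otlp_json(spans, service_name):
    """Wrap spans in the resourceSpans/scopeSpans envelope."""
    attribute = {"key": "service.name", "value": {"stringValue": service_name}}
    return json.dumps({"resourceSpans": [{
        "resource": {"attributes": [attribute]},
        "scopeSpans": [{"scope": {"name": "sketch"}, "spans": spans}],
    }]})


# Hypothetical RAG pipeline with stubbed steps.
@traced
def retrieve(question):
    return ["Paris is the capital of France."]


@traced
def generate(question, context):
    return context[0]


@traced
def answer(question):
    return generate(question, retrieve(question))


answer("What is the capital of France?")
payload = to_otlp_json(finished_spans, "demo-rag-app")  # assumed service name
print([span["name"] for span in finished_spans])  # ['retrieve', 'generate', 'answer']
```

Spans are appended as they finish, so child spans appear before their parent; the call tree is recovered from `parentSpanId`, not from list order.
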

Other plugins

Superpowers

Core skills library for Claude Code: TDD, debugging, collaboration patterns, and proven techniques

Supabase

Auto-connect

Manage databases, authentication, and storage

Vercel

Auto-connect

Analyze, debug, and manage projects and deployments

Playwright

Browser automation and end-to-end testing MCP server by Microsoft. Enables Claude to interact with web pages, take screenshots, fill forms, click elements, and perform automated browser testing workflows.

Cloudflare

Build websites and applications, and manage your Cloudflare account

Datadog

Auto-connect

Debug and resolve issues using Datadog telemetry
