DeepIP

Patent search, file history, and litigation tools

DeepIP is an AI patent intelligence platform. This connector lets Claude search patents and assignees, retrieve patent details, look up USPTO file history and cited prior art, search PTAB decisions, standards documents, non-patent literature, and case law (including German RIS), and run DeepIP claim-chart workflows for signed-in users.

DeepIP gives Claude search and retrieval over patent and IP-legal sources: keyword prior-art search and patent lookup, non-patent literature, telecom standards, prosecution file histories and cited prior art, USPTO PTAB decisions, German federal case law, and IP-office examination guidelines and manuals (MPEP, EPO Guidelines, UKIPO). Claim-chart analysis, context creation, and document import are not available on this connector. Every tool on this connector is read-only retrieval.

Setup: add the DeepIP MCP URL that matches your region as a custom connector in Claude, then sign in with a DeepIP account.

  • United States: `https://app.deepip.ai/mcp`
  • Europe: `https://app.eu.deepip.ai/mcp`
  • Product docs: https://docs.deepip.ai/
  • Privacy policy: https://www.deepip.ai/privacy-policy
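
If you script onboarding for several teams, the region choice can be kept in one place. This is a minimal sketch: the two URLs come from the setup instructions, while the region keys (`us`, `eu`) and the `mcp_url` helper are hypothetical names, not part of DeepIP.

```python
# URLs are from the setup instructions; the keys "us" and "eu" are hypothetical labels.
DEEPIP_MCP_URLS = {
    "us": "https://app.deepip.ai/mcp",
    "eu": "https://app.eu.deepip.ai/mcp",
}


def mcp_url(region: str) -> str:
    """Hypothetical helper: return the MCP URL to paste into the custom connector."""
    key = region.strip().lower()
    if key not in DEEPIP_MCP_URLS:
        # Fail instead of silently falling back to another region's endpoint.
        raise ValueError(f"unknown region: {region!r}")
    return DEEPIP_MCP_URLS[key]


print(mcp_url("EU"))  # prints https://app.eu.deepip.ai/mcp
```

Raising an error on an unknown region avoids pointing an account at the wrong regional endpoint by default.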

Tools

  • getChunk
  • getDocumentMetadata
  • getFileHistory
  • getFileHistoryDocument
  • getGermanCaseLaw
  • getPatentDetails
  • getPriorArt
  • getPriorArtDocument
  • getPtabDecision
  • lookupDocumentsByNumber
  • searchAssignees
  • searchCaseLaw
  • searchGermanCaseLaw
  • searchNpl
  • searchPtabDecisions
  • searchStandards
  • standaloneSearch
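
The tool names suggest a search-then-retrieve pattern, for example `searchPtabDecisions` followed by `getPtabDecision`. As a rough sketch, using the standard MCP JSON-RPC `tools/call` message shape, such a pair of requests might look like this. The `tool_call` helper is the example's own, and the argument names are placeholders; the real input schemas are the ones the server reports through `tools/list`. The sketch only builds messages and does not handle transport or sign-in.

```python
import itertools
import json

# Tool names as listed for this connector.
TOOLS = frozenset({
    "getChunk", "getDocumentMetadata", "getFileHistory",
    "getFileHistoryDocument", "getGermanCaseLaw", "getPatentDetails",
    "getPriorArt", "getPriorArtDocument", "getPtabDecision",
    "lookupDocumentsByNumber", "searchAssignees", "searchCaseLaw",
    "searchGermanCaseLaw", "searchNpl", "searchPtabDecisions",
    "searchStandards", "standaloneSearch",
})

# Each JSON-RPC request gets its own id so responses can be matched to it.
_request_ids = itertools.count(1)


def tool_call(name: str, arguments: dict) -> dict:
    """Example helper: build an MCP tools/call request for a listed tool."""
    if name not in TOOLS:
        raise ValueError(f"tool not on this connector: {name}")
    return {
        "jsonrpc": "2.0",
        "id": next(_request_ids),
        "method": "tools/call",
        "params": {"name": name, "arguments": arguments},
    }


# Step 1: search. The argument name is a placeholder.
search = tool_call(
    "searchPtabDecisions",
    {"<argument name from tools/list>": "wireless charging obviousness"},
)

# Step 2: retrieve one result. The argument name and its value are placeholders.
fetch = tool_call("getPtabDecision", {"<argument name from tools/list>": "<value>"})

print(json.dumps([search, fetch], indent=2))
```

Checking names against the list catches requests for features the connector does not expose, such as claim-chart analysis, before anything is sent.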

Only use plugins from developers you trust. Anthropic does not control which tools developers make available and cannot verify that they will work as intended or that they won’t change.
