DeepL

Translate text and documents across 100+ languages, with your preferred styles applied

DeepL brings high-accuracy translation into Claude.

Translate text and entire documents across 100+ languages, control formality and tone, and rephrase or correct your writing, all from chat. Your organization's glossaries, style rules, and custom instructions are applied automatically, so terminology and brand voice stay consistent in every language.

Tools

  • correct-text
  • download-document
  • get-custom-instruction
  • get-document-status
  • get-glossary-dictionary-entries
  • get-glossary-info
  • get-source-languages
  • get-style-rule
  • get-target-languages
  • list-glossaries
  • list-style-rules
  • rephrase-text
  • translate-text
  • upload-document

Only use plugins from developers you trust. Anthropic does not control which tools developers make available and cannot verify that they will work as intended or that they won’t change.

Other plugins

Google Drive

Search, read, and upload files instantly

By Google

Microsoft 365

Access SharePoint, OneDrive, Outlook, and Teams directly in Claude

By Anthropic

Slack

Auto-connect

Send messages, create canvases, and fetch Slack data

By Slack

Notion

Auto-connect

Connect your Notion workspace to search and update content and to power workflows across tools

By Notion

Atlassian

Auto-connect

Search, read, and update Jira, Confluence, Bitbucket, Loom, and other Atlassian apps with your existing Atlassian permissions

By Atlassian

Linear

Auto-connect

Manage issues, projects, and team workflows in Linear

By Linear (Linear Orbit, Inc.)
