Deepline

Find prospects, enrich work contacts and automate go-to-market (GTM) workflows. Track account signals such as hiring, funding and company news. Plan comparisons may promote Deepline’s paid plans. Your sending platform’s unsubscribe rules apply to outreach.

What’s included

  • account-signals: Track account signals across a watchlist of companies. Use for hiring trends, funding rounds, company news, industry trends and a daily Slack digest.
  • build-tam: Build a Total Addressable Market list: size the audience, source companies from ICP filters, then find contacts at those companies at scale.
  • build-view: Share results or keep a recurring report through a view: a fixed URL on views.deepline.com that shows what a Play returns, with every run kept as a version. Use when results go to other people, inside…
  • clay-to-deepline: Migrate a customer’s tables and workflows to Deepline from a CSV, shared template, screenshots or pasted column settings. Draft Plays and identify missing logic before running anything.
  • deepline-ads-audiences: Match a customer list against first-party records and create Google Customer Match or Meta Custom Audiences, or replace an existing Meta audience.
  • deepline-analytics: Use this skill when answering business analytics, RevOps, GTM metric, pipeline, revenue, funnel, customer, or warehouse questions with Deepline. Triggers on phrases like 'query Snowflake', 'analyze pi…

Small Business

Pre-built workflows to help you run and grow your small business. Supports most of the tools you already use. You approve every step that touches money or customers. Install it, then ask Claude to help you get onboarded.

HubSpot

Auto-connect

CRM context for every answer, insight, and action

Notion

Auto-connect

Connect your Notion workspace to search, update, and power workflows across tools

Supabase

Auto-connect

Manage databases, authentication, and storage

Shopify

Build, manage, and analyze your Shopify store

monday.com

Auto-connect

monday.com project management & CRM for projects, tasks, portfolios, boards, workflows, milestones, dependencies, forms, dashboards, cross-project portfolio status, and critical paths.
