Defense.com Threat Analysis

Access your Defense.com portal to view open threats, security issues, and team workload

Connect Claude to your Defense.com portal to query open threats, security issues, and remediation status. Filter results by risk level, source type, assignee, or keyword, and view team workload and assignments. The plugin also includes interactive security training sessions and recognizes 200+ source type aliases, so you can ask natural-language queries such as 'show me pentest findings' or 'get m365 threats'.

Tools

  • get_biggest_risks
  • get_new_threats
  • get_threat_to_remediate_first
  • search_threats_by_keyword
  • get_latest_detections
  • get_threats_by_assignee
  • get_threats_by_source
  • get_threat_details_with_context
  • get_workload_analysis
  • generate_training_questions
  • get_training_for_threat
  • get_security_awareness_brief
  • start_training_session
  • submit_training_answer
  • get_training_hint
  • get_training_session_status

Only use plugins from developers you trust. Anthropic does not control which tools developers make available and cannot verify that they will work as intended or that they won’t change.
