Definely

Structured contract review tools for legal teams

Definely's Model Context Protocol (MCP) server gives AI assistants live, deterministic access to contract structure. Resolve definitions, validate cross-references, map dependencies, and run structural diffs to see how edits propagate across an agreement. Use it to catch broken links and inconsistencies, explain the impact of a change clearly, and ground legal reasoning in how a contract's parts connect (its topology), not just in its text.
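
One way to picture this is to treat sections as nodes and cross-references as edges. The minimal sketch below flags references to missing sections and walks the edges backwards (breadth-first) to find sections an edit could affect. The toy contract, the "Section N" pattern, and the function names are all hypothetical; this illustrates the idea and is not Definely's implementation.

```python
import re
from collections import deque

# Hypothetical toy contract (section number -> text), not Definely's data model.
CONTRACT = {
    "1": "Definitions. Fees are set out in Section 3.",
    "2": "Term. Termination is governed by Section 4.",
    "3": "Fees. Late payment is a breach under Section 4.",
    "4": "Termination. Notice must follow Section 9.",
}

# Assumption: every cross-reference is written as "Section <number>".
REFERENCE = re.compile(r"Section (\d+)")


def cross_references(contract):
    """Map each section to the set of section numbers it cites."""
    return {sec: set(REFERENCE.findall(text)) for sec, text in contract.items()}


def broken_links(contract):
    """List (section, target) pairs whose target section does not exist."""
    return sorted(
        (sec, target)
        for sec, targets in cross_references(contract).items()
        for target in targets
        if target not in contract
    )


def affected_by(contract, edited):
    """List sections that cite the edited section directly or indirectly."""
    refs = cross_references(contract)
    seen, queue = set(), deque([edited])
    while queue:
        current = queue.popleft()
        for sec, targets in refs.items():
            if current in targets and sec != edited and sec not in seen:
                seen.add(sec)
                queue.append(sec)
    return sorted(seen)


print(broken_links(CONTRACT))      # [('4', '9')]
print(affected_by(CONTRACT, "4"))  # ['1', '2', '3']
```

Section 1 never mentions Section 4, yet it appears in the result because it cites Section 3, which does. A plain text search for "Section 4" would miss that indirect dependency.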

Tools

  • get_document_table_of_contents
  • get_list_of_undefined_terms
  • get_list_of_defined_terms
  • get_containing_section
  • get_items_in_this_section
  • find_where_this_section_is_referenced
  • find_cross_references_in_this_section
  • find_undefined_terms_in_this_text
  • fetch_text_by_item_name
  • get_text_of_this_item
  • find_precedent_in_vault
  • find_similar_precedent_in_vault
  • find_document_in_vault_by_name
  • find_similar_items_in_vault
  • find_items_by_name_in_vault
  • get_proof_issues_in_this_section
  • get_proof_summary_for_document
  • definely_upload_document
  • definely_prepare_document
  • get_issues_list

Only use plugins from developers you trust. Anthropic does not control which tools developers make available and cannot verify that they will work as intended or that they won’t change.
