Deid

Gives Claude the text of a document with names and other personal information replaced by placeholders, then puts the original information back into Claude's answer. Both the replacement and the restoration happen on your computer. Requires the Deid application on a Mac.
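
The replace-and-restore round trip can be pictured with a minimal sketch. This is not Deid's code: the function names (deidentify, reidentify), the [LABEL_N] placeholder format, the sample text, and the hand-supplied list of sensitive terms are all assumptions made for illustration. How Deid detects personal information is not described in this listing.

```python
import re


def deidentify(text, terms):
    """Hypothetical helper: swap each known term for a placeholder.

    terms maps a literal string to an uppercase label (assumed input).
    Returns the masked text and a placeholder -> original mapping.
    """
    if not terms:
        return text, {}
    placeholder_for = {}  # original -> placeholder, so repeats stay consistent
    counts = {}           # label -> number of placeholders issued so far
    # Try longer terms first so a full name wins over a shorter overlapping term.
    ordered = sorted(terms, key=len, reverse=True)
    pattern = re.compile("|".join(re.escape(term) for term in ordered))

    def swap(match):
        original = match.group(0)
        if original not in placeholder_for:
            label = terms[original]
            counts[label] = counts.get(label, 0) + 1
            # Assumed placeholder format, e.g. [NAME_1].
            placeholder_for[original] = f"[{label}_{counts[label]}]"
        return placeholder_for[original]

    masked = pattern.sub(swap, text)
    return masked, {p: o for o, p in placeholder_for.items()}


def reidentify(answer, mapping):
    """Hypothetical helper: restore originals, leaving unknown tokens as-is."""
    return re.sub(
        r"\[[A-Z]+_\d+\]",
        lambda match: mapping.get(match.group(0), match.group(0)),
        answer,
    )


# Invented sample data.
document = "Ana Ruiz emailed Tom Lee at tom@example.com."
terms = {"Ana Ruiz": "NAME", "Tom Lee": "NAME", "tom@example.com": "EMAIL"}

masked, mapping = deidentify(document, terms)
print(masked)  # [NAME_1] emailed [NAME_2] at [EMAIL_1].

# Stand-in for an answer written from the masked text only.
answer = "[NAME_2] was contacted by [NAME_1]."
restored = reidentify(answer, mapping)
print(restored)  # Tom Lee was contacted by Ana Ruiz.
```

In this sketch only the masked text would be shared, while the mapping stays on the local machine. Reusing one placeholder per term lets the answer refer to the same person consistently.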

  • Developer tier: Verified (verified plugins come from developers whose identity Anthropic has verified)
  • Made by roselabs

What’s included

  • Deid: Runs on your computer

  • deid: Work on a document that holds personal information through the Deid application. Use when the user asks to work on the document open in Deid, to de-identify a file before working on it, or to put the…

Google Drive

Search, read, and upload files instantly

Microsoft 365

Access SharePoint, OneDrive, Outlook, and Teams directly in Claude

Slack

Auto-connect

Send messages, create canvases, and fetch Slack data

Notion

Auto-connect

Connect your Notion workspace to search, update, and power workflows across tools

Atlassian

Auto-connect

Search, read, and update Jira, Confluence, Bitbucket, Loom, and other Atlassian apps with your existing Atlassian permissions

Linear

Auto-connect

Manage issues, projects, and team workflows in Linear
