Delegating to Agents

Hand bounded work to another AI agent CLI or TUI (Codex, Cursor, Pi, Claude Code, Hermes) with a complete brief, an isolated workspace, watchable progress, and results reported back up the chain. Adapted by Lex (SigmaStudioz) from davidondrej/skills (MIT).
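
A minimal sketch of that four-part pattern (brief, workspace, progress, report), not the skill's own implementation. The names Brief, Report, delegate, and STUB_AGENT, the brief's fields, and the BRIEF.md/RESULT.md file convention are all hypothetical. A small Python script stands in for a real agent CLI, since each agent takes its own command line.

```python
import subprocess
import sys
import tempfile
from dataclasses import dataclass
from pathlib import Path
from typing import Callable, List, Optional


@dataclass
class Brief:
    """Hypothetical brief: everything the delegate needs, written down up front."""
    goal: str
    constraints: List[str]
    done_when: str

    def render(self) -> str:
        rules = "\n".join(f"- {c}" for c in self.constraints)
        return f"Goal: {self.goal}\nConstraints:\n{rules}\nDone when: {self.done_when}\n"


@dataclass
class Report:
    """Hypothetical report handed back to the caller."""
    exit_code: int
    progress: List[str]
    result: Optional[str]


def delegate(agent_cmd: List[str], brief: Brief,
             on_progress: Callable[[str], None] = print) -> Report:
    # A fresh temporary directory serves as the agent's working directory.
    with tempfile.TemporaryDirectory() as tmp:
        workspace = Path(tmp)
        # Assumption: the agent reads BRIEF.md and writes RESULT.md.
        (workspace / "BRIEF.md").write_text(brief.render(), encoding="utf-8")
        progress = []
        with subprocess.Popen(agent_cmd, cwd=workspace, text=True,
                              stdin=subprocess.DEVNULL,
                              stdout=subprocess.PIPE,
                              stderr=subprocess.STDOUT) as proc:
            # Forward each output line as it arrives so progress is watchable.
            for line in proc.stdout:
                progress.append(line.rstrip("\n"))
                on_progress(progress[-1])
        # Read the result before the workspace is deleted; None if none was written.
        result_file = workspace / "RESULT.md"
        result = result_file.read_text(encoding="utf-8") if result_file.exists() else None
        return Report(proc.returncode, progress, result)


# Hypothetical stand-in for a real agent CLI: reads the brief, writes a result.
STUB_AGENT = [sys.executable, "-c", (
    "from pathlib import Path\n"
    "goal = Path('BRIEF.md').read_text().splitlines()[0]\n"
    "print('read brief', flush=True)\n"
    "Path('RESULT.md').write_text('handled ' + goal)\n"
    "print('wrote result', flush=True)\n"
)]

if __name__ == "__main__":
    task = Brief("Fix the typo in README", ["Touch one file only"], "Typo is gone")
    print(delegate(STUB_AGENT, task).result)
```

A temporary directory only keeps the agent's files apart from yours; it is not a security sandbox. This sketch also suits only a non-interactive CLI, as a TUI expects a terminal rather than a pipe.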

What’s included

delegating-to-agents (Skill): Hand bounded work to another AI agent CLI or TUI (Codex, Cursor, Pi, Claude Code, Hermes) with a complete brief, an isolated workspace, progress updates you can watch, and results reported back up the…

View all plugins

Superpowers

Core skills library for Claude Code: TDD, debugging, collaboration patterns, and proven techniques.

Atlassian

Auto-connect

Search, read and update Jira, Confluence, Bitbucket, Loom and other Atlassian apps with your existing Atlassian permissions.

Supabase

Auto-connect

Manage databases, authentication, and storage.

Linear

Auto-connect

Manage issues, projects, and team workflows in Linear.

monday.com

Auto-connect

monday.com project management & CRM for projects, tasks, portfolios, boards, workflows, milestones, dependencies, forms, dashboards, cross-project portfolio status, and critical paths.

Playwright

Browser automation and end-to-end testing MCP server by Microsoft. Enables Claude to interact with web pages, take screenshots, fill forms, click elements, and perform automated browser testing workflows.
