Delinea Secret Server

Work with Delinea Secret Server and the Delinea Platform from Claude: find and use secrets without exposing passwords, run SQL reports, and manage folders, users, groups, roles and access requests.
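
One way to use a secret without exposing its password is to keep the value on the tool side and return only names and redacted output. This is a minimal sketch of that general pattern, not the plugin's implementation or Delinea's API. The in-memory vault, its contents, `find_secrets`, and `use_secret` are all hypothetical.

```python
from typing import Callable

# Hypothetical in-memory stand-in for a secrets vault (placeholder values).
_VAULT = {"db-admin": "example-password", "smtp-relay": "another-example"}


def find_secrets(term: str) -> list[str]:
    """Hypothetical helper: return matching secret names, never their values."""
    return sorted(name for name in _VAULT if term in name)


def use_secret(name: str, action: Callable[[str], str]) -> str:
    """Hypothetical helper: run an action with the secret, then redact its output."""
    value = _VAULT[name]
    output = action(value)
    # Replace any verbatim echo of the secret before returning the text.
    return output.replace(value, "[REDACTED]")


matches = find_secrets("db")
result = use_secret(matches[0], lambda pw: f"login ok (password={pw})")
print(matches)  # ['db-admin']
print(result)   # login ok (password=[REDACTED])
```

String replacement only catches verbatim echoes, so an encoded or partial copy of the value would slip through this sketch.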

Other plugins

Frontend Design

Frontend design skill for UI/UX implementation.

Superpowers

Core skills library for Claude Code: test-driven development (TDD), debugging, collaboration patterns, and proven techniques.

Code Review

Automated code review for pull requests, using multiple specialized agents and confidence-based scoring.
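
Confidence-based scoring can be pictured as merging the findings from several agents and keeping only the ones that score highly enough. A minimal sketch, using the plugin's 0 to 100 scale and default threshold of 80, plus a highest-score-wins rule for duplicates. That duplicate rule, the `Finding` type, `filter_findings`, and the sample findings are hypothetical rather than the plugin's actual method.

```python
from dataclasses import dataclass


@dataclass(frozen=True)
class Finding:
    """Hypothetical record for one issue reported by one agent."""
    agent: str
    location: str
    issue: str
    confidence: int  # scale: 0 to 100


def filter_findings(findings: list[Finding], threshold: int = 80) -> list[Finding]:
    """Hypothetical filter; 80 is the plugin's default threshold."""
    best: dict[tuple[str, str], Finding] = {}
    for f in findings:
        key = (f.location, f.issue)
        # When agents report the same issue, keep the highest-confidence copy.
        if key not in best or f.confidence > best[key].confidence:
            best[key] = f
    kept = [f for f in best.values() if f.confidence >= threshold]
    # Most confident findings come first.
    return sorted(kept, key=lambda f: f.confidence, reverse=True)


# Illustrative input only.
reported = filter_findings([
    Finding("bugs", "app.py:10", "possible None access", 90),
    Finding("style", "app.py:10", "possible None access", 70),
    Finding("style", "app.py:22", "unclear name", 40),
])
print([(f.agent, f.location) for f in reported])  # [('bugs', 'app.py:10')]
```

Raising the threshold trades recall for fewer false positives in the review.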

Context7

Upstash's Context7 MCP server for up-to-date documentation lookup. Connects to Context7's hosted remote MCP server (https://mcp.context7.com/mcp) to pull version-specific documentation and code examples directly from source repositories into your LLM context. No local Node.js or npx is required. Authenticate with Context7 when prompted.
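
Because the server is hosted, a client entry for it needs a URL rather than a local launch command. A minimal sketch that builds such an entry as JSON. The URL is Context7's hosted endpoint, while the `mcpServers`, `type`, and `url` keys and the `context7` label are assumptions about the client's config format and may differ from what the plugin ships.

```python
import json

# Assumption: the client reads an "mcpServers" map with "type" and "url" keys.
config = {
    "mcpServers": {
        "context7": {  # hypothetical label for this server entry
            "type": "http",  # remote transport, so no command such as npx
            "url": "https://mcp.context7.com/mcp",
        }
    }
}

# Serialize the entry as indented JSON for a config file.
config_json = json.dumps(config, indent=2)
print(config_json)
```

The sketch stores no credentials, since authentication happens when Context7 prompts for it.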

Code Simplifier

Agent that simplifies and refines code for clarity, consistency, and maintainability while preserving its functionality.

Playwright

Microsoft's MCP server for browser automation and end-to-end testing. Lets Claude interact with web pages, take screenshots, fill forms, click elements, and run automated browser testing workflows.
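
An MCP client drives browser actions like these by sending JSON-RPC 2.0 `tools/call` requests. A minimal sketch that builds (but does not send) a navigate-then-screenshot sequence. The tool names `browser_navigate` and `browser_take_screenshot`, their arguments, and the target URL are assumptions, and `tool_call` is a hypothetical helper.

```python
import itertools
import json

_ids = itertools.count(1)  # each request gets a new, increasing id


def tool_call(name: str, arguments: dict) -> dict:
    """Hypothetical helper: build one MCP tools/call request."""
    return {
        "jsonrpc": "2.0",
        "id": next(_ids),
        "method": "tools/call",
        "params": {"name": name, "arguments": arguments},
    }


# Assumption: these tool names and arguments match what the server exposes.
requests = [
    tool_call("browser_navigate", {"url": "https://example.com"}),
    tool_call("browser_take_screenshot", {}),
]

for request in requests:
    print(json.dumps(request))
```

A client can confirm the real tool names and argument schemas with a `tools/list` request before calling them.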