Delulus Director

Course guidance for students of the Delulus Productions filmmaking course: story, Script Draft, characters, directing, performance, editing and video prompts.

What’s included

  • Delulus Director: Connects to director.delulus.productions

  • course-routing: Use for Delulus Productions course work with the Delulus Director connector: developing ideas, story and the Beat Map, the Script Draft, characters and Midjourney prompts, acting, editing, and writing…

Other plugins

Canva

Auto-connect

Search, create, autofill, and export Canva designs

Figma

Auto-connect

Generate diagrams and better code from Figma context

Frontend Design

Frontend design skill for UI/UX implementation

vidIQ

Research and create for YouTube, Instagram & TikTok

Adobe

Design, combine, and edit with Adobe pro tools

Design

Accelerate design workflows: critique, design system management, UX writing, accessibility audits, research synthesis, and dev handoff. From exploration to pixel-perfect specs.
