Denodo MCP Connector

Connect Claude Desktop to a Denodo Virtual DataPort database via MCP

This extension connects Claude Desktop to a running Denodo MCP Server so that Claude can query Denodo Virtual DataPort databases. It supports three authentication modes:

  • (1) Basic Auth: enter a username and password.
  • (2) OAuth bearer token: paste a static JWT, optionally with automatic refresh via a refresh token grant.
  • (3) OAuth Authorization Code flow: log in through a browser window that the connector opens; the connector then refreshes tokens silently. Public clients use PKCE.

The extension requires a running, reachable Denodo MCP Server (v9, build 20260317 or later).
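
The three authentication modes can be sketched as the HTTP values a client would build under the standard specifications (RFC 7617 for Basic Auth, RFC 6749 and RFC 6750 for OAuth, RFC 7636 for PKCE). This is a minimal sketch, not the connector's own code. All function names, the endpoint URL, the client ID, and the redirect URI are hypothetical.

```python
import base64
import hashlib
import secrets
from urllib.parse import urlencode

# All helper names below are hypothetical, for illustration only.


def basic_auth_header(username: str, password: str) -> dict:
    """Mode 1: base64-encode "username:password" (encoding, not encryption)."""
    raw = f"{username}:{password}".encode("utf-8")
    return {"Authorization": "Basic " + base64.b64encode(raw).decode("ascii")}


def bearer_auth_header(access_token: str) -> dict:
    """Modes 2 and 3: send the access token (e.g. a JWT) as a bearer token."""
    return {"Authorization": f"Bearer {access_token}"}


def refresh_request_body(refresh_token: str, client_id: str) -> str:
    """Form body POSTed to the token endpoint to obtain a new access token."""
    return urlencode({
        "grant_type": "refresh_token",
        "refresh_token": refresh_token,
        "client_id": client_id,
    })


def pkce_challenge(verifier: str) -> str:
    """S256 challenge: unpadded base64url of SHA-256(verifier)."""
    digest = hashlib.sha256(verifier.encode("ascii")).digest()
    return base64.urlsafe_b64encode(digest).rstrip(b"=").decode("ascii")


def authorization_url(endpoint: str, client_id: str, redirect_uri: str,
                      state: str, verifier: str) -> str:
    """Mode 3, step 1: URL opened in the browser; carries only the challenge."""
    return endpoint + "?" + urlencode({
        "response_type": "code",
        "client_id": client_id,
        "redirect_uri": redirect_uri,
        "state": state,
        "code_challenge": pkce_challenge(verifier),
        "code_challenge_method": "S256",
    })


def code_exchange_body(code: str, client_id: str, redirect_uri: str,
                       verifier: str) -> str:
    """Mode 3, step 2: trade the returned code plus the verifier for tokens."""
    return urlencode({
        "grant_type": "authorization_code",
        "code": code,
        "client_id": client_id,
        "redirect_uri": redirect_uri,
        "code_verifier": verifier,
    })


if __name__ == "__main__":
    # 32 random bytes give a 43-character verifier, the minimum PKCE length.
    demo_verifier = secrets.token_urlsafe(32)
    # Hypothetical endpoint, client ID, and redirect URI.
    print(authorization_url("https://idp.example.com/authorize", "demo-client",
                            "http://localhost:8080/callback",
                            secrets.token_urlsafe(16), demo_verifier))
```

PKCE matters for a public client because it cannot keep a client secret. With S256, only the hash travels through the browser, so an intercepted authorization code cannot be redeemed without the verifier.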

Tools

  • get_database_schema
  • get_view_names
  • get_view_schema
  • run_vql_query
  • validate_vql_query
  • <database_name>_query_<tagged_view_name>

Only use plugins from developers you trust. Anthropic does not control which tools developers make available and cannot verify that they will work as intended or that they won’t change.

Other plugins

Google Drive

Search, read, and upload files instantly

By Google

Gmail

Draft replies, summarize threads, and search your inbox

By Google

Google Calendar

Manage your schedule and coordinate meetings effortlessly

By Google

Microsoft 365

Access SharePoint, OneDrive, Outlook, and Teams directly in Claude

By Anthropic

Canva

Auto-connect

Search, create, autofill, and export Canva designs

By Canva

Slack

Auto-connect

Send messages, create canvases, and fetch Slack data

By Slack
