Deploy on AWS

Deploy applications to AWS with architecture recommendations, cost estimates, and infrastructure-as-code (IaC) deployment. Generate validated AWS architecture diagrams as draw.io XML.

  • Installs: 10,426

Deploy applications to AWS through a guided five-stage workflow without leaving your editor: analyze your codebase, receive service recommendations, get monthly cost estimates, generate infrastructure as code (CDK or CloudFormation), and run the deployment. The plugin defaults to dev-sized configurations, makes straightforward decisions automatically, and prompts you only when a choice is genuinely ambiguous.

The plugin relies on three MCP servers: awsknowledge for architecture validation and AWS documentation, awspricing for real-time cost calculations, and awsiac for infrastructure-as-code best practices. It applies security defaults during code generation and runs a security check before every deployment.

How to use: Trigger the deploy skill with a natural-language prompt such as "deploy to AWS", "host on AWS", "estimate AWS cost", or "generate infrastructure". For production workloads, specify "production-ready" to get redundant, multi-AZ configurations instead of the default minimal setup. The plugin requires the AWS CLI with configured credentials.
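
As a minimal sketch, the snippet below shows one way to confirm the AWS CLI prerequisite.

```python
import shutil
import subprocess


def has_aws_credentials() -> bool:
    """Hypothetical helper: True if the AWS CLI is installed and can authenticate."""
    if shutil.which("aws") is None:
        return False
    # get-caller-identity exits with a nonzero status when credentials are missing or invalid.
    result = subprocess.run(["aws", "sts", "get-caller-identity"], capture_output=True)
    return result.returncode == 0
```

Calling has_aws_credentials() before the first prompt would surface a missing CLI or invalid credentials early.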

Other plugins

Frontend Design

Frontend design skill for UI/UX implementation

Superpowers

Core skills library for Claude Code: TDD, debugging, collaboration patterns, and proven techniques

Code Review

Automated code review for pull requests using multiple specialized agents with confidence-based scoring

Context7

Upstash Context7 MCP server for up-to-date documentation lookup. Connects to Context7's hosted remote MCP server (https://mcp.context7.com/mcp) to pull version-specific documentation and code examples directly from source repositories into your LLM context. No local Node.js or npx is required. Authenticate with Context7 when prompted.

Code Simplifier

Agent that simplifies and refines code for clarity, consistency, and maintainability while preserving functionality

Playwright

Browser automation and end-to-end testing MCP server by Microsoft. Enables Claude to interact with web pages, take screenshots, fill forms, click elements, and perform automated browser testing workflows.