Descope

Descope authentication skills: integration, Auth0/Okta/WorkOS/Stytch/PingOne/Frontegg/FusionAuth migration, Terraform, FGA authorization schemas, security review, BYOS custom UI, and Descope flows

  • Developer tier: Verified. Verified plugins come from developers whose identity Anthropic has verified.
  • Categories: Engineering, APIs, Code

What’s included

  • auth-review: Static security review for authentication and authorization vulnerabilities. Use when the user invokes /auth-review, asks to audit auth, find identity breaches, review access control, hunt for IDOR/BO…
  • auth0-to-descope: Use this skill whenever anyone asks about migrating from Auth0 to Descope, whether they're a developer doing it themselves or a technical lead evaluating the move. Triggers on: "how do I migrate from…
  • azure-ad-b2c-to-descope: Use this skill whenever anyone asks about migrating from Azure AD B2C (Azure Active Directory B2C) to Descope, whether they're a developer doing it themselves or a technical lead evaluating the move.…
  • descope-auth: Integrate Descope authentication into applications. Use when implementing login, signup, passwordless auth (OTP, Magic Link, Passkeys), OAuth, SSO, or MFA. Detects framework and provides targeted guid…
  • descope-byos-builder: Use when building React "Bring Your Own Screen" (BYOS) custom UI on top of a Descope flow. Reads the flow JSON (through the Descope MCP Server when connected, otherwise from Console exports), extract…
  • descope-fga-schema: Author, edit, or apply a Descope FGA schema using the ReBAC/ABAC DSL. Use this skill whenever the user asks to create a new FGA schema, modify an existing one, add types/relations/permissions/conditio…
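
Two of these skills, auth-review and descope-fga-schema, touch the same underlying question: is this user allowed to act on this object? The minimal sketch below contrasts an IDOR (insecure direct object reference) bug with a relationship-based (ReBAC) check that closes it. It is plain Python, not the Descope FGA DSL or SDK, and every name in it (PERMISSIONS, RelationStore, DOCUMENTS, the relations, the users, and both handlers) is hypothetical.

```python
# Illustrative only: not the Descope FGA DSL or SDK. All names are hypothetical.
from dataclasses import dataclass, field

# Hypothetical schema: each permission lists the relations that grant it.
PERMISSIONS = {
    "can_view": {"owner", "viewer"},
    "can_edit": {"owner"},
}

# Hypothetical data, keyed by resource ID.
DOCUMENTS = {"doc:1": "Alice's notes", "doc:2": "Bob's notes"}


@dataclass
class RelationStore:
    """Holds (resource, relation, user) tuples."""

    tuples: set = field(default_factory=set)

    def add(self, resource: str, relation: str, user: str) -> None:
        self.tuples.add((resource, relation, user))

    def check(self, resource: str, permission: str, user: str) -> bool:
        # Unknown permissions map to no relations, so the check denies by default.
        relations = PERMISSIONS.get(permission, set())
        return any((resource, rel, user) in self.tuples for rel in relations)


def get_document_unsafe(user: str, doc_id: str) -> str:
    # IDOR: the caller-supplied ID is trusted and `user` is never consulted.
    return DOCUMENTS[doc_id]


def get_document(store: RelationStore, user: str, doc_id: str) -> str:
    # Object-level check: the user needs a relation that grants can_view.
    if not store.check(doc_id, "can_view", user):
        raise PermissionError(f"{user} may not view {doc_id}")
    return DOCUMENTS[doc_id]


store = RelationStore()
store.add("doc:1", "owner", "alice")
store.add("doc:1", "viewer", "bob")
store.add("doc:2", "owner", "bob")
```

With these tuples, get_document_unsafe hands doc:2 to alice, while get_document refuses because she holds no relation on it. Keeping permissions separate from relations means a rule change edits the schema rather than every handler.
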

Other plugins

Superpowers

Core skills library for Claude Code: TDD, debugging, collaboration patterns, and proven techniques

Supabase

Auto-connect

Manage databases, authentication, and storage

Cloudflare

Build websites and applications, and manage your Cloudflare account

Playwright

Browser automation and end-to-end testing MCP server by Microsoft. Enables Claude to interact with web pages, take screenshots, fill forms, click elements, and perform automated browser testing workflows.

Atlassian

Auto-connect

Search, read and update Jira, Confluence, Bitbucket, Loom and other Atlassian apps with your existing Atlassian permissions.

Figma

Auto-connect

Generate diagrams and better code from Figma context
