Descript

Transcribe, edit, clean up, and clip videos and podcasts

Descript is a video and podcast editor that you control from Claude. Start from a file, a link, or your Descript drive, and describe what you want: clean up a podcast episode, cut an interview down to its best moments, or turn a webinar into short social clips for TikTok, Instagram, or YouTube. Underlord, Descript’s AI editor, makes each edit in a Descript project that you can open and finish by hand.

Key features:

- Edit video by transcript. Ask Claude to cut a section by what was said, trim an intro, or remove a retake.

- Clean up audio. Remove filler words and long pauses, and reduce background noise with Studio Sound.

- Make social clips. Find the strongest moments in a long recording and cut vertical clips with captions and speaker cropping.

- Caption and translate. Add captions to any video and translate subtitles into more than 60 languages.

- Polish the cut. Add titles, lower thirds, animated text, and b-roll. Blur or replace the background, and fix eye contact so the speaker looks directly into the camera.

- Add background music and sound effects. Put music in the intro, lower its volume when someone starts speaking, or add stock sound effects.

- Search and summarize. Find recordings in your Descript drive, summarize what was said, and draft show notes from the transcript.

- Publish and export. Create a shareable video link, export SRT subtitles, or send an editable timeline to Premiere Pro, DaVinci Resolve, or Final Cut Pro.
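
To picture how editing by transcript and removing fillers and pauses can work, here is a minimal sketch, assuming a transcript with a start and end time for every word. It turns the words into a list of time ranges to keep. The `Word` type, the `keep_ranges` function, the filler list, the one-second pause threshold, and the sample words are all hypothetical; this is an illustration of the idea, not Descript’s implementation or API.

```python
from dataclasses import dataclass

# Assumptions: illustrative filler list and pause threshold, not Descript's values.
FILLERS = {"um", "uh"}
MAX_PAUSE = 1.0  # seconds


@dataclass
class Word:
    """Hypothetical transcript word with timestamps in seconds."""
    text: str
    start: float
    end: float


def keep_ranges(words, max_pause=MAX_PAUSE):
    """Return (start, end) ranges to keep, skipping fillers and long pauses."""
    ranges = []
    can_extend = False  # True when the previous word was kept
    for word in words:
        if word.text.lower().strip(".,?!") in FILLERS:
            can_extend = False  # force a cut around the filler
            continue
        if can_extend and word.start - ranges[-1][1] <= max_pause:
            # Short gap: grow the current range to include this word.
            ranges[-1] = (ranges[-1][0], word.end)
        else:
            # First word, after a filler, or after a long pause: new range.
            ranges.append((word.start, word.end))
        can_extend = True
    return ranges


# Hypothetical sample: one filler and one long pause.
sample = [
    Word("So,", 0.0, 0.3),
    Word("um,", 0.4, 0.7),
    Word("welcome", 0.8, 1.2),
    Word("back", 1.3, 1.6),
    Word("everyone.", 3.5, 4.0),
]
print(keep_ranges(sample))  # [(0.0, 0.3), (0.8, 1.6), (3.5, 4.0)]
```

Everything outside the returned ranges would be cut. A real editor would likely leave a little padding around each cut so the speech still sounds natural.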

Try asking:

- “Remove the ums and long pauses, then cut this to 3 minutes.”

- “Find the three best moments in this interview and make vertical clips with captions.”

- “Make a 30-second promo from my footage, with music and b-roll.”

- “Add Spanish subtitles and export the SRT file.”
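
The last prompt asks for an SRT file: plain text made of numbered cues, each with a time range and the subtitle text, separated by blank lines. A minimal sketch of that layout follows. The `srt_time` and `to_srt` helpers and the sample Spanish lines are hypothetical and only show the general format, not the exact file Descript exports.

```python
def srt_time(seconds):
    """Hypothetical helper: format seconds as HH:MM:SS,mmm."""
    ms = round(seconds * 1000)
    hours, ms = divmod(ms, 3_600_000)
    minutes, ms = divmod(ms, 60_000)
    secs, ms = divmod(ms, 1000)
    return f"{hours:02d}:{minutes:02d}:{secs:02d},{ms:03d}"


def to_srt(cues):
    """Hypothetical helper: render (start, end, text) cues as SRT text."""
    blocks = [
        f"{index}\n{srt_time(start)} --> {srt_time(end)}\n{text}\n"
        for index, (start, end, text) in enumerate(cues, start=1)
    ]
    # Each block ends in a newline, so joining on one more leaves a blank line.
    return "\n".join(blocks)


# Assumption: made-up subtitle lines and timings, for illustration only.
cues = [(0.5, 2.0, "Hola a todos."), (2.5, 4.25, "Bienvenidos de nuevo.")]
print(to_srt(cues))
```

Note that SRT timestamps use a comma, not a period, before the milliseconds.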

Tools:

- prompt_project_agent
- transcribe_audio_video
- import_media
- publish_project
- create_social_clips
- export_transcript
- export_timeline
- search_drive
- list_projects
- get_project
- import_drive_media
- list_folders
- get_drive_info
- open_descript
- import-claude-motion-from-url
- wait_for_job
- list_jobs
- cancel_job
- report_upload_status
- send_feedback

Only use plugins from developers you trust. Anthropic does not control which tools developers make available and cannot verify that they will work as intended or that they won’t change.
