Descript

Descript is a video and podcast editor you direct from Claude. Describe what you want: clean up a podcast episode, cut an interview down to its best moments, or turn a webinar into short social clips. Descript can transcribe recordings, remove filler words and retakes, improve audio, add captions, and apply brand styles. Then publish the video, export captions or a timeline for another editor, or open the project in the Descript editor to finish by hand.

What’s included

  • article-to-video: Turns a blog post, article, or newsletter into a short video with its key points as on-screen text over stock b-roll and music, made for sound-off feeds like LinkedIn and Instagram.
  • batch-edit-recordings: Runs one edit across many recordings, like cleaning up every episode in a folder or making vertical versions of a series. Tests it on the first recording, then runs the rest and reports links. Use whe…
  • create-clips: Clips the best moments of a long podcast, interview, or livestream into captioned TikToks, Reels, and YouTube Shorts, or audiograms for audio-only podcasts. Use when someone says "clip this episode" o…
  • create-social-ad: Makes a 15 to 60 second ad or promo for Reels, TikTok, Shorts, or LinkedIn from the user's own footage, product shots, or testimonials. Writes the hook and on-screen text, then cuts the ad. Use when s…
  • edit-podcast-recording: Turns a raw podcast or interview into a finished episode. Removes filler words, retakes, and pre-show chatter, and adds the user's intro, outro, or music. Video shows also get speaker cuts and lower-t…
  • edit-talking-head-video: Turns a raw talking-head recording, like a vlog, tutorial, or course lesson, into a finished video. Removes retakes and filler words, tightens the pacing, and adds layouts, lower-thirds, and b-roll fr…

Other plugins

Adobe

Design, combine, and edit with Adobe pro tools

Small Business

Pre-built small business workflows to help you run and grow your business. Supports most of the tools you already use. You approve every step that touches money or customers. Install it, then ask Claude to help you get onboarded.

Miro

Access and create new content on Miro boards

Google Drive

Search, read, and upload files instantly

Microsoft 365

Access SharePoint, OneDrive, Outlook, and Teams directly in Claude

Canva

Search, create, autofill, and export Canva designs
