Descrybe Legal Engine

Ground your work in clean, structured U.S. primary law

The Descrybe Connector gives Claude access to legal research tools for working with primary law. It can help analyze a research question; search cases by legal concept or exact wording; find cases from citations or messy references; extract authorities from pasted text; retrieve summaries, case PDFs, and focused opinion passages; search statutes and regulations; check a case's treatment status; find citing cases; and verify quoted language against known cases.

Tools

  • analyze_legal_question
  • search_cases_by_concept
  • search_case_text
  • find_case_from_reference
  • extract_case_references
  • get_case_details
  • get_case_pdf
  • get_case_passages
  • get_case_summary
  • search_laws_and_rules
  • check_case_status
  • find_cases_that_cite
  • verify_quote

Only use plugins from developers you trust. Anthropic does not control which tools developers make available and cannot verify that they will work as intended or that they won’t change.

Other plugins

Vercel

Analyze, debug, and manage projects and deployments

By Vercel

Context7

Up-to-date docs for LLMs and AI code editors

By Context7

Stripe

Payment processing and financial infrastructure tools

By Stripe

Microsoft Learn

Search trusted Microsoft docs to power your development

By Microsoft

CoCounsel Legal

Thomson Reuters CoCounsel Legal, in Claude

By Thomson Reuters

Midpage Legal Research

Research US case law, statutes, and regulations, plus live dockets from federal and state courts.

By Midpage
