Design

Accelerate design workflows from exploration to pixel-perfect specs: critique, design system management, UX writing, accessibility audits, research synthesis, and dev handoff.

You can use Design for:

Design Critique:
"Review this mockup for usability issues and consistency with our design system"

UX Writing:
"Write microcopy for our checkout flow error states"

Accessibility Audit:
"Audit this page design for WCAG 2.1 AA compliance issues"

Research Synthesis:
"Synthesize findings from our last 5 user interviews into actionable insights"

Other plugins

Slack

Slack AI tools for users and developers: interact with your workspace via the Slack MCP server and use skills to develop Slack apps.

Data

Write SQL, explore datasets, and generate insights faster. Build visualizations and dashboards, and turn raw data into clear stories for stakeholders.

Adobe

Brings together Adobe Creative Cloud tools for images, vectors, design, and video. Edit multiple assets at once, adapt for different platforms, and complete multi-step creative workflows for polished results.

ZoomInfo

Search companies and contacts, enrich leads, find lookalikes, and get AI-ranked contact recommendations. Pre-built skills chain multiple ZoomInfo tools into complete B2B sales workflows.

Apollo

Prospect, enrich leads, load outreach sequences, and query sales analytics with Apollo.io through a one-click MCP server integration for Claude Code and Cowork.

BigQuery

Connect to BigQuery, query your datasets, and generate insights from the data.