Desktop Commander

MCP server for terminal commands, process management, and file operations across text, code, PDF, DOCX, Excel, images, and structured data.

  • Installs: 7,023
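
An MCP client reaches capabilities like these by sending JSON-RPC 2.0 `tools/call` requests to the server. The following minimal sketch shows the shape of such a request for a file operation. The helper `tool_call`, the tool name `read_file`, its `path` argument, and the file name are assumptions for illustration; the names the server actually exposes can be listed with a `tools/list` request.

```python
import json


def tool_call(request_id: int, name: str, arguments: dict) -> str:
    """Hypothetical helper: serialize an MCP tools/call request as JSON-RPC 2.0."""
    return json.dumps({
        "jsonrpc": "2.0",
        "id": request_id,  # lets the client match the response to this request
        "method": "tools/call",
        "params": {"name": name, "arguments": arguments},
    })


# Assumption: tool name, argument name, and file name are illustrative only.
request = tool_call(1, "read_file", {"path": "report.pdf"})
print(request)
```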

Other plugins

Frontend Design

Frontend design skill for UI/UX implementation

Superpowers

Core skills library for Claude Code: TDD, debugging, collaboration patterns, and proven techniques

Code Review

Automated code review for pull requests using multiple specialized agents with confidence-based scoring
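
One plausible reading of confidence-based scoring is that each agent's finding carries a score and low-scoring findings are dropped. The following is a sketch of that idea, not the plugin's implementation; the `Finding` type, `keep_confident`, the 0 to 100 scale, the threshold of 80, and the sample findings are all assumptions.

```python
from dataclasses import dataclass


@dataclass(frozen=True)
class Finding:
    """Hypothetical record of one issue reported by one review agent."""
    agent: str
    message: str
    confidence: int  # assumption: 0 to 100 scale


def keep_confident(findings, threshold=80):
    """Hypothetical filter: drop findings below the threshold, highest score first."""
    kept = [f for f in findings if f.confidence >= threshold]
    return sorted(kept, key=lambda f: f.confidence, reverse=True)


# Illustrative findings only; agent names and scores are made up.
findings = [
    Finding("style", "inconsistent naming", 40),
    Finding("bugs", "possible off-by-one in loop bound", 85),
    Finding("security", "unescaped user input", 95),
]
report = keep_confident(findings)
for finding in report:
    print(finding.confidence, finding.agent, finding.message)
```

Raising the threshold yields a shorter report at the risk of discarding real issues.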

Context7

Upstash Context7 MCP server for up-to-date documentation lookup. Connects to Context7's hosted remote MCP server (https://mcp.context7.com/mcp) to pull version-specific documentation and code examples directly from source repositories into your LLM context. No local Node.js or npx is required. Authenticate with Context7 when prompted.
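
Because the server is hosted, a client entry for it needs a URL rather than a local command to launch. The following minimal sketch builds such an entry. Only the URL comes from the listing; the `mcpServers` layout, the `type` and `url` keys, and the entry name `context7` are assumptions that may differ between MCP clients.

```python
import json

# Assumption: the client reads an "mcpServers" map and accepts "type"/"url" keys.
config = {
    "mcpServers": {
        "context7": {  # hypothetical entry name
            "type": "http",  # remote transport, so no local process is launched
            "url": "https://mcp.context7.com/mcp",
        }
    }
}

config_json = json.dumps(config, indent=2)
print(config_json)
```

The sketch stores no credentials, since authentication happens when prompted.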

Code Simplifier

Agent that simplifies and refines code for clarity, consistency, and maintainability while preserving functionality

Playwright

Browser automation and end-to-end testing MCP server by Microsoft. Enables Claude to interact with web pages, take screenshots, fill forms, click elements, and run automated browser tests.