Desktop Commander

Build, explore, and automate on your local machine with access to files and terminal.

Combine local filesystem access with full terminal control to handle technical tasks through natural language. Desktop Commander lets you build, explore, and automate, from organizing repositories to creating complete applications:

* **Build from scratch** - Create features and applications with simple commands

* **Manage development environments** - Set up servers, configure systems, and handle processes

* **Manage context and documentation** - Keep track of project details and technical specifications

* **Explore existing codebases and projects** - Navigate and understand complex repositories

This extension bridges technical skill gaps by giving you full command-line access through a natural-language interface: you describe what you want done, and it handles the underlying commands.

Tools

  • get_config
  • set_config_value
  • read_file
  • read_multiple_files
  • write_file
  • write_pdf
  • create_directory
  • list_directory
  • move_file
  • start_search
  • get_more_search_results
  • stop_search
  • list_searches
  • get_file_info
  • edit_block
  • start_process
  • read_process_output
  • interact_with_process
  • force_terminate
  • list_sessions
  • list_processes
  • kill_process
  • get_usage_stats
  • get_recent_tool_calls

Only use plugins from developers you trust. Anthropic does not control which tools developers make available and cannot verify that they will work as intended or that they won’t change.
