Desktop Steward

Let Claude work with your files safely through the Desktop Steward app on your computer: tidy and find files, fill in and sign PDFs, read bank statements and bills, find deadlines, and check messages for scams. It asks before doing anything risky, and every change can be undone. Works with the free Desktop Steward app.

What’s included

  • Desktop Steward: Connects to relay.desktopsteward.com

  • desktop-steward: Work with files and paperwork on the user's computer through Desktop Steward. Use when the user asks to tidy or sort a folder, find duplicate photos, free disk space, find documents by topic, fill in…

Small Business

Pre-built small business workflows to help you run and grow your business. Supports most of the tools you already use. You approve every step that touches money or customers. Install it, then ask Claude to help you get onboarded.

Google Drive

Search, read, and upload files instantly.

Microsoft 365

Access SharePoint, OneDrive, Outlook, and Teams directly in Claude.

Slack

Auto-connect

Send messages, create canvases, and fetch Slack data.

Notion

Auto-connect

Connect your Notion workspace to search it, update it, and power workflows across tools.

Atlassian

Auto-connect

Search, read, and update Jira, Confluence, Bitbucket, Loom, and other Atlassian apps with your existing Atlassian permissions.
