DevExpress Blazor Components

DevExpress Blazor skills: AI Chat, Charts, Gauges, Grid, TreeList, Pivot Table, Scheduler, ComboBox, Ribbon, and Toolbar.

  • Developer tier: Verified (verified plugins come from developers whose identity Anthropic has verified)
  • Categories: Engineering, Code

What’s included

  • Dxdocs: Connects to api.devexpress.com

  • devexpress-blazor-ai-chat: Generate and configure DevExpress Blazor AI Chat (DxAIChat), an AI-powered chat UI for Blazor apps. Use for building conversational assistants, integrating providers (OpenAI, Azure OpenAI, Ollama, or…
  • devexpress-blazor-charts: Generate and configure DevExpress Blazor Charts (DxChart, DxPieChart, DxPolarChart) for common chart types (line/bar/area/pie/donut/scatter/bubble/financial), data binding, axes, series, labels, toolt…
  • devexpress-blazor-combobox: Build and configure the DevExpress Blazor ComboBox (DxComboBox), a drop-down/select editor for Blazor Server, WebAssembly, and Hybrid apps. Use for data binding (sync/async), searching/filtering, gro…
  • devexpress-blazor-gauges: Generate and configure DevExpress Blazor visualization components such as DxBarGauge, DxRangeSelector, DxSankey, DxSparkline, and DxMap. Use when building dashboards with gauges and range selection, S…
  • devexpress-blazor-grid: Build and configure the DevExpress Blazor Grid (DxGrid), a full-featured data grid for Blazor Server, WebAssembly, and Hybrid apps. Use when binding tabular data (IEnumerable/IQueryable/EF Core/serve…
  • devexpress-blazor-pivot-table: Build and configure the DevExpress Blazor Pivot Table (DxPivotTable), an interactive pivot grid / cross-tab analysis component for Blazor. Use for pivot-style row/column aggregation (sum/count/avg/mi…
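
The pivot-style row/column aggregation named in the Pivot Table entry can be illustrated with a minimal sketch in plain Python. It shows only the general cross-tab idea, not the DxPivotTable API or its implementation. The pivot function, the field names, and the sample records are all hypothetical.

```python
from collections import defaultdict
from statistics import mean

# The three aggregations named in full in the skill description.
AGGREGATES = {"sum": sum, "count": len, "avg": mean}


def pivot(records, row_field, col_field, value_field, agg="sum"):
    """Hypothetical helper (not a DevExpress API): build a cross-tab."""
    # Collect the values that fall into each (row, column) cell.
    cells = defaultdict(list)
    for record in records:
        key = (record[row_field], record[col_field])
        cells[key].append(record[value_field])

    # Reduce each cell's values to one number with the chosen aggregate.
    table = defaultdict(dict)
    for (row, col), values in cells.items():
        table[row][col] = AGGREGATES[agg](values)
    return dict(table)


# Hypothetical sample data, for illustration only.
sales = [
    {"region": "East", "quarter": "Q1", "amount": 100},
    {"region": "East", "quarter": "Q1", "amount": 50},
    {"region": "East", "quarter": "Q2", "amount": 70},
    {"region": "West", "quarter": "Q1", "amount": 30},
]

print(pivot(sales, "region", "quarter", "amount"))
# {'East': {'Q1': 150, 'Q2': 70}, 'West': {'Q1': 30}}
```

In this sketch, a row/column pair with no records (West, Q2) is left out of the result rather than reported as zero.
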

Other plugins

Superpowers

Core skills library for Claude Code: TDD, debugging, collaboration patterns, and proven techniques

Supabase

Auto-connect

Manage databases, authentication, and storage

Cloudflare

Build websites and applications, and manage your Cloudflare account

Playwright

Browser automation and end-to-end testing MCP server by Microsoft. Enables Claude to interact with web pages, take screenshots, fill forms, click elements, and perform automated browser testing workflows.

Atlassian

Auto-connect

Search, read and update Jira, Confluence, Bitbucket, Loom and other Atlassian apps with your existing Atlassian permissions.

Figma

Auto-connect

Generate diagrams and better code from Figma context
