DevExpress Office & PDF File API

DevExpress Office File API skills: Spreadsheet, Word Processing, legacy PDF, new PDF (CTP), Presentation, Barcode, Unit Conversion, Excel Export, Zip, and AI-Powered Extensions for headless .NET document automation.

What’s included

  • Dxdocs: Connects to api.devexpress.com

  • devexpress-office-file-api-ai-powered-extensions: Build .NET applications with the DevExpress AI-Powered Extensions for Office File API to add NLP-powered document processing capabilities: proofreading, translation, and text transformation for Word…
  • devexpress-office-file-api-barcode: Build .NET applications with the DevExpress Barcode Generation API for generating barcode images programmatically. Use when generating QR codes, Data Matrix, Code 128, EAN, UPC, PDF417, Aztec, GS1 bar…
  • devexpress-office-file-api-excel-export: Build .NET applications with the DevExpress Excel Export Library for streaming generation of Excel files with low memory footprint. Use when generating large Excel reports, writing rows sequentially,…
  • devexpress-office-file-api-pdf: Build .NET applications with the DevExpress PDF Document API for creating, reading, editing, merging, signing, and extracting content from PDF files programmatically. Use when working with PDF documen…
  • devexpress-office-file-api-pdf-new: Create, load, modify, secure, and print PDF documents using the new DevExpress.Docs.Pdf API, a modern object-oriented DOM approach for .NET. Use for any PDF task in a project that references the DevE…
  • devexpress-office-file-api-presentation: Build .NET applications with the DevExpress Presentation API for creating, reading, modifying, and exporting PowerPoint presentations programmatically without Microsoft Office. Use when working with .…

Atlassian

Auto-connect

Search, read and update Jira, Confluence, Bitbucket, Loom and other Atlassian apps with your existing Atlassian permissions.

Superpowers

Core skills library for Claude Code: TDD, debugging, collaboration patterns, and proven techniques.

Supabase

Auto-connect

Manage databases, authentication, and storage.

Linear

Auto-connect

Manage issues, projects, and team workflows in Linear.

Cloudflare

Build websites and applications, and manage your Cloudflare account.

Playwright

Browser automation and end-to-end testing MCP server by Microsoft. Enables Claude to interact with web pages, take screenshots, fill forms, click elements, and perform automated browser testing workflows.
