DevRev

Search and update your company's knowledge graph

Interact with your DevRev workspace to search your enterprise knowledge graph and manage customer-product relationships. Query and update issues, tickets, enhancements, and customer data.

Tools

  • create_issue
  • update_issue
  • get_issue
  • list_issues
  • create_ticket
  • update_ticket
  • get_ticket
  • get_enhancement
  • update_enhancement
  • list_enhancements
  • get_part
  • hybrid_search
  • get_org_user
  • fetch_object_context

Only use plugins from developers you trust. Anthropic does not control which tools developers make available and cannot verify that they will work as intended or that they won’t change.
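
Because a developer can change the tool set, one cautious approach is to require approval for anything that may write data or that has not been reviewed. Here is a small sketch of such a check, which asks for approval on the create_ and update_ tools and on any tool name not in the list. The names REVIEWED_TOOLS, WRITE_PREFIXES, and needs_approval are hypothetical and are not part of Claude or DevRev.

```python
# Hypothetical allowlist: the tool names shown in this listing.
REVIEWED_TOOLS = frozenset({
    "create_issue", "update_issue", "get_issue", "list_issues",
    "create_ticket", "update_ticket", "get_ticket",
    "get_enhancement", "update_enhancement", "list_enhancements",
    "get_part", "hybrid_search", "get_org_user", "fetch_object_context",
})

# Tools with these prefixes always need approval in this check.
WRITE_PREFIXES = ("create_", "update_")


def needs_approval(tool_name: str) -> bool:
    """Hypothetical check: True if a person should confirm the call first."""
    if tool_name not in REVIEWED_TOOLS:
        # A new or renamed tool has not been reviewed, so ask first.
        return True
    return tool_name.startswith(WRITE_PREFIXES)


# Reviewed tools that would still prompt for confirmation.
write_tools = sorted(t for t in REVIEWED_TOOLS if needs_approval(t))
print(write_tools)
```

Treating unknown names as needing approval covers added or renamed tools. It cannot detect a tool whose behavior changes under the same name, so it does not replace trusting the developer.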

Other plugins

Google Drive

Search, read, and upload files instantly

By Google

Opus Growth

Manage Google Ads, Meta Ads, Microsoft Advertising, TikTok Ads, LinkedIn Ads, ChatGPT Ads, Apple Ads, Snapchat Ads and Reddit Ads by chatting with AI

By Opus Growth

Metricool Social Media Management

Schedule posts, analyze, and manage social media with AI

By Metricool

OpenAlex

Search 250M+ research papers, citations and authors

By OurResearch

Buffer

Plan, schedule and analyze your social media posts

By Buffer

[Retiring] Intuit QuickBooks

Retiring January 2027. Send QuickBooks invoices, estimates, and payment links; get reports, bills, customers, leads, payroll, benchmarks, and loans. Move to Intuit QuickBooks to keep working in Claude.

By Intuit QuickBooks