Dext

For accounting and bookkeeping firms: ask Dext about client data health, VAT and Corporation Tax (CT) positions, aged debt, workflow and team capacity, for one client or across your whole portfolio. Read-only.

Dext is the bookkeeping automation platform used by 12,000+ accounting and bookkeeping firms. This connector brings your practice data into Claude, so you can ask questions across your whole client portfolio instead of clicking through it.

Ask questions like "which clients have high-severity data health issues?", "what's the VAT position for my practice this quarter?", or "where did the team's time actually go last month?" and get an answer grounded in live Dext data.

What you can do:

Portfolio - list and filter clients by accounting integration, product, managed status, health score or next deadline. See who manages what and who has access.

Data health - surface active insights by severity, review workflow checks, and verify that critical accounts (PAYE, dividends, director's loan account (DLA), entertainment) are configured correctly before you file.

Workflow - track flows by status, due date or assignee to see what's in progress, in review, or at risk across the practice.

UK tax prep - VAT return summaries with tax-code breakdowns, Corporation Tax estimates for an accounting period, P11D requirement checks, and assets eligible for the Annual Investment Allowance.

Ledger detail - invoices, aged payables and receivables, fixed assets, journals and wages journals, plus live bank balances for clients connected to Xero.

Capacity - time spent by client, by colleague, or across the team.
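To show what an aged payables or receivables view summarises, here is a minimal sketch that groups outstanding balances by how far past due they are. The Invoice fields, the 30-day bands, ageing from the due date, and the sample figures are all assumptions for illustration; they are not Dext's data model, and its reports may band or date debt differently.

```python
from collections import defaultdict
from dataclasses import dataclass
from datetime import date
from decimal import Decimal


@dataclass(frozen=True)
class Invoice:
    """Hypothetical record; not the connector's actual schema."""
    client: str
    due: date
    outstanding: Decimal


def age_band(due: date, as_of: date) -> str:
    """Label a balance by days past due (assumed 30-day bands)."""
    days_overdue = (as_of - due).days
    if days_overdue <= 0:
        return "current"
    if days_overdue <= 30:
        return "1-30"
    if days_overdue <= 60:
        return "31-60"
    if days_overdue <= 90:
        return "61-90"
    return "over 90"


def aged_debt(invoices: list, as_of: date) -> dict:
    """Sum outstanding amounts per client and per age band."""
    totals = defaultdict(lambda: defaultdict(Decimal))
    for inv in invoices:
        totals[inv.client][age_band(inv.due, as_of)] += inv.outstanding
    return {client: dict(bands) for client, bands in totals.items()}


# Made-up sample data.
invoices = [
    Invoice("Client A", date(2025, 4, 10), Decimal("500.00")),
    Invoice("Client A", date(2025, 3, 15), Decimal("250.00")),
    Invoice("Client B", date(2024, 12, 1), Decimal("1200.00")),
]
report = aged_debt(invoices, as_of=date(2025, 3, 31))
print(report)
```

Decimal is used instead of float so that currency totals add up exactly.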

Every tool is read-only. The connector reads from Dext and your connected accounting software; it does not create, edit or delete records, post journals or file returns. Access follows your existing Dext permissions, so users see only the practices and clients they can already see in the app.
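A minimal sketch of these two rules (results scoped to existing permissions, and no writes) might look like this. The client records, user names, grants table and visible_clients helper are hypothetical; this models the behaviour described here, not how Dext enforces it.

```python
from types import MappingProxyType

# Hypothetical client records, keyed by an assumed ID.
CLIENTS = {
    "c1": {"name": "Client A"},
    "c2": {"name": "Client B"},
    "c3": {"name": "Client C"},
}

# Hypothetical permissions: which client IDs each user can see in the app.
GRANTS = {
    "alice": {"c1", "c2"},
    "bob": {"c2"},
}


def visible_clients(user: str) -> list:
    """Return read-only views of the clients this user may already see."""
    allowed = GRANTS.get(user, set())  # unknown users get no access
    # MappingProxyType raises TypeError on item assignment or deletion.
    return [MappingProxyType(CLIENTS[cid]) for cid in sorted(allowed)]


print([c["name"] for c in visible_clients("alice")])  # ['Client A', 'Client B']
print([c["name"] for c in visible_clients("bob")])    # ['Client B']
```

Under this model, two colleagues asking the same portfolio question can get different answers, because each result is limited to that user's own clients.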

Requires a Dext practice account. GDPR- and ISO-compliant; see trust.dext.com.

Tools

  • check_account_config
  • client_access
  • client_list
  • client_managers
  • client_users
  • colleague_time_spent
  • get_client_activity
  • get_client_stats
  • get_ct_estimate
  • get_vat_return
  • get_xero_bank_balances
  • invoice_lookup
  • list_aged_payables
  • list_aged_receivables
  • list_assets
  • list_checks
  • list_flows
  • list_insights
  • list_invoices
  • list_journals
  • list_wages_journals
  • organisations
  • practice_users
  • submit_feedback
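Assuming the connector exposes these tools over the Model Context Protocol (MCP), a call to one of them would be a JSON-RPC "tools/call" request roughly like the one sketched here. Only the tool name list_insights comes from the list above; the build_tool_call helper is hypothetical, and the arguments are left empty since the listing does not publish input schemas.

```python
import json


def build_tool_call(request_id: int, name: str, arguments: dict) -> str:
    """Hypothetical helper: serialise an MCP tools/call request."""
    return json.dumps({
        "jsonrpc": "2.0",
        "id": request_id,
        "method": "tools/call",
        "params": {"name": name, "arguments": arguments},
    })


request = build_tool_call(1, "list_insights", {})
print(request)
```

An MCP client would normally read each tool's real input schema from a "tools/list" response before calling it.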

Only use plugins from developers you trust. Anthropic does not control which tools developers make available and cannot verify that they will work as intended or that they won’t change.
