Demographic and Health Surveys

Data from The Demographic and Health Surveys Program

The Demographic and Health Surveys (DHS) Program spans more than 90 countries and more than 450 nationally representative household surveys on population, health, and nutrition. This Model Context Protocol (MCP) server lets AI tools query the DHS Program's public aggregate-indicator API to answer questions on fertility, mortality, maternal and child health, nutrition, family planning, and more. Results can be disaggregated by sex, age, residence, and wealth. No individual-level survey records are exposed; access to microdata remains governed by DHS's existing registration process. Every result includes a citation (survey, country, year).
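
To make "aggregate, disaggregated, and cited" concrete, here is a minimal sketch of how a client might model such results. The IndicatorRow type, its field names, and the disaggregate helper are hypothetical, not the server's actual response schema. The country, survey, and values are dummy placeholders, not DHS data.

```python
from dataclasses import dataclass

# The four breakdowns named in the description.
DIMENSIONS = {"sex", "age", "residence", "wealth"}


@dataclass(frozen=True)
class IndicatorRow:
    """Hypothetical shape of one aggregate result (a subgroup, never a person)."""
    indicator: str
    value: float
    dimension: str  # e.g. "residence"
    category: str   # e.g. "urban"
    survey: str
    country: str
    year: int

    def citation(self) -> str:
        # Survey, country, and year travel with every value.
        return f"{self.survey}, {self.country}, {self.year}"


def disaggregate(rows: list[IndicatorRow], dimension: str) -> dict[str, tuple[float, str]]:
    """Map each category of one dimension to (value, citation).

    Assumes all rows belong to a single indicator and a single survey.
    """
    if dimension not in DIMENSIONS:
        raise ValueError(f"unsupported dimension: {dimension}")
    return {r.category: (r.value, r.citation()) for r in rows if r.dimension == dimension}


# Placeholder rows: fictional country, dummy values.
rows = [
    IndicatorRow("example indicator", 1.0, "residence", "urban", "Example Survey", "Exampleland", 2000),
    IndicatorRow("example indicator", 2.0, "residence", "rural", "Example Survey", "Exampleland", 2000),
    IndicatorRow("example indicator", 3.0, "wealth", "lowest", "Example Survey", "Exampleland", 2000),
]

by_residence = disaggregate(rows, "residence")
for category, (value, source) in by_residence.items():
    print(f"{category}: {value} ({source})")
```

Storing the citation fields on each row, rather than once per response, keeps the source attached when rows are filtered or regrouped.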

Tools

  • list_dhs_countries
  • list_dhs_surveys
  • list_dhs_indicators
  • search_dhs_indicators_by_text
  • get_dhs_indicator_profile
  • list_dhs_tags
  • list_dhs_survey_characteristics
  • resolve_dhs_filters
  • search_dhs_indicator_data
  • get_dhs_data_availability
  • list_dhs_datasets
  • list_dhs_publications
  • list_dhs_geometry
  • list_dhs_data_updates

Only use plugins from developers you trust. Anthropic does not control which tools developers make available and cannot verify that they will work as intended or that they won’t change.

Other plugins

Strava

Analyze, summarize, and explore your Strava data

By Strava, Inc.

athletedata

Connect Garmin, WHOOP, Oura, Apple Health and 40+ apps so Claude can analyse your training, sleep and HRV and send workouts straight to your watch.

By HealthspanOS AG

Hevy

Hevy is a mobile app for tracking gym workouts. Analyse your workouts, build programs and save them to Hevy.

By Hevy Studios S.L.

NPI Registry

Access the US National Provider Identifier (NPI) Registry

By Anthropic

ICD-10 Codes

Access ICD-10-CM and ICD-10-PCS code sets

By Anthropic

Rula

Find a mental health provider who gets you and takes your insurance.

By Rula
