Dice

Find active tech jobs on Dice

Search Dice's database of active tech jobs through conversational AI. With 30+ years of tech-only specialization, Dice covers every tech discipline, from AI/ML to cybersecurity, across companies of all sizes. Describe the job you want in natural language, refine your criteria through chat, and navigate to real opportunities. Skip the complexity of traditional job board filters and narrow your job search within Claude.

Tools

  • search_jobs

Only use plugins from developers you trust. Anthropic does not control which tools developers make available and cannot verify that they will work as intended or that they won’t change.

Other plugins

Indeed

Search for jobs on Indeed

Upwork

Post jobs, hire talent, or find work

Productivity

Manage tasks, plan your day, and build up memory of important context about your work. Syncs with your calendar, email, and chat to keep everything organized and on track.

ZipRecruiter

Search ZipRecruiter jobs and apply without leaving Claude. Find remote, part-time, and full-time jobs near you.

Snagajob

Find your next job.

Outliner

Access your Apple Notes, Reminders, Calendar, Contacts, Messages, and Mail in Claude through Outliner Pro on your Mac: use the outliner command in Claude Code and the Outliner connector everywhere else.
