Didit

Verify identities, screen for fraud, and monitor transactions in natural language

The Didit MCP server gives Claude access to a complete identity and fraud stack through natural language. Verify identities with ID checks, biometric liveness, and face matching; verify businesses with registry lookups, beneficial-owner data, and officer data; and screen people, companies, wallets, and transactions for anti-money-laundering (AML) and fraud risk.

Create and manage verification sessions; build verification workflows with conditional branching and webhooks; run investigations across cases, blocklists, and review queues; and track billing, credit balance, and live conversion rates.

Every action runs as the authenticated user and respects your existing Didit roles and permissions. Coverage spans 220+ countries, 14,000+ document types, and 48+ languages, and 500 verifications are free every month.
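
To make conditional branching concrete, here is a minimal sketch of how a verification workflow might route a session based on an ID check, liveness, face matching, and AML screening. It illustrates the idea only and is not Didit's workflow format: the CheckResults fields, the route function, the outcome names, and the 0.8 threshold are all hypothetical.

```python
from dataclasses import dataclass


@dataclass(frozen=True)
class CheckResults:
    """Hypothetical summary of one verification session."""
    id_valid: bool
    liveness_passed: bool
    face_match_score: float  # assumption: ranges from 0.0 to 1.0
    aml_hit: bool


def route(results: CheckResults, match_threshold: float = 0.8) -> str:
    """Pick an outcome; the names and default threshold are assumptions."""
    # Hard failures end the workflow immediately.
    if not results.id_valid or not results.liveness_passed:
        return "decline"
    # Ambiguous signals branch to a human review queue.
    if results.aml_hit or results.face_match_score < match_threshold:
        return "review"
    return "approve"


print(route(CheckResults(True, True, 0.93, False)))  # approve
print(route(CheckResults(True, True, 0.93, True)))   # review
```

In this sketch an AML hit goes to review rather than an automatic decline, on the assumption that screening matches can be false positives.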

Tools

  • didit_alert_configure
  • didit_alert_list
  • didit_allowlist_add
  • didit_analytics
  • didit_audit_log_list
  • didit_blocklist_add
  • didit_blocklist_get
  • didit_blocklist_remove
  • didit_branding_get
  • didit_branding_update
  • didit_case_create
  • didit_case_get
  • didit_case_list
  • didit_case_manage
  • didit_case_search
  • didit_case_statistics
  • didit_compliance_check_workflow
  • didit_compliance_generate_workflow
  • didit_compliance_interview_next
  • didit_compliance_profile_set
  • didit_compliance_requirements
  • didit_context_get
  • didit_lists_create
  • didit_lists_delete
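
An MCP client invokes tools like these with a JSON-RPC 2.0 tools/call request. The following is a minimal sketch of building that message for didit_case_list. The build_tool_call helper is hypothetical; each tool's actual input schema is what the server reports in its tools/list response.

```python
import json
from typing import Any, Optional


def build_tool_call(request_id: int, tool_name: str,
                    arguments: Optional[dict[str, Any]] = None) -> str:
    """Hypothetical helper: serialize an MCP tools/call request as JSON."""
    message = {
        "jsonrpc": "2.0",
        "id": request_id,  # lets the client match the response to this request
        "method": "tools/call",
        "params": {"name": tool_name, "arguments": arguments or {}},
    }
    return json.dumps(message)


# Placeholder: fill in from the tool's input schema in tools/list.
arguments: dict[str, Any] = {}
print(build_tool_call(1, "didit_case_list", arguments))
```

The sketch only builds the message; transport and authentication are left out.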

Only use plugins from developers you trust. Anthropic does not control which tools developers make available and cannot verify that they will work as intended or that they won’t change.

Other plugins

Atlassian

Auto-connect

Search, read, and update Jira, Confluence, Bitbucket, Loom, and other Atlassian apps with your existing Atlassian permissions

By Atlassian

Supabase

Auto-connect

Manage databases, authentication, and storage

By Supabase

Vercel

Auto-connect

Analyze, debug, and manage projects and deployments

By Vercel

Linear

Auto-connect

Manage issues, projects, and team workflows in Linear

By Linear (Linear Orbit, Inc.)

Context7

Up-to-date docs for LLMs and AI code editors

By Context7

Cloudflare

Build websites and applications, and manage your Cloudflare account

By Cloudflare
