Diffchecker
Anthropic verified
Compare text, images, and spreadsheets, or redline Word and PDF documents, on your computer with Diffchecker Desktop.
- Made by Diffchecker
Other plugins
Frontend Design
Anthropic verified
Frontend design skill for UI/UX implementation
Superpowers
Anthropic verified
Core skills library for Claude Code: TDD, debugging, collaboration patterns, and proven techniques
Code Review
Anthropic verified
Automated code review for pull requests using multiple specialized agents with confidence-based scoring
Context7
Anthropic verified
Upstash Context7 MCP server for up-to-date documentation lookup. Connects to Context7's hosted remote MCP server (https://mcp.context7.com/mcp) to pull version-specific documentation and code examples directly from source repositories into your LLM context. No local Node.js or npx is required. Authenticate with Context7 when prompted.
Code Simplifier
Anthropic verified
Agent that simplifies and refines code for clarity, consistency, and maintainability while preserving functionality
Playwright
Anthropic verified
Browser automation and end-to-end testing MCP server by Microsoft. Enables Claude to interact with web pages, take screenshots, fill forms, click elements, and perform automated browser testing workflows.
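
The Context7 entry above says the plugin connects to a hosted remote MCP server and needs no local Node.js or npx. A minimal sketch of what such a remote server entry could look like follows. Only the URL comes from the listing. The "mcpServers", "type", and "url" keys, the "http" value, and the "context7" entry name are assumptions about the client's config schema, and remote_server is a hypothetical helper, so this may differ from the plugin's actual configuration.

```python
import json


def remote_server(url: str) -> dict:
    """Hypothetical helper: describe an MCP server reached by URL."""
    # Assumption: the client accepts a "type"/"url" pair for remote servers.
    return {"type": "http", "url": url}


# Assumption: servers are grouped under a top-level "mcpServers" key,
# and "context7" is an illustrative entry name.
config = {
    "mcpServers": {
        "context7": remote_server("https://mcp.context7.com/mcp"),
    }
}

# Serialize the config as indented JSON and print it.
config_json = json.dumps(config, indent=2)
print(config_json)
```

Under these assumptions the entry holds only an address and no command to launch, so nothing has to run locally. It also holds no credentials, since the listing says you authenticate with Context7 when prompted.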