Diffit

Quality, classroom-ready resources for anything

Get quality supplemental resources and differentiation support for any topic, skill or standard. Just ask Claude for what you need, and Diffit generates it while you watch. Open the resource in Diffit to edit it, add activities, and print it or export it to your favorite tool.

Tools

  • create_resource
  • get_resource_status

Only use plugins from developers you trust. Anthropic does not control which tools developers make available and cannot verify that they will work as intended or that they won’t change.

Other plugins

OpenAlex

Search 250M+ research papers, citations and authors

By OurResearch

Lacuna Research

Literature search over 2.3M ML and AI papers with full text, author profiles and research directions.

By Tiptree Systems

SciSpace

Search 280M+ research papers for literature reviews, then build evidence tables with AI columns for methods, results, limitations and datasets

By SciSpace

Claude Academy

Search, read, and work through Claude Academy courses and tutorials

By Anthropic

Jotform

Create forms, surveys and quizzes, and analyze submissions

By Jotform

Goony

Plans your whole week (classes, deadlines, gym, shifts, plans with friends) right from your chat with Claude.

By Goony
