Digits

Track and analyze your finances with Digits

Turn your Digits financials into a live data feed for Claude. Get instant answers about transactions, balances, and financial statements, or configure Claude to automate recurring tasks such as weekly cash summaries, burn rate alerts, and board-ready reports.
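
A burn rate alert comes down to a small amount of arithmetic. This is a minimal sketch, assuming burn rate means the average monthly drop in cash and runway means current cash divided by that drop; Digits may define these differently. The function names, the balances, and the 12-month threshold are all hypothetical.

```python
import math


def burn_rate(balances: list[float]) -> float:
    """Average monthly drop in cash (assumed definition); positive means cash is shrinking."""
    if len(balances) < 2:
        raise ValueError("need at least two month-end balances")
    drops = [prev - curr for prev, curr in zip(balances, balances[1:])]
    return sum(drops) / len(drops)


def runway_months(balances: list[float]) -> float:
    """Months of cash left at the average burn; infinite if cash is flat or growing."""
    burn = burn_rate(balances)
    return balances[-1] / burn if burn > 0 else math.inf


def burn_alert(balances: list[float], min_months: int) -> str:
    """Return an alert message, or an empty string if runway meets the threshold."""
    runway = runway_months(balances)
    if runway < min_months:
        return f"Runway is {runway:.1f} months, below the {min_months}-month threshold"
    return ""


# Hypothetical month-end cash balances, oldest first.
balances = [500_000, 460_000, 410_000, 380_000]
print(burn_alert(balances, min_months=12))
# Runway is 9.5 months, below the 12-month threshold
```

Averaging over several months keeps a single large payment from triggering the alert on its own.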

Tools

  • list_businesses
  • select_business
  • list_business_users
  • query_transactions
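
A weekly cash summary could be built from the kind of data query_transactions provides. This is a minimal sketch, assuming each transaction reduces to a date and a signed amount (positive for cash in, negative for cash out); the tool's actual output format is not documented here. The Transaction record, the function name, the Monday week start, and the sample values are all hypothetical.

```python
from dataclasses import dataclass
from datetime import date, timedelta
from decimal import Decimal


@dataclass(frozen=True)
class Transaction:
    """Hypothetical record shape, not the documented query_transactions output."""
    posted: date
    amount: Decimal  # assumed sign: positive is cash in, negative is cash out


def weekly_cash_summary(transactions: list[Transaction]) -> dict[date, dict[str, Decimal]]:
    """Total cash in, cash out, and net change per week, keyed by the week's Monday."""
    weeks: dict[date, dict[str, Decimal]] = {}
    for t in transactions:
        # weekday() is 0 for Monday, so subtracting it gives the start of the week.
        monday = t.posted - timedelta(days=t.posted.weekday())
        totals = weeks.setdefault(
            monday, {"in": Decimal(0), "out": Decimal(0), "net": Decimal(0)}
        )
        if t.amount >= 0:
            totals["in"] += t.amount
        else:
            totals["out"] -= t.amount  # stored as a positive total
        totals["net"] += t.amount
    return dict(sorted(weeks.items()))


# Hypothetical sample data.
sample = [
    Transaction(date(2024, 3, 4), Decimal("1200.00")),
    Transaction(date(2024, 3, 6), Decimal("-300.50")),
    Transaction(date(2024, 3, 12), Decimal("-450.00")),
]
for monday, totals in weekly_cash_summary(sample).items():
    print(monday, totals["net"])
# 2024-03-04 899.50
# 2024-03-11 -450.00
```

Decimal is used instead of float so that currency amounts add up exactly, without binary rounding error.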

Only use plugins from developers you trust. Anthropic does not control which tools developers make available and cannot verify that they will work as intended or that they won’t change.

Other plugins

Stripe

Payment processing and financial infrastructure tools

[Retiring] Intuit QuickBooks

Retiring January 2027. Send QuickBooks invoices, estimates, and payment links; get reports, bills, customers, leads, payroll, benchmarks, and loans. Move to Intuit QuickBooks to keep working in Claude.

Small Business

Pre-built workflows to help you run and grow your small business. Supports most of the tools you already use. You approve every step that touches money or customers. Install it, then ask Claude to help you get set up.

Xero

Access your Xero financials from any conversation

NetSuite

Connect Claude to NetSuite data for analysis and insights

freee

Draft, automatically register, and analyze data across freee products
