DirectBooker

Find great hotels, then book direct. Search, availability, and reservations.

DirectBooker: Book hotels direct for better rates and better service

DirectBooker helps you discover, compare, and book hotels at your destination. Find accommodation in the right neighborhood, with the right vibe and the amenities you need. See photos, real-time rates, and availability for every property. Unlock member prices and special packages available only when you book directly.

When you book, you do so directly with the hotel on its official website, so you get the direct rate and keep everything you've earned: points, elite status and benefits, and exclusive member offers. DirectBooker helps you find great rates at independent and boutique hotels, as well as at all major hotel brands worldwide, including Best Western, Choice, Hilton, Hyatt, Marriott, and Radisson.

From a last-minute airport room tonight to a resort or wellness retreat booked weeks ahead, DirectBooker helps you plan your trip and book smarter.

Direct is best. Better rates, better service, better travel.

Travel planning • hotel search • hotel booking • compare hotel rates • direct hotel deals • trip planning • accommodation • loyalty points & rewards • hotels • booking • travel • resorts • hotel spas • pet-friendly hotels • family-friendly hotels • vacation planning • family travel

Tools

  • hotel-search
  • hotel-details
  • hotel-availability-lowest-direct-rate
  • hotel-lookup-by-name-and-coordinates
  • hotel-lookup-by-google-place-id
  • hotel-photos
  • create-context

Only use plugins from developers you trust. Anthropic does not control which tools developers make available and cannot verify that they will work as intended or that they won’t change.
