Discord

Discord channel for Claude Code: a messaging bridge with built-in access control. Manage pairing, allowlists, and policy via /discord:access.

  • Installs: 32,323
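
As a rough picture of how pairing, an allowlist, and a policy could fit together in a messaging bridge, here is a minimal sketch. It is not the plugin's implementation: the AccessGate class and its methods are hypothetical, and the real behavior is whatever /discord:access configures. Like the plugin, the sketch uses "pairing" as its default policy.

```python
import secrets
from dataclasses import dataclass, field


# Hypothetical model for illustration only; not the plugin's actual code or API.
@dataclass
class AccessGate:
    policy: str = "pairing"  # "pairing" (the default) or "allowlist"
    allowlist: set = field(default_factory=set)  # approved sender IDs
    pending: dict = field(default_factory=dict)  # pairing code -> sender ID

    def check(self, sender_id):
        """Return (action, pairing_code) for an incoming message."""
        if sender_id in self.allowlist:
            return ("deliver", None)
        if self.policy != "pairing":
            # Strict mode: unknown senders are ignored.
            return ("drop", None)
        # Reuse an outstanding code so repeat messages don't pile up entries.
        for code, waiting_id in self.pending.items():
            if waiting_id == sender_id:
                return ("pair", code)
        code = secrets.token_hex(3)
        self.pending[code] = sender_id
        return ("pair", code)

    def approve(self, code):
        """Owner confirms a code; the sender moves onto the allowlist."""
        sender_id = self.pending.pop(code, None)
        if sender_id is None:
            return False  # unknown or already-used code
        self.allowlist.add(sender_id)
        return True


gate = AccessGate()
first_action, pairing_code = gate.check("user-1")  # unknown sender gets a code
gate.approve(pairing_code)  # the owner approves that code
second_action, _ = gate.check("user-1")  # the sender is now allowlisted
print(first_action, second_action)
```

In this sketch, pairing is only a way onto the allowlist. Switching the policy to "allowlist" stops new pairing codes from being issued without affecting senders who were already approved.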

Other plugins

Frontend Design

Frontend design skill for UI/UX implementation

Superpowers

Core skills library for Claude Code: TDD, debugging, collaboration patterns, and proven techniques

Code Review

Automated code review for pull requests using multiple specialized agents with confidence-based scoring

Context7

Upstash Context7 MCP server for up-to-date documentation lookup. Connects to Context7's hosted remote MCP server (https://mcp.context7.com/mcp) to pull version-specific documentation and code examples directly from source repositories into your LLM context. No local Node.js or npx is required. Authenticate with Context7 when prompted.

Code Simplifier

Agent that simplifies and refines code for clarity, consistency, and maintainability while preserving functionality

Playwright

Browser automation and end-to-end testing MCP server by Microsoft. Lets Claude interact with web pages, take screenshots, fill forms, click elements, and run automated browser testing workflows.