Discord Messages Skills by Automations.app

Independent writing skills developed by Automations.app for use with Discord. Not affiliated with, sponsored by, or endorsed by Discord. Use them to draft channel messages, announcements, replies, forum posts, event reminders and community notices. Includes 15 instruction-only skills; they do not connect to an account or send messages.

What’s included

  • discord-announcement-writing: Write Discord community announcements, release notes, product updates and important notices using verified availability, impact and reader instructions.
  • discord-channel-thread-replies: Draft concise in-context Discord replies, thread starters, Q&A prompts and topic redirects while preserving context and avoiding unwanted pings.
  • discord-community-event-promotions: Draft Discord event promotion, reminder, agenda, cancellation and attendance copy with exact time zones and verified access details.
  • discord-community-reporting: Summarize authorized aggregate Discord community communication outcomes and suggest editorial improvements without member profiling or private scraping.
  • discord-feedback-poll-design: Design neutral Discord community feedback prompts, poll questions and interpretable follow-ups without coercion, identity collection or fake engagement.
  • discord-forum-post-design: Draft Discord forum post titles, first messages, useful tags and follow-up questions for organized community discussions and support.

Other plugins

Gmail

Draft replies, summarize threads, and search your inbox

Microsoft 365

Access SharePoint, OneDrive, Outlook, and Teams directly in Claude

Slack

Send messages, create canvases, and fetch Slack data

Metricool Social Media Management

Schedule posts, analyze, and manage social media with AI

ClickUp

Project management and collaboration for teams and agents

Windsor.ai

Report on Instagram, Meta Ads, Google Ads, Google Analytics, Google Search Console, Google Business Profile, YouTube, TikTok, LinkedIn and 350+ sources, and manage ads and posts.
