Display & Video 360 by Markifact

Create, manage and report on Display & Video 360 (DV360) campaigns from Claude. Markifact's Display & Video 360 MCP server builds campaigns, insertion orders and line items; manages budgets, pacing, targeting, channels and keyword lists; and pulls reports. Every change waits for your approval.
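
The approval step can be pictured as a queue that holds proposed changes until someone accepts them. This is a minimal sketch of that pattern, not Markifact's implementation or the DV360 API: ProposedChange, ApprovalGate, the line item name and the budget and pacing values are all hypothetical.

```python
from dataclasses import dataclass, field
from typing import Callable


@dataclass
class ProposedChange:
    """Hypothetical record of one write operation (not a real DV360 type)."""
    entity: str
    setting: str
    old: object
    new: object


@dataclass
class ApprovalGate:
    """Hypothetical queue: nothing is written until review() approves it."""
    pending: list = field(default_factory=list)

    def propose(self, change: ProposedChange) -> None:
        # Proposing only records the change; the state is left untouched.
        self.pending.append(change)

    def review(self, state: dict, approve: Callable[[ProposedChange], bool]) -> list:
        applied = []
        for change in self.pending:
            if approve(change):
                state[change.entity][change.setting] = change.new
                applied.append(change)
        # Rejected changes are discarded along with the applied ones.
        self.pending.clear()
        return applied


# Assumed in-memory stand-in for a line item; the values are made up.
state = {"line_item_a": {"budget": 500, "pacing": "even"}}

gate = ApprovalGate()
gate.propose(ProposedChange("line_item_a", "budget", 500, 750))
gate.propose(ProposedChange("line_item_a", "pacing", "even", "asap"))

# The lambda stands in for a person who accepts only the budget change.
applied = gate.review(state, lambda change: change.setting == "budget")
print(state)  # {'line_item_a': {'budget': 750, 'pacing': 'even'}}
```

Keeping the old value next to the new one lets the reviewer see exactly what would change before accepting it.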

Other plugins

Frontend Design

Skill for designing and implementing frontend UI/UX.

Superpowers

Core skills library for Claude Code: test-driven development (TDD), debugging, collaboration patterns, and proven techniques.

Code Review

Automated pull request review that uses multiple specialized agents and confidence-based scoring.
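
One way to combine several reviewers with confidence scores is to drop the low-confidence findings. This sketch uses the plugin's 0 to 100 scale and its default cutoff of 80; the Finding type and the sample findings are hypothetical.

```python
from dataclasses import dataclass


@dataclass(frozen=True)
class Finding:
    """Hypothetical review finding reported by one agent."""
    agent: str
    path: str
    line: int
    issue: str
    confidence: int  # scale: 0 to 100


def filter_findings(findings: list, threshold: int = 80) -> list:
    """Keep findings at or above the threshold."""
    return [f for f in findings if f.confidence >= threshold]


# Made-up findings from two hypothetical agents.
findings = [
    Finding("bugs", "app.py", 12, "unclosed file", 90),
    Finding("style", "app.py", 30, "vague name", 40),
]

kept = filter_findings(findings)
print([(f.line, f.issue, f.confidence) for f in kept])  # [(12, 'unclosed file', 90)]
```

Raising the threshold yields fewer false positives at the cost of missing some real issues.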

Context7

Upstash Context7 MCP server for up-to-date documentation lookup. Connects to Context7's hosted remote MCP server (https://mcp.context7.com/mcp) to pull version-specific documentation and code examples directly from source repositories into your LLM context. No local Node.js or npx installation is required. Authenticate with Context7 when prompted.

Code Simplifier

Agent that simplifies and refines code for clarity, consistency, and maintainability while preserving its functionality.

Playwright

Browser automation and end-to-end testing MCP server by Microsoft. Lets Claude interact with web pages, take screenshots, fill forms, click elements, and run automated browser tests.
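
Context7 is reached over a URL, while a browser automation server such as Playwright's typically runs as a local process. This sketch prints a client configuration showing that difference. Only the Context7 URL comes from the listing; the mcpServers layout, the type, command and args keys, and the @playwright/mcp package name are assumptions to check against your client's documentation, and installing the plugins may set this up for you.

```python
import json

# Assumed configuration layout; key names can vary between MCP clients.
config = {
    "mcpServers": {
        # Remote server: the client only needs the hosted endpoint.
        "context7": {
            "type": "http",
            "url": "https://mcp.context7.com/mcp",
        },
        # Local server: the client launches a process (assumed package name).
        "playwright": {
            "command": "npx",
            "args": ["@playwright/mcp@latest"],
        },
    }
}

# An entry with a URL is treated here as remote; the rest run locally.
remote = [name for name, entry in config["mcpServers"].items() if "url" in entry]
print(remote)  # ['context7']

text = json.dumps(config, indent=2)
print(text)
```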