Display & Video 360 Skills - Automations.app

12 AI agent skills for Google Display & Video 360 (DV360): programmatic campaign planning, PMP deals, pacing, creative, Floodlight, reporting and experiments.

What’s included

  • dv360-account-access: Audit DV360 account access, user roles, advertiser IDs, report permissions, and approval boundaries.
  • dv360-attribution-reconciliation: Reconcile DV360 performance with Floodlight, Campaign Manager 360, commerce or analytics reports.
  • dv360-brand-suitability: Audit DV360 brand suitability, inventory restrictions, exclusions and measurement coverage without changing targeting.
  • dv360-budget-pacing: Diagnose DV360 insertion-order and line-item budget pacing using a flight-aware spend forecast.
  • dv360-campaign-planning: Plan DV360 campaigns, insertion orders and line items by objective, inventory, audience and conversion measurement.
  • dv360-creative-qa: Review DV360 creative formatting, preview, landing destinations, creative approval and inventory compatibility.
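
The listing does not say how dv360-budget-pacing builds its flight-aware spend forecast, so here is a minimal sketch of what such a check could look like. It assumes even pacing across the flight and a simple linear run-rate forecast. The names `Flight` and `pacing_report`, the 5% tolerance, and the sample figures are all hypothetical; none of them come from the skill or from the DV360 API.

```python
from dataclasses import dataclass
from datetime import date


@dataclass(frozen=True)
class Flight:
    """Hypothetical flight: a date range (both ends inclusive) and its budget."""
    start: date
    end: date
    budget: float


def pacing_report(flight, spend_to_date, as_of, tolerance=0.05):
    """Compare spend through `as_of` (inclusive) with an even-pacing target.

    Assumption: even pacing, a linear forecast, and a 5% default tolerance.
    """
    total_days = (flight.end - flight.start).days + 1
    if total_days <= 0 or flight.budget <= 0:
        raise ValueError("flight needs a valid date range and a positive budget")

    # Clamp to the flight window so days outside it are never counted.
    elapsed = min(max((as_of - flight.start).days + 1, 0), total_days)
    if elapsed == 0:
        return {"status": "not started"}

    remaining_days = total_days - elapsed
    expected = flight.budget * elapsed / total_days  # even-pacing target so far
    forecast = spend_to_date / elapsed * total_days  # run rate over the whole flight
    index = spend_to_date / expected                 # 1.0 means exactly on target

    if index < 1 - tolerance:
        status = "underpacing"
    elif index > 1 + tolerance:
        status = "overpacing"
    else:
        status = "on pace"

    # Daily spend needed to use the rest of the budget; 0 once the flight ends.
    left = max(flight.budget - spend_to_date, 0.0)
    required_daily = left / remaining_days if remaining_days else 0.0

    return {
        "status": status,
        "expected": expected,
        "forecast": forecast,
        "index": index,
        "required_daily": required_daily,
    }


# Hypothetical figures: 30-day flight, 8,000 of 30,000 spent after 10 days.
march = Flight(date(2025, 3, 1), date(2025, 3, 30), 30_000.0)
report = pacing_report(march, 8_000.0, date(2025, 3, 10))
print(report["status"], report["forecast"], report["required_daily"])
```

With these sample figures, the even-pacing target after 10 days is 10,000. The current run rate projects 24,000 by the end of the flight, and spending the full budget would take 1,100 per day over the remaining 20 days. The same check could be run once per insertion order and once per line item to see at which level the gap appears.
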

Other plugins

vidIQ

Research and create content for YouTube, Instagram & TikTok.

Metricool Social Media Management

Schedule posts, analyze results, and manage social media with AI.

Windsor.ai

Report on Instagram, Meta Ads, Google Ads, Google Analytics, Google Search Console, Google Business Profile, YouTube, TikTok, LinkedIn & 350+ sources, and manage ads and posts.

Small Business

Pre-built workflows to help you run and grow your small business. Supports most of the tools you already use. You approve every step that touches money or customers. Install it, then ask Claude to help you get onboarded.

Windsor.ai for Social Media

Analyze and post organic social content across Instagram, Facebook, TikTok, YouTube, LinkedIn, Threads and Google Business Profile. Reply to comments and reviews, update videos and listings.

Windsor.ai Ads and Marketing Data

Analyze Instagram, Meta Ads (Facebook Ads), Google Ads, Google Analytics 4, YouTube, Search Console, TikTok, Google Business Profile and Facebook Pages in Claude, Cowork and Claude Code through Windsor.ai. It also covers LinkedIn, Shopify, Google Merchant Center, Amazon, Threads, Microsoft Ads, GoHighLevel, HubSpot, Salesforce, Stripe and the rest of Windsor.ai's 350+ sources, and it lets you make changes on many of them. Report on campaigns, keywords, search terms, quality score, impression share, ROAS and