Diversion

Link Claude Code conversations to commits in Diversion and in synced Git repos so you can ask why a change was made. Session recording is off by default. To enable it, run `/plugin configure diversion@diversion`, turn on "Record sessions", and restart Claude Code. Requires `dv`.
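
Since the plugin requires dv, it can help to confirm the tool is available before turning on recording. A minimal sketch, assuming dv is a command-line executable found through PATH; the `missing_tools` helper is hypothetical and not part of the plugin.

```python
import shutil


# Hypothetical helper, not part of the Diversion plugin.
def missing_tools(names, path=None):
    """Return the names that cannot be found as executables on `path`."""
    # shutil.which returns None when nothing matches; path=None searches PATH.
    return [name for name in names if shutil.which(name, path=path) is None]


if __name__ == "__main__":
    # Assumption: "dv" is installed as an executable on PATH.
    if missing_tools(["dv"]):
        print("dv not found on PATH; install it before enabling the plugin.")
    else:
        print("dv found; run /plugin configure diversion@diversion next.")
```

This only checks that the executable exists, not its version or login state.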

What’s included

  • /ask: Investigate AI conversations behind commits, files, or features. A sub-agent blames files, walks the commit log, fetches the linked Claude Code transcripts for any commits it discovers, and synthesize…
  • /checkpoint-status: Show the Diversion plugin checkpoint state for the current session.
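
The lookup that /ask describes (blame, then the commit log, then the linked transcripts) can be sketched with in-memory data. This is an illustration under stated assumptions, not the plugin's implementation: the `collect_transcripts` helper, the data shapes, and the commit IDs are all hypothetical, and the final synthesis step is left out.

```python
# Hypothetical helper and data shapes, for illustration only.
def collect_transcripts(blame, log, transcripts):
    """Map each discovered commit to its linked transcript, if it has one.

    blame: line number -> ID of the commit that last changed that line
    log: commit IDs that touched the file
    transcripts: commit ID -> linked conversation text
    """
    # dict.fromkeys removes duplicates and keeps first-seen order,
    # so blamed commits come before commits found only in the log.
    commits = dict.fromkeys([*blame.values(), *log])
    # Commits without a linked transcript are skipped.
    return {c: transcripts[c] for c in commits if c in transcripts}


# Made-up sample data; "c3" has no linked transcript.
blame = {1: "c1", 2: "c3", 3: "c1"}
log = ["c3", "c2", "c1"]
transcripts = {"c1": "conversation behind c1", "c2": "conversation behind c2"}

found = collect_transcripts(blame, log, transcripts)
print(list(found))  # ['c1', 'c2']
```

Walking the log as well as blame matters because blame only reports the last commit to touch each current line; here `c2` is found through the log alone.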

  • ask-analyst: Use whenever the user asks anything that requires reading the AI conversations captured for Diversion commits, or general questions about repo files that benefit from blame + linked-trajectory analysi…
  • ask-analyst-git: Git-workspace counterpart of ask-analyst. Use whenever the user asks anything that requires reading the AI conversations captured for commits in a `.git/` repo continuously synced to Diversion, or gen…
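
The two analysts appear to differ by workspace type. A minimal sketch of that split, assuming a `.git/` directory at the workspace root marks a Git workspace; the `pick_analyst` helper is hypothetical, and the plugin may decide differently.

```python
from pathlib import Path


# Hypothetical helper, not part of the Diversion plugin.
def pick_analyst(workspace):
    """Return the analyst name that matches the workspace type."""
    # Assumption: a .git/ directory at the root means a Git workspace.
    # This does not verify that the repo is synced to Diversion.
    if (Path(workspace) / ".git").is_dir():
        return "ask-analyst-git"
    return "ask-analyst"


if __name__ == "__main__":
    print(pick_analyst(Path.cwd()))
```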

  • PostToolUse: Runs after a tool call.
  • SessionEnd: Runs when a session ends.
  • SessionStart: Runs when a session starts.

Superpowers

Core skills library for Claude Code: TDD, debugging, collaboration patterns, and proven techniques

Supabase

Auto-connect

Manage databases, authentication, and storage

Cloudflare

Build websites and applications, and manage your Cloudflare account

Playwright

Browser automation and end-to-end testing MCP server by Microsoft. Enables Claude to interact with web pages, take screenshots, fill forms, click elements, and perform automated browser testing workflows.

Atlassian

Auto-connect

Search, read and update Jira, Confluence, Bitbucket, Loom and other Atlassian apps with your existing Atlassian permissions.

Figma

Auto-connect

Generate diagrams and better code from Figma context
