D&B Risk Analytics

Execute risk workflows powered by the D&B Commercial Graph™

Dun & Bradstreet lets teams run risk workflows such as KYC/KYB (Know Your Customer/Know Your Business), entity resolution, screening, and alert triage using relationship-aware business context from the D&B Commercial Graph™. Policy-driven logic and verified risk data, anchored in the D‑U‑N‑S® Number (the global standard business identifier), provide the foundation for consistent decisioning across systems of record and for scalable risk operations in regulated environments.
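
As a minimal sketch of how a shared identifier and policy-driven logic can keep decisions consistent, the example here normalizes a nine-digit D‑U‑N‑S Number and then applies an ordered list of rules where the first match wins. The RiskProfile fields, the 0 to 100 score scale, the threshold, the outcomes, and the function names are all hypothetical; they are not D&B's data model or rule engine.

```python
import re
from dataclasses import dataclass


def normalize_duns(raw: str) -> str:
    """Strip spaces and hyphens, then require exactly nine digits."""
    digits = re.sub(r"[\s-]", "", raw)
    if not re.fullmatch(r"[0-9]{9}", digits):
        raise ValueError(f"not a nine-digit D-U-N-S Number: {raw!r}")
    return digits


@dataclass(frozen=True)
class RiskProfile:
    # Hypothetical fields, for illustration only.
    duns: str
    screening_match: bool
    ownership_verified: bool
    risk_score: int  # assumed scale: 0 (low risk) to 100 (high risk)


# Hypothetical policy: (condition, outcome, reason), checked in order.
POLICY = [
    (lambda p: p.screening_match, "escalate", "screening match"),
    (lambda p: not p.ownership_verified, "review", "ownership not verified"),
    (lambda p: p.risk_score >= 70, "review", "risk score at or above 70"),
]


def decide(profile: RiskProfile) -> tuple:
    """Return (outcome, reason) for the first rule that matches."""
    for condition, outcome, reason in POLICY:
        if condition(profile):
            return outcome, reason
    return "approve", "no rule triggered"


# Placeholder identifier, not a real company record.
profile = RiskProfile(normalize_duns("00-000-0001"), False, True, 82)
print(profile.duns, decide(profile))
```

Returning the reason alongside the outcome keeps each decision traceable to the rule that produced it, and normalizing the identifier first lets different systems of record refer to the same entity.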

Tools

  • RAPortfolioTool
  • RASearchTool
  • RAOverviewTool
  • RAScoreAndRAtingsTool
  • RACompositeRiskScorecardTool
  • RAFinancialTool
  • RACorporateLinkageTool
  • RAUltimateBeneficialOwnerTool
  • RAPublicFilingsTool
  • RAGovernmentIndicatorsTool
  • RASpecialEventsTool
  • RAESGTool
  • RAControlAndOwnershipTool
  • RACyberRiskTool
  • RARiskEngineTool
  • RACounterpartiesTool
  • RAScreeningEventsTool
  • RAScreeningMatchesTool
  • RAScreeningSubjectsTool
  • RADiversityTool
  • RAHistoryTool
  • RADnBAlertsTool
  • RANotificationsTool
  • RAScreeningAlertsTool

Only use plugins from developers you trust. Anthropic does not control which tools developers make available and cannot verify that they will work as intended or that they won’t change.

Other plugins

Intuit QuickBooks

Categorize bank transactions, reconcile accounts, send invoices, and run reports with QuickBooks in Claude.

By Intuit QuickBooks

Intuit Accountant Suite (Beta)

Categorize, reconcile, close, and report on QuickBooks client books. Built for accounting and bookkeeping firms.

By Intuit QuickBooks

Pennylane

Ask Claude about your Pennylane data (read-only): invoices, bank transactions, ledger, financial statements, and VAT.

By Pennylane

AnythingMCP

Connect Claude to SAP, weclapp, DATEV, Odoo, Etsy, Shopware, Billbee, Sendcloud, Deutsche Bahn, Telegram, Bundesbank, and 180+ business APIs, or turn any REST, SOAP, GraphQL, or SQL API into MCP tools.

By helpcode.ai

Gemini

Connect AI assistants to live crypto markets, prediction markets, and your trading accounts, all through our secure read-only plugin.

By Gemini Space Station, LLC

etoro

etoro. Where Our Collective Intelligence Meets Your Claude

By etoro
