Docfarm

Host, share, track and collaborate on anything you build with AI

Create with Claude, share with Docfarm.

Build web pages, slides, proposals, or dashboards, and Docfarm instantly turns them into a secure, trackable link. Rebuild static PowerPoint and PDF files as interactive web pages, edit them live, and track engagement. Get a score and design suggestions to take your artifact from a D to an A+. Docfarm is the ultimate alternative to DocSend, Gamma, Lovable, and v0, built for remote and globally distributed teams.

See who opens your links, how many page views they get, and how long readers spend on each section.

Edit anything inside Claude and push the update to the live link instantly.

Protect your documents by setting a password or requiring readers to enter their name.

Ask Claude to generate a document and publish it at a permanent, shareable URL.

Turn old PDF and PPTX files into links that work across devices, right inside the chat.

Over time, your docs learn from what works. Docfarm identifies winning content, benchmarks it across your organization, and suggests smarter, higher-performing versions of your existing templates.

Get instant scores and targeted suggestions to improve your design, content, and storyline before you hit send.

Present links as slides, self-reading decks, A4 layouts, or web portals, automatically matched to the format each viewer prefers.

Invite teammates via email to view, comment, or edit from any AI agent they use.

Pull data from Notion, Google Drive, Dropbox, Granola, Wispr Flow, or other sources directly into your docs.

Founders: Impress VC investors from Silicon Valley to London with pitch decks and investor updates, and track which pages get the most or least attention.

Sales Teams: Share polished presentations and RFP responses with global enterprise clients.

Consultants: Co-edit findings with global teams from any AI agent, and rebuild old decks as mobile-responsive pages that can be read on a train without pinching to zoom.

Agencies & Creators: Distribute media kits, templates, pitches, and help docs using a single permanent link.
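
To make the tracking features above concrete (who opened a link, total page views, time per section, and which part gets the most or least attention), here is a minimal sketch of how such numbers could be derived from raw viewing events. It is an illustration only, not Docfarm's implementation: the event format, the names SectionEvent and summarize, and the sample data are all hypothetical.

```python
from collections import defaultdict
from typing import NamedTuple


class SectionEvent(NamedTuple):
    """Hypothetical event format (an assumption, not Docfarm's schema)."""
    reader: str     # name the reader entered
    view_id: str    # identifies one opening of the link
    section: str    # section that was on screen
    seconds: float  # time that section was on screen


def summarize(events):
    """Hypothetical helper: aggregate events into engagement metrics."""
    readers, views = set(), set()
    seconds = defaultdict(float)
    for event in events:
        readers.add(event.reader)
        views.add(event.view_id)  # each opening counts as one page view
        seconds[event.section] += event.seconds
    return {
        "readers": sorted(readers),
        "page_views": len(views),
        "seconds_per_section": dict(seconds),
    }


# Made-up sample data: two readers, three openings of the link.
events = [
    SectionEvent("ana", "v1", "Problem", 40),
    SectionEvent("ana", "v1", "Pricing", 95),
    SectionEvent("ben", "v2", "Problem", 20),
    SectionEvent("ben", "v2", "Pricing", 30),
    SectionEvent("ana", "v3", "Pricing", 15),
]

summary = summarize(events)
per_section = summary["seconds_per_section"]
most = max(per_section, key=per_section.get)   # section with the most time
least = min(per_section, key=per_section.get)  # section with the least time
print(summary["page_views"], most, least)      # prints: 3 Pricing Problem
```

Counting views by view_id rather than by reader keeps repeat visits visible: in the sample data, two readers account for three page views.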

Tools

  • delete_doc
  • draft_followup
  • duplicate_doc
  • finalize_upload
  • get_doc_html
  • get_doc_status
  • get_doc_url
  • get_share_link
  • get_tracking_snippet
  • get_upload_url
  • host_html_content
  • invite_collaborator
  • list_docs
  • list_shared_with_me
  • patch_doc
  • patch_doc_batch
  • propose_edit
  • read_shared_doc
  • rename_doc
  • track_html_page
  • update_doc_settings
  • whats_possible
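
In normal use Claude picks and calls these tools for you. As a rough sketch of what one call could look like, the example below assumes the tools are exposed over the Model Context Protocol (MCP), which this listing does not state, and builds a JSON-RPC "tools/call" request. The tool names come from the list above; the helper build_tool_call is hypothetical, and the empty arguments are a placeholder because the listing does not document any tool's parameters.

```python
import json

# A few of the tool names from the list above.
KNOWN_TOOLS = {"list_docs", "get_share_link", "whats_possible"}


def build_tool_call(request_id, name, arguments=None):
    """Hypothetical helper: serialize an MCP-style tools/call request.

    Assumption: the plugin speaks MCP (JSON-RPC 2.0). Nothing is sent here.
    """
    if name not in KNOWN_TOOLS:
        raise ValueError(f"unknown tool: {name}")
    return json.dumps({
        "jsonrpc": "2.0",
        "id": request_id,
        "method": "tools/call",
        # Placeholder: the real argument names are not given in the listing.
        "params": {"name": name, "arguments": arguments or {}},
    })


request = build_tool_call(1, "whats_possible")
print(request)
```

An MCP client would normally read each tool's input schema from the server's "tools/list" response rather than hard-coding names and arguments.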

Only use plugins from developers you trust. Anthropic does not control which tools developers make available and cannot verify that they will work as intended or that they won’t change.
