Docling MCP

Docling MCP Server - Document processing and analysis with remote API and local conversion support

  • Developer tier: Verified. Verified plugins come from developers whose identity Anthropic has verified.
  • Made by Docling team

Other plugins

Google Drive

Search, read, and upload files instantly

Gmail

Draft replies, summarize threads, and search your inbox

Google Calendar

Manage your schedule and coordinate meetings effortlessly

Microsoft 365

Access SharePoint, OneDrive, Outlook, and Teams directly in Claude

Canva

Auto-connect

Search, create, autofill, and export Canva designs

Slack

Auto-connect

Send messages, create canvases, and fetch Slack data
