DocSend

Manage data rooms, track engagement, and move deals forward with Dropbox DocSend in Claude

Connect DocSend to Claude to manage document workflows, analyze engagement, and take action using natural language.

Use the DocSend connector to support workflows such as:

- M&A and due diligence: Create and manage data rooms, add content, grant or update access, create secure links, review buyer activity, and identify the most engaged parties.

- Fundraising: Share pitch decks and fundraising materials, track investor engagement, identify interested investors, and prepare personalized follow-ups.

- Sales: Create links for proposals and presentations, manage prospect access, understand how buyers are engaging, and prioritize your next steps.

- Financial services: Manage sensitive client and stakeholder workflows, control access to shared materials, monitor engagement, and quickly answer questions about your DocSend data.
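
Each of these workflows relies on engagement data, for example to identify the most engaged buyers or investors. Below is a minimal sketch of one way to rank them, using sample records that each hold a visitor and a viewing time. The field names, the helper function, the ranking rule, and the sample records are all the example's own; they are not DocSend's actual schema or scoring method.

```python
from collections import defaultdict


def rank_by_engagement(visits):
    """Hypothetical helper: return visitors ordered from most to least engaged."""
    seconds = defaultdict(int)  # total viewing time per visitor
    counts = defaultdict(int)   # number of visits per visitor
    for visit in visits:
        # "visitor" and "seconds" are the keys of the sample records below.
        seconds[visit["visitor"]] += visit["seconds"]
        counts[visit["visitor"]] += 1
    # Most total time first, then most visits, then name as a tie-breaker.
    return sorted(seconds, key=lambda v: (-seconds[v], -counts[v], v))


# Made-up sample records, for illustration only.
sample_visits = [
    {"visitor": "buyer_a", "seconds": 120},
    {"visitor": "buyer_b", "seconds": 500},
    {"visitor": "buyer_a", "seconds": 300},
    {"visitor": "buyer_c", "seconds": 30},
]

print(rank_by_engagement(sample_visits))  # ['buyer_b', 'buyer_a', 'buyer_c']
```

Total viewing time is only one possible signal; a deal team might instead weight repeat visits or recent activity more heavily.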

The connector lets Claude work with your authorized DocSend Spaces, content, links, permissions, and engagement data while respecting your existing access controls.

Tools

  • create_space
  • create_space_folder
  • create_space_group
  • create_space_link
  • list_space_content
  • list_space_events
  • list_space_permissions
  • list_spaces
  • list_visits
  • move_space_content
  • read_document
  • rename_space_content
  • request_space_upload
  • search_contacts
  • set_space_permission_visibility
  • update_space
  • update_space_group
  • update_space_link
  • upload_file_to_space
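
Judging by their names, some of these tools look read-only while others look like they change Spaces, links, or permissions. Here is a minimal sketch of sorting them into those two groups, which could help when deciding which calls to review before approving. The tool names come from the list above; the prefix rule and the helper function are the example's own and look at naming alone, not at documented tool behavior.

```python
TOOLS = [
    "create_space", "create_space_folder", "create_space_group",
    "create_space_link", "list_space_content", "list_space_events",
    "list_space_permissions", "list_spaces", "list_visits",
    "move_space_content", "read_document", "rename_space_content",
    "request_space_upload", "search_contacts",
    "set_space_permission_visibility", "update_space",
    "update_space_group", "update_space_link", "upload_file_to_space",
]

# Name prefixes that look read-only.
READ_PREFIXES = ("list_", "read_", "search_")


def needs_review(tool_name):
    """Hypothetical helper: flag any tool whose name does not look read-only."""
    return not tool_name.startswith(READ_PREFIXES)


read_only = [t for t in TOOLS if not needs_review(t)]
review_first = [t for t in TOOLS if needs_review(t)]

print(len(read_only), len(review_first))  # 7 12
```

The check allowlists read-style verbs rather than blocklisting write-style ones, so a tool added later with an unfamiliar verb is flagged for review by default.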

Only use plugins from developers you trust. Anthropic does not control which tools developers make available and cannot verify that they will work as intended or that they won’t change.

Notion

Auto-connect

Connect your Notion workspace to search, update, and power workflows across tools

By Notion

HubSpot

Auto-connect

CRM context for every answer, insight, and action

By HubSpot

Wispr Flow

Auto-connect

Your meetings, notes, and tasks from Wispr Flow — now native context for Claude.

By Wispr Flow

Google Cloud BigQuery

BigQuery: Advanced analytical insights for agents

By Google

Atlassian

Auto-connect

Search, read, and update Jira, Confluence, Bitbucket, Loom, and other Atlassian apps with your existing Atlassian permissions.

By Atlassian

Supabase

Auto-connect

Manage databases, authentication, and storage

By Supabase
