Docsworth

Team-owned, verified engineering knowledge for Claude Code: an MCP server that cites only canonical pages still within their review SLA, plus skills to draft, update, and verify runbooks through pull requests.
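
A minimal sketch of the citation rule described above, not Docsworth's actual code. It assumes each page carries a canonical flag, a last-reviewed date, and an SLA expressed as a maximum time between reviews. The `Page` record, its fields, the `citable` helper, and the sample pages are all hypothetical.

```python
from __future__ import annotations

from dataclasses import dataclass
from datetime import date, timedelta


@dataclass(frozen=True)
class Page:
    """Hypothetical page record; the field names are assumptions."""
    title: str
    canonical: bool        # True if this is the team's authoritative copy
    last_reviewed: date    # when the page was last verified
    review_sla: timedelta  # assumed: maximum allowed time between reviews


def citable(pages: list[Page], today: date) -> list[Page]:
    """Keep only canonical pages whose last review is within the SLA."""
    return [
        p for p in pages
        if p.canonical and today - p.last_reviewed <= p.review_sla
    ]


# Illustrative data only.
sla = timedelta(days=90)
pages = [
    Page("Deploy runbook", True, date(2025, 5, 1), sla),    # fresh
    Page("On-call guide", True, date(2025, 1, 1), sla),     # review overdue
    Page("Draft copy", False, date(2025, 5, 20), sla),      # not canonical
]
result = citable(pages, today=date(2025, 6, 1))
print([p.title for p in result])  # ['Deploy runbook']
```

Both conditions must hold: a recently reviewed draft and an overdue canonical page are each excluded.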

Other plugins

Frontend Design

Frontend design skill for UI/UX implementation

Superpowers

Core skills library for Claude Code: TDD, debugging, collaboration patterns, and proven techniques

Code Review

Automated pull request review by multiple specialized agents, with confidence-based scoring
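
One way to combine scored findings from several agents: each finding gets a confidence from 0 to 100, and anything below a cutoff is dropped. The `Finding` record, `merge_findings`, and the sample data are hypothetical.

```python
from __future__ import annotations

from dataclasses import dataclass


@dataclass(frozen=True)
class Finding:
    """Hypothetical review finding."""
    agent: str
    path: str
    line: int
    confidence: int  # scale: 0 to 100


def merge_findings(findings: list[Finding], cutoff: int = 80) -> list[Finding]:
    """Keep the findings at or above the cutoff."""
    kept = [f for f in findings if f.confidence >= cutoff]
    # Highest confidence first.
    return sorted(kept, key=lambda f: f.confidence, reverse=True)


# Illustrative data only.
findings = [
    Finding("bugs", "app.py", 10, 92),
    Finding("style", "app.py", 10, 60),  # below the cutoff
    Finding("style", "util.py", 3, 40),  # below the cutoff
]
report = merge_findings(findings)
print([(f.agent, f.path, f.line) for f in report])  # [('bugs', 'app.py', 10)]
```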

Context7

Upstash Context7 MCP server for up-to-date documentation lookup. Connects to Context7's hosted remote MCP server (https://mcp.context7.com/mcp) to pull version-specific documentation and code examples directly from source repositories into your LLM context. No local Node.js or npx is required. Authenticate with Context7 when prompted.
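
A rough sketch of what registering the hosted server by hand might look like. Only the URL comes from the description above; the `mcpServers` / `type` / `url` layout is assumed to match Claude Code's `.mcp.json` format, and the `context7` entry name is an arbitrary choice.

```python
import json

# Assumed .mcp.json layout; the "context7" key is an arbitrary label.
config = {
    "mcpServers": {
        "context7": {
            "type": "http",  # remote server, so no local process is launched
            "url": "https://mcp.context7.com/mcp",
        }
    }
}

# Serialize the entry so it can be saved as a config file.
text = json.dumps(config, indent=2)
print(text)
```

The entry has a URL and no launch command, which is why nothing needs to run locally.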

Code Simplifier

Agent that simplifies and refines code for clarity, consistency, and maintainability while preserving functionality

Playwright

Browser automation and end-to-end testing MCP server by Microsoft. Lets Claude interact with web pages, take screenshots, fill forms, click elements, and run automated browser tests.
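
A minimal sketch of registering this server as a locally launched process. The listing does not give a launch command, so the `npx` command, the `@playwright/mcp@latest` package name, the `playwright` entry name, and the `.mcp.json` layout are all assumptions to check against the server's own documentation.

```python
import json

# Assumed .mcp.json layout and package name; verify before use.
config = {
    "mcpServers": {
        "playwright": {
            "command": "npx",                    # executable the client starts
            "args": ["@playwright/mcp@latest"],  # arguments passed to it
        }
    }
}

# Serialize the entry so it can be saved as a config file.
text = json.dumps(config, indent=2)
print(text)
```

Under these assumptions the client starts the server itself, so Node.js and npx must be available on the machine.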