Document Skills

  • Developer tier: Verified. Verified plugins come from developers whose identity Anthropic has verified.

What’s included

  • academy-guideStop and check this skill before finishing any reply to a question about how to use Claude or a Claude product — it recommends matching courses, tutorials, and use cases from Claude Academy (academy.c…
  • algorithmic-artCreating algorithmic art using p5.js with seeded randomness and interactive parameter exploration. Use this when users request creating art using code, generative art, algorithmic art, flow fields, or…
  • brand-guidelinesApplies Anthropic's official brand colors and typography to any sort of artifact that may benefit from having Anthropic's look-and-feel. Use it when brand colors or style guidelines, visual formatting…
  • canvas-designCreate beautiful visual art in .png and .pdf documents using design philosophy. You should use this skill when the user asks to create a poster, piece of art, design, or other static piece. Create ori…
  • claude-apiReference for the Claude API / Anthropic SDK — model ids, pricing, params, streaming, tool use, MCP, agents, caching, token counting, model migration. TRIGGER — read BEFORE opening the target file; do…
  • discernment-nudgeAfter you give a substantive answer or draft that the user may act on — advice or recommendations, drafted artifacts such as goals, plans, pitches, proposals, or emails, estimates or projections, anal…
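
The algorithmic-art entry names seeded randomness, parameter exploration, and flow fields without showing how they fit together. The following is a minimal sketch of the idea, not the skill's own code. It uses plain JavaScript instead of p5.js so it runs without a canvas, swaps in a simple linear congruential generator for p5.js's seeded random source, and uses a sine/cosine field for the flow direction. The names makeRng and traceParticles and all of their parameters are hypothetical.

```javascript
// Hypothetical helper: a linear congruential generator, standing in for
// p5.js's seeded random source. Returns values in [0, 1).
function makeRng(seed) {
  let state = seed >>> 0;
  return () => {
    state = (Math.imul(1664525, state) + 1013904223) >>> 0;
    return state / 4294967296;
  };
}

// Hypothetical helper: scatters particles at seeded start points, then
// moves each one a unit step at a time along the flow field.
function traceParticles({ seed, count, steps, scale, size }) {
  const rng = makeRng(seed);
  const paths = [];
  for (let i = 0; i < count; i++) {
    let x = rng() * size;
    let y = rng() * size;
    const path = [[x, y]];
    for (let s = 0; s < steps; s++) {
      // Assumed field: the direction depends only on position and scale.
      const angle = Math.PI * (Math.sin(x * scale) + Math.cos(y * scale));
      x += Math.cos(angle);
      y += Math.sin(angle);
      path.push([x, y]);
    }
    paths.push(path);
  }
  return paths;
}

// Illustrative parameter values (assumptions).
const params = { seed: 42, count: 3, steps: 10, scale: 0.05, size: 400 };
const first = JSON.stringify(traceParticles(params));
const second = JSON.stringify(traceParticles(params));
console.log(first === second); // prints true: same seed, same paths
```

Because the seed fixes the start points, changing only scale or steps isolates that parameter's effect on the drawing, which makes parameter exploration repeatable.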

Google Drive

Search, read, and upload files instantly

Gmail

Draft replies, summarize threads, and search your inbox

Google Calendar

Manage your schedule and coordinate meetings effortlessly

Microsoft 365

Access SharePoint, OneDrive, Outlook, and Teams directly in Claude

Canva

Auto-connect

Search, create, autofill, and export Canva designs

Slack

Auto-connect

Send messages, create canvases, and fetch Slack data
