DocuSeal

Sign, send & manage documents with DocuSeal

DocuSeal lets you create document templates, send them for signing, and track submission status, all through Claude. Search your existing templates by name, upload PDFs to create signable forms with auto-detected fields, email documents to multiple signers, and find signed or pending submissions by submitter name, email, or template. It is built for teams that need fast, simple e-signatures without leaving their workflow.
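
To make the submission search concrete, here is a minimal sketch of filtering by submitter name, email, or template, optionally narrowed to signed or pending items. The Submission record, its field names, the filter_submissions helper, the case-insensitive substring match, and the sample data are all assumptions for illustration, not DocuSeal's schema or search logic.

```python
from dataclasses import dataclass


# Hypothetical record: field names are assumptions, not DocuSeal's schema.
@dataclass
class Submission:
    submitter_name: str
    email: str
    template: str
    status: str  # assumed values: "signed" or "pending"


# Hypothetical helper: assumes a case-insensitive substring match.
def filter_submissions(submissions, query, status=None):
    needle = query.lower()
    return [
        s
        for s in submissions
        # Skip the status check when no status is requested.
        if (status is None or s.status == status)
        # Keep the record if the name, email, or template contains the query.
        and any(needle in field.lower()
                for field in (s.submitter_name, s.email, s.template))
    ]


# Made-up sample data.
submissions = [
    Submission("Ana Ruiz", "ana@example.com", "NDA", "signed"),
    Submission("Ben Cole", "ben@example.com", "NDA", "pending"),
    Submission("Ana Ruiz", "ana@example.com", "Lease", "pending"),
]

# Who still has to sign the NDA?
pending_nda = filter_submissions(submissions, "nda", status="pending")
print([s.email for s in pending_nda])  # ['ben@example.com']
```

A single query checked against all three fields covers questions such as "what has Ana signed?" and "who has not signed the NDA?" with the same call.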

Tools

  • search_templates
  • create_template
  • send_documents
  • search_documents
  • load_template

Only use plugins from developers you trust. Anthropic does not control which tools developers make available and cannot verify that they will work as intended or that they won’t change.
