Docusign

Intelligent, secure contract management by Docusign

Simplify contract management with intelligent automation powered by Docusign. Go beyond executing agreements and streamline the complex workflows around them. Use natural language to query your agreement data, instantly surface details such as renewal dates and key obligations, and create automated workflows that keep your business moving faster and with less friction.

Tools

  • getUserInfo
  • getUser
  • getUsers
  • getAccount
  • getEnvelopes
  • getEnvelope
  • getTemplates
  • resolveEnvelopeSendMethod
  • createEnvelope
  • createEnvelopeWithDocuments
  • updateEnvelope
  • listEnvelopeDocuments
  • listRecipients
  • updateEnvelopeRecipients
  • updateEnvelopeTabs
  • sendReminder
  • getAllAgreements
  • getAgreementDetails
  • getAgreementFilterSkill
  • getEnvelopeVsAgreementSkill
  • getWorkflowsList
  • getWorkflowTriggerRequirements
  • triggerWorkflow
  • getWorkflowInstancesList

Only use plugins from developers you trust. Anthropic does not control which tools developers make available and cannot verify that they will work as intended or that they won’t change.

Other plugins

Google Drive

Search, read, and upload files instantly

By Google

Microsoft 365

Access SharePoint, OneDrive, Outlook, and Teams directly in Claude

By Anthropic

Slack

Auto-connect

Send messages, create canvases, and fetch Slack data

By Slack

Notion

Auto-connect

Connect your Notion workspace to search, update, and power workflows across tools

By Notion

Atlassian

Auto-connect

Search, read, and update Jira, Confluence, Bitbucket, Loom, and other Atlassian apps with your existing Atlassian permissions

By Atlassian

Linear

Auto-connect

Manage issues, projects, and team workflows in Linear

By Linear (Linear Orbit, Inc.)
