Does It Make Sense?
Anthropic verified
Explain an existing build, trace actual behavior back to the end goal, and recommend evidence-backed refinements within scope. By Lex from SigmaStudioz.
- Made by Lex from SigmaStudioz
Other plugins
Frontend Design
Anthropic verified
Frontend design skill for UI/UX implementation.
Superpowers
Anthropic verified
Core skills library for Claude Code: test-driven development (TDD), debugging, collaboration patterns, and proven techniques.
Code Review
Anthropic verified
Automated code review for pull requests using multiple specialized agents with confidence-based scoring.
Context7
Anthropic verified
Upstash Context7 MCP server for up-to-date documentation lookup. Connects to Context7's hosted remote MCP server (https://mcp.context7.com/mcp) to pull version-specific documentation and code examples directly from source repositories into your LLM context. No local Node.js or npx is required. Authenticate with Context7 when prompted.
Code Simplifier
Anthropic verified
Agent that simplifies and refines code for clarity, consistency, and maintainability while preserving functionality.
Playwright
Anthropic verified
Browser automation and end-to-end testing MCP server by Microsoft. Enables Claude to interact with web pages, take screenshots, fill forms, click elements, and run automated browser tests.
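
The Context7 entry needs no local Node.js or npx because the client only has to know a URL rather than launch a process. Here is a minimal sketch of what such a remote server entry could look like. Only the URL comes from the listing; the "mcpServers", "type", and "url" keys, the server name "context7", and the helper remote_mcp_entry are assumptions for illustration, not the plugin's actual configuration.

```python
import json


def remote_mcp_entry(name: str, url: str) -> dict:
    """Hypothetical helper: build a config entry for a hosted MCP server."""
    # Assumption: the client accepts a "mcpServers" map whose remote entries
    # use "type" and "url" keys. Check your client's docs for the real schema.
    # There is no launch command here, since nothing runs locally.
    return {"mcpServers": {name: {"type": "http", "url": url}}}


# The URL is from the listing; the name "context7" is an assumed label.
config = remote_mcp_entry("context7", "https://mcp.context7.com/mcp")

# Print the entry as indented JSON.
print(json.dumps(config, indent=2))
```

The sketch stores no credentials, on the assumption that authentication happens at the prompt the listing mentions.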