Domain Driven Design
Anthropic verified
Principal Driven Domain Design: principal-level domain architecture, reusable engines, module gap tracing, and explicit agent handoffs.
- Made by Lex from SigmaStudioz
Other plugins
Frontend Design
Anthropic verified
Frontend design skill for UI/UX implementation.
Superpowers
Anthropic verified
Core skills library for Claude Code: TDD, debugging, collaboration patterns, and proven techniques.
Code Review
Anthropic verified
Automated code review for pull requests, using multiple specialized agents with confidence-based scoring.
Context7
Anthropic verified
Upstash Context7 MCP server for up-to-date documentation lookup. Connects to Context7's hosted remote MCP server (https://mcp.context7.com/mcp) to pull version-specific documentation and code examples directly from source repositories into your LLM context. No local Node.js or npx is required. Authenticate with Context7 when prompted.
Code Simplifier
Anthropic verified
Agent that simplifies and refines code for clarity, consistency, and maintainability while preserving functionality.
Playwright
Anthropic verified
Browser automation and end-to-end testing MCP server by Microsoft. Lets Claude interact with web pages, take screenshots, fill forms, click elements, and run automated browser testing workflows.
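
Context7 and Playwright are both MCP servers, but they can be reached in different ways. The following minimal sketch contrasts a hosted remote server with a locally launched one by building a client configuration for each. Only the Context7 URL comes from the listing. The "mcpServers" layout, the field names, the server keys, the npx launch of "@playwright/mcp@latest", and the helper build_mcp_config are assumptions for illustration, not the plugins' own configuration.

```python
import json


def build_mcp_config():
    """Hypothetical helper: return an MCP client config as a dict."""
    # Assumption: the client reads a top-level "mcpServers" mapping.
    return {
        "mcpServers": {
            # Remote server: only an endpoint is needed, so nothing runs locally.
            # The URL is from the listing; the "type"/"url" fields are assumed.
            "context7": {
                "type": "http",
                "url": "https://mcp.context7.com/mcp",
            },
            # Local server: the client starts a process on this machine.
            # Assumption: launched through npx with this package name.
            "playwright": {
                "command": "npx",
                "args": ["@playwright/mcp@latest"],
            },
        }
    }


if __name__ == "__main__":
    # Print the config as indented JSON.
    print(json.dumps(build_mcp_config(), indent=2))
```

Under these assumptions, the Context7 entry has no command to run, which matches its lack of a Node.js or npx requirement, while the Playwright entry depends on a local npx.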