Domino Data Lab

Full Domino Data Lab platform support for data science teams: workspaces, jobs, model deployment, experiment tracking, GenAI tracing, Spark/Ray/Dask, and app deployment

What’s included

  • Domino Server: Runs on your computer

  • domino-ai-gateway: Access external LLM providers through Domino AI Gateway, a secure proxy with centralized API key management, usage monitoring, and compliance. Supports OpenAI, AWS Bedrock, Azure OpenAI, Anthropic, a…
  • domino-apps: Deploy web applications to Domino Data Lab with expertise in React apps (Vite) behind Domino's reverse proxy. Covers app.sh configuration, port configuration, base path handling for SPAs, CI/CD with G…
  • domino-data-connectivity: Connect Domino workloads to external data sources including AWS S3 (via Mountpoint CSI driver), credential propagation with AWS IRSA and Azure Entra ID, and External Data Volumes. Use when configuring…
  • domino-data-sdk: Use the domino-data Python SDK (dominodatalab-data) for programmatic data access in Domino. Covers DataSourceClient for SQL queries and object storage, DatasetClient for dataset files, TrainingSets fo…
  • domino-datasets: Work with Domino Datasets, which provide high-performance, versioned filesystem storage. Covers dataset creation, snapshots for versioning, sharing across projects, mounting paths (/domino/datasets/), and performa…
  • domino-distributed-computing: Work with distributed computing frameworks in Domino including Apache Spark, Ray, and Dask clusters. Covers cluster configuration, on-demand clusters, choosing between frameworks, PySpark usage, and s…
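
Because Domino Datasets are mounted as filesystem storage, ordinary file APIs should be enough to inspect them. Here is a minimal sketch, assuming the /domino/datasets/ mount path from the domino-datasets entry is readable from your workload. The helper summarize_mounts is hypothetical and not part of the Domino SDK, and it makes no assumption about how datasets or snapshots are nested below the mount root.

```python
from pathlib import Path

# Mount root named in the domino-datasets entry.
DATASETS_ROOT = Path("/domino/datasets")


def summarize_mounts(root=DATASETS_ROOT):
    """Hypothetical helper: map each top-level directory to its total file size in bytes."""
    root = Path(root)
    if not root.is_dir():
        # Nothing is mounted here, for example when running outside Domino.
        return {}
    return {
        # Walk the directory recursively and add up the sizes of regular files.
        entry.name: sum(f.stat().st_size for f in entry.rglob("*") if f.is_file())
        for entry in sorted(root.iterdir())
        if entry.is_dir()
    }


if __name__ == "__main__":
    for name, size in summarize_mounts().items():
        print(f"{name}: {size} bytes")
```

The recursive walk touches every file, so it can be slow on very large datasets.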

  • /domino-app-init: Initialize a new Domino-ready web application with Vite+React, Streamlit, Dash, or Flask. Configures proxy-compatible settings and app.sh.
  • /domino-debug-proxy: Debug Domino proxy and routing issues for web applications. Analyzes vite.config.js, package.json, and app.sh for misconfigurations.
  • /domino-experiment-setup: Set up MLflow experiment tracking for traditional ML. Configures unique experiment names and auto-logging.
  • /domino-trace-setup: Set up GenAI tracing for an agent or LLM application. Adds Domino SDK imports, @add_tracing decorators, and DominoRun context.
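
To illustrate the kind of setup /domino-experiment-setup describes (unique experiment names plus auto-logging), here is a rough sketch, not the command's actual output. The naming scheme, the helpers experiment_name and start_tracking, and the environment variables DOMINO_PROJECT_NAME and DOMINO_STARTING_USERNAME are assumptions; it also assumes MLflow is installed and already points at a tracking server.

```python
import os
import re


def experiment_name(base, env=None):
    """Hypothetical helper: append project and user to reduce name collisions."""
    env = os.environ if env is None else env
    parts = [
        base,
        # Assumption: these variable names may differ in your deployment.
        env.get("DOMINO_PROJECT_NAME", "local"),
        env.get("DOMINO_STARTING_USERNAME", "unknown"),
    ]
    # Lowercase each part and collapse non-alphanumeric runs into single hyphens.
    return "-".join(re.sub(r"[^a-z0-9]+", "-", p.lower()).strip("-") for p in parts)


def start_tracking(base):
    """Hypothetical helper: select the experiment and enable auto-logging."""
    import mlflow  # imported here so experiment_name works without MLflow installed

    name = experiment_name(base)
    mlflow.set_experiment(name)  # creates the experiment if it does not exist yet
    mlflow.autolog()  # enables auto-logging for supported ML libraries
    return name
```

Calling start_tracking("churn model") before training would group your runs under one stable name per project and user, rather than creating a new experiment on every run.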

  • domino-debug: Specialized agent for debugging Domino issues including app deployment problems, job failures, environment build errors, and connectivity issues. Use PROACTIVELY when troubleshooting errors or unexpec…
  • domino-deploy: Specialized agent for deploying applications, models, and endpoints to Domino. Use PROACTIVELY when deploying React/Streamlit/Dash apps, publishing model APIs, or configuring deployments.
  • domino-setup: Specialized agent for setting up new Domino projects, environments, and configurations. Use PROACTIVELY when starting a new project, configuring experiment tracking, setting up GenAI tracing, or initi…

Supabase

Auto-connect

Manage databases, authentication, and storage

Vercel

Auto-connect

Analyze, debug, and manage projects and deployments

Small Business

Pre-built small business workflows to help you run and grow your business. Supports most of the tools you already use. You approve every step that touches money or customers. Install it, then ask Claude to help you get onboarded.

Cloudflare

Build websites and applications, and manage your Cloudflare account

Lovable

Auto-connect

Build, iterate, inspect, and deploy Lovable apps

Notion

Auto-connect

Connect your Notion workspace to search, update, and power workflows across tools
