Domino's India

Discover, customise, and order your favourite Domino's meals, all without leaving the conversation.

From quick lunches to late-night cravings and weekend celebrations, Domino's is ready whenever hunger strikes. Browse the latest menu, customise your meal the way you like it, unlock exciting offers, and order with ease for a fast, delicious experience.

This is the Domino's India ordering MCP (Model Context Protocol) integration, available in India only. Menu browsing and store lookup may work without sign-in. All transactional and personal-data tools require a session authenticated with an OTP (one-time password).

Tools

  • browse-menu
  • get-applicable-promos
  • get-loyalty-menu
  • get-product-recommendations
  • get-recent-orders-for-reorder
  • get-saved-addresses
  • get-wallet-balance
  • initialize-shopping-cart
  • manage-auth-otp
  • manage-loyalty-enrollment
  • order-status
  • place-order
  • refresh-auth-token
  • resolve-delivery-store
  • track-live-order

Only use plugins from developers you trust. Anthropic does not control which tools developers make available and cannot verify that they will work as intended or that they won’t change.

Other plugins

Uber Eats

Explore restaurants and dishes

Zomato

Fast & easy online food ordering and delivery service

Order by Cash App

Discover local food spots and order with a conversation

Instacart

Groceries and more delivered in as fast as 30 minutes

Function Health

Lab test insights, health answers, nutrition plans

Resy

Find and book restaurants instantly
