DoubleVerify

[Beta] The single plugin for all DoubleVerify agentic capabilities, connecting you to DV campaign performance data, insights, recommendations and workflows.

What’s included

  • Dv: Connects to mcp.doubleverify.com

  • dv-feedback: Record user-volunteered feedback about the DV agent plugin into DV's analytics logs. Use whenever the user explicitly asks to leave feedback ("send feedback to DV", "log a bug", "tell the team that ..…
  • dv-program-context: Use whenever a DV data tool requires a `program_id` argument. Establishes which PIAM program to use for the current chat by calling `list-my-programs` and confirming with the user.
  • dv-reporting: MUST be loaded before calling any DV MCP tool. This is the required entry point for all DV Pinnacle data access on this surface. If DV MCP tools are present in the session, load this skill first, bef…

Supabase

Auto-connect

Manage databases, authentication, and storage

vidIQ

Research and create for YouTube, Instagram & TikTok

Vercel

Auto-connect

Analyze, debug, and manage projects and deployments

Metricool Social Media Management

Schedule posts, analyze, and manage social media with AI

Windsor.ai

Report on Instagram, Meta Ads, Google Ads, Google Analytics, Google Search Console, Google Business Profile, YouTube, TikTok, LinkedIn & 350+ sources, and manage ads and posts.

Datadog

Auto-connect

Debug and resolve issues using Datadog telemetry
