Dovetail

Turn scattered feedback into decisions grounded in customer evidence

Connect your customer intelligence to Claude and put real customer data behind every answer.

Tools

  • get_project_highlights
  • get_project_insight
  • get_insight_content
  • list_project_insights
  • get_data_content
  • get_project_data
  • list_project_data
  • get_dovetail_projects
  • search_workspace

Only use plugins from developers you trust. Anthropic does not control which tools developers make available and cannot verify that they will work as intended or that they won’t change.

Wispr Flow

Auto-connect

Your meetings, notes, and tasks from Wispr Flow, now available to Claude as native context.

By Wispr Flow

Notion

Auto-connect

Connect your Notion workspace to search and update its content and to power workflows across tools.

By Notion

Atlassian

Auto-connect

Search, read, and update Jira, Confluence, Bitbucket, Loom, and other Atlassian apps using your existing Atlassian permissions.

By Atlassian

HubSpot

Auto-connect

CRM context for every answer, insight, and action.

By HubSpot

Linear

Auto-connect

Manage issues, projects, and team workflows in Linear.

By Linear (Linear Orbit, Inc.)

Granola

Auto-connect

The AI notepad for meetings, now in Claude. Ask about your notes, transcripts, and meeting context.

By Granola
