Drafts

MCP server for interacting with the Drafts app on macOS

A Model Context Protocol (MCP) server that lets AI assistants interact with the Drafts app on macOS through AppleScript. Manage drafts, workspaces, and tags, and run actions programmatically.
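
To give a rough sense of what "through AppleScript" can involve, here is a minimal sketch that builds a script and hands it to the macOS osascript command. It is not the server's actual code. The helper names are hypothetical, and the "make new draft" command and "content" property are assumptions about the Drafts scripting dictionary.

```python
import subprocess


def quote_applescript(text: str) -> str:
    """Hypothetical helper: return text as an AppleScript string literal."""
    # Escape backslashes first so the ones added for quotes are not doubled.
    escaped = text.replace("\\", "\\\\").replace('"', '\\"')
    return f'"{escaped}"'


def build_create_draft_script(content: str) -> str:
    """Hypothetical helper: build a one-line script that creates a draft."""
    # Assumption: Drafts accepts "make new draft" with a "content" property.
    return (
        'tell application "Drafts" to make new draft '
        f"with properties {{content:{quote_applescript(content)}}}"
    )


def run_applescript(script: str) -> str:
    """Hypothetical helper: run a script (macOS only) and return its output."""
    # Passing an argument list avoids shell interpolation of the script text.
    result = subprocess.run(
        ["osascript", "-e", script],
        capture_output=True,
        text=True,
        check=True,
    )
    return result.stdout.strip()


if __name__ == "__main__":
    # Print the script only; nothing is sent to Drafts here.
    print(build_create_draft_script('Say "hello"'))
```

On a Mac with Drafts installed, passing the built script to run_applescript would execute it. Escaping matters because text supplied by an assistant may contain quotes that would otherwise end the string literal early.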

Tools

  • drafts_list_workspaces
  • drafts_list_tags
  • drafts_get_tag
  • drafts_get_current_workspace
  • drafts_get_current
  • drafts_get_workspace_drafts
  • drafts_get_drafts
  • drafts_create_draft
  • drafts_get_draft
  • drafts_update_draft
  • drafts_add_tags
  • drafts_search
  • drafts_run_action
  • drafts_list_actions
  • drafts_flag
  • drafts_archive
  • drafts_inbox
  • drafts_trash
  • drafts_open
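
An MCP client discovers and invokes tools like these with JSON-RPC 2.0 requests, using the tools/list and tools/call methods. The sketch below only builds those request messages, and it omits the transport and the initialization handshake. The helper names are hypothetical.

```python
import itertools
import json
from typing import Any, Optional

# Each JSON-RPC request needs its own id so responses can be matched to it.
_request_ids = itertools.count(1)


def make_request(method: str, params: Optional[dict] = None) -> str:
    """Hypothetical helper: serialize one JSON-RPC 2.0 request."""
    message: dict = {"jsonrpc": "2.0", "id": next(_request_ids), "method": method}
    if params is not None:
        message["params"] = params
    return json.dumps(message)


def call_tool(name: str, **arguments: Any) -> str:
    """Hypothetical helper: build a tools/call request for a named tool."""
    return make_request("tools/call", {"name": name, "arguments": arguments})


if __name__ == "__main__":
    # Ask the server for its tools and their input schemas.
    print(make_request("tools/list"))
    print(call_tool("drafts_list_workspaces"))
```

In practice, the tools/list response includes an input schema for each tool, which is the place to confirm the real argument names.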

Only use plugins from developers you trust. Anthropic does not control which tools developers make available and cannot verify that they will work as intended or that they won’t change.

Other plugins

Google Drive

Search, read, and upload files instantly

Gmail

Draft replies, summarize threads, and search your inbox

Google Calendar

Manage your schedule and coordinate meetings effortlessly

Microsoft 365

Access SharePoint, OneDrive, Outlook, and Teams directly in Claude

Canva

Auto-connect

Search, create, autofill, and export Canva designs

Slack

Auto-connect

Send messages, create canvases, and fetch Slack data
