Dragonboat

Run an agentic product development lifecycle (PDLC) with Dragonboat's live operating context, from strategy, insights, and investments to products, portfolio, roadmaps, delivery, and outcomes.

Product, engineering and go-to-market teams can work with live data and insight from Dragonboat and the tools synced into it:

• Strategy and steering: create goals and OKRs, get progress updates, and analyze and adjust investments.

• Insights and feedback: turn calls, meeting notes and other insights into intake items that carry semantic and ontological meaning, then analyze, prioritize and link them to portfolio items.

• Products and roadmaps: plan roadmaps, with scenarios and ripple effects shown before you commit.

• Delivery: let coding agents build with context, track progress, close the loop on documentation, and automate release notes, enablement and launch plans.

• Outcomes: automate outcome tracking, and spot opportunities as well as strategic and investment risks.

Examples:

• Search: "Show me all initiatives that are at risk." Returns at-risk items with owners and health status.

• Create intake: "Create intake from this meeting note and assign to me." Parses notes into structured intake items.

• Agentic workflow: "Find Q2 2026 portfolio items for the Platform team and create a slide deck." Filters the data and hands it off to generate a presentation.

--

Requires a Dragonboat account with MCP enabled.

Access: <your-account>.dragonboat.io/mcp

Tools

  • create_capability
  • create_customer_request
  • create_entity_comment
  • create_objective
  • create_portfolio_item
  • create_solution_request
  • get_custom_fields
  • get_org_integrations
  • get_portfolio_item_integrations
  • get_portfolio_item_pdlc_deliverables
  • get_system_field_names
  • link_portfolio_item_to_integration
  • link_portfolio_item_to_request
  • link_request_to_portfolio_item
  • promote_request_to_portfolio_item
  • search_capabilities
  • search_customer_requests
  • search_metadata
  • search_objectives
  • search_portfolio_history
  • search_portfolio_items
  • search_solution_requests
  • search_timeframes
  • search_user_views
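
The tool names share a verb prefix, which suggests a simple way to decide which calls need user confirmation. This sketch lets get and search tools run without confirmation and asks for approval on create, link, and promote tools. The needs_confirmation helper is hypothetical.

```python
from collections import Counter

TOOLS = [
    "create_capability", "create_customer_request", "create_entity_comment",
    "create_objective", "create_portfolio_item", "create_solution_request",
    "get_custom_fields", "get_org_integrations", "get_portfolio_item_integrations",
    "get_portfolio_item_pdlc_deliverables", "get_system_field_names",
    "link_portfolio_item_to_integration", "link_portfolio_item_to_request",
    "link_request_to_portfolio_item", "promote_request_to_portfolio_item",
    "search_capabilities", "search_customer_requests", "search_metadata",
    "search_objectives", "search_portfolio_history", "search_portfolio_items",
    "search_solution_requests", "search_timeframes", "search_user_views",
]

# Verbs this policy lets through without confirmation.
AUTO_APPROVED_VERBS = {"get", "search"}


def verb(tool: str) -> str:
    """Return the part of the tool name before the first underscore."""
    return tool.split("_", 1)[0]


def needs_confirmation(tool: str) -> bool:
    """Hypothetical policy: any verb not on the list needs approval."""
    return verb(tool) not in AUTO_APPROVED_VERBS


counts = Counter(verb(tool) for tool in TOOLS)
confirm_tools = [tool for tool in TOOLS if needs_confirmation(tool)]

print(dict(counts))
# prints: {'create': 6, 'get': 5, 'link': 3, 'promote': 1, 'search': 9}
print(len(confirm_tools))
# prints: 10
```

Listing the verbs that skip confirmation rather than the ones that need it means a newly added tool with an unfamiliar verb defaults to requiring approval.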

Only use plugins from developers you trust. Anthropic does not control which tools developers make available and cannot verify that they will work as intended or that they won’t change.
