Drata

Agentic Trust Management on demand.

Drata's MCP (Model Context Protocol) server lets you automate all aspects of governance, risk, and compliance (GRC) directly inside the Drata platform, covering the full lifecycle of controls, policies, risks, evidence, frameworks, vendors, personnel, and devices.
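As a rough picture of what an MCP client sends to a server like this one, here is a minimal sketch of the two JSON-RPC 2.0 requests MCP uses for tools: tools/list to discover them and tools/call to run one. The helper rpc is hypothetical. The tool name Drata_listWorkspaces comes from the list below, and the arguments are a placeholder. Transport, authentication, and the initialize handshake are left out.

```python
import json
from itertools import count

_ids = count(1)  # each JSON-RPC request needs its own id


def rpc(method, params=None):
    """Hypothetical helper: serialize one JSON-RPC 2.0 request."""
    message = {"jsonrpc": "2.0", "id": next(_ids), "method": method}
    if params is not None:
        message["params"] = params
    return json.dumps(message)


# Ask the server which tools it exposes, along with their input schemas.
discover = rpc("tools/list")

# Placeholder: fill in the arguments from the tool's inputSchema.
arguments = {}
call = rpc("tools/call", {"name": "Drata_listWorkspaces", "arguments": arguments})

print(discover)
print(call)
```

The inputSchema returned for each tool by tools/list is the place to confirm which arguments a call actually needs.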

Tools

  • Drata_createControl
  • Drata_createEvidence
  • Drata_createRisk
  • Drata_createVendor
  • Drata_deleteEvidence
  • Drata_deleteEvidenceArtifact
  • Drata_deleteRisk
  • Drata_deleteVendor
  • Drata_getCompany
  • Drata_getEvidence
  • Drata_getVendor
  • Drata_listDevices
  • Drata_listEvidence
  • Drata_listEvidenceArtifacts
  • Drata_listPersonnel
  • Drata_listPersonnelGroups
  • Drata_listPolicies
  • Drata_listRequirements
  • Drata_listRiskRegisters
  • Drata_listVendorDocuments
  • Drata_listVendorSecurityReviews
  • Drata_listVendors
  • Drata_listWorkspaces
  • Drata_lookupUserIdentity
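The names above follow a Drata_ + verb + resource pattern, so a client could use the verb to decide which calls need a person's approval. This is a minimal sketch in which the client lets get, list, and lookup tools through and asks before any other call, such as create and delete. The functions split_tool and needs_confirmation are hypothetical, not part of Drata's server.

```python
import re

# Verbs that this client lets through without asking.
ALLOWED_VERBS = {"get", "list", "lookup"}
TOOL_NAME = re.compile(r"Drata_([a-z]+)([A-Z]\w*)")


def split_tool(name):
    """Hypothetical helper: return (verb, resource), or None if the name does not match."""
    match = TOOL_NAME.fullmatch(name)
    return match.groups() if match else None


def needs_confirmation(name):
    """Hypothetical policy: confirm anything whose verb is not on the allow-list."""
    parts = split_tool(name)
    return parts is None or parts[0] not in ALLOWED_VERBS


for tool in ["Drata_listVendors", "Drata_createRisk", "Drata_deleteEvidenceArtifact"]:
    print(tool, split_tool(tool), needs_confirmation(tool))
```

Allow-listing these verbs, rather than block-listing create and delete, means any tool with an unfamiliar name defaults to asking first.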

Only use plugins from developers you trust. Anthropic does not control which tools developers make available and cannot verify that they will work as intended or that they won’t change.

Other plugins

Freshservice

Manage tickets, assets, changes, and IT requests

By Freshworks

Tines

Securely deploy servers in Tines in a matter of seconds

By Tines

Sprinto MCP

Manage trust workflows

By Sprinto

Phished

Phished's entire ZIR app at your fingertips, directly in Claude

By Phished BV

Fingerprint

Fraud prevention through device intelligence. Query identification events and manage your Fingerprint workspace to detect bots, account takeovers, and suspicious activity.

By Fingerprint

atlasFindings

Search, investigate, and act on Atlas data

By eSentire
