Draup for Sales

Account intelligence for B2B sellers: priorities, buyers, signals, tech stack, deals and hiring for any company, from Draup's proprietary data.

Draup Sales brings Draup's account and market intelligence into your AI assistant, so sellers and account teams can research any company in the flow of work instead of switching between tools.

Ask about an account or an industry and get answers grounded in Draup's proprietary data:

- Account profile and financials: what the company does, where it operates, its revenue (overall, by business unit and by region), and its IT and R&D spend

- Strategic priorities: board-level priorities, with the incumbent vendors and technology tied to each

- Buyers: key executives with their functions and budget influence, plus recent executive arrivals and exits

- Signals: news and events such as launches, partnerships, acquisitions, investments and leadership changes

- Technology: the products an account uses and its technology adoptions, with dates

- Outsourcing and deals: the service providers an account works with, and for which workloads

- Hiring and workforce: job postings, headcount trends and the skills an account is hiring for

- Industry views: top priorities, IT spend, outsourcing vendors, top employers and fast-growing or shrinking companies in a vertical

Typical uses: prepare for a meeting in minutes, find the right decision makers, spot why-now triggers, map incumbents before a displacement play, and prioritize a territory.

The connector is read-only: it retrieves Draup data and never changes anything in your Draup account. Access follows each user's Draup subscription and permissions.

Tools

  • accounts_customers_summary_v3
  • accounts_financials_forecast_v3
  • accounts_financials_get_financials_tabs_v3
  • accounts_financials_revenue_by_region_post_v3
  • accounts_financials_revenue_rnd_timelines_v3
  • accounts_get_skills_architecture_v3
  • accounts_hiring_demand_category_v3
  • accounts_hiring_timeline_v3
  • accounts_talent_flow_insights_locations_v3
  • accounts_talent_flow_top_metrics_v3
  • accounts_talent_flow_workforce_trends_v3
  • build_company_filters_v3
  • build_news_filters_v3
  • customers_deals_v3
  • deals_get_data_count
  • ecosystem_get_organization_decreasing_workforce
  • ecosystem_get_organization_increasing_workforce
  • ecosystem_get_vertical_it_spend
  • ecosystem_get_vertical_key_priorities
  • ecosystem_get_vertical_organization_top_employers
  • ecosystem_get_vertical_organization_top_startups
  • ecosystem_get_vertical_organization_top_top_hiring_accounts
  • ecosystem_get_vertical_outsourcing_customers
  • ecosystem_get_vertical_outsourcing_vendors
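
The tool names follow a pattern: a leading prefix (accounts, build, customers, deals, ecosystem) and, on some tools, a suffix such as _v3. The sketch here groups a sample of the names by that prefix. The helper functions are hypothetical.

```python
import re
from collections import defaultdict
from typing import Optional

# A sample of the tool names in the listing.
TOOLS = [
    "accounts_financials_forecast_v3",
    "accounts_hiring_timeline_v3",
    "build_news_filters_v3",
    "customers_deals_v3",
    "deals_get_data_count",
    "ecosystem_get_vertical_it_spend",
]


def group_by_prefix(names: list) -> dict:
    """Hypothetical helper: group names by the text before the first underscore."""
    groups = defaultdict(list)
    for name in names:
        groups[name.split("_", 1)[0]].append(name)
    return dict(groups)


def suffix_number(name: str) -> Optional[int]:
    """Hypothetical helper: return N for a trailing _vN suffix, else None."""
    match = re.search(r"_v(\d+)$", name)
    return int(match.group(1)) if match else None


prefixes = group_by_prefix(TOOLS)
for prefix, members in prefixes.items():
    print(prefix, [(member, suffix_number(member)) for member in members])
```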

Only use plugins from developers you trust. Anthropic does not control which tools developers make available and cannot verify that they will work as intended or that they won’t change.
