Dremio Cloud

Analyze and get insights from your lakehouse data

Dremio provides a Model Context Protocol (MCP) server that lets AI agents securely access, query, and reason over enterprise lakehouse data through Dremio's unified semantic layer. Agents interact with data exactly as Dremio users do: the same fine-grained access controls, row- and column-level security, and shared business definitions apply.

Queries run directly on the data in your lakehouse (Iceberg, Parquet, Delta), so nothing is duplicated or moved. AI agents see only what they're authorized to see, and they get the same semantic consistency and performance that teams rely on for analytics and BI.
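
To make row- and column-level security concrete, here is a minimal toy model of the idea: rows are filtered and columns are masked according to the identity a query runs under, so an agent acting for a user gets that user's view. This is a sketch of the concept, not Dremio's implementation. The table, user names, policy layout, "***" mask, and `query_as` helper are all hypothetical.

```python
from typing import Any

Row = dict[str, Any]

# Hypothetical table contents, for illustration only.
ORDERS: list[Row] = [
    {"id": 1, "region": "EU", "email": "a@example.com"},
    {"id": 2, "region": "US", "email": "b@example.com"},
]

# Hypothetical policies: user -> (row filter, columns to mask).
POLICIES = {
    "eu_analyst": (lambda row: row["region"] == "EU", {"email"}),
    "admin": (lambda row: True, set()),
}


def query_as(user: str, rows: list[Row]) -> list[Row]:
    """Hypothetical helper: return the rows and values `user` may see."""
    if user not in POLICIES:
        # Deny by default when no policy exists for the caller.
        raise PermissionError(f"no policy for {user}")
    row_filter, masked = POLICIES[user]
    return [
        # Column-level security: replace masked values.
        {col: "***" if col in masked else val for col, val in row.items()}
        for row in rows
        # Row-level security: drop rows the filter rejects.
        if row_filter(row)
    ]


# An agent acting for eu_analyst goes through the same check as that user.
print(query_as("eu_analyst", ORDERS))
```

In this model the policy is enforced where the query runs, so the agent never receives the hidden rows or values in the first place.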

Tools

  • GetFailedJobDetails
  • BuildUsageReport
  • GetRelevantMetrics
  • RunSqlQuery
  • GetSchemaOfTable
  • GetTableOrViewLineage
  • SemanticSearch

Only use plugins from developers you trust. Anthropic does not control which tools developers make available and cannot verify that they will work as intended or that they won’t change.

Other plugins

Google Cloud BigQuery

BigQuery: Advanced analytical insights for agents

By Google

Notion

Auto-connect

Connect your Notion workspace to search, update, and power workflows across tools

By Notion

Supabase

Auto-connect

Manage databases, authentication, and storage

By Supabase

Airtable

Bring your structured data to Claude

By Airtable

Cloudflare

Build websites and applications, and manage your Cloudflare account

By Cloudflare

Lovable

Auto-connect

Build, iterate, inspect, and deploy Lovable apps

By Lovable
