Dropbox

The Dropbox plugin for Claude connects your Dropbox files directly to Claude, so you can search and organize files, save generated content, and create shared links without switching tools. It respects your existing Dropbox permissions, and Claude works only with files you already have access to.

The Dropbox plugin connects Claude to your Dropbox account so you can find, inspect, organize, share, and clean up content without leaving Claude. It works only with files you already have access to and respects your existing Dropbox permissions.

Key features

  • Search files and folders by name, keyword, type, or location, and browse folder and file metadata.
  • Read and summarize supported file content.
  • Save generated content and outputs directly to Dropbox.
  • Inspect, create, or reuse Dropbox shared links after you confirm.
  • Create and inspect file requests to collect uploads.
  • Organize folders by creating, copying, and moving content, with status checks for operations that run as asynchronous jobs.
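
An asynchronous job finishes some time after the request that starts it, so the caller has to check its status. The minimal sketch below shows one common way to do that: poll until the job succeeds, fails, or runs out of attempts. The function names, status strings, job ID, and timing values are all hypothetical, chosen for illustration; they are not the plugin's or Dropbox's actual API.

```python
import time
from typing import Callable


def wait_for_job(
    check_status: Callable[[str], str],
    job_id: str,
    interval: float = 0.01,
    max_attempts: int = 10,
) -> str:
    """Poll a job until it completes, fails, or exhausts max_attempts."""
    for _ in range(max_attempts):
        status = check_status(job_id)
        # Assumption: "complete" and "failed" are the terminal statuses.
        if status == "complete":
            return status
        if status == "failed":
            raise RuntimeError(f"job {job_id} failed")
        time.sleep(interval)  # Still running, so wait before asking again.
    raise TimeoutError(f"job {job_id} did not finish in {max_attempts} checks")


# Hypothetical stand-in for a remote status call: busy twice, then done.
_responses = iter(["in_progress", "in_progress", "complete"])


def fake_check_status(job_id: str) -> str:
    return next(_responses)


result = wait_for_job(fake_check_status, "job-1")
print(result)  # complete
```

Capping the number of attempts keeps a stuck copy or move from blocking forever, and raising on failure prevents a failed job from being reported as a success.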

How to use

Install the plugin, complete Dropbox OAuth when prompted, and review the requested permissions. Then ask in plain language:

  • "Find the Q4 planning deck in Dropbox."
  • "Summarize this Dropbox file and tell me when it was last modified."
  • "Create a shared link for the Launch folder."
  • "Create a Dropbox file request for vendor invoices."
  • "Review duplicate exports in this folder and ask before deleting anything."
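
The last request combines two steps: find duplicates, then delete only what you approve. A minimal sketch of that pattern follows, assuming "duplicate" means byte-identical content (compared here with SHA-256) and that the copy with the shortest name is kept. The in-memory folder, file names, and helper functions are hypothetical and do not describe how the plugin itself detects duplicates.

```python
import hashlib
from collections import defaultdict
from typing import Callable, Dict, List


def find_duplicates(files: Dict[str, bytes]) -> List[List[str]]:
    """Group paths whose contents are identical (assumed meaning of duplicate)."""
    groups = defaultdict(list)
    for path, data in files.items():
        groups[hashlib.sha256(data).hexdigest()].append(path)
    # Shortest name first; assumption: that copy is the one to keep.
    return [
        sorted(paths, key=lambda p: (len(p), p))
        for paths in groups.values()
        if len(paths) > 1
    ]


def review_and_delete(
    files: Dict[str, bytes], confirm: Callable[[str, str], bool]
) -> List[str]:
    """Delete an extra copy only when confirm(extra, kept) returns True."""
    deleted = []
    for keep, *extras in find_duplicates(files):
        for path in extras:
            if confirm(path, keep):
                del files[path]
                deleted.append(path)
    return deleted


# Hypothetical folder: three identical exports and one unrelated file.
folder = {
    "export.csv": b"a,b\n1,2\n",
    "export (1).csv": b"a,b\n1,2\n",
    "export (2).csv": b"a,b\n1,2\n",
    "notes.txt": b"draft",
}

# Stand-in for the user's answers: approve only one of the two extra copies.
deleted = review_and_delete(folder, lambda path, keep: path == "export (1).csv")
print(deleted)  # ['export (1).csv']
```

Because every deletion passes through the confirmation callback, declining a prompt leaves that file in place, and one copy from each group is never offered for deletion.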

Other plugins

Frontend Design

Frontend design skill for UI/UX implementation

Superpowers

Core skills library for Claude Code: TDD, debugging, collaboration patterns, and proven techniques

Code Review

Automated code review for pull requests using multiple specialized agents with confidence-based scoring

Context7

Upstash Context7 MCP server for up-to-date documentation lookup. Connects to Context7's hosted remote MCP server (https://mcp.context7.com/mcp) to pull version-specific documentation and code examples directly from source repositories into your LLM context. No local Node.js or npx is required. Authenticate with Context7 when prompted.

Code Simplifier

Agent that simplifies and refines code for clarity, consistency, and maintainability while preserving functionality

Playwright

Browser automation and end-to-end testing MCP server by Microsoft. Enables Claude to interact with web pages, take screenshots, fill forms, click elements, and perform automated browser testing workflows.