Dropbox

Search, organize, and take action on your Dropbox content

The Dropbox connector gives Claude direct access to your Dropbox files, so you can search and organize them, save generated content, and create sharing links without switching tools. It respects your existing Dropbox permissions: Claude works only with files you already have access to.

Tools

  • check_job_status
  • copy
  • create_file
  • create_file_request
  • create_folder
  • create_shared_link
  • delete
  • download_link
  • fetch
  • file_preview
  • get_file_metadata
  • get_file_request
  • get_shared_link_metadata
  • list_file_requests
  • list_folder
  • list_shared_links
  • move
  • search
  • who_am_i

Only use plugins from developers you trust. Anthropic does not control which tools developers make available and cannot verify that they will work as intended or that they won’t change.

Other plugins

Google Drive

Search, read, and upload files instantly

By Google

Microsoft 365

Access SharePoint, OneDrive, Outlook, and Teams directly in Claude

By Anthropic

Slack

Auto-connect

Send messages, create canvases, and fetch Slack data

By Slack

Notion

Auto-connect

Connect your Notion workspace to search and update content and to power workflows across tools

By Notion

Atlassian

Auto-connect

Search, read, and update Jira, Confluence, Bitbucket, Loom, and other Atlassian apps with your existing Atlassian permissions

By Atlassian

Linear

Auto-connect

Manage issues, projects, and team workflows in Linear

By Linear (Linear Orbit, Inc.)
