droplinked

Discover and verify products across droplinked's network of KYB-attested (Know Your Business) merchants. The plugin provides read-only discovery for agentic commerce.

Tools

  • find_inventory
  • find_merchant
  • get_feed
  • find_affiliate_programs
  • verify_brand_attestation
  • get_brand_attestation_status
  • get_trust_fabric_stats

Only use plugins from developers you trust. Anthropic does not control which tools developers make available and cannot verify that they will work as intended or that they won’t change.

Other plugins

Google Drive

Search, read, and upload files instantly

By Google

Gmail

Draft replies, summarize threads, and search your inbox

By Google

Google Calendar

Manage your schedule and coordinate meetings effortlessly

By Google

Microsoft 365

Access SharePoint, OneDrive, Outlook, and Teams directly in Claude

By Anthropic

Canva

Auto-connect

Search, create, autofill, and export Canva designs

By Canva

Slack

Auto-connect

Send messages, create canvases, and fetch Slack data

By Slack
