DrugBank

Decision-ready biopharma intelligence for drug, target, and pipeline evaluation.

Make faster, defensible calls on drugs, targets, and pipelines without leaving Claude.

DrugBank’s Biopharma OS brings trusted intelligence directly into your workflow. Built from decades of continuous curation, it links scientific and commercial data into one deeply connected knowledge graph, giving you deterministic results you can trace back to the source.

An active Biopharma OS account is required. Existing Biopharma OS customers can connect directly, with no additional purchase.

With DrugBank, you can:

  • Conduct target diligence: see every drug that hits a target, its action type and phase, and safety liabilities such as adverse effects and interactions.
  • Run landscape analyses: map the drugs, targets, trials, and sponsors in a disease area or drug class, and see where it’s crowded or underexplored.
  • Track clinical pipelines: query trials by phase, sponsor, recruitment status, and intervention across any therapeutic area.
  • Benchmark safety across a drug class: compare mechanisms, approval status, safety profiles, drug-drug interactions, and categorized trial stop reasons.
  • Discover modality-fit targets: find validated targets where incumbent drugs carry liabilities your modality could address.
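
To make the landscape and modality-fit use cases concrete, here is a minimal sketch of the kind of reasoning involved, applied to drug-target rows. The row shape (DrugTargetRow), the function names, the placeholder drugs, targets, and liabilities, and the rule that a target counts as "validated" once it has an approved drug are all assumptions for illustration, not DrugBank’s schema or method.

```python
from collections import defaultdict
from dataclasses import dataclass


@dataclass(frozen=True)
class DrugTargetRow:
    """Hypothetical row shape; not DrugBank's actual schema."""
    drug: str
    target: str
    approved: bool
    liabilities: frozenset


def crowding(rows):
    """Count distinct drugs per target (higher means more crowded)."""
    drugs_by_target = defaultdict(set)
    for row in rows:
        drugs_by_target[row.target].add(row.drug)
    return {target: len(drugs) for target, drugs in drugs_by_target.items()}


def modality_fit_targets(rows, addressable):
    """Map each validated target to incumbent liabilities in `addressable`."""
    liabilities_by_target = defaultdict(set)
    for row in rows:
        # Assumption: an approved drug marks the target as validated.
        if row.approved:
            liabilities_by_target[row.target] |= row.liabilities
    fits = {}
    for target, liabilities in liabilities_by_target.items():
        overlap = liabilities & addressable
        if overlap:
            fits[target] = sorted(overlap)
    return fits


# Placeholder data, invented for illustration only.
rows = [
    DrugTargetRow("drug_1", "target_a", True, frozenset({"liability_x"})),
    DrugTargetRow("drug_2", "target_a", True, frozenset({"liability_y"})),
    DrugTargetRow("drug_3", "target_b", True, frozenset({"liability_z"})),
    DrugTargetRow("drug_4", "target_c", False, frozenset({"liability_x"})),
]

print(crowding(rows))
# {'target_a': 2, 'target_b': 1, 'target_c': 1}
print(modality_fit_targets(rows, {"liability_x", "liability_y"}))
# {'target_a': ['liability_x', 'liability_y']}
```

In this sketch, target_b drops out because its incumbent’s liability is not one the modality addresses, and target_c drops out because it has no approved drug.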

Querying is read-only: list_drugbank_skills and get_drugbank_skill load usage guides, explore_schema returns the data schema, and run_query returns structured results.

When you ask it to, the connector can also write to your own DrugBank projects: it can create and edit projects (pages of data and note blocks) and build landscapes (with build_landscape, or with the landscape builder agent through run_agent). Your organization’s administrators can limit which actions are allowed.

Tools

  • list_drugbank_skills
  • get_drugbank_skill
  • explore_schema
  • run_query
  • create_project
  • list_projects
  • get_project
  • get_block
  • add_data_block
  • add_note_block
  • update_data_block
  • update_note_block
  • refresh_data_block
  • move_block
  • restyle_block
  • remove_block
  • mark_block_reviewed
  • set_project_status
  • update_project_overview
  • create_monitor
  • monitor_block
  • list_monitors
  • pending_changes
  • adopt_fetch

Only use plugins from developers you trust. Anthropic does not control which tools developers make available and cannot verify that they will work as intended or that they won’t change.
