DualEntry

Search, create, and manage your DualEntry accounting data

Run your books without leaving the conversation. Access and create financial records across your ledger, draft revenue recognition contracts with automated billing and recognition schedules, and capitalize fixed assets with full depreciation schedules. Review bank-match suggestions to speed up reconciliation, look up any transaction by number, trace audit trails, and fuzzy-match customers, vendors, and accounts.

Access is governed by your existing DualEntry role and permissions.

Tools

  • create_contract
  • create_fixed_asset
  • get_contract_detail
  • get_record_by_number
  • get_record_detail
  • get_record_history
  • get_related_records
  • list_bank_match_suggestions
  • list_companies
  • preview_contract_schedule
  • preview_fixed_asset_schedule
  • save_entity
  • save_record
  • search_entities
  • search_records
  • create_bank_match
  • delete_fixed_asset
  • get_bank_match_status_counts
  • get_bank_transaction
  • get_depreciation_book
  • get_fixed_asset_schedule
  • list_bank_transactions
  • list_depreciation_books
  • patch_fixed_asset

Only use plugins from developers you trust. Anthropic does not control which tools developers make available and cannot verify that they will work as intended or that they won’t change.

[Retiring] Intuit QuickBooks

Retiring January 2027. Send QuickBooks invoices, estimates, and payment links; get reports, bills, customers, leads, payroll, benchmarks, and loans. Move to Intuit QuickBooks to keep working in Claude.

Small Business

Pre-built small business workflows to help you run and grow your business. Supports most of the tools you already use. You approve every step that touches money or customers. Install it, then ask Claude to help you get onboarded.

Stripe

Payment processing and financial infrastructure tools

Shopify

Build, manage, and analyze your Shopify store

HubSpot

Auto-connect

CRM context for every answer, insight, and action

monday.com

Auto-connect

monday.com project management & CRM for projects, tasks, portfolios, boards, workflows, milestones, dependencies, forms, dashboards, cross-project portfolio status, and critical paths.
