DuckDB Skills

  • Made by DuckDB Foundation
  • Installs: 1,188

DuckDB-powered skills for Claude Code: read any data file, attach and query DuckDB databases, search the DuckDB and DuckLake docs, search past session logs, and install or update DuckDB extensions.

Other plugins

Frontend Design

Frontend design skill for UI/UX implementation.

Superpowers

Core skills library for Claude Code: TDD, debugging, collaboration patterns, and proven techniques.

Code Review

Automated code review for pull requests, using multiple specialized agents with confidence-based scoring.
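
Confidence-based scoring is sketched here: each issue is independently scored on a 0 to 100 scale, and only high-scoring findings (default threshold: 80) are reported. The `Finding` type, the `filter_findings` helper, and the sample findings are made up for illustration, not the plugin's actual code.

```python
from dataclasses import dataclass


@dataclass(frozen=True)
class Finding:
    """Hypothetical review finding reported by one agent."""
    agent: str
    issue: str
    confidence: int  # scale: 0 to 100


def filter_findings(findings, threshold=80):
    """Hypothetical helper; 80 is the plugin's default threshold."""
    # Drop low-confidence issues and list the strongest ones first.
    kept = [f for f in findings if f.confidence >= threshold]
    return sorted(kept, key=lambda f: f.confidence, reverse=True)


# Made-up findings from made-up agents.
sample = [
    Finding("bugs", "unchecked null", 90),
    Finding("style", "long function", 40),
    Finding("security", "unescaped input", 80),
]
reported = [f.issue for f in filter_findings(sample)]
print(reported)  # ['unchecked null', 'unescaped input']
```

Raising the threshold trades coverage for fewer false positives.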

Context7

Upstash Context7 MCP server for up-to-date documentation lookup. Connects to Context7's hosted remote MCP server (https://mcp.context7.com/mcp), so no local Node.js or npx is required, and pulls version-specific documentation and code examples directly from source repositories into your LLM context. Authenticate with Context7 when prompted.
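
As a rough picture of why no local runtime is needed, this sketch builds a client configuration entry that points at the hosted URL instead of launching a local command. Only the URL comes from the listing. The `mcpServers`, `type`, and `url` keys follow a common MCP client convention and are an assumption here, as is the server name `context7`; the plugin's bundled configuration may differ.

```python
import json

# Assumed config layout; key names and the server name are illustrative.
config = {
    "mcpServers": {
        "context7": {
            "type": "http",  # remote transport, so no local command to run
            "url": "https://mcp.context7.com/mcp",  # hosted endpoint
        }
    }
}

# Serialize to the JSON text a client config file would contain.
config_text = json.dumps(config, indent=2)
print(config_text)
```

No credentials appear in the entry because authentication happens when Context7 prompts for it.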

Code Simplifier

Agent that simplifies and refines code for clarity, consistency, and maintainability while preserving functionality.

Playwright

Browser automation and end-to-end testing MCP server by Microsoft. Enables Claude to interact with web pages, take screenshots, fill forms, click elements, and perform automated browser testing workflows.