Duende Agent Skills

Duende development skills and agents for Claude Code, covering OAuth/OIDC protocols, IdentityServer, token management, ASP.NET Core authentication and authorization, BFF (Backend for Frontend) patterns, and secure identity architecture

  • Installs: 470

Other plugins

Frontend Design

Frontend design skill for UI/UX implementation

Superpowers

Core skills library for Claude Code: TDD, debugging, collaboration patterns, and proven techniques

Code Review

Automated code review for pull requests using multiple specialized agents with confidence-based scoring
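
As a rough illustration of confidence-based scoring, the sketch below merges findings from several agents and keeps only those at or above a cutoff. The 0 to 100 scale and the default threshold of 80 match the plugin, but the sketch is not the plugin's actual logic: the Finding fields, the filter_findings helper, and the sample data are all hypothetical.

```python
from dataclasses import dataclass


# Hypothetical shape of one issue reported by a review agent.
@dataclass(frozen=True)
class Finding:
    agent: str
    location: str
    message: str
    confidence: int  # scale: 0 to 100


def filter_findings(findings, threshold=80):
    """Hypothetical helper; 80 is the plugin's default threshold."""
    # Collapse duplicate reports, keeping the most confident one.
    best = {}
    for f in findings:
        key = (f.location, f.message)
        if key not in best or f.confidence > best[key].confidence:
            best[key] = f
    # Drop low-confidence findings and list the most confident first.
    kept = [f for f in best.values() if f.confidence >= threshold]
    return sorted(kept, key=lambda f: f.confidence, reverse=True)


# Made-up sample data.
reports = [
    Finding("bugs", "auth.py:10", "Token not validated", 90),
    Finding("security", "auth.py:10", "Token not validated", 95),
    Finding("style", "ui.py:3", "Long line", 40),
]
kept = filter_findings(reports)
for f in kept:
    print(f.location, f.message, f.confidence)
```

Raising the threshold cuts noise on a pull request at the risk of hiding real issues.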

Context7

Upstash Context7 MCP server for up-to-date documentation lookup. Connects to Context7's hosted remote MCP server (https://mcp.context7.com/mcp) to pull version-specific documentation and code examples directly from source repositories into your LLM context, with no local Node.js or npx required. Authenticate with Context7 when prompted.
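
To show what pointing a client at a hosted server might look like, this minimal sketch builds a JSON entry for the Context7 URL. Only the URL comes from the listing; the mcpServers, type, and url keys, the server name "context7", and the remote_mcp_entry helper are assumptions, so check your client's documentation for the exact schema.

```python
import json


def remote_mcp_entry(name: str, url: str) -> dict:
    """Hypothetical helper that describes a remote MCP server."""
    # Assumed schema: a remote server needs a URL, not a local command.
    return {"mcpServers": {name: {"type": "http", "url": url}}}


# "context7" is an illustrative name; the URL is the hosted endpoint.
config = remote_mcp_entry("context7", "https://mcp.context7.com/mcp")
print(json.dumps(config, indent=2))
```

The entry launches no local process, which is why Node.js and npx are not needed, and it holds no credentials because authentication happens when prompted.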

Code Simplifier

Agent that simplifies and refines code for clarity, consistency, and maintainability while preserving functionality

Playwright

Browser automation and end-to-end testing MCP server by Microsoft. Enables Claude to interact with web pages, take screenshots, fill forms, click elements, and perform automated browser testing workflows.