Duvo

Create, monitor, and manage your Duvo automations

Connect your Duvo workspace to start and monitor agent runs, manage case queues, and pull up Clarity processes and Pulse dashboards.

Tools

  • answerPulseDashboardQuestion
  • assignCaseLabels
  • assignClarityProcessLabels
  • attachPulseDashboardConnection
  • attachRevisionIntegrations
  • attachRevisionLogin
  • attachRevisionSecret
  • authorizeMcpOAuth
  • bulkReprocessCases
  • bulkUpdateCasePriority
  • bulkUpdateCaseStatus
  • checkMcpOAuth
  • consumeAgentSuggestion
  • createAgent
  • createAgentCaseTrigger
  • createAgentFolder
  • createCases
  • createClarityLandscapeNode
  • createClarityProcess
  • createClarityProcessLabel
  • createClarityProcessLink
  • createConnection
  • createCredential
  • createCustomIntegration
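
To show how a client might invoke one of these tools, here is a minimal sketch using Model Context Protocol (MCP) messages. It only builds the JSON-RPC 2.0 messages and sends nothing. The helper functions are the example's own and the arguments are a placeholder; only the tool name bulkUpdateCaseStatus comes from the list above.

```python
import itertools
import json

# MCP messages are JSON-RPC 2.0.
# Each request gets its own id so responses can be matched to requests.
_request_ids = itertools.count(1)


def build_request(method, params=None):
    """Helper: wrap a method and optional params in a JSON-RPC request."""
    message = {"jsonrpc": "2.0", "id": next(_request_ids), "method": method}
    if params is not None:
        message["params"] = params
    return message


def build_tool_call(name, arguments):
    """Helper: build an MCP tools/call request for a named tool."""
    return build_request("tools/call", {"name": name, "arguments": arguments})


# Ask the server which tools it offers and what input schema each one expects.
list_request = build_request("tools/list")

# Placeholder arguments: the real names come from the tool's input schema.
call_request = build_tool_call(
    "bulkUpdateCaseStatus",
    {"<argument name>": "<value>"},
)

print(json.dumps(list_request))
print(json.dumps(call_request))
```

Listing tools first lets a client read each tool's current input schema instead of hard-coding argument names that may change.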

Only use plugins from developers you trust. Anthropic does not control which tools developers make available and cannot verify that those tools will work as intended or remain unchanged.

Other plugins

Notion

Auto-connect

Connect your Notion workspace to search and update content and to power workflows across tools

By Notion

Atlassian

Auto-connect

Search, read, and update Jira, Confluence, Bitbucket, Loom, and other Atlassian apps with your existing Atlassian permissions.

By Atlassian

Supabase

Auto-connect

Manage databases, authentication, and storage

By Supabase

Linear

Auto-connect

Manage issues, projects, and team workflows in Linear

By Linear (Linear Orbit, Inc.)

Cloudflare

Build websites and applications, and manage your Cloudflare account

By Cloudflare

Wispr Flow

Auto-connect

Your meetings, notes, and tasks from Wispr Flow, now available as native context for Claude.

By Wispr Flow
