Dx Devextreme

DevExtreme skills: App Setup, DataGrid, Scheduler, Form, Chat, Button, SelectBox, DateBox, CheckBox, NumberBox, TextBox, TextArea, DataSource, and Theming for Angular, React, Vue, jQuery, and ASP.NET Core Controls.

  • Developer tier: Verified (verified plugins come from developers whose identity Anthropic has verified)
  • Made by: DevExpress
  • Categories: Engineering, Code

What’s included

  • Dxdocs: Connects to api.devexpress.com

  • devextreme-app-setup: Set up DevExtreme in a new or existing Angular, React, Vue, jQuery or ASP.NET Core (Razor) app: scaffold a project, install devextreme and its UI wrapper, pick the version, load a theme. Use it before…
  • devextreme-button: Help developers use the DevExtreme Button component (dxButton) in Angular, React, Vue, jQuery, and ASP.NET Core Controls. Use when someone asks about Button configuration, click handling, icons, styli…
  • devextreme-chat: Help developers use the DevExtreme Chat component (dxChat) in Angular, React, Vue, jQuery, and ASP.NET Core Controls. Use when someone asks about Chat configuration, rendering messages, managing users…
  • devextreme-checkbox: Help developers use the DevExtreme CheckBox component (dxCheckBox) in Angular, React, Vue, jQuery, and ASP.NET Core Controls. Use when someone asks about CheckBox configuration, value states, three-st…
  • devextreme-datagrid: Help developers use the DevExtreme DataGrid component (dxDataGrid) in Angular, React, Vue, jQuery, and ASP.NET Core Controls. Use when someone asks about DataGrid configuration, columns, data binding,…
  • devextreme-datasource: Help developers configure the DevExtreme data layer across Angular, React, Vue, jQuery, and ASP.NET Core Controls: DataSource, ArrayStore, LocalStore, ODataStore, and CustomStore. Use when someone ask…

Other plugins

Superpowers

Core skills library for Claude Code: TDD, debugging, collaboration patterns, and proven techniques

Supabase

Auto-connect

Manage databases, authentication, and storage

Playwright

Browser automation and end-to-end testing MCP server by Microsoft. Enables Claude to interact with web pages, take screenshots, fill forms, click elements, and perform automated browser testing workflows.

Cloudflare

Build websites and applications, and manage your Cloudflare account

Atlassian

Auto-connect

Search, read and update Jira, Confluence, Bitbucket, Loom and other Atlassian apps with your existing Atlassian permissions.

Figma

Auto-connect

Generate diagrams and better code from Figma context
