Dx Reporting

DevExpress XtraReports skills for .NET, ASP.NET Core, Blazor, WinForms, WPF, and Visual Studio designer code patterns: runtime report creation, web and desktop viewer/designer integration, safe *.Designer.cs edits, report storage, customization, and export (PDF, XLSX, DOCX, and more).

What’s included

  • Dxdocs: Connects to api.devexpress.com

  • devexpress-reports-aspnetcore: Integrate DevExpress Report Viewer and Report Designer into ASP.NET Core MVC and Razor Pages. Configure Program.cs with AddDevExpressControls and ConfigureReportingServices. Register client assets via pa…
  • devexpress-reports-blazor: Add, configure, and fix DevExpress report viewers and the Report Designer in Blazor apps (Interactive Server, WebAssembly, Auto): DxReportViewer, DxDocumentViewer, DxReportDesigner, DxWasmDocumentViewe…
  • devexpress-reports-core: Build, change, and fix DevExpress reports in code with the XtraReports runtime API (.NET and .NET Framework): XtraReport classes, bands, XRLabel/XRTable, expressions, group totals, page numbers, parame…
  • devexpress-reports-winforms: Use this skill to integrate DevExpress Reports into WinForms applications: show a report viewer/print preview with ReportPrintTool, open the built-in End-User Report Designer with ReportDesignTool, or…
  • devexpress-reports-wpf: AI skill for DevExpress WPF Reporting (.NET and .NET Framework). Use when embedding DocumentPreviewControl in a WPF window, using PrintHelper for quick previews, opening the built-in End-User Report D…
  • devexpress-visual-studio-rider-report-design: Expert skill for creating and modifying DevExpress XtraReport layout code in Visual Studio and JetBrains Rider, including writing and editing *.Designer.cs files, InitializeComponent structure, bands, controls…

  • DevExpress Report Designer Expert: An expert agent for creating and modifying DevExpress XtraReport layouts in Visual Studio and JetBrains Rider. Works with `.Designer.cs` files and the Report Designer surface. Use this agent for tasks…
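
To give a sense of the Program.cs setup that devexpress-reports-aspnetcore covers, here is a minimal configuration sketch. Only AddDevExpressControls and ConfigureReportingServices come from the skill description. The MVC setup, the namespaces, the viewer options (ConfigureWebDocumentViewer, UseCachedReportSourceBuilder), and the UseDevExpressControls call are assumptions, not output from the skill, and may differ between DevExpress versions.

```csharp
// Program.cs: configuration sketch. Assumes an ASP.NET Core MVC project
// that references the DevExpress.AspNetCore.Reporting package.
using DevExpress.AspNetCore;
using DevExpress.AspNetCore.Reporting;
using Microsoft.AspNetCore.Builder;
using Microsoft.Extensions.DependencyInjection;

var builder = WebApplication.CreateBuilder(args);

// Register the DevExpress services, then MVC controllers and views.
builder.Services.AddDevExpressControls();
builder.Services.AddControllersWithViews();

// Configure reporting-specific services.
builder.Services.ConfigureReportingServices(configurator =>
{
    // Assumption: the viewer should build documents from a cached report source.
    configurator.ConfigureWebDocumentViewer(viewer =>
    {
        viewer.UseCachedReportSourceBuilder();
    });
});

var app = builder.Build();

// Serve static files from wwwroot (assumed location of the client assets).
app.UseStaticFiles();
app.UseRouting();

// Assumption: initializes the DevExpress components for this application.
app.UseDevExpressControls();

// Conventional MVC route: {controller=Home}/{action=Index}/{id?}
app.MapDefaultControllerRoute();

app.Run();
```

This covers server-side registration only. Client assets, the viewer and designer controllers, and report storage would still need to be set up separately.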

Other plugins

Atlassian

Auto-connect

Search, read and update Jira, Confluence, Bitbucket, Loom and other Atlassian apps with your existing Atlassian permissions.

Superpowers

Core skills library for Claude Code: TDD, debugging, collaboration patterns, and proven techniques.

Supabase

Auto-connect

Manage databases, authentication, and storage.

Linear

Auto-connect

Manage issues, projects, and team workflows in Linear.

Playwright

Browser automation and end-to-end testing MCP server by Microsoft. Enables Claude to interact with web pages, take screenshots, fill forms, click elements, and perform automated browser testing workflows.

Cloudflare

Build websites and applications, and manage your Cloudflare account.
