Dx Winforms

DevExpress WinForms skills: Data Grid, Tree List, Pivot Grid, Property Grid, Charts, Scheduler, AI Chat, Data Editors, Loading Indicators, Layout Management, Ribbon and Bars, Accordion, Tab Control, MVVM Framework.

  • Developer tier: Verified (verified plugins come from developers whose identity Anthropic has verified)
  • Made by: DevExpress
  • Categories: Engineering, Code

What’s included

  • Dxdocs: Connects to api.devexpress.com

  • devexpress-winforms-accordion: Expert skill for the DevExpress WinForms AccordionControl (DevExpress.XtraBars.Navigation.AccordionControl, DevExpress.Win.Navigation NuGet). Covers creating and populating accordion menus, data-drive…
  • devexpress-winforms-ai-chat: AI agent skill for the DevExpress WinForms AIChatControl. Covers NuGet setup, the project SDK change, AI client registration (OpenAI, Azure OpenAI, Ollama), adding the control to a form, streaming, Ma…
  • devexpress-winforms-charts: DevExpress WinForms Chart Control (DevExpress.XtraCharts.ChartControl) for 2D and 3D data visualization. Covers the element hierarchy (ChartControl, Diagram, Series, SeriesView); data binding (DataSou…
  • devexpress-winforms-data-grid: DevExpress WinForms Data Grid (GridControl with GridView, BandedGridView, AdvBandedGridView, CardView, LayoutView, TileView, and WinExplorerView), plus the TreeList for hierarchical data. Covers data…
  • devexpress-winforms-editors: DevExpress WinForms Editors suite, covering every editor under DevExpress.XtraEditors: the BaseEdit hierarchy (TextEdit, ButtonEdit, MemoEdit, ComboBoxEdit, ImageComboBoxEdit, CheckedComboBoxEdit, LookUpEdit,…
  • devexpress-winforms-layout: DevExpress WinForms Layout Management, covering form layout and docking controls: LayoutControl (free/flow/table layout modes, groups, tabbed groups, size constraints, runtime customization), DataLayoutContro…

Superpowers

Core skills library for Claude Code: TDD, debugging, collaboration patterns, and proven techniques.

Supabase

Auto-connect

Manage databases, authentication, and storage.

Playwright

Browser automation and end-to-end testing MCP server by Microsoft. Lets Claude interact with web pages, take screenshots, fill forms, click elements, and run automated browser testing workflows.

Cloudflare

Build websites and applications, and manage your Cloudflare account.

Atlassian

Auto-connect

Search, read, and update Jira, Confluence, Bitbucket, Loom, and other Atlassian apps with your existing Atlassian permissions.

Figma

Auto-connect

Generate diagrams and better code from Figma context.
