Dx Xaf

DevExpress XAF (eXpressApp Framework) skills: business model, business logic, controllers, views, editors, filtering, appearance, validation, security, reports, and performance for EF Core and XPO.

What’s included

  • Dxdocs: Connects to api.devexpress.com

  • devexpress-xaf-appearance: XAF Conditional Appearance module for dynamic UI styling. Covers AppearanceAttribute for controlling FontColor, BackColor, FontStyle, Enabled, and Visibility on UI elements, AppearanceItemType (ViewIt…
  • devexpress-xaf-application-model: Change or explain the XAF Application Model: the .xafml files (Model.DesignedDiffs.xafml, Model.xafml) that the Model Editor edits. Load it first, before reading or editing any .xafml file, whenever a…
  • devexpress-xaf-business-logic: Implement XAF CRUD operations and business logic with IObjectSpace. Use when creating, reading, updating, or deleting objects, calling CommitChanges, handling ObjectSpace events (Committing, Committed…
  • devexpress-xaf-business-logic-xpo: XPO-specific CRUD and business logic patterns for XAF applications. Sub-skill of devexpress-xaf-business-logic; load this when XPO ORM is detected. Covers UnitOfWork, Session, XPCollection, XPQuery (…
  • devexpress-xaf-business-model: Design XAF business model classes with EF Core or XPO. Use when creating persistent classes, defining entity relationships (one-to-many, many-to-many, aggregated), applying data annotations and XAF at…
  • devexpress-xaf-controllers: XAF Controllers and Actions for implementing UI logic and user interaction. Covers ViewController, ObjectViewController<ViewType,ObjectType>, WindowController lifecycle (Activated/Deactivated/OnViewCo…
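
To illustrate the kind of file the devexpress-xaf-application-model skill works with, here is a minimal sketch of a Model.DesignedDiffs.xafml file that overrides one class caption. The class name and caption are hypothetical, and the Application > BOModel > Class node layout is an assumption based on typical XAF projects rather than something this listing specifies.

```xml
<?xml version="1.0" encoding="utf-8"?>
<!-- Assumed layout: Application > BOModel > Class; check it against a file generated by your own Model Editor. -->
<Application>
  <BOModel>
    <!-- Hypothetical class name and caption: overrides the caption shown in the UI for this class. -->
    <Class Name="MySolution.Module.BusinessObjects.Contact" Caption="Customer Contact" />
  </BOModel>
</Application>
```

The sketch lists only the overridden value, on the assumption that such files store differences from the generated model rather than a full copy of it.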

Supabase

Auto-connect

Manage databases, authentication, and storage

Cloudflare

Build websites and applications, and manage your Cloudflare account

Superpowers

Core skills library for Claude Code: TDD, debugging, collaboration patterns, and proven techniques

Playwright

Browser automation and end-to-end testing MCP server by Microsoft. Enables Claude to interact with web pages, take screenshots, fill forms, click elements, and perform automated browser testing workflows.

Lovable

Auto-connect

Build, iterate, inspect, and deploy Lovable apps

Notion

Auto-connect

Connect your Notion workspace to search, update, and power workflows across tools
