DynamicWhere.ex

Helps Claude write correct C# and JSON for DynamicWhere.ex, the .NET library for dynamic filtering, sorting, paging, joins and grouping on Entity Framework Core. Holds the complete API reference, split by topic, so Claude reads only what a task needs: queries, field-level policies, errors and the reflection cache.

What’s included

dynamicwhere (Skill)

API reference for the DynamicWhere.ex .NET library and its Policies packages. JSON-driven dynamic filtering, sorting, paging, joins, grouping and aggregation over IQueryable and EF Core, plus field-le…
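
To show what JSON-driven filtering, sorting and paging over IQueryable can look like, here is a minimal sketch built on plain LINQ expression trees. It does not use DynamicWhere.ex and is not the library's API or implementation: the JSON keys (field, equals, sortBy, page, pageSize), the ApplyRequest helper and the sample data are all hypothetical, and it assumes the filtered and sorted properties are strings.

```csharp
using System;
using System.Linq;
using System.Linq.Expressions;
using System.Text.Json;

// Hypothetical helper, not part of DynamicWhere.ex.
// Assumes "field" and "sortBy" name public string properties of T.
static IQueryable<T> ApplyRequest<T>(IQueryable<T> source, string json)
{
    using JsonDocument doc = JsonDocument.Parse(json);
    JsonElement root = doc.RootElement;
    string field = root.GetProperty("field").GetString()!;
    string value = root.GetProperty("equals").GetString()!;
    string sortBy = root.GetProperty("sortBy").GetString()!;
    int page = root.GetProperty("page").GetInt32(); // 1-based
    int pageSize = root.GetProperty("pageSize").GetInt32();

    ParameterExpression x = Expression.Parameter(typeof(T), "x");

    // Build the predicate x => x.<field> == value at run time.
    var predicate = Expression.Lambda<Func<T, bool>>(
        Expression.Equal(
            Expression.Property(x, field),
            Expression.Constant(value, typeof(string))),
        x);

    // Build the sort key selector x => x.<sortBy> at run time.
    var sortKey = Expression.Lambda<Func<T, string>>(
        Expression.Property(x, sortBy), x);

    // Filter, then sort, then take the requested page.
    return source.Where(predicate)
                 .OrderBy(sortKey)
                 .Skip((page - 1) * pageSize)
                 .Take(pageSize);
}

// Hypothetical in-memory data standing in for an EF Core DbSet.
var customers = new[]
{
    new { Name = "Cy", City = "Oslo" },
    new { Name = "Ben", City = "Lima" },
    new { Name = "Ada", City = "Oslo" },
    new { Name = "Dee", City = "Oslo" },
}.AsQueryable();

// Hypothetical request shape, not the DynamicWhere.ex schema.
string request =
    @"{ ""field"": ""City"", ""equals"": ""Oslo"", ""sortBy"": ""Name"", ""page"": 1, ""pageSize"": 2 }";

string result = string.Join(", ", ApplyRequest(customers, request).Select(c => c.Name));
Console.WriteLine(result); // prints "Ada, Cy"
```

The sketch passes expression trees rather than compiled delegates so that a query provider such as EF Core can inspect them and translate them to SQL. It also accepts any property name the caller sends, so real code would need to restrict which fields a request may reference.
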

Other plugins

Superpowers

Core skills library for Claude Code: TDD, debugging, collaboration patterns, and proven techniques

Supabase

Auto-connect

Manage databases, authentication, and storage

Vercel

Auto-connect

Analyze, debug, and manage projects and deployments

Context7

Up-to-date docs for LLMs and AI code editors

Playwright

Microsoft's MCP server for browser automation and end-to-end testing. Lets Claude interact with web pages, take screenshots, fill forms, click elements, and run automated browser testing workflows.

Cloudflare

Build websites and applications, and manage your Cloudflare account
