Dynatrace

Connect Claude Code to your Dynatrace environment to investigate production issues, review deployments, and check for vulnerabilities using real data pulled directly into your session: root cause details, logs, metrics, traces, and CPU/memory profiling. Ask in plain language and get answers grounded in what's actually happening in your environment, not just documentation summaries. Use Dynatrace Skills alongside the MCP server to query your environment without leaving Claude Code.

Dynatrace observability skills: DQL query patterns, application and infrastructure monitoring, log analysis, problem investigation, and incident response workflows, with the Dynatrace MCP server for live platform access.
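
To give a sense of what a DQL query pattern for log analysis can look like, here is a minimal sketch that assembles one as a pipeline of stages. It only builds the query text and does not contact Dynatrace. The helper name error_hotspot_query, the default time window, and the field names loglevel and host.name are assumptions for illustration; the fields in your environment and the queries the skills produce may differ.

```python
def error_hotspot_query(hours: int = 2, top: int = 10) -> str:
    """Hypothetical helper: build DQL text that ranks hosts by error log count."""
    stages = [
        f"fetch logs, from: now() - {hours}h",  # restrict to a recent time window
        'filter loglevel == "ERROR"',  # assumption: field is named loglevel
        "summarize errors = count(), by: {host.name}",  # assumption: grouping field
        "sort errors desc",  # hosts with the most errors first
        f"limit {top}",  # keep the result small
    ]
    # DQL chains commands with a pipe, each stage feeding the next.
    return "\n| ".join(stages)


print(error_hotspot_query(hours=1, top=5))
```

Narrowing the time window and filtering before aggregating keeps the result focused on the incident under investigation.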

Other plugins

Frontend Design

Frontend design skill for UI/UX implementation

Superpowers

Core skills library for Claude Code: TDD, debugging, collaboration patterns, and proven techniques

Code Review

Automated code review for pull requests using multiple specialized agents with confidence-based scoring
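
One plausible way to combine findings from several agents using confidence scores is sketched here: merge duplicates, then drop anything under a threshold. This is an illustration rather than the plugin's actual logic. The Finding type, the 0 to 100 scale, the threshold of 80, and the sample findings are all assumptions.

```python
from dataclasses import dataclass


@dataclass(frozen=True)
class Finding:
    """Hypothetical record for one issue reported by one review agent."""
    agent: str
    location: str
    message: str
    confidence: int  # assumption: scored from 0 to 100


def select_findings(findings: list[Finding], threshold: int = 80) -> list[Finding]:
    """Hypothetical helper: deduplicate findings and keep the confident ones."""
    best: dict[tuple[str, str], Finding] = {}
    for f in findings:
        key = (f.location, f.message)
        # When agents report the same issue, keep the highest-scoring report.
        if key not in best or f.confidence > best[key].confidence:
            best[key] = f
    kept = [f for f in best.values() if f.confidence >= threshold]
    # Most confident findings come first.
    return sorted(kept, key=lambda f: f.confidence, reverse=True)


# Made-up sample input.
sample = [
    Finding("bugs", "app.py:10", "possible None access", 70),
    Finding("history", "app.py:10", "possible None access", 90),
    Finding("style", "app.py:22", "unclear name", 40),
]
print([(f.location, f.confidence) for f in select_findings(sample)])
# prints [('app.py:10', 90)]
```

A higher threshold trades some missed issues for fewer false positives in the review comments.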

Context7

Upstash Context7 MCP server for up-to-date documentation lookup. Connects to Context7's hosted remote MCP server (https://mcp.context7.com/mcp) to pull version-specific documentation and code examples directly from source repositories into your LLM context. No local Node.js or npx is required. Authenticate with Context7 when prompted.
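
A minimal sketch of why no local runtime is needed: a remote MCP server can be described by a URL instead of a command to launch. Only the URL comes from this listing. The mcpServers/type/url layout, the entry name context7, and the helper remote_mcp_config are assumptions, so check your client's documentation for the exact schema.

```python
import json


def remote_mcp_config(name: str, url: str) -> str:
    """Hypothetical helper: render a JSON config entry for a remote MCP server."""
    # Assumption: the client accepts this mcpServers/type/url layout.
    # There is no "command" key because no local process is started.
    config = {"mcpServers": {name: {"type": "http", "url": url}}}
    return json.dumps(config, indent=2)


print(remote_mcp_config("context7", "https://mcp.context7.com/mcp"))
```

The sketch stores no credentials, since authentication happens when Context7 prompts for it.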

Code Simplifier

Agent that simplifies and refines code for clarity, consistency, and maintainability while preserving functionality

Playwright

Browser automation and end-to-end testing MCP server by Microsoft. Enables Claude to interact with web pages, take screenshots, fill forms, click elements, and perform automated browser testing workflows.
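
As a rough sketch of how browser actions travel over MCP, each action can be expressed as a JSON-RPC 2.0 tools/call request. The code only builds the messages and does not start a browser or a server. The tool names browser_navigate and browser_take_screenshot, their arguments, the example URL, and the helper tool_call are assumptions; a client would normally discover the real tools with a tools/list request.

```python
import json
from itertools import count

_ids = count(1)  # each request in a session needs its own id


def tool_call(name: str, arguments: dict) -> dict:
    """Hypothetical helper: build one MCP tools/call request."""
    return {
        "jsonrpc": "2.0",
        "id": next(_ids),
        "method": "tools/call",
        "params": {"name": name, "arguments": arguments},
    }


# Assumption: the tool names and arguments below match the server's tool list.
steps = [
    tool_call("browser_navigate", {"url": "https://example.com"}),
    tool_call("browser_take_screenshot", {}),
]
for step in steps:
    print(json.dumps(step))
```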