Dynatrace MCP Server

[DEPRECATED] Access Dynatrace observability data (logs, metrics, problems, and vulnerabilities) via DQL and Dynatrace Intelligence

⚠️ This package is deprecated and no longer maintained.

  • For local development (VS Code, Cursor, Claude Code, IntelliJ, …), migrate to Dynatrace-for-AI + dtctl: https://github.com/Dynatrace/dynatrace-for-ai/
  • For agent-to-agent use cases (Atlassian Rovo, GitHub Coding Agent, …), use the Dynatrace Remote MCP Server: https://www.dynatrace.com/hub/detail/dynatrace-mcp-server/

Tools

  • get_environment_info
  • list_vulnerabilities
  • list_problems
  • find_entity_by_name
  • send_slack_message
  • verify_dql
  • execute_dql
  • generate_dql_from_natural_language
  • explain_dql_in_natural_language
  • chat_with_davis_copilot
  • get_kubernetes_events
  • reset_grail_budget
  • send_email
  • send_event
  • list_exceptions
  • list_davis_analyzers
  • execute_davis_analyzer
  • create_dynatrace_notebook

Only use plugins from developers you trust. Anthropic does not control which tools developers make available and cannot verify that they will work as intended or that they won’t change.

Other plugins

Google Drive

Search, read, and upload files instantly

By Google

Gmail

Draft replies, summarize threads, and search your inbox

By Google

Google Calendar

Manage your schedule and coordinate meetings effortlessly

By Google

Microsoft 365

Access SharePoint, OneDrive, Outlook, and Teams directly in Claude

By Anthropic

Canva

Auto-connect

Search, create, autofill, and export Canva designs

By Canva

Slack

Auto-connect

Send messages, create canvases, and fetch Slack data

By Slack
