E2e

Write, run, and debug end-to-end tests. Installs e2e@0.26.1 in Claude's plugin cache and starts its MCP server. Asks before saving a telemetry ID, installing other tools, or writing config, skills, tests, or reports.
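
The ask-first behavior amounts to a consent gate in front of each side effect. Here is a minimal sketch of that pattern, assuming a synchronous yes/no prompt. Every name in it (SideEffect, AskUser, runWithConsent, allowWritesOnly) is hypothetical and is not part of the e2e package or its MCP server.

```typescript
// Assumption: all names here are hypothetical, not e2e's actual API.
// The three kinds of side effect that need approval first.
type SideEffect = "save-telemetry-id" | "install-tool" | "write-file";

// Stand-in for a user prompt: returns true when the user approves.
type AskUser = (effect: SideEffect, detail: string) => boolean;

// Runs the action only after approval and reports whether it ran.
function runWithConsent(
  effect: SideEffect,
  detail: string,
  ask: AskUser,
  action: () => void,
): boolean {
  if (!ask(effect, detail)) {
    return false;
  }
  action();
  return true;
}

// Example: a simulated user who approves file writes and declines the rest.
const allowWritesOnly: AskUser = (effect) => effect === "write-file";
const performed: string[] = [];

runWithConsent("write-file", "test report", allowWritesOnly, () => {
  performed.push("report");
});
runWithConsent("save-telemetry-id", "telemetry ID", allowWritesOnly, () => {
  performed.push("telemetry");
});

console.log(performed); // contains only "report"
```

Passing the action as a callback means a declined step never runs, and the boolean result lets the caller skip any work that depended on it.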

What’s included

  • E2e: Runs on your computer

  • create-verification-skill: Generate a project-local verify-<app> skill and feature map on top of e2e so any coding agent can launch the app, run a smoke doctor check, exercise features over e2e mcp or tests, keep evidence, and…
  • e2e: Writes, migrates, runs, and debugs web, mobile, desktop, and Electron end-to-end tests with e2e (mixing agent.act goals with locator assertions), drives apps live over e2e mcp, and runs e2e explore bu…

Playwright

Browser automation and end-to-end testing MCP server by Microsoft. Enables Claude to interact with web pages, take screenshots, fill forms, click elements, and perform automated browser testing workflows.

Superpowers

Core skills library for Claude Code: TDD, debugging, collaboration patterns, and proven techniques.

Supabase

Auto-connect

Manage databases, authentication, and storage.

Cloudflare

Build websites and applications, and manage your Cloudflare account.

Netlify

Create, deploy, manage, and secure websites on Netlify.

Lovable

Auto-connect

Build, iterate, inspect, and deploy Lovable apps.
