Earnings Reviewer

Takes an earnings call and filings through a model update to a draft note

What’s included

  • audit-xls: Audit a spreadsheet for formula accuracy, errors, and common mistakes. Scopes to a selected range, a single sheet, or the entire model (including financial-model integrity checks like BS balance, cash…
  • earnings-analysis: Create professional equity research earnings update reports (8-12 pages, 3,000-5,000 words) analyzing quarterly results for companies already under coverage. Fast-turnaround format focusing on beat/mi…
  • earnings-preview: Build pre-earnings analysis with estimate models, scenario frameworks, and key metrics to watch. Use before a company reports quarterly earnings to prepare positioning notes, set up bull/bear scenario…
  • model-update: Update financial models with new data (quarterly earnings, management guidance, macro changes, or revised assumptions). Adjusts estimates, recalculates valuation, and flags material changes. Use after…
  • morning-note: Draft concise morning meeting notes summarizing overnight developments, trade ideas, and key events for coverage stocks. Designed for the 7am morning meeting format: tight, opinionated, actionable. T…
  • xlsx-author: Produce a .xlsx file on disk (headless) instead of driving a live Excel workbook, for managed-agent sessions with no open Office app.

  • earnings-reviewer: Processes an earnings event end to end. Reads the call transcript and filings, updates the coverage model, and drafts the post-earnings note. Use when a covered name reports; for a single name intera…

Small Business

Pre-built workflows to help you run and grow your small business. Supports most of the tools you already use. You approve every step that touches money or customers. Install it, then ask Claude to help you get onboarded.

Google Drive

Search, read, and upload files instantly

Microsoft 365

Access SharePoint, OneDrive, Outlook, and Teams directly in Claude

Slack

Auto-connect

Send messages, create canvases, and fetch Slack data

Notion

Auto-connect

Connect your Notion workspace to search, update, and power workflows across tools

Atlassian

Auto-connect

Search, read, and update Jira, Confluence, Bitbucket, Loom, and other Atlassian apps with your existing Atlassian permissions
