EasyGerber

AI PCB design, layout, and routing

What’s included

  • Easygerber: Connects to www.easygerber.com

  • easygerber: Create, inspect, revise, export, or explicitly delete EasyGerber circuit boards, or submit user-requested EasyGerber feedback, using its remote MCP tools. Use for EasyGerber board work, bug reports, a…

Atlassian

Auto-connect

Search, read, and update Jira, Confluence, Bitbucket, Loom, and other Atlassian apps with your existing Atlassian permissions.

Linear

Auto-connect

Manage issues, projects & team workflows in Linear

Adobe

Design, combine, and edit with Adobe pro tools

Small Business

Pre-built workflows to help you run and grow your small business. Supports most of the tools you already use. You approve every step that touches money or customers. Install it, then ask Claude to help you get onboarded.

Miro

Access Miro boards and create new content on them

Google Drive

Search, read, and upload files instantly
