EasyPost

Make smarter shipping decisions, instantly

Connect your EasyPost account and manage your shipping from Claude. Ask Claude to get rates, buy labels, check delivery status, confirm which carriers are live on your account, add insurance coverage, or check on a claim.

EasyPost brings your shipping data into Claude. See where your packages are, what you paid, and how your account is set up, all without leaving the conversation. It's a quick way to get a clear read on your shipping operation before you make your next move.

Buying a label or adding insurance charges the payment method on your EasyPost account. Before making either purchase, Claude shows the carrier, service, and price, then asks you to confirm.
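
That confirm-before-charge rule can be sketched in a few lines of Python. This is a minimal illustration of the behavior, not the plugin's actual code: Quote, confirm_then_charge, the ask and charge callbacks, the US dollar formatting, and the sample carrier and price are all hypothetical.

```python
from dataclasses import dataclass
from decimal import Decimal
from typing import Callable


@dataclass(frozen=True)
class Quote:
    """Hypothetical summary of a pending charge (not an EasyPost type)."""
    carrier: str
    service: str
    price: Decimal  # assumption: US dollars


def confirm_then_charge(
    quote: Quote,
    ask: Callable[[str], str],
    charge: Callable[[Quote], None],
) -> bool:
    """Hypothetical helper: charge only after an explicit "yes"."""
    # Show the carrier, service, and price before anything is purchased.
    prompt = (
        f"{quote.carrier} {quote.service} for ${quote.price:.2f}. "
        "Confirm? (yes/no)"
    )
    # Any answer other than "yes" leaves the payment method untouched.
    if ask(prompt).strip().lower() != "yes":
        return False
    charge(quote)
    return True


# Made-up values; appending to a list stands in for the real charge.
charged: list[Quote] = []
quote = Quote("ExampleCarrier", "Ground", Decimal("7.50"))
confirm_then_charge(quote, ask=lambda _: "no", charge=charged.append)
confirm_then_charge(quote, ask=lambda _: "yes", charge=charged.append)
print(len(charged))  # 1
```

Treating every answer except "yes" as a refusal means an empty or ambiguous reply never results in a charge.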

Tools

  • buy_pickup
  • buy_shipment
  • cancel_claim
  • cancel_pickup
  • carrier_metadata
  • claims
  • create_and_verify_address
  • create_claim
  • create_claim_message
  • create_pickup
  • create_refund
  • create_report
  • create_scan_form
  • create_shipment
  • create_tracker
  • get_address
  • get_shipment
  • get_tracker
  • insurances
  • insure_shipment
  • list_carrier_accounts
  • list_claim_messages
  • list_luma_rulesets
  • list_payment_methods

Only use plugins from developers you trust. Anthropic does not control which tools developers make available and cannot verify that they will work as intended or that they won’t change.

Other plugins

Wispr Flow

Auto-connect

Your meetings, notes, and tasks from Wispr Flow, now available as native context for Claude.

By Wispr Flow

Notion

Auto-connect

Connect your Notion workspace to search, update, and power workflows across tools.

By Notion

Atlassian

Auto-connect

Search, read, and update Jira, Confluence, Bitbucket, Loom, and other Atlassian apps with your existing Atlassian permissions.

By Atlassian

HubSpot

Auto-connect

CRM context for every answer, insight, and action.

By HubSpot

Linear

Auto-connect

Manage issues, projects, and team workflows in Linear.

By Linear (Linear Orbit, Inc.)

Granola

Auto-connect

The AI notepad for meetings, now in Claude. Ask about your notes, transcripts, and meeting context.

By Granola
