Anthropic Economic Index

Explore public data on how the world uses Claude

Query the Anthropic Economic Index, a public dataset built from Claude conversations that tracks how Claude is used across countries, occupations, and tasks. Get worldwide usage patterns, country and subregion profiles, occupation and task breakdowns, and side-by-side regional comparisons. Access is read-only.

Tools

  • econ_index_get_dataset_overview
  • econ_index_get_global_usage
  • econ_index_list_countries
  • econ_index_get_usage_by_country
  • econ_index_list_subregions
  • econ_index_get_usage_by_subregion
  • econ_index_get_occupation_usage
  • econ_index_list_top_work_tasks
  • econ_index_compare_regions

Other plugins

Google Drive

Search, read, and upload files instantly

By Google

Gmail

Draft replies, summarize threads, and search your inbox

By Google

Google Calendar

Manage your schedule and coordinate meetings effortlessly

By Google

Microsoft 365

Access SharePoint, OneDrive, Outlook, and Teams directly in Claude

By Anthropic

Canva

Auto-connect

Search, create, autofill, and export Canva designs

By Canva

Slack

Auto-connect

Send messages, create canvases, and fetch Slack data

By Slack
