Eddie AI

Turn hours of footage into a story you can share. Multicam? Synced. Separate audio? Handled. A-roll and B-roll? Logged. Everything else? Eddie's got your back.

Turn hours of interview footage into a cut you can finish in Premiere Pro, DaVinci Resolve, or Final Cut Pro.

Upload your footage to Eddie and give Claude the project link. Then ask for what you need: "Find every answer about pricing." "Make a 90-second story that opens on the strongest line." "Cut a vertical version with captions." Claude reads the transcripts and checks the shots, and Eddie builds the edit.

Export the timeline to Premiere Pro, DaVinci Resolve, or Final Cut Pro, or render it as an MP4.

New accounts get 500 free credits, enough for about two hours of imported footage.

Tools

  • add_break
  • add_brolls
  • add_captions
  • add_comment
  • add_graphic
  • add_music_track
  • add_watermark
  • analyze_edit
  • animate_segments
  • append_to_edit
  • assign_media_to_multicam_group
  • build_document
  • correct_transcript
  • create_edit_result
  • create_multicam_group
  • create_recipe
  • create_video_sequence
  • crop_segments
  • delete_edit
  • detect_beats
  • export_edit
  • export_selects
  • find_stock_broll
  • find_transcript_segments

Only use plugins from developers you trust. Anthropic does not control which tools developers make available and cannot verify that they will work as intended or that they won’t change.

Other plugins

Wispr Flow

Auto-connect

Your meetings, notes, and tasks from Wispr Flow, now available as native context for Claude.

By Wispr Flow

Notion

Auto-connect

Connect your Notion workspace to search and update content and power workflows across tools.

By Notion

Atlassian

Auto-connect

Search, read, and update Jira, Confluence, Bitbucket, Loom, and other Atlassian apps with your existing Atlassian permissions.

By Atlassian

vidIQ

Research and create content for YouTube, Instagram, and TikTok.

By vidIQ

HubSpot

Auto-connect

CRM context for every answer, insight, and action.

By HubSpot

Linear

Auto-connect

Manage issues, projects, and team workflows in Linear.

By Linear (Linear Orbit, Inc.)
