EDEN by Basecamp Research

Design antibiotics and prioritise vaccine targets against drug-resistant pathogens using EDEN, Basecamp Research's biological foundation model

EDEN is Basecamp Research's frontier biological foundation model, trained on BaseData, the world's largest biological dataset, encompassing over 10 billion novel genes from more than a million species collected across 200+ sampling expeditions in 30+ countries.

This connector gives Claude access to two EDEN capabilities:

Antibiotic design (EDEN-AMP): Generate novel antimicrobial peptide (AMP) candidates with predicted potency against 11 drug-resistant bacterial strains, including methicillin-resistant Staphylococcus aureus (MRSA), Acinetobacter baumannii, and Pseudomonas aeruginosa. 97% of EDEN-designed AMPs are active in the lab; one candidate showed efficacy in mice comparable to that of last-resort antibiotics.

Vaccine target prioritisation (EDEN-Immunogenicity): Predict the probability that a protein-coding antigen will trigger an immune response, using EDEN embeddings. The predictor reaches an AUROC (area under the receiver operating characteristic curve) of 0.85 on external validation data and reduces weeks of empirical target selection to a single workflow.

Every BaseData sequence is collected under informed-consent and benefit-sharing agreements and is traceable to country-specific collection permits. For research use only.
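To make the AUROC figure for vaccine target prioritisation concrete, here is a minimal sketch of ranking antigens by predicted probability and scoring that ranking with the standard pairwise definition of AUROC. It does not call the connector and is not EDEN's evaluation code: the function names, antigen names, scores, and labels are all hypothetical, and a single probability per antigen is an assumed output format.

```python
def prioritise(predictions, top_k):
    """Hypothetical helper: return the top_k antigens by predicted probability."""
    return sorted(predictions, key=predictions.get, reverse=True)[:top_k]


def auroc(predictions, labels):
    """Fraction of (positive, negative) pairs ranked correctly; ties count as half."""
    positives = [p for name, p in predictions.items() if labels[name] == 1]
    negatives = [p for name, p in predictions.items() if labels[name] == 0]
    if not positives or not negatives:
        raise ValueError("AUROC needs at least one positive and one negative")
    wins = 0.0
    for pos in positives:
        for neg in negatives:
            if pos > neg:
                wins += 1.0
            elif pos == neg:
                wins += 0.5
    return wins / (len(positives) * len(negatives))


# Hypothetical toy values for illustration only, not EDEN output.
predictions = {"antigen_a": 0.91, "antigen_b": 0.74, "antigen_c": 0.62, "antigen_d": 0.18}
# 1 = immune response observed, 0 = none observed (also hypothetical).
labels = {"antigen_a": 1, "antigen_b": 0, "antigen_c": 1, "antigen_d": 0}

print(prioritise(predictions, top_k=2))  # ['antigen_a', 'antigen_b']
print(auroc(predictions, labels))        # 0.75 (3 of 4 pairs ranked correctly)
```

Read this way, an AUROC of 0.85 means a randomly chosen immunogenic antigen scores above a randomly chosen non-immunogenic one about 85% of the time, where 0.5 is chance. It measures ranking quality, so a top-ranked antigen can still be a false positive, as antigen_b is in the toy data.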

Tools

  • create_dataset_upload
  • delete_dataset
  • generate_antimicrobial_peptides
  • list_datasets
  • predict_immunogenicity
  • create_dataset_download

Only use plugins from developers you trust. Anthropic does not control which tools developers make available and cannot verify that they will work as intended or that they won’t change.