eDreams

Find flights and hotels

Skip the hassle of comparing dozens of tabs. eDreams helps you search and compare flights and hotels in one place, through a simple conversation.

Just tell it where and when you want to travel, and it quickly shows the cheapest and best options so you can decide faster.

Tools

  • search_flights
  • search_hotels

Only use plugins from developers you trust. Anthropic does not control which tools developers make available and cannot verify that they will work as intended or that they won’t change.

Other plugins

AccuWeather®

Hyper-local forecasts & alerts

SlickTrip

Search flights, hotels and seats, then get alerted the moment a price drops.

Mapbox

Location infrastructure for AI. Build maps, dashboards, and apps with live location data.

LetsFG | Book the best flights or hotels

Don't book before checking here: same hotels often 20% cheaper, every airline in the world, real trip costs. Then we book it for you.

Tineo

Connect Tineo to Claude to review trips, flights, hotels and activities, and add or update itinerary details. Organize and share plans with friends in Tineo.

Yelp

Discover and connect with local services, restaurants, and nearby businesses.
