Eedi

Access Eedi's high-quality math questions

Find Diagnostic Questions that go beyond right and wrong to reveal student thinking and deepen insights. Quickly locate questions aligned to your topics and standards, build sets of quizzes, and identify student strengths and misconceptions.

Tools

  • search_questions
  • get_questions

Only use plugins from developers you trust. Anthropic does not control which tools developers make available and cannot verify that they will work as intended or that they won’t change.

Wolfram

Inject precise, real-time computation and knowledge

By Wolfram Research

Coteach

Create classroom-ready K-12 math diagrams in Claude

By Coteach

Jotform

Create forms, surveys, and quizzes, and analyze submissions

By Jotform

OpenAlex

Search 250M+ research papers, citations and authors

By OurResearch

Claude Academy

Search, read, and work through Claude Academy courses and tutorials

By Anthropic

Kahoot!

Create kahoots instantly

By Kahoot! ASA
