Egnyte

Securely search and analyze your Egnyte content

The Egnyte MCP (Model Context Protocol) server lets AI agents securely search, retrieve, and analyze content stored in any Egnyte domain. It wraps Egnyte’s public APIs and enforces Egnyte’s native permissions, compliance rules, and audit logging.
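
As a rough illustration of a wrapper that enforces permissions and keeps an audit trail, here is a minimal sketch of the general pattern: check access, record the attempt, and only then return content. It is not Egnyte’s implementation. The `GuardedStore` class, its fields, the user names, and the file path are all hypothetical, and in-memory dictionaries stand in for the real content and permission APIs.

```python
from dataclasses import dataclass, field


@dataclass
class GuardedStore:
    """Hypothetical wrapper; not part of any Egnyte API."""

    files: dict      # assumption: path -> file content
    readers: dict    # assumption: path -> set of users allowed to read it
    audit_log: list = field(default_factory=list)

    def read(self, user: str, path: str) -> str:
        # A path with no permission entry is treated as unreadable.
        allowed = user in self.readers.get(path, set())
        # Log before acting, so denied attempts are recorded too.
        self.audit_log.append((user, "read", path, allowed))
        if not allowed:
            raise PermissionError(f"{user} may not read {path}")
        return self.files[path]


# Hypothetical data, for illustration only.
store = GuardedStore(
    files={"/Shared/plan.txt": "draft plan"},
    readers={"/Shared/plan.txt": {"alice"}},
)

content = store.read("alice", "/Shared/plan.txt")
try:
    store.read("bob", "/Shared/plan.txt")
except PermissionError as err:
    denial = str(err)

print(content)
print(denial)
```

In this pattern the agent never reaches the content directly, so it can only see what the requesting user is allowed to see.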

Tools

  • advanced_search
  • ask_agent
  • ask_ai_assistant
  • ask_document
  • create_comment
  • create_folder
  • create_link
  • fetch
  • get_agent_ask_status
  • get_comment
  • get_download_url
  • get_file_content
  • get_link_details
  • get_upload_url
  • list_agents
  • list_comments
  • list_filesystem_by_path
  • list_links
  • list_metadata_namespaces
  • list_projects
  • search
  • set_file_metadata
  • summarize_document
  • upload_file
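
MCP clients invoke a tool by name through a JSON-RPC 2.0 `tools/call` request. The minimal sketch below builds such a message for the `search` tool; it does not connect to a server or handle authentication. The helper `build_tool_call` is hypothetical, and the arguments are left empty, since this page lists tool names but not their parameters.

```python
import itertools
import json

# Each JSON-RPC request carries an id so its response can be matched to it.
_request_ids = itertools.count(1)


def build_tool_call(name: str, arguments: dict) -> dict:
    """Hypothetical helper: wrap a tool name and arguments in a tools/call request."""
    return {
        "jsonrpc": "2.0",
        "id": next(_request_ids),
        "method": "tools/call",
        "params": {"name": name, "arguments": arguments},
    }


# Arguments are left empty; fill them in from the tool's inputSchema.
request = build_tool_call("search", {})
payload = json.dumps(request)
print(payload)
```

A client would normally send a `tools/list` request first and read each tool’s `inputSchema` to learn the arguments it actually accepts.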

Only use plugins from developers you trust. Anthropic does not control which tools developers make available and cannot verify that they will work as intended or that they won’t change.

Google Drive

Search, read, and upload files instantly

By Google

Microsoft 365

Access SharePoint, OneDrive, Outlook, and Teams directly in Claude

By Anthropic

Slack

Auto-connect

Send messages, create canvases, and fetch Slack data

By Slack

Notion

Auto-connect

Connect your Notion workspace to search, update, and power workflows across tools

By Notion

Atlassian

Auto-connect

Search, read, and update Jira, Confluence, Bitbucket, Loom, and other Atlassian apps with your existing Atlassian permissions

By Atlassian

Linear

Auto-connect

Manage issues, projects & team workflows in Linear

By Linear (Linear Orbit, Inc.)
