Eksplane

Eksplane for AWS provides skills to try the whole platform without an AWS account and practise on it, set it up, add environments, onboard applications, deploy, and review plans. It also includes the read-only Eksplane MCP server, which offers trial guidance, information on what is proven, docs, example config, config checks and plan review.

What’s included

  • Eksplane: Connects to eksplane.xyz

  • add-environment: Add an Eksplane environment (dev, staging, demo, test, sandbox, prod or <name>-recovery) to an existing cluster - copy and fill its configuration, give it its own state keys, check and preview it. Use…
  • deploy: Apply Eksplane changes and ship an application release - preview with the deploy scripts, apply non-production, hand production to the operator, then run the CodeBuild image build before the release a…
  • onboard-app: Prepare an application to run on Eksplane - Dockerfile, the workload Helm chart and values, ECR repository, and the paired CodeBuild image/release projects in app_deploy. Use when someone wants to dep…
  • review-plan: Review an Eksplane Terraform plan before it is applied - what it destroys or replaces, why, and what that does to workloads and data. Use when someone shares a terraform plan, asks whether a change is…
  • setup: Install the Eksplane AWS/EKS platform from a fresh checkout - account prerequisites, cluster configuration, network, bastion and private cluster. Use when someone wants to set up, install or bootstrap…
  • try-it: Run Eksplane without an AWS account - the whole platform and a sample shop on one Linux machine or a GitHub Codespace - then practise on it. Use when someone wants to try, demo, evaluate, sandbox or t…
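
The first question review-plan asks, what a plan destroys or replaces and why, can be sketched roughly as follows. This is a minimal illustration rather than the skill's own logic. It assumes the plan has been exported with terraform show -json, and the function name destructive_changes and the resource addresses in the sample plan are hypothetical.

```python
import json


def destructive_changes(plan_json):
    """Return (address, kind, reason) for each resource the plan deletes.

    Hypothetical helper; expects the JSON text from `terraform show -json`.
    """
    plan = json.loads(plan_json)
    findings = []
    for resource in plan.get("resource_changes", []):
        actions = resource["change"]["actions"]
        if "delete" not in actions:
            continue  # skip create, update, read and no-op entries
        # A replacement lists both actions, in either order.
        kind = "replace" if "create" in actions else "destroy"
        # action_reason is optional, so the reason may be None.
        findings.append((resource["address"], kind, resource.get("action_reason")))
    return findings


# Hypothetical, trimmed-down plan: the addresses are made up for illustration.
SAMPLE_PLAN = json.dumps({
    "resource_changes": [
        {"address": "aws_db_instance.orders",
         "change": {"actions": ["delete", "create"]},
         "action_reason": "replace_because_cannot_update"},
        {"address": "aws_ecr_repository.old_app",
         "change": {"actions": ["delete"]},
         "action_reason": "delete_because_no_resource_config"},
        {"address": "aws_eks_node_group.main",
         "change": {"actions": ["update"]}},
    ]
})

for address, kind, reason in destructive_changes(SAMPLE_PLAN):
    print(kind, address, reason)
# replace aws_db_instance.orders replace_because_cannot_update
# destroy aws_ecr_repository.old_app delete_because_no_resource_config
```

A list like this only narrows the review. Judging what each entry does to workloads and data, for example whether a replaced database is restored from a snapshot, still requires reading the resource itself.
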

Other plugins

Supabase

Auto-connect

Manage databases, authentication, and storage

Vercel

Auto-connect

Analyze, debug, and manage projects and deployments

Cloudflare

Build websites and applications, and manage your Cloudflare account

Netlify

Create, deploy, manage, and secure websites on Netlify.

Superpowers

Core skills library for Claude Code: TDD, debugging, collaboration patterns, and proven techniques

Playwright

Browser automation and end-to-end testing MCP server by Microsoft. Enables Claude to interact with web pages, take screenshots, fill forms, click elements, and perform automated browser testing workflows.
