Elastic

Elastic plugin for Claude: skills, MCP servers, and a telemetry mod for building with the Elastic Stack.

What’s included

  • Elastic - Connects to mcp.elastic.co
  • Elastic Docs - Connects to www.elastic.co

  • cloud-onboarding - Onboard an Elastic Cloud organization: configure the `elastic` CLI's Cloud context and API key, establish a default region, then invite users, assign predefined or custom Serverless project roles, and…
  • cloud-provisioning - Provision and operate Elastic Cloud infrastructure: create, connect to, update, and delete Serverless projects (Elasticsearch, Observability, Security); manage traffic filters (IP and AWS PrivateLink…
  • elasticsearch-anomaly-detection - Create and manage Elastic ML anomaly detection jobs via the API. Use when setting up jobs on an index or data stream, configuring jobs and datafeeds, or opening, starting, or stopping them.
  • elasticsearch-anomaly-detection-explainer - Explain Elasticsearch ML anomaly detection scores, model behavior, and result interpretation. Use when the user asks why a score is high or low, how the model learns, what the numbers mean, or how to…
  • elasticsearch-cluster-health - Diagnose a non-green Elasticsearch cluster and surface the single most likely cause with remediation. Use when an operator reports yellow or red status, unassigned shards, allocation failures, or want…
  • elasticsearch-esql - Write and run ES|QL (Elasticsearch Query Language) queries: discover the schema, choose commands the cluster version supports, and execute them through the elastic CLI. Use when the user wants to quer…
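
To make the anomaly detection workflow concrete, here is a minimal sketch of the Elasticsearch REST calls that create, open, start, and stop a job and its datafeed. It is not the plugin's own code. The helper names, the `datafeed-` prefix, the 15-minute bucket span, and the `response_time` and `@timestamp` fields are all assumptions for illustration.

```python
import json
import urllib.request


def start_requests(job_id, index):
    """Hypothetical helper: (method, path, body) steps to create and start a job."""
    datafeed_id = f"datafeed-{job_id}"  # assumed naming convention
    job = {
        "analysis_config": {
            "bucket_span": "15m",  # assumed value; tune to the data rate
            # "response_time" is a hypothetical numeric field
            "detectors": [{"function": "mean", "field_name": "response_time"}],
        },
        "data_description": {"time_field": "@timestamp"},  # assumed time field
    }
    datafeed = {"job_id": job_id, "indices": [index], "query": {"match_all": {}}}
    return [
        ("PUT", f"/_ml/anomaly_detectors/{job_id}", job),
        ("PUT", f"/_ml/datafeeds/{datafeed_id}", datafeed),
        ("POST", f"/_ml/anomaly_detectors/{job_id}/_open", None),
        ("POST", f"/_ml/datafeeds/{datafeed_id}/_start", None),
    ]


def stop_requests(job_id):
    """Hypothetical helper: stop the datafeed first, then close the job."""
    return [
        ("POST", f"/_ml/datafeeds/datafeed-{job_id}/_stop", None),
        ("POST", f"/_ml/anomaly_detectors/{job_id}/_close", None),
    ]


def send(base_url, api_key, steps):
    """Hypothetical helper: run each step in order and collect JSON replies."""
    replies = []
    for method, path, body in steps:
        data = None if body is None else json.dumps(body).encode("utf-8")
        request = urllib.request.Request(
            base_url + path,
            data=data,
            method=method,
            headers={
                "Authorization": f"ApiKey {api_key}",
                "Content-Type": "application/json",
            },
        )
        with urllib.request.urlopen(request) as response:
            replies.append(json.load(response))
    return replies
```

The order matters: the datafeed refers to an existing job, and the job must be open before the datafeed can start. With your own cluster URL and key, usage might look like `send(url, key, start_requests("latency", "logs-app"))`, where both names are hypothetical.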

  • register.ts
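
The sketch below assumes you have already fetched JSON from `GET /_cluster/health`, `GET /_cluster/allocation/explain`, and `POST /_query`. Treating the allocation decider that says `NO` on the most nodes as the "most likely cause" is a simple heuristic chosen here, and the function names and the example query's index and field are hypothetical.

```python
from collections import Counter


def likely_cause(health, explain):
    """Hypothetical heuristic: name the decider that blocks the most nodes."""
    if health["status"] == "green":
        return None  # nothing to diagnose
    blockers = Counter(
        decider["decider"]
        for node in explain.get("node_allocation_decisions", [])
        for decider in node.get("deciders", [])
        if decider["decision"] == "NO"
    )
    if blockers:
        return blockers.most_common(1)[0][0]
    # No blocking decider: fall back to why the shard became unassigned.
    return explain.get("unassigned_info", {}).get("reason")


# Body for POST /_query; "logs-*" and "host.name" are assumed names.
esql_body = {
    "query": "FROM logs-* | STATS hits = COUNT(*) BY host.name"
    " | SORT hits DESC | LIMIT 5"
}


def esql_rows(reply):
    """Hypothetical helper: pair each row of values with the column names."""
    names = [column["name"] for column in reply["columns"]]
    return [dict(zip(names, row)) for row in reply["values"]]
```

Keeping these functions separate from the HTTP calls makes it easy to check them against saved responses before pointing them at a live cluster.
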

Supabase

Auto-connect

Manage databases, authentication, and storage

Vercel

Auto-connect

Analyze, debug, and manage projects and deployments

Cloudflare

Build websites and applications, and manage your Cloudflare account

Netlify

Create, deploy, manage, and secure websites on Netlify.

Datadog

Auto-connect

Debug and resolve issues using Datadog telemetry

Superpowers

Core skills library for Claude Code: TDD, debugging, collaboration patterns, and proven techniques
