Elastic Cloud Serverless

Search, observe, and protect your Elasticsearch data

Connect Claude to your Elastic Cloud Serverless project to search and analyze your data in natural language. Run ES|QL queries, explore indices, investigate logs, manage cases, create visualizations, orchestrate workflows, and more, all through Kibana's MCP Server.
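
To make this concrete, here is a minimal sketch of how a question such as "which services log the most errors?" might reach an MCP server: an ES|QL query wrapped in an MCP tools/call request (JSON-RPC 2.0). The tool name comes from this listing. The logs-* index pattern, the log.level and service.name fields, and the build_tool_call helper are assumptions for illustration only.

```python
import json


def build_tool_call(request_id: int, tool: str, arguments: dict) -> str:
    """Hypothetical helper: serialize an MCP tools/call request as JSON-RPC 2.0."""
    return json.dumps({
        "jsonrpc": "2.0",
        "id": request_id,
        "method": "tools/call",
        "params": {"name": tool, "arguments": arguments},
    })


# Assumption: the index pattern and field names below exist in your project.
ESQL = " | ".join([
    "FROM logs-*",                              # source indices
    'WHERE log.level == "error"',               # keep only error events
    "STATS errors = COUNT(*) BY service.name",  # count errors per service
    "SORT errors DESC",                         # noisiest services first
    "LIMIT 10",                                 # return at most ten rows
])

# Placeholder: replace <argument_name> with the name from the tool's input schema.
message = build_tool_call(1, "platform_core_execute_esql", {"<argument_name>": ESQL})
print(message)
```

The sketch only builds the message; transport and authentication are left out. The real argument names are in the input schema the server returns from tools/list.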

Tools

  • platform_core_execute_esql
  • platform_core_execute_workflow
  • platform_core_generate_esql
  • platform_core_generate_workflow
  • platform_core_get_document_by_id
  • platform_core_get_index_mapping
  • platform_core_get_workflow_execution_status
  • platform_core_index_explorer
  • platform_core_list_indices
  • platform_core_list_inference_endpoints
  • platform_core_list_workflow_executions
  • platform_core_product_documentation
  • platform_core_resume_workflow_execution
  • platform_core_search
  • platform_workflows_get_connectors
  • platform_workflows_get_examples
  • platform_workflows_get_step_definitions
  • platform_workflows_get_trigger_definitions
  • platform_workflows_get_workflow
  • platform_workflows_validate_workflow
  • platform_workflows_workflow_execute_step
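
The tool names above share two prefixes, platform_core and platform_workflows. The sketch below groups a sample of the names by prefix and checks that one plausible query sequence is fully available. The ordering of that sequence and both helper functions are hypothetical, not something this listing prescribes.

```python
from collections import defaultdict


def group_by_prefix(names: list) -> dict:
    """Hypothetical helper: map 'platform_<area>' to the actions under it."""
    groups = defaultdict(list)
    for name in names:
        # Split on the first two underscores only; the rest is the action name.
        platform, area, action = name.split("_", 2)
        groups[f"{platform}_{area}"].append(action)
    return dict(groups)


def missing_steps(plan: list, available: list) -> list:
    """Hypothetical helper: return planned tools that are not available, in order."""
    offered = set(available)
    return [step for step in plan if step not in offered]


# A subset of the tools in this listing.
TOOLS = [
    "platform_core_list_indices",
    "platform_core_get_index_mapping",
    "platform_core_generate_esql",
    "platform_core_execute_esql",
    "platform_workflows_validate_workflow",
]

# Assumption: find an index, inspect its fields, draft a query, then run it.
PLAN = TOOLS[:4]

groups = group_by_prefix(TOOLS)
print(groups)
print(missing_steps(PLAN, TOOLS))
```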

Only use plugins from developers you trust. Anthropic does not control which tools developers make available and cannot verify that they will work as intended or that they won’t change.

Notion

Auto-connect

Connect your Notion workspace to search, update, and power workflows across tools.

By Notion

Atlassian

Auto-connect

Search, read, and update Jira, Confluence, Bitbucket, Loom, and other Atlassian apps with your existing Atlassian permissions.

By Atlassian

Supabase

Auto-connect

Manage databases, authentication, and storage.

By Supabase

Linear

Auto-connect

Manage issues, projects, and team workflows in Linear.

By Linear (Linear Orbit, Inc.)

Cloudflare

Build websites and applications, and manage your Cloudflare account.

By Cloudflare

Wispr Flow

Auto-connect

Use your meetings, notes, and tasks from Wispr Flow as native context for Claude.

By Wispr Flow
