ElevenLabs

Manage your ElevenAgents voice agents in your chat

Connect Claude to your ElevenLabs workspace to build with ElevenAgents without leaving your chat.

ElevenAgents: describe what you want to create natural-sounding AI voice and chat agents for customer support, phone answering, appointment scheduling, billing questions, and lead qualification.

Update prompts, voices, languages, and first messages. Compare configurations, duplicate your best-performing agents, and get shareable widget links to deploy them. Review conversations, read transcripts, explore the topics your agents handle, and estimate LLM usage and cost before making changes.

Sign in with ElevenLabs to get started.

Tools

  • agents_add_triage_ticket_comment
  • agents_add_triage_ticket_turn_comment
  • agents_bulk_delete_knowledge_base
  • agents_bulk_move_knowledge_base
  • agents_calculate_llm_usage
  • agents_compile_procedures
  • agents_create
  • agents_create_branch
  • agents_create_deployment
  • agents_create_draft
  • agents_create_kb_folder
  • agents_create_kb_text
  • agents_create_kb_url
  • agents_create_manual_triage_ticket
  • agents_create_mcp_server
  • agents_create_procedure
  • agents_create_test
  • agents_create_tool
  • agents_create_triage_ticket
  • agents_delete
  • agents_delete_draft
  • agents_delete_kb_document
  • agents_delete_mcp_server
  • agents_delete_phone_number

Only use plugins from developers you trust. Anthropic does not control which tools developers make available and cannot verify that they will work as intended or that they won’t change.

monday.com

Auto-connect

monday.com project management & CRM for projects, tasks, portfolios, boards, workflows, milestones, dependencies, forms, dashboards, cross-project portfolio status, and critical paths.

By monday.com

Hugging Face

Access the Hugging Face Hub and thousands of Gradio Apps

By Hugging Face

Speko

Make phone calls, transcribe audio, and narrate text.

By Speko

MyChatBot

Build and run an AI sales agent for your business

By MyChatBot Corp

CodeWords

Build AI agents and automations by chatting

By Agemo

Roboflow

Build, search, and run computer vision with Roboflow

By Roboflow
