Elfcare

Explore your Elfcare test results

Connect your Elfcare account to ask Claude questions about your published health results, including your doctor summary, biomarkers, imaging results, body composition data, and trends over time. Access is read-only and requires your consent.

Tools

  • get_image
  • get_marker_history
  • get_marker_info
  • get_results

Only use plugins from developers you trust. Anthropic does not control which tools developers make available and cannot verify that they will work as intended or that they won’t change.

Other plugins

Strava

Analyze, summarize, and explore your Strava data

By Strava, Inc.

Function Health

Lab test insights, health answers, nutrition plans

By Function

HealthEx

Connect your health records for personalized insights

By HDX Labs, Inc. (dba HealthEx)

Health Data Avatar (HDA)

Your complete health history structured for Claude

By Health Data Avatar

Alma

Your nutrition data, inside every Claude conversation

By Alma

athletedata

Connect Garmin, WHOOP, Oura, Apple Health, and 40+ apps so Claude can analyze your training, sleep, and heart rate variability (HRV), and send workouts straight to your watch.

By HealthspanOS AG
