Elicit

Search and analyze scientific papers

Access a corpus of over 125 million academic papers programmatically: search for relevant literature with natural language queries, create structured reports that extract and synthesize data across papers, and retrieve detailed report results. Built for life sciences R&D workflows, the server lets agents rapidly survey evidence, compare findings across studies, and surface key data points without manual literature review, accelerating work from target discovery to systematic evidence assessment.

Tools

  • search_papers
  • search_trials
  • create_report
  • list_reports
  • get_report
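
To show what invoking one of these tools might look like on the wire, here is a minimal sketch that builds a request message. It assumes the server speaks the Model Context Protocol (MCP), where a client invokes a tool with a JSON-RPC 2.0 `tools/call` request. The `build_tool_call` helper is hypothetical and the argument name and value are placeholders; the real argument schemas would come from the server itself.

```python
import json
from typing import Any

# Tool names as listed on this page.
TOOLS = {"search_papers", "search_trials", "create_report", "list_reports", "get_report"}


def build_tool_call(request_id: int, name: str, arguments: dict[str, Any]) -> str:
    """Hypothetical helper: serialize an MCP-style tools/call request."""
    if name not in TOOLS:
        raise ValueError(f"unknown tool: {name}")
    # Assumption: the server uses MCP's JSON-RPC 2.0 message format.
    return json.dumps({
        "jsonrpc": "2.0",
        "id": request_id,
        "method": "tools/call",
        "params": {"name": name, "arguments": arguments},
    })


# Replace the placeholders with arguments from the tool's input schema.
message = build_tool_call(1, "search_papers", {"<argument_name>": "<value>"})
print(message)
```

In MCP, a `tools/list` request returns each tool's name and input schema, so a client can check argument names there rather than hard-coding them.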

Only use plugins from developers you trust. Anthropic does not control which tools developers make available and cannot verify that they will work as intended or that they won’t change.

PubMed

Search biomedical literature from PubMed

By Anthropic

Firecrawl

Search and extract web data

By Firecrawl

Consensus

Explore scientific research

By Consensus

bioRxiv

Access bioRxiv and medRxiv preprint data

By Anthropic

SciSpace

Search 280M+ research papers for literature reviews, then build evidence tables with AI-generated columns for methods, results, limitations, and datasets

By SciSpace

Scite

Evidence-based answers grounded in research

By Scite
