Elixir LS

ElixirLS for Claude Code: code intelligence and diagnostics for .ex, .exs, and .heex files.

Integrates the ElixirLS language server with Claude Code, providing code intelligence and diagnostics for Elixir projects. Supports .ex (Elixir source), .exs (Elixir script), and .heex (Phoenix HEEx template) files.
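
To see which files in a project match these three extensions, a small helper like this sketch can list them. The function name list_elixir_files is hypothetical, and skipping deps and _build assumes a standard Mix project layout; it is not a statement of how the plugin itself selects files.

```shell
# Hypothetical helper: list .ex, .exs, and .heex files under a directory
# (defaults to the current directory), sorted by path.
list_elixir_files() {
  # Assumption: deps/ and _build/ hold third-party and generated files,
  # so they are pruned from the search.
  find "${1:-.}" \( -name deps -o -name _build \) -prune -o \
    -type f \( -name '*.ex' -o -name '*.exs' -o -name '*.heex' \) -print | sort
}
```

Run list_elixir_files from the project root, or pass a path such as list_elixir_files lib to narrow the search.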

With this plugin enabled, Claude Code gains real-time compiler diagnostics, code navigation, and language-aware analysis from ElixirLS, the same language server used with popular editors like VS Code and Neovim. The result is more accurate code suggestions, better error detection, and a richer understanding of your Elixir and Phoenix codebases.

Prerequisites: Elixir and Erlang must be installed. ElixirLS can be installed via Homebrew (brew install elixir-ls) or Nix, or built from source.
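
A quick way to check these prerequisites is to confirm each executable is on your PATH, as in this minimal sketch. The helper name check_cmds is hypothetical, and the executable name elixir-ls is an assumption based on the Homebrew formula name; a Nix or source install may expose the server under a different name.

```shell
# Hypothetical helper: print "found" or "missing" for each command name
# and return nonzero if any command is not on PATH.
check_cmds() {
  missing=0
  for cmd in "$@"; do
    if command -v "$cmd" >/dev/null 2>&1; then
      echo "found: $cmd"
    else
      echo "missing: $cmd"
      missing=1
    fi
  done
  return "$missing"
}

# erl is the Erlang runtime and elixir is the Elixir CLI.
# Assumption: the language server is installed as "elixir-ls".
check_cmds erl elixir elixir-ls || echo "Install the missing tools before using the plugin."
```

This only confirms that the commands can be found; it does not check whether the installed versions are compatible with each other.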

How to use: Once installed, the plugin activates automatically when you work with Elixir files. Try prompts like: "Find all compiler warnings in this Phoenix project," "Refactor this GenServer module," or "Explain what this Ecto changeset pipeline does." The language server runs in the background, giving Claude deeper insight into your code structure, types, and potential issues.
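
To try prompts like these on something small, one option is a throwaway GenServer with a deliberate compiler warning. In this sketch, the Counter module and the file name counter.ex are hypothetical examples, not part of the plugin.

```shell
# Write a hypothetical sample module to a temporary directory.
demo_dir=$(mktemp -d)
cat > "$demo_dir/counter.ex" <<'EOF'
defmodule Counter do
  use GenServer

  @impl true
  def init(n), do: {:ok, n}

  # `from` is never used, so the compiler should warn about an unused variable.
  @impl true
  def handle_call(:get, from, n), do: {:reply, n, n}
end
EOF

# If the Elixir compiler is available, compile the file to see the warning directly.
if command -v elixirc >/dev/null 2>&1; then
  elixirc -o "$demo_dir" "$demo_dir/counter.ex"
fi

echo "Sample written to $demo_dir/counter.ex"
```

Copy the file into the lib directory of a Mix project, then ask Claude to find the compiler warnings. Renaming from to _from should clear the warning.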
