Email Campaigns - Automations.app

14 practical AI agent skills for setting up and managing email campaigns in Poptin. Connect with OAuth, draft newsletters and promotions, use saved templates or import custom HTML, preview eligible subscribers, build reusable segments, and manage contact properties. Check sender readiness, personalize safely, send a test, schedule with explicit approval, compare campaign analytics, design A/B tests, and use the documented REST API. Instruction-only; connect Poptin separately for

What’s included

  • analyze-poptin-campaign-performance: Compare campaign open, click, delivery, bounce, and opt-out metrics, including link breakdowns and engagement timing.
  • apply-poptin-email-template: Find, preview, and attach a Poptin gallery or saved email template to a campaign without discarding edited HTML.
  • build-poptin-email-segment: Create or update reusable Poptin segments from verified contact properties, tags, purchase behavior, or campaign engagement.
  • connect-poptin-campaigns: Connect or troubleshoot Poptin for campaign work; choose the right MCP endpoint, account, or REST authentication, and diagnose missing tools.
  • control-poptin-campaign-delivery: Inspect, pause, resume, or delete an existing Poptin campaign without misreading its state or continuing delivery by accident.
  • draft-poptin-campaign: Create or edit a Poptin newsletter, promotion, or announcement draft with verified sender details; never send it as part of drafting.
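
The kind of comparison described for analyze-poptin-campaign-performance comes down to turning raw counts into rates, so that campaigns of different sizes can be set side by side. Here is a minimal sketch of that step. The names CampaignCounts, campaign_rates, and compare, the field names, the choice of denominators, and the sample numbers are all assumptions made for illustration; Poptin may name and define its metrics differently.

```python
from dataclasses import dataclass


@dataclass(frozen=True)
class CampaignCounts:
    """Hypothetical raw totals for one campaign (not Poptin's schema)."""
    sent: int
    bounced: int
    unique_opens: int
    unique_clicks: int
    opt_outs: int


def _ratio(part: int, whole: int) -> float:
    # Return 0.0 instead of dividing by zero, e.g. for an unsent campaign.
    return part / whole if whole else 0.0


def campaign_rates(c: CampaignCounts) -> dict:
    # Assumption: delivered = sent - bounced.
    delivered = c.sent - c.bounced
    return {
        # Delivery and bounce rates are measured against messages sent.
        "delivery": _ratio(delivered, c.sent),
        "bounce": _ratio(c.bounced, c.sent),
        # Assumption: engagement rates are measured against messages delivered.
        "open": _ratio(c.unique_opens, delivered),
        "click": _ratio(c.unique_clicks, delivered),
        "opt_out": _ratio(c.opt_outs, delivered),
    }


def compare(a: CampaignCounts, b: CampaignCounts) -> dict:
    """Return b's rate minus a's rate for each metric."""
    rates_a, rates_b = campaign_rates(a), campaign_rates(b)
    return {name: rates_b[name] - rates_a[name] for name in rates_a}


# Made-up numbers for illustration only.
newsletter = CampaignCounts(sent=1000, bounced=40, unique_opens=240,
                            unique_clicks=48, opt_outs=6)
promotion = CampaignCounts(sent=500, bounced=20, unique_opens=144,
                           unique_clicks=36, opt_outs=6)

for metric, delta in compare(newsletter, promotion).items():
    print(f"{metric}: {delta:+.2%}")
```

In the sample, the promotion has fewer opens in total but the higher open rate, which a comparison of raw counts would hide.
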

Small Business

Pre-built workflows to help you run and grow your small business. Supports most of the tools you already use. You approve every step that touches money or customers. Install it, then ask Claude to help you get onboarded.

Gmail

Draft replies, summarize threads, and search your inbox

Microsoft 365

Access SharePoint, OneDrive, Outlook, and Teams directly in Claude

Slack

Auto-connect

Send messages, create canvases, and fetch Slack data

Shopify

Build, manage, and analyze your Shopify store

HubSpot

Auto-connect

CRM context for every answer, insight, and action
