Email Campaigns & Newsletters - Poptin

Draft and analyze email marketing campaigns, send test emails, and send, schedule, pause, resume, or delete campaigns in Poptin.

What’s included

  • Poptin Email Campaigns: Connects to mcp.popt.in

  • analyze-poptin-email-campaigns: Review Poptin email campaign performance and inspect saved segments using the connected Poptin account.
  • manage-poptin-email-campaigns: Create, edit, and design Poptin email campaigns; review launch readiness; send approved tests; send or schedule campaigns with confirmation; and pause, resume, or delete existing campaigns. Use for camp…

Other plugins

Gmail

Draft replies, summarize threads, and search your inbox

Microsoft 365

Access SharePoint, OneDrive, Outlook, and Teams directly in Claude

Slack

Auto-connect

Send messages, create canvases, and fetch Slack data

Metricool Social Media Management

Schedule posts, analyze, and manage social media with AI

ClickUp

Auto-connect

Project management & collaboration for teams & agents

Windsor.ai

Instagram, Meta Ads, Google Ads, Google Analytics, Google Search Console, Google Business Profile, YouTube, TikTok, LinkedIn & 350+ sources. Report on them and manage ads and posts.
