Email Design & Copy - Automations.app

Email design, email copy, and an email writer in one pack. Start with a website URL and optional brand kit to create subject lines, preheaders, calls to action, and responsive email HTML. Built for creators, agencies, nonprofits, and teams in any industry. Design newsletters, launches, promotions, welcome emails, and more. Prepare custom HTML for Poptin, or use the pack for standalone design and copy drafts.

What’s included

  • design-email: Turn a website URL and optional brand kit into a complete branded email: subject, preheader, copy, downloadable responsive HTML, and plain text. Use for new email templates, newsletters, announcements…
  • design-lifecycle-email: Design and write finished responsive HTML for welcome, onboarding, trial activation, abandoned cart, post-purchase, and win-back emails. Use when a message depends on lifecycle stage or a customer eve…
  • design-promo-email: Build branded HTML for ecommerce sales, product launches, seasonal campaigns, discounts, restocks, or product announcements, with accurate offers, product imagery, and clear calls to action.
  • edit-email-html: Revise an existing HTML email, or convert a user-owned design, copy, or mockup into inbox-safe HTML, while preserving approved copy, brand elements, and campaign requirements.
  • prepare-poptin-campaign: After the user opts in, turn approved email HTML and copy into a Poptin Campaign import package. Verify whether the connected Poptin MCP supports the requested draft action; otherwise provide the direct i…
  • qa-email-html: Review email HTML for responsive layout, Outlook fallbacks, accessibility, broken or unsafe links, asset handling, copy consistency, preheader, and marketing footer readiness without sending anything.…
  • write-email-copy: Write or rewrite email subject lines, preheaders, headlines, body copy, and calls to action in the language and tone of a supplied brand. Choose this for copy-only work, editorial polish, or meaningfu…
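
To make the qa-email-html checklist more concrete, here is a minimal sketch of what a few of those checks could look like as an offline static pass that sends nothing. It is not the pack's implementation. The names `EmailChecker` and `check_email`, the allowed link schemes, the `preheader` class name, and the use of link text containing "unsubscribe" as a footer signal are all hypothetical assumptions.

```python
from html.parser import HTMLParser

# Assumption: only these link schemes are treated as safe.
SAFE_SCHEMES = {"https", "mailto"}


class EmailChecker(HTMLParser):
    """Hypothetical static checker for a single HTML email."""

    def __init__(self):
        super().__init__()
        self.issues = []
        self.has_viewport = False
        self.has_preheader = False
        self.has_unsubscribe = False
        self._in_link = False

    def handle_starttag(self, tag, attrs):
        attr = dict(attrs)
        # Assumption: the preheader element carries class="preheader".
        if "preheader" in (attr.get("class") or "").split():
            self.has_preheader = True
        if tag == "meta" and attr.get("name") == "viewport":
            self.has_viewport = True
        elif tag == "img" and "alt" not in attr:
            # An empty alt="" passes, since decorative images may use it.
            self.issues.append(f"image without alt: {attr.get('src')}")
        elif tag == "a":
            self._in_link = True
            href = (attr.get("href") or "").strip()
            scheme, sep, _ = href.partition(":")
            # Flags missing, relative, and non-allowed hrefs alike.
            if not sep or scheme.lower() not in SAFE_SCHEMES:
                self.issues.append(f"unsafe or relative link: {href}")

    def handle_endtag(self, tag):
        if tag == "a":
            self._in_link = False

    def handle_data(self, data):
        # Assumption: footer readiness is approximated by the link text.
        if self._in_link and "unsubscribe" in data.lower():
            self.has_unsubscribe = True


def check_email(markup):
    """Return a list of human-readable issues found in the markup."""
    checker = EmailChecker()
    checker.feed(markup)
    checker.close()
    issues = list(checker.issues)
    if not checker.has_viewport:
        issues.append("missing viewport meta tag")
    if not checker.has_preheader:
        issues.append("missing preheader")
    if not checker.has_unsubscribe:
        issues.append("missing unsubscribe link")
    return issues


SAMPLE = """
<meta name="viewport" content="width=device-width">
<div class="preheader">Spring sale starts today</div>
<img src="hero.png">
<a href="javascript:void(0)">Shop now</a>
<a href="https://example.com/unsub">Unsubscribe</a>
"""

if __name__ == "__main__":
    for issue in check_email(SAMPLE):
        print(issue)
```

On the sample, the sketch reports the image without alt text and the `javascript:` link. It only inspects markup, so it cannot confirm that a link resolves or how Outlook renders the layout, and template placeholders used as link targets would need their own allowance.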

Other plugins

Small Business

Pre-built workflows to help you run and grow your small business. Supports most of the tools you already use. You approve every step that touches money or customers. Install it, then ask Claude to help you get onboarded.

Microsoft 365

Access SharePoint, OneDrive, Outlook, and Teams directly in Claude

Slack

Auto-connect

Send messages, create canvases, and fetch Slack data

Adobe

Design, combine, and edit with Adobe pro tools

ClickUp

Auto-connect

Project management & collaboration for teams & agents

Miro

Access and create new content on Miro boards
