Email List Growth - Automations.app

Grow your email list with 16 skills for email list building, lead generation, signup popups, triggers, audience targeting, content gates, embedded signup forms, lead magnets, ebooks, and landing pages. Capture newsletter subscribers through social DMs, comment keywords, QR codes, offline events, quizzes, referrals, and blog traffic. Draft signup copy and welcome emails, A/B test offers, and measure confirmed subscribers. Use your existing email marketing tools or optionally try Poptin.

What’s included

  • content-gate-popups: Plan and set up email capture content gate popups and content lockers for a resource, video, or bonus page. Decide what stays public, what unlocks after submission, and whether a softer opt-in would wo…
  • content-upgrades-and-newsletter-growth: Grow an email list from search traffic, blog posts, YouTube descriptions, resource hubs, and evergreen content with relevant content upgrades and signup placements.
  • ebook-lead-magnet-builder: Choose and draft a lead magnet, such as an ebook, checklist, template, calculator, swipe file, or mini email course, and plan its signup and delivery.
  • email-list-growth-audit: Audit a website URL or signup funnel and prioritize email list growth across popups, forms, landing pages, social, and offline channels. Use it when you need a growth plan or have low signup rates.
  • email-signup-landing-pages: Draft an email signup landing page for a newsletter, waitlist, resource, course, or campaign, with copy, layout, thank-you page, and measurement.
  • email-signup-testing-and-attribution: Measure email list growth and run signup A/B tests with confirmed opt-ins, attribution, subscriber quality, cost, and downstream outcomes.
