Email Marketing for GoHighLevel

Write a newsletter or campaign email, preview it as it will look in the inbox, save it as a draft in GoHighLevel and schedule it once you approve. Then see how many people opened, clicked, unsubscribed or were not reached. You get all MakeBox tools for GoHighLevel, not only the email campaign tools: more than 700 actions for contacts, conversations, calendars, deals, workflows, invoices, social posts, AI agents and more. One MakeBox plan covers all the tools and all MakeBox plugins for GoHighLevel.

What’s included

  • Makebox Ghl: Connects to mcp.makebox.ai

  • check-email-results: Read the results of an email campaign in plain words, with opens, clicks, unsubscribes, spam reports and bounces, and what to do next. Use when someone asks how did our newsletter do, how many opened…
  • compare-email-campaigns: Compare two or more email campaigns by opens, clicks, unsubscribes and bounces, and say honestly whether the difference is meaningful. Use when someone asks which newsletter or subject line worked be…
  • improve-email-subject: Improve email subject lines and preview texts so they are clear, honest and short, and do not get cut off on a phone. Use when someone asks for a better subject line, subject line ideas, a headline fo…
  • manage-email-templates: List the email templates in GoHighLevel, save an email as a new template, or change the text, subject or name of one. Use when someone asks for their email templates, says save this as a template, wan…
  • more-gohighlevel-tools: Read or change any part of GoHighLevel other than email campaigns, and show everything MakeBox can do there. Use when no other installed skill fits, always before the first tool call, also for a short…
  • schedule-email-campaign: Schedule or send an email campaign in GoHighLevel after showing the exact subject, the sender, the audience and its size, and the date with its time zone. Use when someone says schedule the newsletter, send…
  • write-email-campaign: Write a newsletter, announcement or offer email with subject lines, preview text and body, show it as it will look in the inbox, and save it as a draft campaign in GoHighLevel after approval. Use when som…
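
The listing does not say how compare-email-campaigns judges whether a difference between two campaigns matters. One common way to make that call is a pooled two-proportion z-test, sketched here. The function name `compare_rates`, its parameters and the campaign numbers are all hypothetical.

```python
from math import erfc, sqrt


def compare_rates(hits_a, delivered_a, hits_b, delivered_b):
    """Hypothetical helper: pooled two-proportion z-test.
    Returns (rate_a, rate_b, p_value)."""
    rate_a = hits_a / delivered_a
    rate_b = hits_b / delivered_b
    # Combined rate, assuming both campaigns perform equally well.
    pooled = (hits_a + hits_b) / (delivered_a + delivered_b)
    std_err = sqrt(pooled * (1 - pooled) * (1 / delivered_a + 1 / delivered_b))
    if std_err == 0:
        # Nobody (or everybody) responded in both campaigns: no difference.
        return rate_a, rate_b, 1.0
    z = (rate_a - rate_b) / std_err
    # Two-sided p-value from the standard normal distribution.
    return rate_a, rate_b, erfc(abs(z) / sqrt(2))


# Hypothetical opens: 24% vs 30%, on a small list and on a larger one.
small_list = compare_rates(24, 100, 30, 100)
large_list = compare_rates(240, 1000, 300, 1000)
print(small_list)
print(large_list)
```

The same gap of six percentage points gives a p-value above 0.05 with 100 delivered emails per campaign and below 0.05 with 1,000, so audience size matters as much as the rates. The test assumes comparable audiences and reasonably large counts.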

Small Business

Pre-built small business workflows to help you run and grow your business. Supports a majority of the tools you already use. You approve every step that touches money or customers. Install and then ask Claude to help you get onboarded.

HubSpot

Auto-connect

CRM context for every answer, insight, and action

ClickUp

Auto-connect

Project management & collaboration for teams & agents

monday.com

Auto-connect

monday.com project management & CRM for projects, tasks, portfolios, boards, workflows, milestones, dependencies, forms, dashboards, cross-project portfolio status, and critical paths.

Gmail

Draft replies, summarize threads, & search your inbox

Microsoft 365

Access SharePoint, OneDrive, Outlook, and Teams directly in Claude
