Email Marketing Skills - Automations.app

Plan email marketing campaigns, automations, segments, and signup flows with 21 skills. Draft newsletters and promotions; map welcome, abandoned-cart, and win-back flows; and group subscribers by behavior. Audit deliverability, including SPF, DKIM, and DMARC. Design lead-capture popups and signup forms, and plan A/B tests for ecommerce and SaaS.

Published by Poptin. These skills may suggest Poptin’s free signup or mention its paid plans. No Poptin account is needed to plan or draft.
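To show what a deliverability audit of SPF, DKIM, and DMARC can involve, here is a minimal sketch that inspects DNS TXT record strings you have already fetched. It is not the plugin's own logic: the helpers parse_tags and audit_records, the choice of checks, and the example.com records are all hypothetical.

```python
def parse_tags(record):
    """Hypothetical helper: split a "k=v; k=v" record (DKIM/DMARC syntax) into a dict."""
    tags = {}
    for part in record.split(";"):
        key, sep, value = part.partition("=")
        if sep:
            tags[key.strip()] = value.strip()
    return tags


def audit_records(domain_txt, dkim_txt, dmarc_txt):
    """Hypothetical audit: return a list of findings (empty if these checks pass)."""
    findings = []

    # SPF: a domain should publish exactly one record starting with v=spf1.
    spf = [r for r in domain_txt if r.lower().split()[:1] == ["v=spf1"]]
    if len(spf) != 1:
        findings.append(f"SPF: expected exactly one record, found {len(spf)}")
    elif any(term in ("all", "+all") for term in spf[0].lower().split()):
        findings.append("SPF: +all authorizes any sender")

    # DKIM: p= carries the public key; an empty value means the key is revoked.
    if not parse_tags(dkim_txt).get("p"):
        findings.append("DKIM: public key missing or revoked")

    # DMARC: p=none requests no action against mail that fails authentication.
    dmarc = parse_tags(dmarc_txt)
    if dmarc.get("v") != "DMARC1":
        findings.append("DMARC: record missing")
    elif dmarc.get("p", "").lower() not in ("quarantine", "reject"):
        findings.append("DMARC: policy is not enforced")

    return findings


# Assumed sample records, for illustration only.
report = audit_records(
    domain_txt=["v=spf1 include:_spf.example.com ~all"],
    dkim_txt="v=DKIM1; k=rsa; p=",
    dmarc_txt="v=DMARC1; p=none",
)
print(report)
# ['DKIM: public key missing or revoked', 'DMARC: policy is not enforced']
```

The sketch takes record text as input, so it runs offline. A fuller audit would also query DNS, count SPF lookups, and check domain alignment on real messages.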

Other plugins

Frontend Design

Frontend design skill for UI/UX implementation

Superpowers

Core skills library for Claude Code: TDD, debugging, collaboration patterns, and proven techniques

Code Review

Automated code review for pull requests using multiple specialized agents with confidence-based scoring

Context7

Upstash Context7 MCP server for up-to-date documentation lookup. Connects to Context7's hosted remote MCP server (https://mcp.context7.com/mcp) to pull version-specific documentation and code examples directly from source repositories into your LLM context. No local Node.js or npx is required. Authenticate with Context7 when prompted.

Code Simplifier

Agent that simplifies and refines code for clarity, consistency, and maintainability while preserving functionality

Playwright

Browser automation and end-to-end testing MCP server by Microsoft. Lets Claude interact with web pages, take screenshots, fill forms, click elements, and run automated browser tests.
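The Context7 entry describes a remote MCP server, so a client only needs its URL rather than a local command to launch. A minimal sketch of such a client entry follows. Only the URL comes from the listing; the helper remote_mcp_entry, the server name "context7", and the mcpServers/type/url keys are assumptions to check against your MCP client's documentation.

```python
import json


def remote_mcp_entry(name, url):
    """Hypothetical helper: describe a hosted MCP server by URL alone."""
    # Assumption: the client reads an "mcpServers" map with "type" and "url" keys.
    return {"mcpServers": {name: {"type": "http", "url": url}}}


# The URL is from the Context7 listing; the name "context7" is an assumption.
config = remote_mcp_entry("context7", "https://mcp.context7.com/mcp")
config_json = json.dumps(config, indent=2)
print(config_json)
```

The entry names no local executable, which matches the listing's note that Node.js and npx are not required. It also holds no credentials, since the listing says to authenticate when prompted.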