Email Template Design – Automations.app

Build reusable, responsive HTML email templates for newsletters, launches, ecommerce, and transactional messages. Includes 13 template design, accessibility, QA, and export skills. No account is required to create or export HTML.

What’s included

  • accessible-email-template – Improve email template accessibility: logical reading order, headings, alt text, contrast, dark mode, and usable links and buttons.
  • campaign-html-template – Create responsive announcement, launch, promotion, seasonal, and holiday email templates without fabricating offers, dates, or urgency.
  • edit-reusable-email-template – Revise an existing HTML email template, or a mockup you own, while preserving approved copy, links, branding, and reusable blocks.
  • email-brand-template-system – Build a reusable brand email design system with color and typography tokens, text and image rules, and documented template variants.
  • email-template-blocks – Design portable HTML email template blocks and reusable modules for headers, heroes, buttons, feature rows, dividers, and footer variants.
  • email-template-export – Package HTML email templates, plain-text versions, token mappings, an asset inventory, and instructions for reuse or custom HTML import.
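
To show how color tokens, reusable blocks, and a contrast check can fit together, here is a minimal sketch of a button block filled from brand tokens. It is not the plugin's own output or API: the token names, colors, function names, and URL are hypothetical, and the sketch's contrast check uses the WCAG 2 contrast formula with the 4.5:1 AA threshold for normal text.

```python
from html import escape
from string import Template

# Hypothetical brand tokens (illustrative names and values only).
BRAND_TOKENS = {"button_bg": "#1a56db", "button_text": "#ffffff"}

# WCAG 2 level AA minimum for normal-size text.
MIN_CONTRAST = 4.5

# Table layout with inline styles; role="presentation" marks the table
# as layout-only for assistive technology.
BUTTON_BLOCK = Template(
    '<table role="presentation" cellpadding="0" cellspacing="0" border="0">'
    '<tr><td style="background-color:$button_bg;padding:12px 24px;">'
    '<a href="$href" style="color:$button_text;text-decoration:none;">'
    "$label</a></td></tr></table>"
)


def relative_luminance(hex_color: str) -> float:
    """Return the WCAG 2 relative luminance of a #rrggbb color."""
    digits = hex_color.lstrip("#")
    channels = [int(digits[i:i + 2], 16) / 255 for i in (0, 2, 4)]
    # Convert each sRGB channel to linear light.
    r, g, b = (
        c / 12.92 if c <= 0.04045 else ((c + 0.055) / 1.055) ** 2.4
        for c in channels
    )
    return 0.2126 * r + 0.7152 * g + 0.0722 * b


def contrast_ratio(color_a: str, color_b: str) -> float:
    """Return the contrast ratio of two colors, from 1 up to 21."""
    darker, lighter = sorted(map(relative_luminance, (color_a, color_b)))
    return (lighter + 0.05) / (darker + 0.05)


def render_button(label: str, href: str, tokens: dict) -> str:
    """Fill the button block, rejecting low-contrast token pairs."""
    ratio = contrast_ratio(tokens["button_text"], tokens["button_bg"])
    if ratio < MIN_CONTRAST:
        raise ValueError(f"contrast {ratio:.2f}:1 is below {MIN_CONTRAST}:1")
    # Escape the label and link so they cannot break the markup.
    return BUTTON_BLOCK.substitute(tokens, label=escape(label), href=escape(href))


if __name__ == "__main__":
    # Hypothetical URL for illustration.
    print(render_button("Read the update", "https://example.com/news", BRAND_TOKENS))
```

Keeping colors in a token mapping means a template variant, such as a dark-mode palette, can be checked by passing a different dictionary to the same block.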