Embat

Ask Embat about cash, debt, payments, and accounting

Ask about your cash, debt, treasury forecasts, accounting, payment service provider (PSP) reconciliations, payments, and intercompany positions in plain language, and get answers based on your real numbers from Embat. TellMe is read-only and inherits your existing permissions, so every reply is limited to data you can already see. Make your treasury management system a native part of your AI workflow without leaving the conversation.

Tools

  • ask_tellme

Only use plugins from developers you trust. Anthropic does not control which tools developers make available and cannot verify that they will work as intended or that they won’t change.

Stripe

Payment processing and financial infrastructure tools

By Stripe

[Retiring] Intuit QuickBooks

Retiring January 2027. Send QuickBooks invoices, estimates, and payment links; get reports, bills, customers, leads, payroll, benchmarks, and loans. Move to Intuit QuickBooks to keep working in Claude.

By Intuit QuickBooks

Xero

Access your Xero financials from any conversation

By Xero Limited

NetSuite

Connect Claude to NetSuite data for analysis and insights

By Oracle NetSuite

freee

Draft data, register it automatically, and analyze registered data across freee products

By freee K.K.

Ramp

Auto-connect

Analyze spend and handle expenses, bills, and approvals in Ramp

By Ramp
