Emem

Signed-in memory for AI agents, grounded in the physical world. Ask the world fact agent about any place, and cite every number with a token that another agent can check offline. Keep notes, files and observations private to your account; files can stay on your machine, with only their tokens sent. Share sources with your organisation and partners, watch places for change, and hand work off between agents. You sign in when you connect, using a passkey, Google, GitHub or your company's single sign-on; nothing is

Other plugins

Frontend Design

Frontend design skill for implementing UI/UX.

Superpowers

Core skills library for Claude Code: test-driven development (TDD), debugging, collaboration patterns, and proven techniques.

Code Review

Automated code review for pull requests, using multiple specialized agents and confidence-based scoring.
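
Confidence-based scoring across several agents might look roughly like this sketch, which drops low-confidence findings. The plugin scores each finding on a 0 to 100 scale with a default threshold of 80; the `Finding` fields and the sample findings are for illustration only.

```python
from dataclasses import dataclass


@dataclass(frozen=True)
class Finding:
    # Hypothetical shape of one agent's review comment.
    agent: str
    location: str
    issue: str
    confidence: int  # Scale: 0 to 100.


def filter_findings(findings: list[Finding], threshold: int = 80) -> list[Finding]:
    # Drop anything below the threshold, then list the most confident first.
    kept = [f for f in findings if f.confidence >= threshold]
    return sorted(kept, key=lambda f: f.confidence, reverse=True)


# Hypothetical sample findings.
report = filter_findings([
    Finding("bugs", "app.py:10", "unchecked None", 85),
    Finding("history", "app.py:10", "unchecked None", 95),
    Finding("style", "app.py:42", "long function", 40),
])
print([(f.agent, f.confidence) for f in report])  # [('history', 95), ('bugs', 85)]
```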

Context7

Upstash Context7 MCP server for up-to-date documentation lookup. Connects to Context7's hosted remote MCP server (https://mcp.context7.com/mcp) to pull version-specific documentation and code examples directly from source repositories into your LLM context. No local Node.js or npx is required. Authenticate with Context7 when prompted.
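
Because the server is hosted, a client configuration entry needs little more than its URL. This is a minimal sketch that prints such an entry; only the URL comes from the listing, while the `mcpServers`, `type`, and `url` keys, the `context7` entry name, and the helper function are assumptions that may differ by MCP client.

```python
import json


def remote_mcp_entry(name: str, url: str) -> dict:
    # Hypothetical helper. Assumption: the client reads an "mcpServers" map
    # and treats "type": "http" as a remote server, so no local command is launched.
    return {"mcpServers": {name: {"type": "http", "url": url}}}


config = remote_mcp_entry("context7", "https://mcp.context7.com/mcp")
print(json.dumps(config, indent=2))
```

No credentials appear in the entry, since authentication happens when Context7 prompts for it.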

Code Simplifier

Agent that simplifies and refines code for clarity, consistency, and maintainability while preserving its functionality.

Playwright

Microsoft's MCP server for browser automation and end-to-end testing. Enables Claude to interact with web pages, take screenshots, fill in forms, click elements, and run automated browser tests.
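
A server that drives a browser is often launched as a local process by the client. The sketch below prints a configuration entry for that case, assuming the server is started with `npx @playwright/mcp@latest` and that the client reads `mcpServers`, `command`, and `args` keys. None of these names, nor the helper function, come from the listing.

```python
import json


def local_mcp_entry(name: str, command: str, args: list[str]) -> dict:
    # Hypothetical helper. Assumption: the client spawns `command` with `args`
    # as a local subprocess and talks to it as an MCP server.
    return {"mcpServers": {name: {"command": command, "args": list(args)}}}


# Assumed launch command and package name.
config = local_mcp_entry("playwright", "npx", ["@playwright/mcp@latest"])
print(json.dumps(config, indent=2))
```

Under this assumption, Node.js must be installed on the machine running the client, because `npx` ships with it.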