Employment Legal

Reviews hires and terminations for jurisdiction-specific risk flags, classifies workers against the controlling state test, tracks leave deadlines before they're missed, runs internal investigations, and drafts policies with state supplements where the law differs.

What’s included

  • cold-start-interview: Cold-start setup. Learns your jurisdictional footprint and escalation rules from your handbook and termination memos. Asks which states and countries have employees, reads seed documents, and builds…
  • customize: Guided customization of your employment practice profile. Change one thing without re-running the whole cold-start interview. Adjust jurisdictional footprint, risk posture, escalation contacts, hirin…
  • expansion-kickoff: Kick off international expansion planning for a new country. Gathers intake, runs employer of record (EOR) vs. entity framing, drafts cross-functional questions, surfaces country-specific flags, and creates a persistent…
  • expansion-update: Update the status of an in-progress international expansion project. Recalculates what is now unblocked, flags anything overdue, and surfaces the next priorities. Use when work has happened since the…
  • handbook-updates: Diff a proposed handbook change against the current version, and flag ripple effects and state supplement impacts. Use when the user says "update the handbook", "add this to the handbook", "handbook change",…
  • hiring-review: Review an offer letter and any restrictive covenants, jurisdiction check included. Substantive rules (covenant enforceability, pay transparency, salary-history limits, exemption criteria) are researc…

  • leave-tracker: Weekly agent that monitors open employee leaves with hard legal deadlines (FMLA, state equivalents such as CA CFRA and NY PFL, USERRA, ADA leave as accommodation) and fires decision-point alerts before…
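
A weekly check like leave-tracker's has to alert early enough that a deadline can't slip past between two runs. Here is a minimal sketch of that scheduling logic, not the plugin's actual implementation. The names LeaveDeadline and weekly_alerts, the status labels, the 14-day lead time, and the sample records are all hypothetical. Due dates are assumed to be supplied as inputs; the sketch does not compute any statutory deadline.

```python
from dataclasses import dataclass
from datetime import date

# The agent runs weekly, so the next chance to alert is 7 days away.
RUN_INTERVAL_DAYS = 7


@dataclass(frozen=True)
class LeaveDeadline:
    """Hypothetical record; `due` is assumed to be determined elsewhere."""
    employee_id: str
    regime: str      # e.g. "FMLA", "CA CFRA", "NY PFL"
    due: date
    closed: bool = False


def weekly_alerts(deadlines, today, lead_days=14):
    """Hypothetical helper: return (status, days_left, deadline) tuples,
    most urgent first. The 14-day default lead time is an assumption."""
    alerts = []
    for item in deadlines:
        if item.closed:
            continue  # only open leaves are monitored
        days_left = (item.due - today).days
        if days_left < 0:
            status = "OVERDUE"
        elif days_left - RUN_INTERVAL_DAYS < lead_days:
            # Waiting for the next run would leave less than lead_days of notice.
            status = "DECIDE"
        else:
            continue  # safe to defer to a later run
        alerts.append((status, days_left, item))
    return sorted(alerts, key=lambda alert: alert[1])


# Hypothetical sample data; the dates are illustrative only.
sample = [
    LeaveDeadline("E1", "FMLA", date(2025, 3, 20)),
    LeaveDeadline("E2", "CA CFRA", date(2025, 2, 28)),
    LeaveDeadline("E3", "NY PFL", date(2025, 4, 30)),
    LeaveDeadline("E4", "USERRA", date(2025, 3, 5), closed=True),
]

for status, days_left, item in weekly_alerts(sample, today=date(2025, 3, 3)):
    print(status, item.employee_id, item.regime, days_left)
# OVERDUE E2 CA CFRA -3
# DECIDE E1 FMLA 17
```

The sketch subtracts the run interval before comparing against the lead time. E1 is 17 days out, but by the next weekly run it would be only 10 days out, inside the assumed 14-day window, so it is flagged now.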

Notion

Auto-connect

Connect your Notion workspace to search and update it, and to power workflows across tools.

Atlassian

Auto-connect

Search, read, and update Jira, Confluence, Bitbucket, Loom, and other Atlassian apps with your existing Atlassian permissions.

Linear

Auto-connect

Manage issues, projects, and team workflows in Linear.

ClickUp

Auto-connect

Project management and collaboration for teams and agents.

Zoom for Claude

Auto-connect

Search, recap, and act on your Zoom meetings

monday.com

Auto-connect

monday.com project management & CRM for projects, tasks, portfolios, boards, workflows, milestones, dependencies, forms, dashboards, cross-project portfolio status, and critical paths.
