Endform

Endform runs your existing Playwright suite in parallel, up to 10x faster, and helps you keep it healthy as it grows. This plugin lets your agent run your tests on Endform, find failing, flaky, and slow tests, and then fix or quarantine them. It can also verify user flows in a remote browser.
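To show one way failing, flaky, and slow tests can be told apart, here is a minimal sketch that labels a test from repeated runs against the same code. It is not Endform's API or logic: the TestRun shape, the triage function, and the 30-second threshold are all hypothetical.

```typescript
// Hypothetical record of one run of a test; not Endform's result format.
interface TestRun {
  passed: boolean;
  durationMs: number;
}

type Verdict = "failing" | "flaky" | "slow" | "healthy";

// Assumed cutoff for "slow"; pick a value that suits your suite.
const SLOW_THRESHOLD_MS = 30000;

// Hypothetical helper: labels one test from repeated runs on unchanged code.
function triage(runs: TestRun[], slowMs: number = SLOW_THRESHOLD_MS): Verdict {
  if (runs.length === 0) {
    throw new Error("triage needs at least one run");
  }

  const passes = runs.filter((run) => run.passed).length;

  // Never passed: likely a real bug or a broken test.
  if (passes === 0) {
    return "failing";
  }

  // Mixed results on the same code: nondeterministic behavior.
  if (passes < runs.length) {
    return "flaky";
  }

  // Always passed: check whether the mean duration exceeds the cutoff.
  const meanMs = runs.reduce((sum, run) => sum + run.durationMs, 0) / runs.length;
  return meanMs > slowMs ? "slow" : "healthy";
}
```

Under these assumptions, a failing test would usually be a candidate for a fix, while a flaky one could be quarantined until its cause is found.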

Other plugins

Frontend Design

Frontend design skill for UI/UX implementation

Superpowers

Core skills library for Claude Code: TDD, debugging, collaboration patterns, and proven techniques

Code Review

Automated code review for pull requests using multiple specialized agents with confidence-based scoring

Context7

Upstash Context7 MCP server for up-to-date documentation lookup. Connects to Context7's hosted remote MCP server (https://mcp.context7.com/mcp) to pull version-specific documentation and code examples directly from source repositories into your LLM context. No local Node.js or npx is required. Authenticate with Context7 when prompted.

Code Simplifier

Agent that simplifies and refines code for clarity, consistency, and maintainability while preserving functionality

Playwright

Browser automation and end-to-end testing MCP server by Microsoft. Enables Claude to interact with web pages, take screenshots, fill forms, click elements, and run automated browser testing workflows.