Endgame

Use your Endgame customer and prospect context to prepare for meetings, write follow-ups, review pipeline and calls, map stakeholders, summarize customer evidence, and more.

What’s included

  • Endgame: Connects to app.endgame.io

  • account-brief: Produce a source-backed account brief for GTM work. Use when the user asks for an account overview, account brief, account research, account prep, account strategy snapshot, or a concise customer/pros…
  • call-review: Review customer, prospect, partner, renewal, implementation, support, or sales calls using transcripts, recordings, summaries, CRM, and account context. Use when the user asks for call review, call co…
  • customer-evidence: Find, evaluate, and package source-backed customer evidence for GTM work. Use when the user asks for customer proof, examples, quotes, references, case-study material, win evidence, product feedback,…
  • meeting-follow-up: Generate source-backed follow-up after customer, prospect, renewal, implementation, partner, or internal account meetings. Use when the user asks for a recap, follow-up email, action items, CRM update…
  • meeting-prep: Prepare a GTM user for a customer, prospect, partner, renewal, implementation, or internal account meeting. Use when the user asks to prep for a meeting, get a pre-read, identify attendees, draft an a…
  • pipeline-review: Review active GTM pipeline for reps, managers, teams, segments, regions, accounts, or time periods. Use when the user asks for pipeline review, forecast inspection, deal risk, slip risk, close plan re…
  • stakeholder-map: Build or update a stakeholder map for an account, opportunity, renewal, implementation, buying committee, executive relationship, or deal team. Use when the user asks who is involved, who to engage, r…

HubSpot

Auto-connect

CRM context for every answer, insight, and action.

Small Business

Pre-built workflows to help you run and grow your small business. Supports most of the tools you already use. You approve every step that touches money or customers. Install it, then ask Claude to help you get onboarded.

monday.com

Auto-connect

monday.com project management and CRM, covering projects, tasks, portfolios, boards, workflows, milestones, dependencies, forms, dashboards, cross-project portfolio status, and critical paths.

Atlassian

Auto-connect

Search, read, and update Jira, Confluence, Bitbucket, Loom, and other Atlassian apps using your existing Atlassian permissions.

Shopify

Build, manage, and analyze your Shopify store.

Linear

Auto-connect

Manage issues, projects, and team workflows in Linear.
