Energy Aspects

Access Energy Aspects' energy market research and data

Energy Aspects gives AI agents direct access to expert energy market intelligence: research reports, real-time analyst commentary, and timeseries data across oil, gas, power, and related markets.

Energy Aspects is an independent research firm trusted by traders, investors, and energy professionals worldwide. The connector draws on three content types: in-depth research publications with analysis and forecasts; EA Live posts with intraday market commentary from analysts; and a library of quantitative timeseries covering supply, demand, inventories, flows, and prices, with support for point-in-time queries against historical releases.
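
A point-in-time query generally asks what a series showed on a given date, ignoring any revisions published later. The following is a minimal sketch of that idea, assuming each release carries a period, a release date, and a value. The Release record, the value_as_of helper, and the numbers are all hypothetical placeholders, not Energy Aspects' data model or data.

```python
from dataclasses import dataclass
from datetime import date
from typing import List, Optional


@dataclass(frozen=True)
class Release:
    """Hypothetical record: one published value for one period."""
    period: str        # period the value describes, e.g. "2024-01"
    released_on: date  # date this version of the value was published
    value: float


def value_as_of(releases: List[Release], period: str, as_of: date) -> Optional[float]:
    """Hypothetical helper: latest value for `period` published on or before `as_of`."""
    known = [r for r in releases if r.period == period and r.released_on <= as_of]
    if not known:
        return None  # nothing had been published for this period yet
    return max(known, key=lambda r: r.released_on).value


# Made-up placeholder values: a first release and a later revision.
RELEASES = [
    Release("2024-01", date(2024, 2, 10), 100.0),
    Release("2024-01", date(2024, 3, 10), 103.0),
]

print(value_as_of(RELEASES, "2024-01", date(2024, 2, 20)))  # 100.0 (first release)
print(value_as_of(RELEASES, "2024-01", date(2024, 3, 20)))  # 103.0 (revision)
```

Filtering on the release date rather than the period is what keeps later revisions out of a backtest, so the analysis sees only what was available at the time.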

Tools

  • get_ea_live_posts
  • get_insight_and_data
  • get_publications
  • get_timeseries_data
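
To show how an agent might address these tools, here is a minimal sketch, assuming the connector speaks the Model Context Protocol (MCP), where tools are invoked with a JSON-RPC tools/call request. Only the four tool names come from this listing. The build_tool_call helper is hypothetical, and the arguments are left empty because this page does not document them.

```python
import json

# Tool names as listed for the connector.
TOOLS = {
    "get_ea_live_posts",
    "get_insight_and_data",
    "get_publications",
    "get_timeseries_data",
}


def build_tool_call(request_id: int, name: str, arguments: dict) -> str:
    """Hypothetical helper: serialize a tools/call request (assumes MCP)."""
    if name not in TOOLS:
        raise ValueError(f"unknown tool: {name}")
    return json.dumps({
        "jsonrpc": "2.0",
        "id": request_id,
        "method": "tools/call",
        "params": {"name": name, "arguments": arguments},
    })


# Empty arguments are a placeholder; the real fields are not documented here.
message = build_tool_call(1, "get_timeseries_data", {})
print(message)
```

Under the MCP assumption, a client would first send tools/list and read each tool's inputSchema to learn which arguments it accepts.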

Only use plugins from developers you trust. Anthropic does not control which tools developers make available and cannot verify that they will work as intended or that they won’t change.

PubMed

Search biomedical literature from PubMed

By Anthropic

Firecrawl

Search and extract web data

By Firecrawl

Consensus

Explore scientific research

By Consensus

Hugging Face

Access the Hugging Face Hub and thousands of Gradio Apps

By Hugging Face

SciSpace

Search 280M+ research papers for literature reviews, then build evidence tables with AI columns for methods, results, limitations and datasets

By SciSpace

bioRxiv

Access bioRxiv and medRxiv preprint data

By Anthropic
