Engineering

Streamline engineering workflows: standups, code review, architecture decisions, incident response, and technical documentation. Works with your existing tools or on its own.

You can use Engineering for tasks such as:

Code Review:
"Review this pull request and flag potential issues with error handling and performance"

Architecture Decision:
"Draft an ADR for migrating our monolith to microservices"

Incident Response:
"Write a post-mortem for yesterday's database outage with root cause analysis"

Standup Summary:
"Summarize our team's recent commits and PRs into a standup update"

Other plugins

Slack

Slack AI tools for users and developers: interact with your workspace via the Slack MCP server and use skills to develop Slack apps.

Data

Write SQL, explore datasets, and generate insights faster. Build visualizations and dashboards, and turn raw data into clear stories for stakeholders.

Adobe

Bring together Adobe Creative Cloud tools for images, vectors, design, and video. Edit multiple assets at once, adapt them for different platforms, and complete multi-step creative workflows for polished results.

ZoomInfo

Search companies and contacts, enrich leads, find lookalikes, and get AI-ranked contact recommendations. Pre-built skills chain multiple ZoomInfo tools into complete B2B sales workflows.

Apollo

Prospect, enrich leads, load outreach sequences, and query sales analytics with Apollo.io through a one-click MCP server integration for Claude Code and Cowork.

BigQuery

Connect to BigQuery, query your datasets, and generate insights from your data.