Engineering Spikes
Anthropic verified
Plan timeboxed engineering spikes, trace evidence to decisions, and deliver separate stakeholder and technical documents for Confluence. By Lex from SigmaStudioz.
- Made by Lex from SigmaStudioz
Other plugins
Frontend Design
Anthropic verified
Frontend design skill for UI/UX implementation.
Superpowers
Anthropic verified
Core skills library for Claude Code: TDD, debugging, collaboration patterns, and proven techniques.
Code Review
Anthropic verified
Automated code review for pull requests using multiple specialized agents with confidence-based scoring.
Context7
Anthropic verified
Upstash Context7 MCP server for up-to-date documentation lookup. Connects to Context7's hosted remote MCP server (https://mcp.context7.com/mcp) to pull version-specific documentation and code examples directly from source repositories into your LLM context. No local Node.js or npx is required. Authenticate with Context7 when prompted.
Code Simplifier
Anthropic verified
Agent that simplifies and refines code for clarity, consistency, and maintainability while preserving functionality.
Playwright
Anthropic verified
Browser automation and end-to-end testing MCP server by Microsoft. Enables Claude to interact with web pages, take screenshots, fill forms, click elements, and perform automated browser testing workflows.
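
Two of the plugins above, Context7 and Playwright, are MCP servers. The following is a minimal sketch of how a hosted remote server might differ from a locally launched one in an MCP client configuration. Only the Context7 URL comes from the listing. The "mcpServers" layout, the "type", "url", "command", and "args" keys, the entry names, the @playwright/mcp@latest package, and the choice to run Playwright locally through npx are all assumptions, not necessarily what these plugins ship.

```python
import json

# Assumption: the client reads a JSON file with a top-level "mcpServers" map.
# The entry names and keys below are illustrative, not taken from the listing.
config = {
    "mcpServers": {
        # Remote server: only a URL, so nothing is launched on your machine.
        "context7": {
            "type": "http",
            "url": "https://mcp.context7.com/mcp",
        },
        # Local server (assumed): the client starts a process through npx.
        "playwright": {
            "command": "npx",
            "args": ["@playwright/mcp@latest"],
        },
    }
}

# An entry with a "command" key needs a local runtime; a URL-only entry does not.
needs_local_runtime = {
    name: "command" in entry for name, entry in config["mcpServers"].items()
}

print(json.dumps(config, indent=2))
```

Under these assumptions, the URL-only entry illustrates why Context7 needs no local Node.js or npx: the client connects over the network instead of starting a process.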