Enginy

Find B2B prospects by hiring signals, enrich contacts and preview personalized campaigns. See credit estimates before import and track replies after launch. Include an unsubscribe option in every cold email and honor opt-outs.

What’s included

  • Enginy: Connects to openapi.enginy.ai

  • ai-message-builder: Write a personalized email for each prospect using their company and role. Use AI Messages to generate full emails at send time. Preview an example with missing data and include an unsubscribe option.…
  • ai-research-builder: Research every company on a list with one question. Create and test AI Research fields or AI variables to classify accounts, score prospect fit or save facts for personalization.
  • ai-snippet-builder: Personalize one line across a sequence. Create reusable AI snippets for opening lines, proof points or buying signals, with a fallback when a detail is missing.
  • build-targeted-lead-list: Find prospects by role, industry, location or buying signal. Search existing records or preview AI Finder matches and estimated credits before importing a list.
  • campaign-angle-finder: Compare three ways to approach the same buyer. Get a distinct opening line, pain point and reason to reach out for each campaign angle.
  • campaign-performance-analyzer: Find where a campaign loses prospects. Compare engagement and replies across steps, identify the weakest point and choose what to test next using Enginy campaign data.
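
One way to picture the comparison campaign-performance-analyzer describes is a step-to-step conversion check. This is a minimal sketch, assuming "weakest point" means the step that keeps the smallest share of prospects from the step before it. It is not Enginy's method or API: the function weakest_step, the step names and the counts are all hypothetical.

```python
def weakest_step(steps):
    """Hypothetical helper (not an Enginy API).

    steps: ordered list of (step_name, prospect_count) pairs.
    Returns (step_name, conversion_rate) for the step that keeps the
    smallest share of the previous step, or None if nothing is comparable.
    """
    worst = None
    # Pair each step with the step that follows it.
    for (_, prev_count), (name, count) in zip(steps, steps[1:]):
        if prev_count == 0:
            continue  # No prospects entered this step, so the rate is undefined.
        rate = count / prev_count
        if worst is None or rate < worst[1]:
            worst = (name, rate)
    return worst


# Assumption: made-up step names and counts, for illustration only.
funnel = [("sent", 1000), ("opened", 400), ("replied", 40), ("booked", 20)]
print(weakest_step(funnel))  # ('replied', 0.1)
```

Comparing rates instead of raw counts matters here: in these made-up numbers the largest absolute drop is from sent to opened, but the smallest share carries over from opened to replied, which makes that step a reasonable candidate for the next test.
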

Small Business

Pre-built workflows to help you run and grow your small business. Supports most of the tools you already use. You approve every step that touches money or customers. Install it, then ask Claude to help you get onboarded.

HubSpot

Auto-connect

CRM context for every answer, insight, and action

Gmail

Draft replies, summarize threads, and search your inbox

Microsoft 365

Access SharePoint, OneDrive, Outlook, and Teams directly in Claude

Slack

Auto-connect

Send messages, create canvases, and fetch Slack data

Notion

Auto-connect

Connect your Notion workspace to search, update, and power workflows across tools
