Eno.vn

Search eno.vn, a marketplace in Vietnam, answer your chats and offers, and run your eno.vn shop from Claude Code. Through eno.vn's hosted MCP server, you can find listings to buy or rent; post and edit listings; sync a catalogue; read views, leads and ad results; and manage webhooks. You sign in with your eno.vn account, so no API key is needed.

What’s included

  • Eno Vn: Connects to eno.vn

  • chat-and-offers: Read and answer a person's eno.vn conversations with buyers and sellers, and make, counter or decline offers in VND. Use when someone asks what is waiting in their chats, wants a reply sent, or wants…
  • find-a-rental: Find a flat, house or room to rent in Vietnam on eno.vn (Ho Chi Minh City, Hanoi, Da Nang and the rest of the country) and ask the landlord about one. Use when someone wants a place to rent, compares…
  • sell-on-eno: List and manage a shop's items, rentals, services or jobs on eno.vn: create listings that go live, fix refusals, mark sold, import or sync a catalogue, and read views and leads. Use when a seller want…

Other plugins

HubSpot

Auto-connect

CRM context for every answer, insight, and action

monday.com

Auto-connect

monday.com project management & CRM for projects, tasks, portfolios, boards, workflows, milestones, dependencies, forms, dashboards, cross-project portfolio status, and critical paths.

Small Business

Pre-built small business workflows to help you run and grow your business. Supports a majority of the tools you already use. You approve every step that touches money or customers. Install and then ask Claude to help you get onboarded.

Atlassian

Auto-connect

Search, read and update Jira, Confluence, Bitbucket, Loom and other Atlassian apps with your existing Atlassian permissions.

Shopify

Build, manage, and analyze your Shopify store

Linear

Auto-connect

Manage issues, projects & team workflows in Linear
