Enrichley

Find, enrich, and validate B2B leads inside Claude: People Search, Company Lookalike, Email Finder, and Email Validation.

Turn Claude into a B2B lead-generation workspace built around your best customers. Give Enrichley one customer's website: Company Lookalike analyzes what that business actually does, then finds and scores similar companies, going beyond broad industry labels and keyword filters. Use People Search to find decision-makers at those companies, then Email Finder to find and verify their work emails, including addresses on catch-all domains; Email Finder charges only for verified emails. You can also use Email Validation on its own to check existing email addresses, including those that other tools simply label "catch-all". Build a precise company list first so that your enrichment spend and outreach go toward prospects that fit.
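
A minimal sketch of why the company list comes first: companies that do not fit are dropped before any person or email lookup happens, and only verified emails count as billable. Every name here (Company, build_prospects, people_at, find_email), the 0.8 cutoff, and the sample data are hypothetical stand-ins, not Enrichley's API.

```python
from dataclasses import dataclass


@dataclass(frozen=True)
class Company:
    domain: str
    score: float  # made-up sample score


def build_prospects(companies, people_at, find_email, min_score=0.8):
    """Return (verified prospects, number of email lookups attempted).

    people_at and find_email are hypothetical stand-ins for People Search
    and Email Finder; min_score is an arbitrary illustrative cutoff.
    """
    prospects = []
    lookups = 0
    for company in companies:
        if company.score < min_score:
            continue  # poor fit: skip people and email lookups entirely
        for name in people_at(company.domain):
            lookups += 1
            email, verified = find_email(name, company.domain)
            if verified:  # only verified emails are kept, and so billed
                prospects.append((name, email))
    return prospects, lookups


# Made-up sample data, for illustration only.
COMPANIES = [Company("a.example", 0.92), Company("b.example", 0.41)]
PEOPLE = {"a.example": ["Ana", "Ben"], "b.example": ["Cy"]}


def fake_find_email(name, domain):
    # Pretend every derived address verifies except Ben's.
    return f"{name.lower()}@{domain}", name != "Ben"


prospects, lookups = build_prospects(COMPANIES, PEOPLE.get, fake_find_email)
print(prospects, lookups)  # [('Ana', 'ana@a.example')] 2
```

In this toy run the low-scoring company is never enriched, two lookups are attempted, and only one verified email is billable.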

Work entirely in plain language. Quotes are free, as are previews within your free allowance. Before any paid search or enrichment run, you review the quantity and maximum credits, then confirm. Standalone single-email validation is the exception: it costs 1 credit per check, with no separate quote or confirmation. Download your completed prospect lists from Enrichley. Requires an Enrichley account with an active subscription; OAuth sign-in keeps your API key private.
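
The billing rules above can be modeled roughly as follows. Only the 1-credit validation cost and the confirm-before-run step come from this listing; the Quote and Account classes and the credit figures are made up for illustration.

```python
from dataclasses import dataclass

VALIDATION_COST = 1  # credits per standalone single-email check


@dataclass(frozen=True)
class Quote:  # hypothetical shape; requesting a quote costs nothing
    quantity: int
    max_credits: int


class Account:  # hypothetical local model, not Enrichley's API
    def __init__(self, credits):
        self.credits = credits

    def run_paid(self, quote, confirmed, credits_used):
        """Charge for a search or enrichment run only after confirmation."""
        if not confirmed:
            raise PermissionError("review the quote and confirm first")
        charge = credits_used
        self.credits -= charge
        return charge

    def charge_validation(self):
        """Charge for one email check, with no quote or confirmation."""
        self.credits -= VALIDATION_COST
        return VALIDATION_COST


account = Account(credits=100)  # made-up balance
quote = Quote(quantity=50, max_credits=50)  # made-up quote
account.run_paid(quote, confirmed=True, credits_used=42)
account.charge_validation()
print(account.credits)  # 57
```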

Business contact data comes from third-party B2B data partners and public sources, including company websites, business registries and professional profiles. Email Finder derives likely work emails from names and company domains and checks them. Where Enrichley acts as controller, processing relies on legitimate interests under GDPR Art. 6(1)(f); CCPA/CPRA sale or sharing opt-outs are available. To ask whether we hold your data, request deletion, or opt out, visit https://enrichley.com/data-removal or email privacy@enrichley.com. Details: https://enrichley.com/privacy-policy.

Tools

  • enrichley_confirm_paid_company_lookalike_preview
  • enrichley_confirm_paid_people_search_preview
  • enrichley_create_company_lookalike_discovery
  • enrichley_create_people_search_discovery
  • enrichley_get_account_status
  • enrichley_get_business_context
  • enrichley_get_download_instructions
  • enrichley_get_job_metadata
  • enrichley_get_job_status
  • enrichley_get_result_schema
  • enrichley_get_usage_guide
  • enrichley_list_business_context_profiles
  • enrichley_list_company_lookalike_discoveries
  • enrichley_list_jobs
  • enrichley_list_people_search_discoveries
  • enrichley_prepare_company_lookalike_run
  • enrichley_prepare_email_finder_run
  • enrichley_prepare_people_search_run
  • enrichley_preview_company_lookalike
  • enrichley_preview_people_search
  • enrichley_run_company_lookalike
  • enrichley_run_email_finder
  • enrichley_run_people_search
  • enrichley_search_company_lookalike_cities

Only use plugins from developers you trust. Anthropic does not control which tools developers make available and cannot verify that they will work as intended or that they won’t change.
