Enrichr MCP Server

Gene set enrichment analysis using the Enrichr API, with multi-library support

  • Developer tier: Verified (verified plugins come from developers whose identity Anthropic has verified)
  • Made by Tianqi Tang

A Model Context Protocol (MCP) server that provides gene set enrichment analysis using the Enrichr API. This server supports all available gene set libraries from Enrichr and returns only statistically significant results (adjusted p < 0.05) for LLM tools to interpret.
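
The significance rule can be sketched in a few lines. This is a minimal illustration rather than the server's code: the Term record, the keep_significant helper, and all term names and p-values are made up for the example. Only the strict adjusted p < 0.05 cutoff comes from the description.

```python
from typing import NamedTuple


class Term(NamedTuple):
    """Hypothetical record for one enriched term."""
    name: str
    p_value: float      # raw p-value
    adjusted_p: float   # p-value after multiple-testing correction


def keep_significant(terms: list[Term], alpha: float = 0.05) -> list[Term]:
    """Hypothetical helper: keep terms whose adjusted p-value is below alpha."""
    return [t for t in terms if t.adjusted_p < alpha]


# Placeholder values, not real enrichment results.
terms = [
    Term("TERM_A", p_value=0.001, adjusted_p=0.01),
    Term("TERM_B", p_value=0.03, adjusted_p=0.12),  # raw p passes, adjusted p does not
    Term("TERM_C", p_value=0.0001, adjusted_p=0.002),
]
print([t.name for t in keep_significant(terms)])  # ['TERM_A', 'TERM_C']
```

TERM_B is dropped even though its raw p-value is below 0.05. Filtering on the adjusted value accounts for the many terms tested at once in a library.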

Features:

- Multi-Library Enrichment Analysis: Query multiple Enrichr libraries simultaneously

- Comprehensive Library Support: Access hundreds of gene set libraries, including GO, pathways, diseases, tissues, and drugs

- GO Enrichment Analysis: Specialized tool for GO Biological Process enrichment analysis

- Configurable Output Formats: Choose detailed, compact, or minimal output

- TSV Export: Export results to TSV files

Tools

  • enrichr_analysis
  • suggest_libraries
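
An MCP client invokes these tools with a JSON-RPC tools/call request. The sketch below only builds such a message for enrichr_analysis and does not send it. The build_tool_call helper is made up for illustration and the arguments are left empty; the server's own tool schema, available through tools/list, defines the real parameters.

```python
import json


def build_tool_call(request_id: int, tool: str, arguments: dict) -> dict:
    """Hypothetical helper: wrap a tool name and arguments in an MCP tools/call request."""
    return {
        "jsonrpc": "2.0",
        "id": request_id,
        "method": "tools/call",
        "params": {"name": tool, "arguments": arguments},
    }


request = build_tool_call(
    1,
    "enrichr_analysis",
    {
        # Fill in argument names and values from the server's schema.
    },
)
print(json.dumps(request, indent=2))
```

A call to suggest_libraries would use the same envelope with a different tool name and its own arguments.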

Only use plugins from developers you trust. Anthropic does not control which tools developers make available and cannot verify that they will work as intended or that they won’t change.
