Entendre

Manage accounting and reporting with agents

Connect Claude to Entendre’s Unified API and work across your accounting data from a single conversation. Browse accounts, query transactions, review balances, classify activity, create journal entries, generate reports, and keep your general ledger in sync, all without exporting data or switching tools.
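
To make three of those tasks concrete (classifying activity, creating journal entries, and reviewing balances), here is a minimal sketch that assumes standard double-entry bookkeeping against a single cash account. It does not call Entendre’s Unified API. Every class, function, account name, keyword rule, and amount is hypothetical and exists only for illustration.

```python
from collections import defaultdict
from dataclasses import dataclass
from decimal import Decimal

# Assumption: every name, rule, and amount here is hypothetical, not Entendre's API.


@dataclass(frozen=True)
class Transaction:
    description: str
    amount: Decimal  # positive = cash received, negative = cash paid


@dataclass(frozen=True)
class Line:
    account: str
    debit: Decimal
    credit: Decimal


# Hypothetical keyword-to-account rules, matched by naive substring search.
RULES = {"invoice": "Sales Revenue", "rent": "Rent Expense"}


def classify(txn):
    """Return the account for the first matching keyword, else a fallback."""
    text = txn.description.lower()
    for keyword, account in RULES.items():
        if keyword in text:
            return account
    return "Uncategorized"


def journal_entry(txn):
    """Build a two-line entry between Cash and the classified account."""
    zero, amount, other = Decimal("0"), abs(txn.amount), classify(txn)
    if txn.amount >= 0:
        return [Line("Cash", amount, zero), Line(other, zero, amount)]
    return [Line(other, amount, zero), Line("Cash", zero, amount)]


def balances(entries):
    """Net each account as debits minus credits, rejecting unbalanced entries."""
    totals = defaultdict(Decimal)
    for entry in entries:
        if sum(line.debit for line in entry) != sum(line.credit for line in entry):
            raise ValueError("debits and credits must be equal")
        for line in entry:
            totals[line.account] += line.debit - line.credit
    return dict(totals)


# Made-up sample transactions.
txns = [
    Transaction("Invoice paid by customer", Decimal("1200.00")),
    Transaction("March rent", Decimal("-800.00")),
]
ledger = balances(journal_entry(t) for t in txns)
for account, balance in ledger.items():
    print(account, balance)
```

The sketch uses Decimal rather than float so that currency amounts add up exactly. Because each entry is checked for equal debits and credits, the account balances always sum to zero, and credit-side accounts such as revenue appear as negative numbers.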

Tools

  • list_directory
  • read_file
  • execute_code

Only use plugins from developers you trust. Anthropic does not control which tools developers make available and cannot verify that they will work as intended or that they won’t change.

Other plugins

Stripe

Payment processing and financial infrastructure tools

[Retiring] Intuit QuickBooks

Retiring January 2027. Send QuickBooks invoices, estimates, and payment links; get reports, bills, customers, leads, payroll, benchmarks, and loans. Move to Intuit QuickBooks to keep working in Claude.

Small Business

Pre-built workflows to help you run and grow your small business. Supports most of the tools you already use. You approve every step that touches money or customers. Install it, then ask Claude to help you get onboarded.

Xero

Access your Xero financials from any conversation

NetSuite

Connect Claude to NetSuite data for analysis and insights

freee

Draft data, register it automatically, and analyze registered data across freee products
