Enterpret

Get answers from your unified customer feedback.

Connect Enterpret to analyze customer feedback and voice-of-customer data in Claude. Ask what customers are saying across support tickets, sales call transcripts, app reviews, NPS and CSAT surveys, and Slack, all unified in your Enterpret customer context graph.

Enterpret brings together feedback from 50+ sources, including Zendesk, Intercom, Salesforce, Gong, the App Store, Google Play, G2, and Qualtrics. Find top complaints and feature requests, uncover churn reasons and NPS drivers, track sentiment trends, measure feedback after a product launch, and pull customer evidence for PRDs and roadmap prioritization.

Built for product, CX, and support teams, Enterpret links every insight back to the real customer conversations behind it. No dashboards or query language needed. Just ask.

Tools

  • get_organization_details
  • get_graph_schema
  • run_graph_query
  • search_graph_values
  • get_query_examples
  • search_graph_fields
  • find_user_quote
  • resolve_taxonomy_scope

Only use plugins from developers you trust. Anthropic does not control which tools developers make available and cannot verify that they will work as intended or that they won’t change.

Other plugins

PostHog

Auto-connect

Query, analyze, and manage your PostHog insights.

By PostHog

Amplitude

Auto-connect

Search, access, and get insights on your Amplitude data.

By Amplitude

Mixpanel

Auto-connect

Analyze, query, and manage your Mixpanel data.

By Mixpanel

Pendo

Auto-connect

Connect to Pendo for product and user insights.

By Pendo

Fullstory

Product analytics with receipts. Build segments, compute metrics, and analyze conversions from your Fullstory behavioral data. Then pull the real sessions to back it up.

By Fullstory

Craft.io

Manage your end-to-end product lifecycle (backlog, PRDs, customer feedback, roadmaps, and strategic OKRs) with Claude connected directly to your Craft.io data.

By Craft.io
