Enterprise Search

Search all of your company's tools in one place. Find anything in email, chat, documents, and wikis without switching between apps.

Enterprise Search treats all your company's tools as one searchable knowledge base. A single query searches chat, email, cloud storage, wikis, project management, CRM, and ticketing simultaneously, so you no longer have to check each app in turn to find the answer.

Claude decomposes your natural-language question into targeted searches across every connected source, then synthesizes the results into a single coherent answer. The answer includes source attribution and confidence scoring based on freshness and authority.
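
To make the idea concrete, here is a minimal sketch of running per-source searches in parallel and ranking the results by freshness and authority. It is not the plugin's actual implementation. The Hit type, the search_all and confidence functions, the authority weights, the 30-day half-life, the scoring formula, and the stub connectors are all hypothetical assumptions.

```python
from concurrent.futures import ThreadPoolExecutor
from dataclasses import dataclass
from typing import Callable


@dataclass(frozen=True)
class Hit:
    """Hypothetical search result that remembers where it came from."""
    source: str
    text: str
    age_days: float


# Assumption: illustrative weights and half-life, not the plugin's values.
AUTHORITY = {"wiki": 0.9, "email": 0.6, "chat": 0.4}
HALF_LIFE_DAYS = 30.0


def confidence(hit: Hit) -> float:
    """Assumed score: exponential freshness decay times source authority."""
    freshness = 0.5 ** (hit.age_days / HALF_LIFE_DAYS)
    return freshness * AUTHORITY.get(hit.source, 0.5)  # 0.5 for unlisted sources


def search_all(
    queries: dict[str, str],
    connectors: dict[str, Callable[[str], list[Hit]]],
) -> list[tuple[float, Hit]]:
    """Run one targeted query per source in parallel; best score first."""
    with ThreadPoolExecutor() as pool:
        futures = [pool.submit(connectors[name], q) for name, q in queries.items()]
        hits = [hit for future in futures for hit in future.result()]
    scored = [(confidence(hit), hit) for hit in hits]
    return sorted(scored, key=lambda pair: pair[0], reverse=True)


# Hypothetical stub connectors standing in for real connected sources.
connectors = {
    "wiki": lambda q: [Hit("wiki", f"Page matching '{q}'", age_days=30)],
    "chat": lambda q: [Hit("chat", f"Message matching '{q}'", age_days=0)],
}
ranked = search_all({"wiki": "travel policy", "chat": "travel limit"}, connectors)
for score, hit in ranked:
    print(f"{score:.2f} [{hit.source}] {hit.text}")
# 0.45 [wiki] Page matching 'travel policy'
# 0.40 [chat] Message matching 'travel limit'
```

With these assumed weights, a month-old wiki page still outranks a chat message from today. Keeping the source on each hit is what would let a final answer cite where each claim came from.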

Use /search to query all sources at once, and narrow the results with filters such as from:, in:, after:, and type:. Use /digest to generate daily or weekly activity summaries, grouped by topic, with action items and decisions highlighted.
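
As a rough illustration of how filters can sit alongside free text, the sketch below splits a query into search terms and key:value filters. Only the four filter names come from the description above; the parse_query function, the whitespace-based parsing rule, and the sample values (including the date format) are assumptions, and the plugin may interpret queries differently.

```python
FILTER_KEYS = {"from", "in", "after", "type"}


def parse_query(query: str) -> tuple[str, dict[str, str]]:
    """Hypothetical parser: separate free-text terms from key:value filters."""
    terms: list[str] = []
    filters: dict[str, str] = {}
    # Assumption: filter values contain no spaces.
    for token in query.split():
        key, sep, value = token.partition(":")
        if sep and value and key in FILTER_KEYS:
            filters[key] = value  # a repeated filter keeps its last value
        else:
            terms.append(token)  # everything else stays in the search text
    return " ".join(terms), filters


# Hypothetical sample values.
text, filters = parse_query("budget approval from:alex in:email after:2025-01-01")
print(text)     # budget approval
print(filters)  # {'from': 'alex', 'in': 'email', 'after': '2025-01-01'}
```

Matching only known filter names keeps other tokens that contain a colon, such as URLs or times, in the search text.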

The more Model Context Protocol (MCP) sources you connect, the more complete your results. Start with chat, email, and cloud storage, then add your wiki, project tracker, and CRM as needed.

Other plugins

Slack

Slack AI tools for users and developers: interact with your workspace via the Slack MCP server and use skills to develop Slack apps.

Data

Write SQL, explore datasets, and generate insights faster. Build visualizations and dashboards, and turn raw data into clear stories for stakeholders.

Adobe

Bring together Adobe Creative Cloud tools for images, vectors, design, and video. Edit multiple assets at once, adapt them for different platforms, and complete multi-step creative workflows for polished results.

ZoomInfo

Search companies and contacts, enrich leads, find lookalikes, and get AI-ranked contact recommendations. Pre-built skills chain multiple ZoomInfo tools into complete B2B sales workflows.

Apollo

Prospect, enrich leads, load outreach sequences, and query sales analytics with Apollo.io through a one-click MCP server integration for Claude Code and Cowork.

Dropbox

The Dropbox plugin for Claude connects your Dropbox files directly to Claude, so you can search, organize, save generated content, and create sharing links without switching tools. It respects your existing Dropbox permissions, and Claude only works with files you already have access to.