Eon

The Eon MCP server exposes the Eon AI agent's tools and skills for multi-cloud backup, recovery, inventory, and onboarding.

What’s included

  • Eon: Connects to mcp.eon.io

  • aws-onboarding: Guide users through connecting their AWS source accounts to the Eon platform. Covers viewing existing connections, deploying the Eon CloudFormation stack to provision the IAM role, registering the rol…
  • backup-policy-creation: Guide users through creating a backup policy in Eon: choosing the policy type, defining the resource selector, configuring schedules with vaults and retention, and submitting the create request. Also…
  • cost-explorer-query: Answer Eon customer questions about cloud-resource consumption, such as how many GB/month or USD/credits an account, project, or department spent on EC2, RDS, S3, Azure, or GCP storage, across any time range…
  • gcp-onboarding: Guide users through onboarding their GCP cloud accounts to the Eon platform. Covers viewing existing connections, preparing the GCP environment, connecting organizations/folders/projects, and triggeri…
  • ransomware-remediation: Investigate ransomware, malware, and data-anomaly findings on Eon-protected resources, and build a remediation playbook to restore affected resources to their last verified-clean recovery point. Cover…
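
The ransomware-remediation skill depends on picking the "last verified-clean recovery point". The following is a minimal sketch of one way that choice could work, assuming each recovery point carries a timestamp and a scan verdict. The RecoveryPoint type, its fields, the verdict strings, the function name, and the sample data are all hypothetical and are not Eon's API or its actual logic.

```python
from dataclasses import dataclass
from datetime import datetime
from typing import Iterable, Optional


@dataclass(frozen=True)
class RecoveryPoint:
    """Hypothetical model, not an Eon API type."""
    resource_id: str
    taken_at: datetime
    scan: str  # assumed verdicts: "clean", "infected", "unscanned"


def last_verified_clean(
    points: Iterable[RecoveryPoint], resource_id: str, detected_at: datetime
) -> Optional[RecoveryPoint]:
    """Hypothetical helper: newest clean point taken before the finding."""
    candidates = [
        p for p in points
        if p.resource_id == resource_id
        and p.scan == "clean"          # unscanned points are not "verified"
        and p.taken_at < detected_at   # skip points taken at or after detection
    ]
    # Returns None when no clean point exists for this resource.
    return max(candidates, key=lambda p: p.taken_at, default=None)


# Made-up sample data for illustration only.
history = [
    RecoveryPoint("db-1", datetime(2024, 1, 1), "clean"),
    RecoveryPoint("db-1", datetime(2024, 1, 2), "clean"),
    RecoveryPoint("db-1", datetime(2024, 1, 3), "unscanned"),
    RecoveryPoint("db-1", datetime(2024, 1, 4), "infected"),
]
choice = last_verified_clean(history, "db-1", datetime(2024, 1, 4, 12))
print(choice.taken_at.date())  # 2024-01-02
```

The sketch passes over the newer unscanned point on purpose: it accepts losing an extra day of data rather than restoring from a copy that was never checked.
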

Supabase

Auto-connect

Manage databases, authentication, and storage

Vercel

Auto-connect

Analyze, debug, and manage projects and deployments

Datadog

Auto-connect

Debug and resolve issues using Datadog telemetry

Cloudflare

Build websites and applications, and manage your Cloudflare account

Netlify

Create, deploy, manage, and secure websites on Netlify

Sentry

Search, query, and debug errors intelligently
