Epiq Access

Secure, identity-aware access to the Epiq Access platform

Make better-informed decisions by connecting to project and support request metrics from Epiq Access. Find data quickly by asking questions in natural language instead of navigating the platform. Data security and governance are enforced by the same permissions and controls that apply in Epiq Access.

Identify active projects and key details. “What’s the project number for the Henderson matter?”

Identify available workspaces and applications. “What apps do I have access to?”

Discover reports and open dashboards. “Show me my dashboards.”

Track your submitted requests. “Show me my open work requests.”

Monitor requests across projects. “Show my team’s work requests.”

View, approve, and reject requests. “Approve request 12345.”

Check support issues and status. “Do I have any open tickets?”

Tools

  • get_my_applications
  • get_my_projects
  • get_my_support_tickets
  • get_my_workspaces
  • get_support_ticket_details

Only use plugins from developers you trust. Anthropic does not control which tools developers make available and cannot verify that they will work as intended or that they won’t change.

Arca FDA, Trials & PubMed

Free biomedical research and regulatory intelligence: FDA guidance, warning letters, drug labels, device approvals, and scientific literature, with citations to the original sources. No account needed.

By Arca

Clio

Research the law, analyze dockets, and develop case strategy with Clio Library and Clio Docket, with citations back to the sources.

By Themis Solutions Inc. (DBA Clio)

DocSend

Manage data rooms, track engagement, and move deals forward with Dropbox DocSend in Claude.

By Dropbox DocSend

Airwallex

Manage global finances.

By Airwallex

Zoho Sign

The Zoho Sign MCP Server lets AI assistants manage document-signing workflows using natural language.

By Zoho Corporation

SpotDraft

Search, review, and manage contracts from your SpotDraft workspace, right inside Claude.

By SpotDraft
