Epiq AI

Accelerate fact research in legal and compliance matters with Epiq AI

Accelerate fact research by surfacing Epiq AI™ project and matter information directly in Claude. Find and analyze key facts and documents using natural language queries. Maintain data security and governance under the same permissions and controls that apply in Epiq AI.

Tools

  • list_collections
  • list_my_accounts
  • list_projects
  • search_documents
  • search_entities

Only use plugins from developers you trust. Anthropic does not control which tools developers make available and cannot verify that they will work as intended or that they won’t change.

General Legal

Submit contracts for attorney review, answer the attorneys' questions, and get redlined documents back, all without leaving Claude.

By General Legal

RIA Sign

Electronic document signing via WhatsApp

By RIA

Harvey

Answer legal queries, search vaults, and conduct research

By Harvey

Datasite

Manage your M&A data room from Claude

By Datasite

Arca FDA, Trials & PubMed

Free biomedical research and regulatory intelligence: FDA guidance, warning letters, drug labels, device approvals & scientific literature, with original-source citations. No account needed.

By Arca

Zoho Sign

The Zoho Sign MCP Server lets AI assistants manage document signing workflows using natural language.

By Zoho Corporation
