Epiq Discover

Tools for the Epiq Discover eDiscovery platform.

Every call runs as the authenticated user; results are scoped to their permissions.

Workflow: resolve the project first (list_projects, set_active_project), then act. Tools accept names (project, saved search, folder, tag, coding form, production template) and resolve them server-side; an ambiguous name returns the list of candidates.

Capabilities:

  • projects (list / create / overview)
  • Data Hub files (browse / manage / delete)
  • search (ad-hoc + saved)
  • reports
  • Early Data Assessment
  • email-domain analysis and flagging
  • document retrieval (metadata / text / markup) and history
  • tagging and coding
  • coding-form management
  • promotion to review
  • heavy document jobs (OCR, imaging, exports, near-dupe + threading)
  • summarization
  • Bates-numbered productions

Long-running operations return a job handle. Poll it with get_jobs (waitUntilDone works well for short jobs); a finished job carries a downloadHandle for its output.

Destructive tools (create_project, run_document_action, create_production, delete_file) require human approval.
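
One way to picture this rule is a gate in front of the tool call. The sketch is illustrative only: this page does not say where or how approval is enforced. The four tool names come from the page; guarded_call, the approve callback, and the fake_call_tool stub are hypothetical.

```python
# The four tools this page lists as requiring human approval.
DESTRUCTIVE_TOOLS = frozenset({
    "create_project",
    "run_document_action",
    "create_production",
    "delete_file",
})


def guarded_call(call_tool, approve, tool, args):
    """Hypothetical helper: run a tool, asking `approve` first if it is destructive."""
    if tool in DESTRUCTIVE_TOOLS and not approve(tool, args):
        raise PermissionError(f"{tool} was not approved")
    return call_tool(tool, args)


executed = []  # records which calls actually went through


def fake_call_tool(tool, args):
    """Hypothetical stand-in for the real tool call."""
    executed.append(tool)


def deny(tool, args):
    """Stands in for a human who rejects the request."""
    return False


guarded_call(fake_call_tool, deny, "list_tags", {})  # not gated, so it runs
try:
    guarded_call(fake_call_tool, deny, "delete_file", {})
except PermissionError as err:
    print(err)  # delete_file was not approved

print(executed)  # ['list_tags']
```

Passing the arguments to approve lets the reviewer see exactly what would be created or deleted before agreeing to it.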

Tools

  • analyze_domains
  • assess_data
  • browse_files
  • create_production
  • create_project
  • delete_file
  • download_document
  • export_data_assessment
  • generate_report
  • get_document
  • get_document_history
  • get_jobs
  • get_project_overview
  • list_custodians_and_sources
  • list_fields
  • list_job_templates
  • list_productions
  • list_projects
  • list_tags
  • manage_coding_forms
  • manage_files
  • manage_folders
  • manage_job
  • manage_saved_searches

Only use plugins from developers you trust. Anthropic does not control which tools developers make available and cannot verify that they will work as intended or that they won’t change.

General Legal

Submit contracts for attorney review, answer the attorneys' questions, and get redlined documents back without leaving Claude.

By General Legal

RIA Sign

Electronic document signing via WhatsApp.

By RIA

Harvey

Answer legal queries, search vaults, and conduct research.

By Harvey

Datasite

Manage your M&A data room from Claude.

By Datasite

Arca FDA, Trials & PubMed

Free biomedical research and regulatory intelligence: FDA guidance, warning letters, drug labels, device approvals & scientific literature, with original-source citations. No account needed.

By Arca

Zoho Sign

Zoho Sign MCP Server lets AI assistants manage document signing workflows using natural language.

By Zoho Corporation
