Equibles

Stock research on live market data: prices, options, financials, filings with line citations, earnings calls, 13F and insider ownership, screens, and valuations. Every figure is dated and sourced.

What’s included

  • Equibles: Connects to mcp.equibles.com

  • equibles: Load before the first Equibles MCP tool call in a conversation, because it holds the call budget, citation and card rules every Equibles answer needs. Use for any question answered with market or comp…

Stripe

Payment processing and financial infrastructure tools

Vercel

Auto-connect

Analyze, debug, and manage projects and deployments

Context7

Up-to-date docs for LLMs and AI code editors

Small Business

Pre-built small business workflows to help you run and grow your business. Supports most of the tools you already use. You approve every step that touches money or customers. Install it, then ask Claude to help you get onboarded.

S&P Global

Financial data and analytics skills, including company tearsheets, earnings previews, and transaction summaries

FXMacroData

Official economic data, release calendars and actual release times, with source-linked charts, release replays and FX backtests.
