Equity Research

Equity research tools for earnings analysis, initiating coverage reports, and research workflows.

Analyze earnings, generate investment ideas, and draft initiating coverage reports using structured equity research workflows.

You can use Equity Research for the following tasks, each shown with an example prompt:

Earnings Analysis:
"Analyze AAPL earnings results vs consensus estimates and highlight key takeaways"

Initiating Coverage:
"Draft an initiating coverage report for Shopify with a bull/bear framework"

Idea Generation:
"Screen for high-conviction investment ideas in the enterprise software sector"

Morning Note:
"Generate a morning note summarizing overnight developments and key catalysts"

Other plugins

Slack

Slack AI tools for users and developers: interact with your workspace via the Slack MCP server and use skills to develop Slack apps.

Data

Write SQL, explore datasets, and generate insights faster. Build visualizations and dashboards, and turn raw data into clear stories for stakeholders.

Adobe

Bring together Adobe Creative Cloud tools for images, vectors, design, and video. Edit multiple assets at once, adapt them for different platforms, and complete multi-step creative workflows for polished results.

ZoomInfo

Search companies and contacts, enrich leads, find lookalikes, and get AI-ranked contact recommendations. Pre-built skills chain multiple ZoomInfo tools into complete B2B sales workflows.

Apollo

Prospect, enrich leads, load outreach sequences, and query sales analytics with Apollo.io, using a one-click MCP server integration for Claude Code and Cowork.

BigQuery

Connect to BigQuery, query your datasets, and generate insights from the data.