Era Context

Manage your personal finances using Claude

Era Context is a secure place to manage your finances. Set up automations, curb overspending, make sense of your portfolio, or tell Claude a goal and see it in the context of your full financial life.

Tools

  • accounts__check_account_balance
  • accounts__list_financial_accounts
  • billing__get_current_plan
  • billing__list_plans
  • billing__upgrade
  • connections__connect_bank_account
  • insights__analyze_spending
  • insights__compare_spending_periods
  • insights__forecast_spending
  • insights__get_cash_flow
  • insights__get_daily_financial_summary
  • knowledge__confirm_or_reject_inference
  • knowledge__defer_question
  • knowledge__forget
  • knowledge__get_financial_context_and_overview
  • knowledge__get_pending_questions
  • knowledge__recall_history
  • knowledge__remember
  • knowledge__show_question_ui
  • transactions__list_recurring_charges
  • transactions__list_spending_categories
  • transactions__list_transactions
  • transactions__manage_automation_rules
  • transactions__manage_transaction_tags
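
Every tool name in the list has a prefix and an action separated by a double underscore. Here is a minimal sketch that groups the names by prefix. The group_by_prefix helper is hypothetical and is not part of Era Context.

```python
from collections import defaultdict

# A subset of the tool names from the listing.
TOOL_NAMES = [
    "accounts__check_account_balance",
    "accounts__list_financial_accounts",
    "billing__upgrade",
    "connections__connect_bank_account",
    "insights__analyze_spending",
    "knowledge__remember",
    "knowledge__forget",
    "transactions__list_transactions",
]


def group_by_prefix(names):
    """Hypothetical helper: map each prefix to the list of its actions."""
    groups = defaultdict(list)
    for name in names:
        # The text before the first "__" is the prefix.
        prefix, separator, action = name.partition("__")
        if not separator:
            raise ValueError(f"no '__' separator in {name!r}")
        groups[prefix].append(action)
    return dict(groups)


groups = group_by_prefix(TOOL_NAMES)
for prefix, actions in groups.items():
    print(f"{prefix}: {', '.join(actions)}")
```

Splitting only on the first double underscore keeps the single underscores inside action names, such as check_account_balance, intact.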

Only use plugins from developers you trust. Anthropic does not control which tools developers make available and cannot verify that they will work as intended or that they won’t change.

Other plugins

Stripe

Payment processing and financial infrastructure tools

By Stripe

[Retiring] Intuit QuickBooks

Retiring January 2027. Send QuickBooks invoices, estimates, and payment links; get reports, bills, customers, leads, payroll, benchmarks, and loans. Move to Intuit QuickBooks to keep working in Claude.

By Intuit QuickBooks

Interactive Brokers (IBKR)

Trade, invest, analyze, and manage global markets

By Interactive Brokers

PocketSmith Complete Access

Search and categorise transactions, track your budgets, analyse spending trends, forecast your net worth and monitor your cash flow! Work with your live PocketSmith data in plain language.

By PocketSmith Ltd

Intuit Credit Karma

Credit score factors & insights

By Intuit Credit Karma

Webull

Your Global Multi-Asset Trading & Analysis Powerhouse

By Webull
