Eraser

Generate, manage, and update Eraser diagrams and files

Generate, create, read, and update diagrams, documents, and files in your Eraser workspace directly from Claude. Make Eraser a native part of your AI workflow: describe a system in natural language and have your agent generate a complete diagram, turn code or conversations into rich technical docs, and manage files across your workspace. All changes are saved to your Eraser account and are accessible from the Eraser app.

Tools

  • get
  • list
  • search
  • generate
  • generateEdit
  • create
  • update
  • delete
  • export
  • selectTeam

Only use plugins from developers you trust. Anthropic does not control which tools developers make available and cannot verify that they will work as intended or that they won’t change.

Atlassian

Auto-connect

Search, read, and update Jira, Confluence, Bitbucket, Loom, and other Atlassian apps with your existing Atlassian permissions

By Atlassian

Linear

Auto-connect

Manage issues, projects, and team workflows in Linear

By Linear (Linear Orbit, Inc.)

Adobe

Design, combine, and edit with Adobe pro tools

By Adobe Inc.

Miro

Access and create new content on Miro boards

By Miro

Google Drive

Search, read, and upload files instantly

By Google

Microsoft 365

Access SharePoint, OneDrive, Outlook, and Teams directly in Claude

By Anthropic
