Etherscan

Explore wallets, tokens, transactions, contracts, logs, blocks, and gas across 60+ EVM chains with Etherscan

Etherscan is the most-used block explorer in crypto. This connector gives Claude read-only access to authoritative onchain data through the Etherscan API V2. A single endpoint covers 60+ EVM chains, including Ethereum, BNB Chain, Polygon, Arbitrum, Optimism, and Base. No API key or account is required.
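
To show how one endpoint can serve many chains, here is a minimal sketch that builds a balance query and changes only the chain ID. The base URL and the query parameter names (chainid, module, action, address, tag) are assumptions about the API V2 conventions, and the balance_url helper and sample address are hypothetical. The numeric values are the standard public chain IDs. The sketch only builds URLs and makes no network request.

```python
from urllib.parse import urlencode

# Assumption: base URL and parameter names follow Etherscan API V2 conventions.
BASE_URL = "https://api.etherscan.io/v2/api"

# Standard EVM chain IDs for the networks named above.
CHAIN_IDS = {
    "ethereum": 1,
    "optimism": 10,
    "bnb": 56,
    "polygon": 137,
    "base": 8453,
    "arbitrum": 42161,
}


def balance_url(chain: str, address: str) -> str:
    """Hypothetical helper: build a native-balance query URL for one chain."""
    params = {
        "chainid": CHAIN_IDS[chain],  # the only value that differs per chain
        "module": "account",
        "action": "balance",
        "address": address,
        "tag": "latest",
    }
    return f"{BASE_URL}?{urlencode(params)}"


# Hypothetical placeholder address (20 bytes of 0x11).
ADDRESS = "0x" + "11" * 20

for name in ("ethereum", "base"):
    print(balance_url(name, ADDRESS))
```

Calling the API directly would normally also require an API key parameter, which you do not need when using the connector.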

With this connector, Claude can:

• Look up native coin balances and ERC-20/721/1155 token transfer history for any address

• Retrieve normal, internal, and token-transfer transaction history

• Fetch a transaction by hash, check its status, and retrieve its receipt

• Read verified smart-contract source code and ABIs, and find a contract's creator and creation transaction

• Query event logs by address and topics over a block range

• Look up a block by timestamp and read live gas-oracle prices

• Resolve ENS names and list all supported chains
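
Querying logs by topic is easier to follow with a concrete event. The sketch below decodes a token Transfer log, assuming the log arrives in the usual Ethereum shape with a topics list and a hex data field (the connector's exact response format may differ). The first topic is the keccak256 hash of Transfer(address,address,uint256), which ERC-20 and ERC-721 share. The helper functions and the sample log are hypothetical.

```python
# keccak256("Transfer(address,address,uint256)"), shared by ERC-20 and ERC-721.
TRANSFER_TOPIC = "0xddf252ad1be2c89b69c2b068fc378daa952ba7f163c4a11628f55a4df523b3ef"


def address_to_topic(address: str) -> str:
    """Hypothetical helper: left-pad a 20-byte address to a 32-byte topic."""
    return "0x" + address[2:].lower().rjust(64, "0")


def topic_to_address(topic: str) -> str:
    """Hypothetical helper: keep the last 20 bytes (40 hex digits) of a topic."""
    return "0x" + topic[-40:]


def decode_transfer(log: dict) -> dict:
    """Hypothetical helper. Assumption: log has "topics" and "data" fields."""
    topics = log["topics"]
    if topics[0] != TRANSFER_TOPIC:
        raise ValueError("not a Transfer event")
    result = {"from": topic_to_address(topics[1]), "to": topic_to_address(topics[2])}
    if len(topics) == 4:
        # ERC-721 indexes the token ID, so it appears as a fourth topic.
        result.update(standard="ERC-721", token_id=int(topics[3], 16))
    else:
        # ERC-20 leaves the amount unindexed, so it is stored in data.
        result.update(standard="ERC-20", amount=int(log["data"], 16))
    return result


# Hypothetical sample log: 1,000,000 base units moved between placeholder addresses.
SENDER, RECIPIENT = "0x" + "aa" * 20, "0x" + "bb" * 20
sample_log = {
    "topics": [TRANSFER_TOPIC, address_to_topic(SENDER), address_to_topic(RECIPIENT)],
    "data": "0x" + format(1_000_000, "064x"),
}

print(decode_transfer(sample_log))
```

The same padding works in the other direction: a padded address in the second or third topic position filters transfers by sender or recipient. ERC-1155 uses different event signatures and would need its own decoder.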

Every tool is read-only: it retrieves public blockchain data and never signs transactions, moves funds, or modifies state. Results preserve exact addresses, hashes, amounts, and timestamps so you can verify them on Etherscan. An optional interactive dashboard renders wallet, transaction, token, and contract results as visual cards.
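
Exact amounts matter because onchain values are large integers in a token's smallest unit (wei for ether, which has 18 decimals), and floating-point conversion can silently drop digits. Here is a minimal sketch of a lossless conversion, assuming amounts arrive as non-negative decimal strings. The format_units helper and the sample values are hypothetical.

```python
def format_units(raw: str, decimals: int) -> str:
    """Hypothetical helper: format a base-unit amount without floating point.

    Assumption: raw is a non-negative integer written in decimal.
    """
    whole, fraction = divmod(int(raw), 10**decimals)
    # Restore leading zeros in the fraction, then trim trailing zeros.
    digits = str(fraction).rjust(decimals, "0").rstrip("0")
    return f"{whole}.{digits}" if digits else str(whole)


# Hypothetical balance in wei.
wei = "1234567890123456789012"

print(format_units(wei, 18))        # 1234.567890123456789012
print(format_units("2500000", 6))   # 2.5
print(int(float(wei)) == int(wei))  # False: the float round trip loses digits
```

Keeping the value as an integer until display time means every digit can still be compared against the explorer.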

Use it to investigate wallets and transactions, inspect and audit contracts, trace token flows, monitor gas, and answer onchain questions in plain language — across every major EVM network from one connector.
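
As one example of tracing token flows, a wallet's transfer history can be reduced to a net change per token. This is a rough sketch, assuming each transfer record has from, to, value, and contractAddress fields (those names are assumptions, not a confirmed response format). The net_flows helper, addresses, and amounts are hypothetical.

```python
from collections import defaultdict


def net_flows(wallet: str, transfers: list) -> dict:
    """Hypothetical helper: net base-unit change per token contract for a wallet."""
    wallet = wallet.lower()  # ignore checksum casing when comparing addresses
    net = defaultdict(int)
    for transfer in transfers:
        # Assumption: field names below match the transfer records.
        token = transfer["contractAddress"].lower()
        value = int(transfer["value"])
        if transfer["to"].lower() == wallet:
            net[token] += value
        # A separate "if" makes self-transfers cancel out to zero.
        if transfer["from"].lower() == wallet:
            net[token] -= value
    return dict(net)


# Hypothetical placeholder addresses and transfers.
WALLET, OTHER, TOKEN = "0x" + "aa" * 20, "0x" + "bb" * 20, "0x" + "cc" * 20
history = [
    {"from": OTHER, "to": WALLET, "value": "500", "contractAddress": TOKEN},
    {"from": WALLET, "to": OTHER, "value": "200", "contractAddress": TOKEN},
    {"from": WALLET, "to": WALLET, "value": "50", "contractAddress": TOKEN},
]

print(net_flows(WALLET, history)[TOKEN])  # 300
```

Grouping by contract address rather than by symbol avoids merging unrelated tokens that share a ticker.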

Tools

  • get_block_by_timestamp
  • get_contract_abi
  • get_contract_creation
  • get_contract_source
  • get_gas_oracle
  • get_internal_transactions
  • get_logs
  • get_native_balance
  • get_supported_chains
  • get_token_transfers
  • get_transaction_by_hash
  • get_transaction_receipt
  • get_transaction_receipt_status
  • get_transaction_status
  • get_transactions
  • render_etherscan_widget
  • resolve_ens_name
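
To illustrate what a result from get_transaction_receipt can tell you, here is a small sketch that reads the outcome and execution fee from a receipt. It assumes the standard Ethereum JSON-RPC receipt fields (status, gasUsed, effectiveGasPrice) encoded as hex strings, which may differ from what the tool actually returns. The summarize_receipt helper and the sample receipt are hypothetical.

```python
def summarize_receipt(receipt: dict) -> dict:
    """Hypothetical helper. Assumption: JSON-RPC style hex-encoded fields."""
    gas_used = int(receipt["gasUsed"], 16)
    gas_price = int(receipt["effectiveGasPrice"], 16)  # wei per unit of gas
    return {
        # Status 1 means success and 0 means failure.
        "succeeded": int(receipt["status"], 16) == 1,
        "fee_wei": gas_used * gas_price,
    }


# Hypothetical receipt: a plain 21,000-gas transfer priced at 20 gwei.
receipt = {
    "status": "0x1",
    "gasUsed": hex(21_000),
    "effectiveGasPrice": hex(20 * 10**9),
}

print(summarize_receipt(receipt))  # {'succeeded': True, 'fee_wei': 420000000000000}
```

A failed transaction still pays for the gas it used, and some rollups charge an additional layer-1 data fee that this product does not include.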

Only use plugins from developers you trust. Anthropic does not control which tools developers make available and cannot verify that they will work as intended or that they won’t change.
