ETL Integrator
Anthropic verified
Generate ETL scripts, REST and GraphQL connectors, and webhook handlers from Claude Code with Fibtec's ETL Integrator. Drives the etlgen command-line client.
- Made by Fibtec Limited
Other plugins
Frontend Design
Anthropic verified
Frontend design skill for UI/UX implementation.
Superpowers
Anthropic verified
Core skills library for Claude Code: TDD, debugging, collaboration patterns, and proven techniques.
Code Review
Anthropic verified
Automated code review for pull requests using multiple specialized agents with confidence-based scoring.
Context7
Anthropic verified
Upstash Context7 MCP server for up-to-date documentation lookup. Connects to Context7's hosted remote MCP server (https://mcp.context7.com/mcp) to pull version-specific documentation and code examples directly from source repositories into your LLM context. No local Node.js or npx is required. Authenticate with Context7 when prompted.
Code Simplifier
Anthropic verified
Agent that simplifies and refines code for clarity, consistency, and maintainability while preserving functionality.
Playwright
Anthropic verified
Browser automation and end-to-end testing MCP server by Microsoft. Enables Claude to interact with web pages, take screenshots, fill forms, click elements, and perform automated browser testing workflows.
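
The Context7 entry above needs no local Node.js or npx because the client only has to know a URL, not a command to launch. A minimal sketch of such a remote-server entry, assuming an "mcpServers" JSON layout with "type" and "url" keys: only the URL comes from the listing, while the key names, the server name "context7", and the remote_mcp_config helper are assumptions for illustration and may differ from what the plugin actually ships.

```python
import json

# URL taken from the Context7 listing.
CONTEXT7_URL = "https://mcp.context7.com/mcp"


def remote_mcp_config(name: str, url: str) -> dict:
    """Hypothetical helper: describe a hosted MCP server by its URL alone."""
    # Assumed layout: the keys "mcpServers", "type", and "url" are not from the listing.
    # There is no launch command here, so no local process has to be started.
    return {"mcpServers": {name: {"type": "http", "url": url}}}


# "context7" is an illustrative server name.
config = remote_mcp_config("context7", CONTEXT7_URL)
print(json.dumps(config, indent=2))
```

The sketch stores no credentials, since the listing says to authenticate with Context7 when prompted.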