etoro

etoro. Where Our Collective Intelligence Meets Your Claude

Connect your etoro account to Claude and explore markets through conversation. Ask about your portfolio, open positions, and balances; live and historical prices for stocks, ETFs, crypto, and commodities; and how Popular Investors are positioned. This official connector is read-only: it cannot place or close trades, copy other investors, or transfer funds. To trade, Claude will send you to etoro (app or web), where you review and confirm the trade yourself.

Tools

  • execute-read
  • get-all-routes
  • get-route-spec

Only use plugins from developers you trust. Anthropic does not control which tools developers make available and cannot verify that they will work as intended or that they won’t change.

Other plugins

Intuit QuickBooks

Categorize bank transactions, reconcile accounts, send invoices, and run reports with QuickBooks in Claude.

By Intuit QuickBooks

Intuit Accountant Suite (Beta)

Categorize, reconcile, close, and report on QuickBooks client books. Built for accounting and bookkeeping firms.

By Intuit QuickBooks

Polywhaler

Whale trades, trade scores, and Smart Money rankings for Polymarket and Kalshi, so Claude can research prediction-market flow for you.

By Polywhaler

Pennylane

Ask Claude about your Pennylane data: invoices, bank transactions, ledger, financial statements, and VAT. Access is read-only.

By Pennylane

AnythingMCP

Connect Claude to SAP, weclapp, DATEV, Odoo, Etsy, Shopware, Billbee, Sendcloud, Deutsche Bahn, Telegram, Bundesbank, and 180+ business APIs, or turn any REST, SOAP, GraphQL, or SQL API into MCP tools.

By helpcode.ai

Gemini

Connect AI assistants to live crypto markets, prediction markets, and your trading accounts, all through our secure, read-only plugin.

By Gemini Space Station, LLC
