EUDR compliance

Check farm plots for forest loss after the EU Deforestation Regulation (EUDR) cut-off date, find the Article 9 information missing for each supplier, and prepare a signed Annex II Due Diligence Statement.

Some tools do more than read: preparing a statement spends credits and publishes a 7-day share link; plot and farm tools send plot geometry to emem.dev for measurement; a supplier request creates a link that lets its holder submit data; and setting a farm boundary replaces the old one. The README lists which tool
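
The first two checks (forest loss after the cut-off and missing Article 9 information) can be pictured with a minimal sketch. It is not the plugin's code or API. The function names, field names, and sample records are hypothetical, the field list covers only part of Article 9, and it assumes loss dates per plot have already been measured elsewhere. The cut-off of 31 December 2020 comes from the regulation.

```python
from datetime import date

# EUDR cut-off date: only loss strictly after this day is flagged.
CUTOFF = date(2020, 12, 31)

# Assumption: hypothetical field names for a subset of Article 9 information.
REQUIRED_FIELDS = (
    "product_description",
    "quantity",
    "country_of_production",
    "plot_geolocation",
    "production_period",
)


def plots_with_loss_after_cutoff(loss_events):
    """Return sorted IDs of plots with at least one loss date after CUTOFF.

    loss_events maps a plot ID to a list of detected forest-loss dates.
    """
    return sorted(
        plot_id
        for plot_id, dates in loss_events.items()
        if any(d > CUTOFF for d in dates)
    )


def missing_information(suppliers):
    """Map each incomplete supplier to the required fields it lacks."""
    gaps = {}
    for name, record in suppliers.items():
        # Absent keys and empty values both count as missing.
        missing = [f for f in REQUIRED_FIELDS if not record.get(f)]
        if missing:
            gaps[name] = missing
    return gaps


# Hypothetical sample data for illustration only.
loss_events = {
    "plot-a": [date(2019, 6, 1)],
    "plot-b": [date(2018, 3, 5), date(2022, 8, 14)],
    "plot-c": [],
}
suppliers = {
    "supplier-1": {
        "product_description": "cocoa beans",
        "quantity": 1200,
        "country_of_production": "GH",
        "plot_geolocation": [],
    },
}

print(plots_with_loss_after_cutoff(loss_events))
print(missing_information(suppliers))
```

A flag from a date comparison like this is only a screening signal: the regulation defines deforestation as conversion of forest to agricultural use, so a flagged plot still needs review.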

Other plugins

Frontend Design

Frontend design skill for UI/UX implementation

Superpowers

Core skills library for Claude Code: TDD, debugging, collaboration patterns, and proven techniques

Code Review

Automated code review for pull requests using multiple specialized agents with confidence-based scoring

Context7

Upstash Context7 MCP server for up-to-date documentation lookup. Connects to Context7's hosted remote MCP server (https://mcp.context7.com/mcp) to pull version-specific documentation and code examples directly from source repositories into your LLM context. No local Node.js or npx is required. Authenticate with Context7 when prompted.

Code Simplifier

Agent that simplifies and refines code for clarity, consistency, and maintainability while preserving functionality

Playwright

Browser automation and end-to-end testing MCP server by Microsoft. Enables Claude to interact with web pages, take screenshots, fill forms, click elements, and perform automated browser testing workflows.