EULER

Manage your partner program and access your Partner Data Lake with Claude.

Get instant actions and answers on deals, commissions, onboarding, and partner performance, no dashboard required. Partners can register deals and access live data across their pipeline, enablement, certifications, payouts, and more.

Tools

  • list_accounts
  • partner_directory_search
  • partner_directory_manage
  • partner_directory_profiles
  • partners
  • partner_access_diagnosis
  • partner_artifacts
  • referrals
  • submit_referral
  • get_outbound_form
  • send_outbound_referral
  • resolve_referral
  • get_search_deals
  • charges_lookup
  • manage_deals
  • list_partner_contacts
  • create_partner_contact
  • invite_partners_to_portal
  • flows
  • flows_manage
  • quizzes
  • quizzes_manage
  • company_invoices
  • commissions

Only use plugins from developers you trust. Anthropic does not control which tools developers make available and cannot verify that they will work as intended or that they won’t change.

Other plugins

HubSpot

Auto-connect

CRM context for every answer, insight, and action

Small Business

Pre-built workflows to help you run and grow your small business. Supports most of the tools you already use. You approve every step that touches money or customers. Install it, then ask Claude to help you get onboarded.

[Retiring] Intuit QuickBooks

Retiring January 2027. Send QuickBooks invoices, estimates, and payment links; get reports, bills, customers, leads, payroll, benchmarks, and loans. Move to Intuit QuickBooks to keep working in Claude.

Shopify

Build, manage, and analyze your Shopify store

monday.com

Auto-connect

monday.com project management & CRM for projects, tasks, portfolios, boards, workflows, milestones, dependencies, forms, dashboards, cross-project portfolio status, and critical paths.

Stripe

Payment processing and financial infrastructure tools
