EULER for Partner Managers

Skills for partner-relationship managers (customer-admin scope) that orchestrate the EULER MCP to generate Quarterly Business Reviews, pre-meeting partner briefings, a whole-portfolio pulse, and approvals triage. Output is self-contained HTML styled with the EULER design system.

What’s included

  • generate-qbr: Generate a Quarterly Business Review (QBR) document for a specific partner using EULER MCP tools. Use this skill whenever the user mentions a QBR, quarterly review, partner business review, quarterly…
  • partner-briefing: Generate a pre-meeting briefing about a specific partner, a 30-second read covering what they'll want to discuss, what you should bring up, and key stats from the last 30 days. Use this skill whenever the…
  • pending-approvals-triage: Build a prioritized, age-sorted worklist of everything awaiting a customer admin's approval (partner applications, pending referrals, and pending deal registrations) using EULER MCP tools. Use this…
  • portfolio-pulse: Generate a one-screen pulse of a customer's entire partner portfolio (totals, top performers, who needs attention, and coverage gaps) using EULER MCP tools. Use this skill whenever a partner manager…
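
To show what an age-sorted approvals worklist might look like, here is a minimal sketch that merges the three queues named for pending-approvals-triage and lists the oldest items first. It does not call EULER MCP and is not the skill's actual logic. The PendingItem record, the build_worklist helper, the tie-break order, and the sample data are all assumptions made for illustration.

```python
from dataclasses import dataclass
from datetime import date


@dataclass(frozen=True)
class PendingItem:
    """Hypothetical record shape; real EULER MCP fields may differ."""
    kind: str        # "application", "referral", or "deal_registration"
    partner: str
    submitted: date


# Assumed tie-break for items submitted on the same day (lower sorts first).
KIND_RANK = {"deal_registration": 0, "referral": 1, "application": 2}


def build_worklist(queues, today):
    """Hypothetical helper: merge queues into (age_in_days, item), oldest first."""
    items = [item for queue in queues for item in queue]
    # The earliest submission date is the greatest age, so sort dates ascending.
    items.sort(key=lambda item: (item.submitted, KIND_RANK[item.kind]))
    return [((today - item.submitted).days, item) for item in items]


# Made-up sample data, one item per queue.
applications = [PendingItem("application", "Partner A", date(2025, 3, 10))]
referrals = [PendingItem("referral", "Partner B", date(2025, 3, 24))]
deals = [PendingItem("deal_registration", "Partner C", date(2025, 3, 10))]

worklist = build_worklist([applications, referrals, deals], date(2025, 3, 31))
for age, item in worklist:
    print(f"{age}d {item.kind} {item.partner}")
# 21d deal_registration Partner C
# 21d application Partner A
# 7d referral Partner B
```

In this sketch, age is the primary sort key, so a long-waiting item is never pushed below newer ones; the item type only decides the order of same-day submissions.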

HubSpot

Auto-connect

CRM context for every answer, insight, and action

monday.com

Auto-connect

monday.com project management & CRM for projects, tasks, portfolios, boards, workflows, milestones, dependencies, forms, dashboards, cross-project portfolio status, and critical paths.

Small Business

Pre-built small business workflows to help you run and grow your business. Supports a majority of the tools you already use. You approve every step that touches money or customers. Install and then ask Claude to help you get onboarded.

Atlassian

Auto-connect

Search, read and update Jira, Confluence, Bitbucket, Loom and other Atlassian apps with your existing Atlassian permissions.

Shopify

Build, manage, and analyze your Shopify store

Linear

Auto-connect

Manage issues, projects & team workflows in Linear
