Eulerian Marketing Platform

Ask Claude about your Eulerian data in plain English: analytics, multi-touch attribution, audience segments, and campaign activation.

The Eulerian Marketing Platform MCP (Model Context Protocol) server connects Claude directly to your Eulerian Technologies account, giving you conversational access to Eulerian's full suite of marketing analytics, attribution, and activation tools.

Analytics & Reporting

Query real-time and batch analytics data across any dimension or metric. Run flat aggregate reports, explore data-mining exports (sales, shopping carts, outbound clicks, search engine data), schedule automated reports, and generate AI-powered insights from your traffic and conversion data.
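
To illustrate what a flat aggregate report typically returns, here is a minimal sketch that groups rows by chosen dimensions and sums chosen metrics into one flat table. The function, field names, and sample rows are hypothetical and do not reflect Eulerian's actual schema or query engine.

```python
from collections import defaultdict

# Hypothetical sample rows; field names and values are illustrative only.
ROWS = [
    {"channel": "sem", "device": "mobile", "visits": 120, "sales": 6},
    {"channel": "sem", "device": "desktop", "visits": 80, "sales": 4},
    {"channel": "email", "device": "mobile", "visits": 50, "sales": 5},
]


def flat_aggregate(rows, dimensions, metrics):
    """Hypothetical helper: one output row per distinct dimension combination."""
    totals = defaultdict(lambda: dict.fromkeys(metrics, 0))
    for row in rows:
        key = tuple(row[d] for d in dimensions)
        for metric in metrics:
            totals[key][metric] += row[metric]
    # Merge each dimension key with its summed metrics, sorted by key.
    return [
        {**dict(zip(dimensions, key)), **sums}
        for key, sums in sorted(totals.items())
    ]


report = flat_aggregate(ROWS, ["channel"], ["visits", "sales"])
print(report)
```

Summing works for additive metrics such as visits or sales; ratios such as conversion rate should be computed from the summed values afterward.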

Attribution

Access multi-touch attribution models, marketing mix modeling (MMM) with saturation curves, incrementality testing, view-augmented attribution, and full customer journey analysis. Manage media categories and real-time attribution model configurations.
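
Two of these ideas can be sketched in a few lines. The example assumes a linear multi-touch model (equal credit to every touchpoint) and a Hill function as the saturation curve. Both are common textbook choices, not necessarily the models Eulerian uses, and all names and numbers are hypothetical.

```python
from collections import defaultdict


def linear_attribution(journeys):
    """Assumed model: split each conversion's revenue equally across touches."""
    credit = defaultdict(float)
    for touches, revenue in journeys:
        if not touches:
            continue  # No touchpoints, so nothing to credit.
        share = revenue / len(touches)
        for channel in touches:
            credit[channel] += share
    return dict(credit)


def hill_response(spend, max_response, half_saturation, slope):
    """Assumed saturation curve: response approaches max_response as spend grows."""
    return max_response * spend**slope / (half_saturation**slope + spend**slope)


# Hypothetical journeys: (ordered channels touched, revenue of the conversion).
journeys = [(["sem", "email", "display"], 90.0), (["sem"], 30.0)]
credit = linear_attribution(journeys)
print(credit)

# When spend equals half_saturation, the response is half of the maximum.
print(hill_response(1000.0, 500.0, 1000.0, 2.0))  # 250.0
```

Multi-touch attribution works from individual journeys, while MMM fits curves like this one to aggregate spend and outcomes.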

Audiences

Build, search, and manage audience segments and external segments, configure the audience engine, run saved queries, sync partner segments, and manage server-side user data workflows.
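
One simple way to picture an audience segment is as a set of rules that a user must all satisfy. This is a minimal sketch under that assumption; the user fields, rules, and function name are hypothetical and do not describe Eulerian's audience engine.

```python
# Hypothetical user profiles; field names are illustrative only.
USERS = [
    {"id": "u1", "cart_value": 80.0, "purchased": False},
    {"id": "u2", "cart_value": 120.0, "purchased": True},
    {"id": "u3", "cart_value": 10.0, "purchased": False},
]

# Assumed segment definition: cart worth at least 50 and no purchase yet.
CART_ABANDONERS = [
    lambda user: user["cart_value"] >= 50.0,
    lambda user: not user["purchased"],
]


def build_segment(users, rules):
    """Return the IDs of users who satisfy every rule."""
    return [user["id"] for user in users if all(rule(user) for rule in rules)]


segment = build_segment(USERS, CART_ABANDONERS)
print(segment)  # ['u1']
```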

Activation

Deploy and monitor server-to-server (S2S) and tag management system (TMS) activations, clone and estimate campaigns, and troubleshoot activation errors.

Collect & Tracking Configuration

Manage the full tracking setup: campaigns, publishers, products, goals, funnels, profiles, sections, labels, custom parameters, search engine marketing (SEM) accounts, campaigns, and creatives, as well as websites and tracking hostnames.

Consent & Cookie Management (CMP)

Configure cookie consent rules, Transparency and Consent Framework (TCF) v2 vendors, and consent categories, and query the Cookiepedia database for vendor and tool information.
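
As a rough illustration of how consent categories can gate vendors, the sketch below allows a vendor only when the visitor has granted every category it requires. This is a simplified assumption, not the TCF v2 consent-string logic or Eulerian's rule engine; the vendor and category names are hypothetical.

```python
# Hypothetical mapping from vendor to the consent categories it requires.
VENDOR_REQUIREMENTS = {
    "vendor_a": {"analytics"},
    "vendor_b": {"analytics", "advertising"},
}


def is_vendor_allowed(vendor, granted):
    """Assumed rule: allow only known vendors whose categories are all granted."""
    required = VENDOR_REQUIREMENTS.get(vendor)
    if required is None:
        return False  # Deny unknown vendors by default.
    return required <= granted  # Subset test.


granted = {"analytics"}
allowed = [v for v in VENDOR_REQUIREMENTS if is_vendor_allowed(v, granted)]
print(allowed)  # ['vendor_a']
```

Denying unknown vendors by default means an unconfigured tag stays blocked until someone assigns it categories.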

Data Warehouse (EDW)

Launch, schedule, and monitor EDW jobs and templated data exports.
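
Monitoring a launched job often comes down to polling its status until it finishes. Here is a minimal sketch, assuming a caller-supplied status function; the status values, job ID, and helper names are hypothetical rather than Eulerian's EDW API.

```python
import time

# Assumed terminal states; real status names may differ.
TERMINAL_STATES = {"done", "failed"}


def wait_for_job(get_status, job_id, interval_s=5.0, max_polls=60):
    """Poll get_status(job_id) until it reports a terminal state."""
    for _ in range(max_polls):
        status = get_status(job_id)
        if status in TERMINAL_STATES:
            return status
        time.sleep(interval_s)
    raise TimeoutError(f"job {job_id} still running after {max_polls} polls")


# Stand-in status source that replays a fixed sequence of states.
statuses = iter(["queued", "running", "done"])
final_status = wait_for_job(lambda _job_id: next(statuses), "job-1", interval_s=0.0)
print(final_status)  # done
```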

Documentation

Query Eulerian's official documentation in natural language for guidance on report queries and platform usage.

Tools

  • ask_documentation_account
  • dimensions_batch_reporting
  • eulerian_tool_invoke
  • flat_aggregate_batch_reporting
  • getallowedwebsite_account
  • how_to_query_flat_aggregate_batch_reporting
  • kinds_batch_reporting
  • mcp_activation_runtimeerror
  • mcp_activation_s2s
  • mcp_activation_s2s_estimate
  • mcp_activation_s2s_order
  • mcp_activation_tms
  • mcp_activation_tms_estimate
  • mcp_activation_tms_order
  • mcp_analytics_autoreport
  • mcp_analytics_batch_reporting
  • mcp_analytics_datamining_estimates
  • mcp_analytics_datamining_goals
  • mcp_analytics_datamining_internal_searchengine_request
  • mcp_analytics_datamining_outbound_clicks
  • mcp_analytics_datamining_sales
  • mcp_analytics_datamining_shopping_carts
  • mcp_analytics_datamining_third_party_sales
  • mcp_analytics_dedimension
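
Claude invokes these tools for you, but it can help to see the shape of a call. MCP clients send a JSON-RPC 2.0 request with the method tools/call, naming the tool and its arguments. In this sketch the tool name comes from the list above, while the arguments are placeholders and the helper function is hypothetical; a tool's real input schema is reported by the server's tools/list response.

```python
import json


def build_tool_call(request_id, tool_name, arguments):
    """Hypothetical helper: serialize an MCP tools/call request as JSON-RPC 2.0."""
    return json.dumps(
        {
            "jsonrpc": "2.0",
            "id": request_id,
            "method": "tools/call",
            "params": {"name": tool_name, "arguments": arguments},
        }
    )


# Replace the placeholders with arguments from the tool's input schema.
payload = build_tool_call(
    1,
    "ask_documentation_account",
    {"<argument_name>": "<value>"},
)
print(payload)
```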

Only use plugins from developers you trust. Anthropic does not control which tools developers make available and cannot verify that they will work as intended or that they won’t change.
