Euromonitor Passport

Global market intelligence from Euromonitor Passport

Euromonitor Passport brings Euromonitor International's trusted global market intelligence into Claude.

Designed for insights, strategy, research, marketing, and consulting professionals, the connector answers your market questions in natural language. Its answers are grounded in Passport's proprietary data and expert analysis, and they include traceable citations so you can verify every insight at the source.

What you can do:

- Ask quantitative questions in natural language to retrieve the data points, statistics, historical series, and forward-looking figures you need across the industries and geographies in your subscription.

- Ask qualitative questions to explore expert analysis, emerging trends, growth drivers, and competitive context drawn from Passport's narrative research.

- Receive clear, sourced answers without leaving your workflow, and follow citations back to the underlying Passport source to validate every figure before you use it.

Key benefits:

- Cut the time spent finding and validating data, and move from question to decision faster.

- Share with confidence: every response includes traceable citations to Passport sources.

- Stay in your workflow: research, analysis, and drafting all happen in one place.

Requirements:

- An active Euromonitor Passport subscription covering the industries and geographies you intend to query.

- Approval from your Claude workspace administrator to enable the connector, if required by your organization's policies.

Tools:

- passport_ai_suggested_questions

- passport_ai_summary

Only use plugins from developers you trust. Anthropic does not control which tools developers make available and cannot verify that they will work as intended or that they won’t change.

Other plugins

Notion

Auto-connect

Connect your Notion workspace to search, update, and power workflows across tools

HubSpot

Auto-connect

CRM context for every answer, insight, and action

Small Business

Pre-built workflows to help you run and grow your small business. Supports most of the tools you already use. You approve every step that touches money or customers. Install it, then ask Claude to help you get onboarded.

Wispr Flow

Auto-connect

Your meetings, notes, and tasks from Wispr Flow, now available as native context for Claude.

Atlassian

Auto-connect

Search, read, and update Jira, Confluence, Bitbucket, Loom, and other Atlassian apps with your existing Atlassian permissions.

Supabase

Auto-connect

Manage databases, authentication, and storage
