Everlaw

Search and explore your Everlaw database in Claude.

Combine Everlaw's powerful AI and analytics with your Claude-based workflows. Connect Everlaw to Claude to search and analyze your documents and pull case insights from them in seconds. Stay in control and move faster on live matters without risking confidentiality or defensibility.

Tools

  • GetProjectSearchResult
  • PostProjectSearch
  • GetProjectBinders

Only use plugins from developers you trust. Anthropic does not control which tools developers make available and cannot verify that they will work as intended or that they won’t change.

Google Drive

Search, read, and upload files instantly

By Google

Microsoft 365

Access SharePoint, OneDrive, Outlook, and Teams directly in Claude

By Anthropic

Slack

Auto-connect

Send messages, create canvases, and fetch Slack data

By Slack

Notion

Auto-connect

Connect your Notion workspace to search, update, and power workflows across tools

By Notion

Atlassian

Auto-connect

Search, read, and update Jira, Confluence, Bitbucket, Loom, and other Atlassian apps with your existing Atlassian permissions

By Atlassian

Linear

Auto-connect

Manage issues, projects, and team workflows in Linear

By Linear (Linear Orbit, Inc.)
