Evernote

Connect Evernote to search, edit, and organize your notes, create new ones, and bring your knowledge into every conversation.

The Evernote MCP server connects your Evernote account to your AI tools, so they can work from the notes, documents, and files you've already collected. Search across years of captured material, edit and organize what's there, and file new work straight back into your notebooks.

Key features:

• Search by keyword or by meaning - Use Evernote's search grammar to filter by notebook, tag, and date, or search semantically to surface notes by what they're about, even when you can't remember the words you used.

• Find what you never typed - Search reaches text inside scanned documents, photos, and images, as well as transcribed audio and video, so handwritten pages, whiteboard shots, receipts, and recorded meetings are all searchable alongside your written notes. You can also download attached files and upload new ones.

• Read, write, and edit real notes - Fetch a note's full content, tags, and attachments; create new notes in the right notebook; update titles and bodies; and restore notes that end up in the trash.

• Keep your account organized - Move notes between notebooks, add and remove tags, rename and re-parent tags, and create notebooks and Spaces as your work grows.

• Manage tasks inside your notes - Create tasks, update status and due dates, and find the ones you own or have been assigned, filtered by priority.
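
To make the keyword search feature concrete, here is a minimal sketch of how notebook, tag, and date filters might combine into one query string. It assumes the notebook:, tag:, and created:YYYYMMDD terms from Evernote's published search grammar, with notebook: placed first. The build_query and format_term helpers and the sample notebook and tag names are hypothetical, not part of the connector.

```python
from datetime import date
from typing import Iterable, Optional


def format_term(prefix: str, value: str) -> str:
    """Hypothetical helper: format one filter, quoting values with whitespace."""
    if any(ch.isspace() for ch in value):
        return f'{prefix}:"{value}"'
    return f"{prefix}:{value}"


def build_query(
    keywords: str = "",
    notebook: Optional[str] = None,
    tags: Iterable[str] = (),
    created_since: Optional[date] = None,
) -> str:
    """Hypothetical helper: join filters and keywords into one query string."""
    parts = []
    if notebook:
        # Assumption: the notebook: term must come first in the query.
        parts.append(format_term("notebook", notebook))
    parts.extend(format_term("tag", tag) for tag in tags)
    if created_since:
        # Assumption: created:YYYYMMDD matches notes created on or after that date.
        parts.append(f"created:{created_since:%Y%m%d}")
    if keywords:
        parts.append(keywords)
    return " ".join(parts)


# Hypothetical notebook and tag names.
query = build_query("hotel", "Work Trips", ["receipts"], date(2024, 1, 1))
print(query)  # notebook:"Work Trips" tag:receipts created:20240101 hotel
```

A filtered query like this works when you remember where a note lives or a word it contains; semantic search covers the case where you only remember what it was about.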

Everything happens inside your own account, under your existing permissions.

Tools

  • create_note
  • create_notebook
  • create_space
  • create_tag
  • create_task
  • delete_note
  • delete_task
  • edit_note
  • edit_tag
  • finalize_attachment
  • get_attachment
  • get_note
  • get_space
  • get_task
  • move_notebook
  • move_notes
  • rename_notebook
  • restore_note
  • search_notebooks
  • search_notes
  • search_spaces
  • search_tags
  • search_tasks
  • semantic_search

Only use plugins from developers you trust. Anthropic does not control which tools developers make available and cannot verify that they will work as intended or that they won’t change.
