Evidence Skills by Devkind
Anthropic verified
Unofficial Agent Skills for Evidence.dev by Devkind: charts, inputs, maps, data sources, CLI, and custom components for AI coding agents.
- Made by Devkind
Other plugins
Frontend Design
Anthropic verified
Frontend design skill for UI/UX implementation.
Superpowers
Anthropic verified
Core skills library for Claude Code: test-driven development (TDD), debugging, collaboration patterns, and proven techniques.
Code Review
Anthropic verified
Automated code review for pull requests using multiple specialized agents with confidence-based scoring.
Context7
Anthropic verified
Upstash Context7 MCP server for up-to-date documentation lookup. Connects to Context7's hosted remote MCP server (https://mcp.context7.com/mcp) to pull version-specific documentation and code examples directly from source repositories into your LLM context. No local Node.js or npx is required. Authenticate with Context7 when prompted.
Code Simplifier
Anthropic verified
Agent that simplifies and refines code for clarity, consistency, and maintainability while preserving functionality.
Playwright
Anthropic verified
Browser automation and end-to-end testing MCP server by Microsoft. Enables Claude to interact with web pages, take screenshots, fill forms, click elements, and perform automated browser testing workflows.
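
Context7 and Playwright are both MCP servers, and the Context7 entry notes that it is hosted remotely and needs no local Node.js or npx. A minimal sketch of that distinction, assuming an MCP client that reads an "mcpServers" JSON config: only the Context7 URL comes from the listing. The config layout (the "type", "url", "command", and "args" keys), the server keys, the local npx launch of Playwright via the "@playwright/mcp@latest" package, and both helper functions are assumptions for illustration, and the plugins themselves may be wired up differently.

```python
import json


def build_mcp_config() -> dict:
    """Hypothetical helper: return one remote and one local MCP server entry."""
    return {
        # Assumption: the client expects a top-level "mcpServers" mapping.
        "mcpServers": {
            # Remote server: the client only needs a URL (taken from the listing).
            "context7": {
                "type": "http",  # assumed transport key and value
                "url": "https://mcp.context7.com/mcp",
            },
            # Assumption: Playwright is launched locally as a subprocess via npx.
            "playwright": {
                "command": "npx",
                "args": ["@playwright/mcp@latest"],  # assumed package name
            },
        }
    }


def local_servers(config: dict) -> list:
    """Hypothetical helper: sorted names of entries that run a local command."""
    return sorted(
        name for name, entry in config["mcpServers"].items() if "command" in entry
    )


if __name__ == "__main__":
    config = build_mcp_config()
    print(json.dumps(config, indent=2))
    print("Needs a local runtime:", local_servers(config))
```

Under these assumptions, an entry with a URL needs only network access and authentication, while an entry with a command needs that command installed on the machine.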