Ex Parte

For Ex Parte Enterprise users: research U.S. patent litigation, explore legal profiles, and read existing reports and available source documents in Claude.

Bring Ex Parte research into Claude with your Enterprise account. Find U.S. patent-litigation cases, patents, and reexaminations; explore parties, attorneys, law firms, and judges; and inspect case dockets.

Retrieve source documents, read passages with page references, and view scanned-page images where supported. Open original documents through Ex Parte links, review existing analytical reports alongside the filings, and read longer source text section by section. Interactive case and firm cards keep records and sources together, and an optional bookmark permission lets you save useful items.

The Model Context Protocol (MCP) must be enabled for your account, and what you can access depends on your record permissions and on document availability. The connector reads existing reports; it does not generate new reports or automatically update court dockets.

Tools

  • bookmark_status
  • download_document
  • find
  • get_attorney
  • get_case
  • get_firm
  • get_judge
  • get_party
  • get_patent
  • get_ptab_institution_statistics
  • get_reexam
  • get_reexam_statistics
  • list_bookmarks
  • list_case_dockets
  • list_entity_analytics
  • list_entity_cases
  • list_itc_attachments
  • list_law_firm_attorneys
  • list_patent_records
  • list_recent_cases
  • list_reports
  • load_context
  • read_context
  • read_context_file_page

Only use plugins from developers you trust. Anthropic does not control which tools developers make available and cannot verify that they will work as intended or that they won’t change.
