Exa Deep Research

Exa web search, content fetching, and multi-step research via MCP tools and skills.

  • Installs: 5,255

Exa AI web search, deep research, and content extraction. Provides MCP tools and research skills for comprehensive web search, people discovery, company research, academic paper search, and more.

Other plugins

Frontend Design

Frontend design skill for UI/UX implementation.

Superpowers

Core skills library for Claude Code: test-driven development (TDD), debugging, collaboration patterns, and proven techniques.

Code Review

Automated code review for pull requests, using multiple specialized agents with confidence-based scoring.
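
In confidence-based scoring, each finding is scored independently on a 0 to 100 scale and only high-scoring findings (default threshold: 80) are reported. Here is a minimal sketch of that idea, not the plugin's actual logic. The Finding type, the filter_findings helper, and the agent names are all hypothetical.

```python
from dataclasses import dataclass


# Hypothetical record for one issue raised by one review agent.
@dataclass(frozen=True)
class Finding:
    agent: str
    message: str
    confidence: int  # scale: 0 to 100


# Hypothetical helper; 80 matches the plugin's default threshold.
def filter_findings(findings: list[Finding], threshold: int = 80) -> list[Finding]:
    """Keep findings at or above the threshold, most confident first."""
    kept = [f for f in findings if f.confidence >= threshold]
    return sorted(kept, key=lambda f: f.confidence, reverse=True)


# Illustrative input from three hypothetical specialized agents.
findings = [
    Finding("style", "inconsistent naming", 40),
    Finding("bugs", "off-by-one in loop bound", 85),
    Finding("security", "unescaped user input", 95),
]
report = filter_findings(findings)
for f in report:
    print(f"[{f.confidence}] {f.agent}: {f.message}")
```

In this sketch, raising the threshold yields fewer low-confidence comments but risks dropping real issues.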

Context7

Upstash Context7 MCP server for up-to-date documentation lookup. Connects to Context7's hosted remote MCP server (https://mcp.context7.com/mcp) to pull version-specific documentation and code examples directly from source repositories into your LLM context. No local Node.js or npx is required. Authenticate with Context7 when prompted.
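
To show why a hosted server needs no local runtime, here is a minimal sketch that builds an MCP client entry from just a URL. Only the URL comes from the listing. The mcpServers/type/url layout, the "http" transport value, the entry name context7, and the remote_mcp_config helper are assumptions, so check your client's documentation for the exact schema.

```python
import json


# Hypothetical helper; the key layout and "http" transport are assumptions.
def remote_mcp_config(name: str, url: str) -> dict:
    """Describe a remote MCP server by URL, with no local command to launch."""
    return {"mcpServers": {name: {"type": "http", "url": url}}}


# The URL is the hosted Context7 endpoint; the entry name is assumed.
config = remote_mcp_config("context7", "https://mcp.context7.com/mcp")
config_json = json.dumps(config, indent=2)
print(config_json)
```

The sketch stores no credentials, since authentication happens when Context7 prompts for it.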

Code Simplifier

Agent that simplifies and refines code for clarity, consistency, and maintainability while preserving its functionality.

Playwright

Browser automation and end-to-end testing MCP server by Microsoft. Enables Claude to interact with web pages, take screenshots, fill forms, click elements, and run automated browser tests.