Exa

Web Search + Code Docs Search

Exa MCP gives you real-time web search and can extract content from any URL. It also finds the best code examples and documentation, searching billions of GitHub repos, docs sites, and Stack Overflow to give you fresh coding context.

Tools

  • web_search_exa
  • get_code_context_exa
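
An MCP client invokes tools like these by name, using a JSON-RPC 2.0 `tools/call` request. Here is a minimal sketch of building such a request. Only the two tool names come from this listing: the helper `build_tool_call` is hypothetical, and the argument names come from the schema the server reports.

```python
import json

# Tool names as listed above.
EXA_TOOLS = ("web_search_exa", "get_code_context_exa")


def build_tool_call(tool: str, arguments: dict, request_id: int = 1) -> str:
    """Hypothetical helper: serialize an MCP tools/call request as JSON."""
    if tool not in EXA_TOOLS:
        raise ValueError(f"unknown tool: {tool}")
    request = {
        "jsonrpc": "2.0",
        "id": request_id,  # lets the client match the response to this request
        "method": "tools/call",
        "params": {
            "name": tool,
            "arguments": arguments,
        },
    }
    return json.dumps(request)


# Build (but do not send) a request for coding context.
# Replace <argument_name> with a name from the tool's input schema.
message = build_tool_call(
    "get_code_context_exa",
    {"<argument_name>": "Python asyncio timeout example"},
)
print(message)
```

The sketch only builds the message; a client such as Claude handles the connection and can read each tool's actual input schema with a `tools/list` request.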

Only use plugins from developers you trust. Anthropic does not control which tools developers make available and cannot verify that they will work as intended or that they won’t change.

Lovable

Auto-connect

Build, iterate, inspect, and deploy Lovable apps

By Lovable

Figma

Auto-connect

Generate diagrams and better code from Figma context

By Figma

Supabase

Auto-connect

Manage databases, authentication, and storage

By Supabase

Shopify

Build, manage, and analyze your Shopify store

By Shopify

Vercel

Auto-connect

Analyze, debug, and manage projects and deployments

By Vercel

HubSpot

Auto-connect

CRM context for every answer, insight, and action

By HubSpot
