Excalidraw

MCP app for creating interactive hand-drawn diagrams in Excalidraw

The official Excalidraw MCP app lets you build interactive visual applications right in Claude. Ask Claude to create hand-drawn-style Excalidraw diagrams with smooth viewport camera control and interactive fullscreen editing.

Tools

  • read_me
  • create_view
  • export_to_excalidraw
  • save_checkpoint
  • read_checkpoint
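
To show how the tool names above might be used, here is a minimal sketch of the JSON-RPC 2.0 `tools/call` message an MCP client sends to invoke a tool by name. The helper `build_tool_call` is hypothetical, and the arguments are left as a placeholder, since this listing does not give the tools' input schemas.

```python
import json

# Tool names as listed for the Excalidraw MCP app.
TOOLS = (
    "read_me",
    "create_view",
    "export_to_excalidraw",
    "save_checkpoint",
    "read_checkpoint",
)


def build_tool_call(request_id, name, arguments=None):
    """Hypothetical helper: serialize an MCP tools/call request as JSON."""
    # Reject names outside the listed tools before anything is sent.
    if name not in TOOLS:
        raise ValueError(f"unknown tool: {name}")
    return json.dumps({
        "jsonrpc": "2.0",
        "id": request_id,  # lets the client match the response to this request
        "method": "tools/call",
        "params": {"name": name, "arguments": arguments or {}},
    })


# Placeholder: fill in from the tool's input schema.
arguments = {}
print(build_tool_call(1, "read_me", arguments))
```

The sketch only builds the message and does not send it. A client would normally call `tools/list` first to get each tool's input schema rather than guess its arguments.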

Only use plugins from developers you trust. Anthropic does not control which tools developers make available and cannot verify that they will work as intended or that they won’t change.

Other plugins

Canva

Auto-connect

Search, create, autofill, and export Canva designs

Figma

Auto-connect

Generate diagrams and better code from Figma context

Frontend Design

Frontend design skill for UI/UX implementation

vidIQ

Research and create for YouTube, Instagram & TikTok

Adobe

Design, combine, and edit with Adobe pro tools

Design

Accelerate design workflows from exploration to pixel-perfect specs: critique, design system management, UX writing, accessibility audits, research synthesis, and dev handoff.
