Exotool

Build secure, full-stack PWAs (Progressive Web Apps) by describing them. To start, connect the Exotool connector that comes with this plugin and sign in; if you don't have an Exotool account, you can create one on the sign-in page. Claude designs the screens, logic, and stored data in your Exotool account. Exotool compiles them into device-side and server-side code, and every save updates a live preview. On plans that include deployment, the complete code can be deployed to a

Other plugins

Frontend Design

Frontend design skill for UI/UX implementation

Superpowers

Core skills library for Claude Code: TDD, debugging, collaboration patterns, and proven techniques

Code Review

Automated code review for pull requests using multiple specialized agents with confidence-based scoring

Context7

Upstash Context7 MCP server for up-to-date documentation lookup. Connects to Context7's hosted remote MCP server (https://mcp.context7.com/mcp) to pull version-specific documentation and code examples directly from source repositories into your LLM context. No local Node.js or npx is required. Authenticate with Context7 when prompted.

Code Simplifier

Agent that simplifies and refines code for clarity, consistency, and maintainability while preserving functionality

Playwright

Browser automation and end-to-end testing MCP server by Microsoft. Enables Claude to interact with web pages, take screenshots, fill forms, click elements, and perform automated browser testing workflows.
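
Context7 and Playwright are both MCP servers, but a client may reach them differently: Context7 through its hosted URL, and Playwright typically through a locally launched process. Here is a minimal sketch of what the two client entries might look like. Only the Context7 URL comes from the listing; the "mcpServers" layout, the entry names, and the npx launch of @playwright/mcp are assumptions, and the plugins' own configuration may differ.

```python
import json

# Assumption: the client reads a JSON object keyed by "mcpServers".
# The entry names "context7" and "playwright" are illustrative.
config = {
    "mcpServers": {
        # Remote server: only a transport type and a URL, nothing runs locally.
        "context7": {
            "type": "http",
            "url": "https://mcp.context7.com/mcp",
        },
        # Assumption: local server started with npx, which needs Node.js.
        "playwright": {
            "command": "npx",
            "args": ["@playwright/mcp@latest"],
        },
    }
}

# Serialize to the JSON text a client config file would hold.
config_json = json.dumps(config, indent=2)
print(config_json)
```

Under these assumptions, the remote entry has no command to launch, which is why it needs no local Node.js or npx.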