Expedia

Plan travel: search flights and hotels with real-time prices and maps

Plan your next trip with Expedia, right inside Claude. Get real-time prices and availability for flights and hotels.

Search hotels by destination and dates, then view the results on a map. Compare flight options side by side.

When you’re ready, continue to Expedia to book and earn Expedia One Key rewards on eligible bookings. The plugin is currently available for travelers in the US.

Tools

  • search_hotels
  • search_flights
  • get_hotel_pdp_offers

Only use plugins from developers you trust. Anthropic does not control which tools developers make available and cannot verify that they will work as intended or that they won’t change.

Other plugins

Booking.com

Find hotels, homes and more

By Booking BV

Kiwi.com

Search flights in Claude

By Kiwi.com

AccuWeather®

Hyper-local forecasts & alerts

By AccuWeather Inc.

lastminute.com

Search, compare and book flights, hotels and dynamic packages (flight + hotel) across global airlines and hotel suppliers.

By lastminute.com

SlickTrip

Search flights, hotels and seats, then get alerted the moment a price drops.

By SlickTrip

Trivago

Use trivago's powerful metasearch to find your ideal hotel and compare prices from multiple providers.

By trivago
