Expensify

Search and analyze your Expensify data

The Expensify MCP server connects Claude directly to your Expensify account. Once connected, you can ask Claude about expenses, reports, reimbursements, receipts, trips, chats, tasks, invoices, and spending trends.

Tools

  • GetCurrentUser
  • GetWorkspaceList
  • Search
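
As a rough illustration of how an MCP client such as Claude reaches these tools, the minimal sketch below builds the JSON-RPC 2.0 messages that MCP uses to discover tools (tools/list) and invoke one (tools/call). Only the three tool names come from this listing. The helper functions are hypothetical, and transport and authentication are left out.

```python
import json

# Tool names as listed for the Expensify MCP server.
TOOLS = ("GetCurrentUser", "GetWorkspaceList", "Search")


def list_tools_request(request_id):
    """Hypothetical helper: build a request asking the server for its tools."""
    return {"jsonrpc": "2.0", "id": request_id, "method": "tools/list"}


def call_tool_request(request_id, name, arguments=None):
    """Hypothetical helper: build a request invoking one listed tool."""
    if name not in TOOLS:
        raise ValueError(f"unknown tool: {name}")
    return {
        "jsonrpc": "2.0",
        "id": request_id,
        "method": "tools/call",
        "params": {"name": name, "arguments": arguments or {}},
    }


discover = list_tools_request(1)

print(json.dumps(discover))
```

The tools/list response includes an input schema for each tool, so a client would read the arguments for Search from that schema rather than hard-coding them.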

Only use plugins from developers you trust. Anthropic does not control which tools developers make available and cannot verify that they will work as intended or that they won’t change.

Other plugins

Stripe

Payment processing and financial infrastructure tools

By Stripe

[Retiring] Intuit QuickBooks

Retiring January 2027. Send QuickBooks invoices, estimates, and payment links; get reports, bills, customers, leads, payroll, benchmarks, and loans. Move to Intuit QuickBooks to keep working in Claude.

By Intuit QuickBooks

Xero

Access your Xero financials from any conversation

By Xero Limited

NetSuite

Connect Claude to NetSuite data for analysis & insights

By Oracle NetSuite

freee

Draft data, register it automatically, and analyze registered data across freee products

By freee K.K.

Ramp

Auto-connect

Analyze spend and handle expenses, bills and approvals in Ramp

By Ramp
