Explanatory Output Style

Adds educational insights about implementation choices and codebase patterns (mimics the deprecated Explanatory output style)

  • Developer tier: Verified (verified plugins come from developers whose identity Anthropic has verified)
  • Categories: Engineering, Code
  • Installs: 64,377

This plugin adds educational insights about implementation choices and codebase patterns to Claude's responses. It recreates the deprecated "Explanatory" output style as a SessionStart hook, which runs automatically whenever you start a new session.
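
To illustrate the mechanism, here is a minimal sketch of a hook script that injects instructions at session start. It is not the plugin's source. The instruction wording and the names INSIGHT_INSTRUCTIONS and build_session_start_output are hypothetical, and the JSON fields (hookSpecificOutput, hookEventName, additionalContext) follow Claude Code's hook output format.

```python
import json

# Hypothetical wording: the plugin's actual instructions may differ.
INSIGHT_INSTRUCTIONS = (
    "While writing code, include 2-3 key educational points in an insight box. "
    "Focus on implementation choices, pattern conventions, and design trade-offs "
    "specific to this codebase, not generic programming concepts."
)


def build_session_start_output(instructions: str) -> str:
    """Hypothetical helper: serialize the instructions as hook output JSON."""
    payload = {
        # These field names match Claude Code's hook output format.
        "hookSpecificOutput": {
            "hookEventName": "SessionStart",
            "additionalContext": instructions,
        }
    }
    return json.dumps(payload)


if __name__ == "__main__":
    # The host reads the hook's JSON from standard output.
    print(build_session_start_output(INSIGHT_INSTRUCTIONS))
```

The hook only supplies extra context when a session starts; Claude itself then writes the insights as it works.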

When the plugin is enabled, Claude provides 2-3 key educational points about your codebase as you work, formatted in a distinctive insight box. These insights focus on implementation choices specific to your codebase, pattern conventions, and design trade-offs rather than generic programming concepts.

How to use: Install the plugin, and it activates automatically in each new session. Claude includes educational insights as it writes code, so you learn about the codebase while completing tasks. Note that the additional instructional output increases token usage.

Example output format:
★ Insight ─────────────────────────────────────
[2-3 key educational points about the code]
─────────────────────────────────────────────────
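
The layout above can be written out as a small sketch: a header line, 2-3 points, and a closing rule. Claude produces the box in its responses, so this code only makes the structure explicit and is not part of the plugin. The function name format_insight_box and the sample points are hypothetical.

```python
def format_insight_box(points: list[str]) -> str:
    """Hypothetical helper: lay out 2-3 points in the insight box format."""
    if not 2 <= len(points) <= 3:
        raise ValueError("an insight box holds 2-3 points")
    header = "★ Insight ─────────────────────────────────────"
    footer = "─────────────────────────────────────────────────"
    return "\n".join([header, *points, footer])


if __name__ == "__main__":
    # Hypothetical sample points about an imaginary codebase.
    print(format_insight_box([
        "Handlers here return errors instead of raising, matching the rest of the module.",
        "The cache trades memory for fewer database round trips.",
    ]))
```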

What’s included

  • SessionStart (Hook): Runs when a session starts