Expo

Official Expo skills for building, deploying, upgrading, and debugging Expo apps

Official Expo skills for building, deploying, upgrading, and debugging React Native apps with Expo. Covers UI development with Expo Router, SwiftUI and Jetpack Compose components, Tailwind CSS setup, API routes, data fetching, CI/CD workflows, App Store and Play Store deployment, SDK upgrades, DOM components, and dev client distribution.
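
To make "API routes" concrete, here is a minimal sketch of an Expo Router handler. It assumes the convention of a `+api.ts` file that exports functions named after HTTP methods, and a project configured for server web output. The file name, the `name` query parameter, and the response shape are hypothetical and are not taken from the plugin.

```typescript
// Hypothetical file: app/hello+api.ts (assumed to be served at /hello).
export function GET(request: Request): Response {
  // Read the optional "name" query parameter (hypothetical), defaulting to "world".
  const name = new URL(request.url).searchParams.get("name") ?? "world";

  // Return a JSON body using the standard Fetch API Response class.
  return new Response(JSON.stringify({ hello: name }), {
    headers: { "Content-Type": "application/json" },
  });
}
```

Because the handler uses only the standard `Request` and `Response` types, it can be called directly in a test without starting a server.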

What’s included

  • eas-app-stores: EAS service (paid). Deploy Expo apps to the app stores with EAS - build and submit to the iOS App Store, Google Play Store, and TestFlight, configure eas.json build and submit profiles, manage app ver…
  • eas-hosting: EAS service (paid). Deploy Expo websites and Expo Router API routes to EAS Hosting - export the web bundle, run eas deploy for production and PR preview URLs, manage environment secrets and custom dom…
  • eas-observe: EAS service (paid). Use for anything related to EAS Observe - adding `expo-observe` to an Expo project (AppMetricsRoot/ObserveRoot HOC, markInteractive and ObserveInteractiveMarker, the useObserve hoo…
  • eas-simulator: EAS service (paid). Run and control a user's app on a remote iOS/Android simulator hosted on EAS cloud. Read before running any `eas simulator:*` commands - it has the current syntax for this experime…
  • eas-update: EAS service (paid). Configure and use EAS Update for over-the-air JavaScript and asset updates with expo-updates and EAS CLI. Use when setting up OTA updates, running eas update:configure or eas updat…
  • eas-update-insights: EAS service (paid). Check the health of a published EAS Update: crash rates, install/launch counts, unique users, payload size, and the split between embedded and OTA users per channel. Use when the use…

  • PostToolUse: Runs after a tool call
  • UserPromptExpansion
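
The over-the-air updates that eas-update targets follow a check, fetch, reload sequence on the device. This is a minimal sketch of that sequence, not the skill's own code. `UpdatesClient`, `UpdateOutcome`, and `applyUpdateIfAvailable` are hypothetical names; the interface assumes the `expo-updates` module exposes `checkForUpdateAsync`, `fetchUpdateAsync`, and `reloadAsync` with the fields shown, and it ignores rollback handling.

```typescript
// Hypothetical interface: an assumed, trimmed view of the expo-updates calls used here.
interface UpdatesClient {
  checkForUpdateAsync(): Promise<{ isAvailable: boolean }>;
  fetchUpdateAsync(): Promise<{ isNew: boolean }>;
  reloadAsync(): Promise<void>;
}

// Hypothetical result type for the caller.
type UpdateOutcome = "up-to-date" | "reload-requested" | "failed";

// Hypothetical helper: check for an OTA update, download it, then ask the app to reload.
async function applyUpdateIfAvailable(updates: UpdatesClient): Promise<UpdateOutcome> {
  try {
    const check = await updates.checkForUpdateAsync();
    if (!check.isAvailable) return "up-to-date";

    // Reload only if the download produced a new update.
    const fetched = await updates.fetchUpdateAsync();
    if (!fetched.isNew) return "up-to-date";

    // In a real app, code after this call may not run because the app restarts.
    await updates.reloadAsync();
    return "reload-requested";
  } catch {
    // Any error (for example, no network) is reported instead of thrown.
    return "failed";
  }
}
```

Passing the client in as a parameter keeps the logic testable with a stub; in an app, the imported `expo-updates` module would be passed instead.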

Supabase

Auto-connect

Manage databases, authentication, and storage

Vercel

Auto-connect

Analyze, debug, and manage projects and deployments

Cloudflare

Build websites and applications, and manage your Cloudflare account

Netlify

Create, deploy, manage, and secure websites on Netlify.

Atlassian

Auto-connect

Search, read and update Jira, Confluence, Bitbucket, Loom and other Atlassian apps with your existing Atlassian permissions.

Superpowers

Core skills library for Claude Code: TDD, debugging, collaboration patterns, and proven techniques
