Expo

Develop, validate, deploy, and monitor mobile apps

Use Expo to develop, verify, deploy, and monitor mobile apps and the software around them. Give your agent on-demand cloud compute: iOS simulators and Android emulators for testing, and build machines for release builds.

Key features:

- Devices: start iOS simulators and Android emulators, then tap, type, scroll, and take screenshots to check your app.

- Builds and submissions: start, cancel, and inspect cloud builds, read build logs, and submit to the App Store and Google Play (requires an Apple or Google developer account connected on expo.dev).

- CI/CD workflows: create, validate, run, and monitor Expo workflows, and read their job logs.

- Observability: query errors, metrics, traces, sessions, and events with Expo Observe. Read Sentry issues.

- Store feedback: read and reply to App Store and Google Play reviews. Read crash reports and TestFlight feedback.

- Docs: search and read the latest Expo documentation.
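
The build and submission feature can be pictured as a small decision step that an agent repeats until a build is done. This is a minimal sketch, not Expo's implementation. Only the tool names (build_run, build_info, build_logs, build_submit) and the developer-account requirement come from this page; the status labels, the BuildState shape, and the nextBuildTool helper are the example's own.

```typescript
// The example's own labels for where a build stands.
type BuildStatus = "not_started" | "in_progress" | "errored" | "finished";

// Hypothetical state an agent might track between tool calls.
interface BuildState {
  status: BuildStatus;
  // True if an Apple or Google developer account is connected on expo.dev.
  storeAccountConnected: boolean;
}

// Hypothetical helper: returns the next tool to call, or null to stop.
function nextBuildTool(state: BuildState): string | null {
  switch (state.status) {
    case "not_started":
      return "build_run"; // start a cloud build
    case "in_progress":
      return "build_info"; // check the build again
    case "errored":
      return "build_logs"; // read the logs to diagnose the failure
    case "finished":
      // Submitting requires a connected developer account.
      return state.storeAccountConnected ? "build_submit" : null;
  }
}

console.log(nextBuildTool({ status: "finished", storeAccountConnected: true })); // build_submit
```

Returning null when no account is connected lets the agent stop and ask the user to connect one instead of attempting a submission that lacks its prerequisite.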

Tools

  • appstore_delete_review_response
  • appstore_reply_review
  • appstore_reviews
  • automation_find_view
  • automation_scroll
  • automation_take_screenshot
  • automation_tap
  • automation_type
  • build_cancel
  • build_info
  • build_list
  • build_logs
  • build_run
  • build_submit
  • observe_error_breakdown
  • observe_error_occurrences
  • observe_errors
  • observe_event_names
  • observe_events
  • observe_metrics
  • observe_metrics_summary
  • observe_routes
  • observe_session
  • observe_span_names

Only use plugins from developers you trust. Anthropic does not control which tools developers make available and cannot verify that they will work as intended or that they won’t change.
