Exporter.dev
Anthropic verified
Search and read your Linear and Notion, and see what changed.
- Made by system operator
Other plugins
Frontend Design
Anthropic verified
Frontend design skill for UI/UX implementation
Superpowers
Anthropic verified
Core skills library for Claude Code: TDD, debugging, collaboration patterns, and proven techniques
Code Review
Anthropic verified
Automated code review for pull requests using multiple specialized agents with confidence-based scoring
Context7
Anthropic verified
Upstash Context7 MCP server for up-to-date documentation lookup. Connects to Context7's hosted remote MCP server (https://mcp.context7.com/mcp) to pull version-specific documentation and code examples directly from source repositories into your LLM context. No local Node.js or npx is required. Authenticate with Context7 when prompted.
Code Simplifier
Anthropic verified
Agent that simplifies and refines code for clarity, consistency, and maintainability while preserving functionality
Playwright
Anthropic verified
Browser automation and end-to-end testing MCP server by Microsoft. Enables Claude to interact with web pages, take screenshots, fill forms, click elements, and perform automated browser testing workflows.