Extend

Turn documents into structured data

Parse, extract, classify, and split documents from chat: pull fields, tables, and line items out of PDFs, images, Office files, and spreadsheets; identify document types; break bundles into separate documents; and fill PDF forms. Build and test reusable extractors, classifiers, and workflows on real documents, then run them at scale in your Extend workspace.
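
One way to picture how splitting, classifying, and extracting fit together is a small local sketch that runs on pages already parsed to text. It does not call Extend and does not reflect its API or its methods: every function name, header keyword, and field pattern here is a hypothetical stand-in, and simple header matching and regular expressions take the place of real splitters, classifiers, and extractors.

```python
import re

# Hypothetical rules for illustration only; these are not Extend's API or logic.
# Assumption: the first line of a document's first page names its type.
HEADERS = {"INVOICE": "invoice", "RECEIPT": "receipt"}

# Hypothetical field patterns, one set per document type.
FIELDS = {
    "invoice": {"number": r"Invoice No:\s*(\S+)", "total": r"Total:\s*([\d.]+)"},
    "receipt": {"total": r"Paid:\s*([\d.]+)"},
}


def header_type(page):
    """Return the type named on the page's first line, or None if there is none."""
    lines = page.strip().splitlines()
    return HEADERS.get(lines[0].strip()) if lines else None


def split_bundle(pages):
    """Group pages into documents, starting a new one at each known header."""
    docs = []
    for page in pages:
        if header_type(page) is not None or not docs:
            docs.append([page])
        else:
            docs[-1].append(page)  # continuation page of the current document
    return docs


def classify(doc):
    """Label a document by the header on its first page."""
    return header_type(doc[0]) or "unknown"


def extract(doc, doc_type):
    """Pull the fields defined for this type; a missing field becomes None."""
    text = "\n".join(doc)
    fields = {}
    for name, pattern in FIELDS.get(doc_type, {}).items():
        match = re.search(pattern, text)
        fields[name] = match.group(1) if match else None
    return fields


def process(pages):
    """Split a bundle, then classify and extract each resulting document."""
    results = []
    for doc in split_bundle(pages):
        doc_type = classify(doc)
        results.append({"type": doc_type, "fields": extract(doc, doc_type)})
    return results


# Made-up sample bundle: a two-page invoice followed by a one-page receipt.
bundle = ["INVOICE\nInvoice No: A-17", "Total: 120.50", "RECEIPT\nPaid: 9.99"]
print(process(bundle))
```

In this sketch, splitting comes first so that a field on a continuation page stays with the right document, and classification comes before extraction because the document type decides which fields to look for.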

Tools

  • add_evaluation_items
  • cancel_classify_run
  • cancel_extract_run
  • cancel_split_run
  • cancel_workflow_run
  • classify_document
  • create_classifier
  • create_evaluation_set
  • create_extractor
  • create_splitter
  • create_webhook_endpoint
  • create_webhook_subscription
  • create_workflow
  • delete_classify_run
  • delete_edit_run
  • delete_evaluation_item
  • delete_extract_run
  • delete_file
  • delete_parse_run
  • delete_split_run
  • delete_webhook_endpoint
  • delete_webhook_subscription
  • delete_workflow_run
  • deploy_workflow_version

Only use plugins from developers you trust. Anthropic does not control which tools developers make available and cannot verify that they will work as intended or that they won’t change.

Google Drive

Search, read, and upload files instantly

By Google

Microsoft 365

Access SharePoint, OneDrive, Outlook, and Teams directly in Claude

By Anthropic

Slack

Auto-connect

Send messages, create canvases, and fetch Slack data

By Slack

Notion

Auto-connect

Connect your Notion workspace to search, update, and power workflows across tools

By Notion

Atlassian

Auto-connect

Search, read, and update Jira, Confluence, Bitbucket, Loom, and other Atlassian apps with your existing Atlassian permissions

By Atlassian

Supabase

Auto-connect

Manage databases, authentication, and storage

By Supabase
