Lena

Bulk-upload ad creative and build campaigns from your AI agent. Every ad lands paused, ready to review.

Lena (by Extuitive) is an AI connector for performance marketers and creative strategists who run paid social on Meta (Facebook and Instagram). Manage ad accounts, launch campaigns and analyze your creative from one conversation.

Build and launch: create campaigns, ad sets, ads, ad creatives and custom audiences; search targeting options and estimate reach. Upload assets yourself, or send one-time upload links to clients and production partners, so files land in your shared library and ad account ready to publish. Group multiple aspect ratios of the same creative into one ad.
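
A minimal sketch of what grouping aspect ratios into one paused ad could look like. It assumes each asset already carries a shared concept label plus its pixel dimensions. The field names, helper functions and sample files are hypothetical and do not describe Lena's tools or how it matches variants.

```python
from collections import defaultdict
from math import gcd


def aspect_ratio(width: int, height: int) -> str:
    """Reduce pixel dimensions to a ratio label such as '9:16'."""
    divisor = gcd(width, height)
    return f"{width // divisor}:{height // divisor}"


def group_variants(assets: list[dict]) -> list[dict]:
    """Hypothetical helper: build one paused ad draft per concept."""
    groups: dict[str, dict[str, str]] = defaultdict(dict)
    for asset in assets:
        ratio = aspect_ratio(asset["width"], asset["height"])
        # A later file with the same concept and ratio replaces the earlier one.
        groups[asset["concept"]][ratio] = asset["file"]
    return [
        {"concept": concept, "status": "PAUSED", "variants": variants}
        for concept, variants in groups.items()
    ]


# Assumed field names and made-up files, for illustration only.
assets = [
    {"concept": "spring", "file": "spring_a.mp4", "width": 1080, "height": 1920},
    {"concept": "spring", "file": "spring_b.mp4", "width": 1080, "height": 1080},
    {"concept": "demo", "file": "demo_a.mp4", "width": 1080, "height": 1350},
]
drafts = group_variants(assets)
for draft in drafts:
    print(draft["concept"], draft["status"], sorted(draft["variants"]))
```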

Meta ops and performance: read spend, return on ad spend (ROAS), cost per acquisition (CPA), click-through rate (CTR), conversions and purchase value live from Meta Insights. Report at account, campaign, ad set or ad level, broken down by age, gender, country, placement, device, hour or dynamic creative asset. List and update campaigns, ad sets and ads, manage audiences, and check ad identities and account setup without opening Ads Manager.
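
A rough sketch of how these metrics relate when rolled up by a breakdown, assuming the common definitions: ROAS is purchase value over spend, CPA is spend over conversions, and CTR is clicks over impressions. The row fields, the helper name and the numbers are hypothetical, not the Meta Insights response format.

```python
from collections import defaultdict

FIELDS = ("spend", "impressions", "clicks", "conversions", "purchase_value")


def ratio(numerator: float, denominator: float):
    """Return None instead of dividing by zero."""
    return numerator / denominator if denominator else None


def roll_up(rows: list[dict], breakdown: str) -> dict[str, dict]:
    """Hypothetical helper: sum raw counts per group, then derive the ratios."""
    totals = defaultdict(lambda: dict.fromkeys(FIELDS, 0))
    for row in rows:
        for field in FIELDS:
            totals[row[breakdown]][field] += row[field]
    return {
        key: {
            "roas": ratio(t["purchase_value"], t["spend"]),
            "cpa": ratio(t["spend"], t["conversions"]),
            "ctr": ratio(t["clicks"], t["impressions"]),
        }
        for key, t in totals.items()
    }


# Made-up rows with assumed field names.
rows = [
    {"country": "US", "spend": 100, "impressions": 10000, "clicks": 200,
     "conversions": 4, "purchase_value": 300},
    {"country": "US", "spend": 50, "impressions": 5000, "clicks": 40,
     "conversions": 1, "purchase_value": 75},
    {"country": "DE", "spend": 80, "impressions": 4000, "clicks": 60,
     "conversions": 0, "purchase_value": 0},
]
by_country = roll_up(rows, "country")
print(by_country["US"]["roas"], by_country["US"]["cpa"])  # 2.5 30.0
```

Summing first and dividing afterward matters: averaging per-row ROAS or CPA would give a small row the same weight as a large one.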

Creative intelligence: Lena indexes every image and video in your library, whether uploaded or already running in your ad accounts. Search by what a creative shows or says, find look-alikes of a winning ad, or filter by visual tags. For any video, get the spoken and on-screen hook, transcript, overlay text, call to action (CTA), offer, message angle, awareness stage, proof types and pacing. Connect these attributes to performance data to see which hooks, formats and angles win.
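
The listing does not say how look-alikes are scored. As one simple stand-in, the sketch below ranks creatives by Jaccard similarity of their visual tags (shared tags divided by all distinct tags). The technique, tag names, creative IDs and helper names are assumptions for illustration.

```python
def jaccard(a: set[str], b: set[str]) -> float:
    """Shared tags divided by the union of tags; 0.0 if both sets are empty."""
    union = a | b
    return len(a & b) / len(union) if union else 0.0


def look_alikes(winner: str, tags: dict[str, set[str]]) -> list[tuple[str, float]]:
    """Hypothetical helper: rank the other creatives by tag overlap, best first."""
    scores = [
        (name, jaccard(tags[winner], other))
        for name, other in tags.items()
        if name != winner
    ]
    # Drop creatives that share no tags with the winner.
    matches = [pair for pair in scores if pair[1] > 0]
    return sorted(matches, key=lambda pair: pair[1], reverse=True)


# Made-up library with assumed tags.
library = {
    "ad_a": {"ugc", "close-up", "text-overlay", "outdoor"},
    "ad_b": {"ugc", "close-up", "text-overlay"},
    "ad_c": {"studio", "close-up"},
    "ad_d": {"animation"},
}
ranked = look_alikes("ad_a", library)
print(ranked)  # [('ad_b', 0.75), ('ad_c', 0.2)]
```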

Try:

"Build a prospecting campaign with these three creatives."

"Which ads spent the most this week and what was their ROAS?"

"Pause the ad sets with CPA above $40."

"Which hooks drove the lowest CPA in the last 30 days?"

"Find every video where the product appears in the first 3 seconds."

"Find look-alikes of my best-performing ad."
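
To show the logic behind a prompt like "Pause the ad sets with CPA above $40," here is a minimal sketch that only selects candidates and makes no API calls. The field names, helper name and figures are hypothetical, and setting aside ad sets with no conversions is an assumed choice rather than documented behavior.

```python
def split_by_cpa(ad_sets: list[dict], max_cpa: float) -> tuple[list[str], list[str]]:
    """Hypothetical helper: return (names to pause, names to review by hand)."""
    to_pause, to_review = [], []
    for ad_set in ad_sets:
        if ad_set["conversions"] == 0:
            # CPA is undefined without conversions, so leave the call to a person.
            to_review.append(ad_set["name"])
        elif ad_set["spend"] / ad_set["conversions"] > max_cpa:
            to_pause.append(ad_set["name"])
    return to_pause, to_review


# Made-up ad sets with assumed field names.
ad_sets = [
    {"name": "broad", "spend": 500, "conversions": 10},      # CPA 50
    {"name": "retarget", "spend": 300, "conversions": 10},   # CPA 30
    {"name": "interests", "spend": 400, "conversions": 10},  # CPA 40, not above 40
    {"name": "test", "spend": 120, "conversions": 0},        # CPA undefined
]
pause, review = split_by_cpa(ad_sets, max_cpa=40)
print(pause, review)  # ['broad'] ['test']
```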

Tools

  • complete_upload
  • contact_support
  • create_meta_adcreatives
  • create_meta_ads
  • create_meta_adset
  • create_meta_campaign
  • create_meta_custom_audience
  • create_upload_batch
  • create_upload_share_link
  • describe_creative
  • estimate_meta_reach
  • get_brand_research
  • get_meta_actions
  • get_meta_ad_config
  • get_meta_ad_identities
  • get_meta_audience
  • get_meta_insights
  • get_upload_content
  • get_upload_share_link
  • group_aspect_ratio_variants
  • list_ad_accounts
  • list_meta_audiences
  • list_meta_objects
  • list_organization_members

Only use plugins from developers you trust. Anthropic does not control which tools developers make available and cannot verify that they will work as intended or that they won’t change.