Facebook Ads by Markifact

Create, manage and report on Facebook Ads in Claude. Markifact's Facebook Ads MCP (Model Context Protocol) integration builds Facebook and Instagram campaigns, ad sets and ads; manages budgets, bids, audiences and creatives; and pulls Ads Manager reports with breakdowns. Every change waits for your approval.
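
The approval step can be pictured as a queue that sits between a proposed change and the ad account. This is a minimal sketch of that pattern, not Markifact's implementation or API. The names (ApprovalQueue, propose_budget, approve, reject), the sample campaign and the use of budgets in cents are all hypothetical.

```python
from dataclasses import dataclass, field


@dataclass
class ApprovalQueue:
    """Hypothetical approval gate: changes are staged until approved."""

    budgets: dict  # assumption: campaign name -> daily budget in cents
    pending: dict = field(default_factory=dict)  # change id -> (campaign, budget)
    next_id: int = 1

    def propose_budget(self, campaign: str, new_budget: int) -> int:
        """Stage a budget change and return its id; budgets stay untouched."""
        if campaign not in self.budgets:
            raise KeyError(campaign)
        change_id = self.next_id
        self.next_id += 1
        self.pending[change_id] = (campaign, new_budget)
        return change_id

    def approve(self, change_id: int) -> None:
        """Apply a staged change and remove it from the queue."""
        campaign, new_budget = self.pending.pop(change_id)
        self.budgets[campaign] = new_budget

    def reject(self, change_id: int) -> None:
        """Discard a staged change without applying it."""
        del self.pending[change_id]


# Hypothetical campaign with a daily budget of 5000 cents.
queue = ApprovalQueue(budgets={"spring_sale": 5000})

raise_id = queue.propose_budget("spring_sale", 7500)
before_approval = queue.budgets["spring_sale"]  # still 5000
queue.approve(raise_id)
after_approval = queue.budgets["spring_sale"]  # now 7500

cut_id = queue.propose_budget("spring_sale", 1000)
queue.reject(cut_id)  # budget stays at 7500
```

In this sketch, approve is the only method that writes to the budgets, so a proposal that is rejected or never reviewed has no effect on spend.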

  • Developer tier: Verified (verified plugins come from developers whose identity Anthropic has verified)
  • Made by: Markifact
  • Categories: Marketing, APIs

What’s included

  • Markifact: Connects to api.markifact.com

  • facebook-ads: Work with Facebook Ads (Meta Ads Manager, including Instagram ads) through Markifact. Use for Facebook Ads reports, account audits, creative fatigue and wasted spend reviews, audiences, lead forms, an…
  • getting-started: Learn how to use the Markifact plugin to discover and run marketing operations, select connections and accounts, and work with files. Use for onboarding or guidance on the plugin's workflow.

Other plugins

Metricool Social Media Management

Schedule posts, and analyze and manage social media with AI.

Windsor.ai

Report on Instagram, Meta Ads, Google Ads, Google Analytics, Google Search Console, Google Business Profile, YouTube, TikTok, LinkedIn and the rest of Windsor.ai's 350+ sources, and manage ads and posts.

Small Business

Pre-built workflows to help you run and grow your small business. Supports most of the tools you already use. You approve every step that touches money or customers. Install it, then ask Claude to help you get onboarded.

Windsor.ai for Social Media

Analyze and post organic social content across Instagram, Facebook, TikTok, YouTube, LinkedIn, Threads and Google Business Profile. Reply to comments and reviews, and update videos and listings.

Windsor.ai Ads and Marketing Data

Analyze Instagram, Meta Ads (Facebook Ads), Google Ads, Google Analytics 4, YouTube, Search Console, TikTok, Google Business Profile and Facebook Pages in Claude, Cowork and Claude Code through Windsor.ai. It also covers LinkedIn, Shopify, Google Merchant Center, Amazon, Threads, Microsoft Ads, GoHighLevel, HubSpot, Salesforce, Stripe and the rest of Windsor.ai's 350+ sources, and lets you make changes on many of them. Report on campaigns, keywords, search terms, quality score, impression share, ROAS and…

Adspirer

Cross-platform ad management for Google Ads, Meta Ads, TikTok Ads, and LinkedIn Ads. 91 tools for keyword research, campaign creation, performance analysis, and budget optimization.
