Facebook Ads Optimizer - Automations.app

Audit Facebook and Instagram ads, check Meta Pixel and Conversions API (CAPI) tracking, draft creative, and plan Meta Ads improvements on a read-only basis. Includes 10 instruction-only skills.
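
To illustrate what a Pixel and Conversions API check might look for, here is a minimal sketch that compares browser and server copies of the same event. It is not part of the plugin, whose skills are instruction-only. It assumes that copies are matched on event name plus event ID. The `check_events` function, the row keys (`source`, `event_name`, `event_id`, `value`), and the sample rows are hypothetical.

```python
from collections import defaultdict


def check_events(events):
    """Compare browser (Pixel) and server (CAPI) copies of each event.

    Assumption: each row is a dict with the hypothetical keys "source"
    ("pixel" or "capi"), "event_name", "event_id", and "value".
    """
    report = {
        "missing_id": 0,
        "pixel_only": [],
        "capi_only": [],
        "value_mismatch": [],
        "repeated": [],
    }
    groups = defaultdict(lambda: {"pixel": [], "capi": []})

    for event in events:
        if not event.get("event_id"):
            # Without an ID, this sketch cannot match the row to its counterpart.
            report["missing_id"] += 1
            continue
        # Assumption: copies of one event share the same name and ID.
        key = (event["event_name"], event["event_id"])
        groups[key][event["source"]].append(event["value"])

    for key, copies in groups.items():
        pixel, capi = copies["pixel"], copies["capi"]
        if not capi:
            report["pixel_only"].append(key)
        elif not pixel:
            report["capi_only"].append(key)
        elif set(pixel) != set(capi):
            # Both channels sent the event but disagree on its value.
            report["value_mismatch"].append(key)
        if len(pixel) > 1 or len(capi) > 1:
            # One channel sent the same event more than once.
            report["repeated"].append(key)
    return report


# Hypothetical placeholder rows, not real account data.
sample = [
    {"source": "pixel", "event_name": "Purchase", "event_id": "a1", "value": 40.0},
    {"source": "capi", "event_name": "Purchase", "event_id": "a1", "value": 40.0},
    {"source": "pixel", "event_name": "Purchase", "event_id": "a2", "value": 25.0},
    {"source": "capi", "event_name": "Purchase", "event_id": "a2", "value": 30.0},
    {"source": "pixel", "event_name": "Purchase", "event_id": "a3", "value": 10.0},
    {"source": "pixel", "event_name": "Purchase", "event_id": "a3", "value": 10.0},
    {"source": "capi", "event_name": "Purchase", "event_id": None, "value": 15.0},
]
print(check_events(sample))
```

The function only reads the rows it is given and returns a report, so each finding is left for a person to review.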

What’s included

  • facebook-ads-account-audit: Audit Meta/Facebook Ads Manager exports for performance changes, funnel problems, and priorities. Use when diagnosing rising CPA, lower ROAS, or weaker lead quality.
  • facebook-ads-action-plan: Turn a Meta Ads audit into a prioritized, review-only action plan with evidence, decision thresholds, owners, and next checks.
  • facebook-ads-audience-placements: Analyze Meta ad-set audiences, Advantage+ controls, and placement breakdowns without proposing sensitive targeting or changing campaigns.
  • facebook-ads-budget-bidding: Review Meta Ads spend pacing, cost targets, delivery constraints, and proposed reallocations; no account or budget changes.
  • facebook-ads-conversion-qa: Review Meta Pixel/CAPI event coverage, duplicate events, diagnostics, purchase values, and measurement discrepancies. Use owner-provided evidence only.
  • facebook-ads-creative-copy: Draft evidence-based Facebook and Instagram ads, primary text, headlines, descriptions, and briefs. Use for Meta ads, Reels, Stories, and creative iterations.
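
The arithmetic behind rising CPA, lower ROAS, and spend pacing can be sketched as follows. This is an illustration rather than the plugin's own logic. It assumes CPA is spend divided by conversions, ROAS is revenue divided by spend, and the budget is meant to be spent evenly across the period. The names `Period`, `audit`, and `pacing`, the 10% tolerance, and the sample figures are hypothetical.

```python
from dataclasses import dataclass


@dataclass(frozen=True)
class Period:
    """Hypothetical totals for one reporting period of an export."""

    spend: float
    conversions: int
    revenue: float

    @property
    def cpa(self):
        # Undefined when there are no conversions.
        return self.spend / self.conversions if self.conversions else None

    @property
    def roas(self):
        # Undefined when nothing was spent.
        return self.revenue / self.spend if self.spend else None


def audit(previous, current, tolerance=0.10):
    """Flag changes larger than tolerance (assumed decision threshold)."""
    flags = []
    if current.spend and not current.conversions:
        flags.append("spend with no conversions")
    if previous.cpa and current.cpa is not None:
        rise = current.cpa / previous.cpa - 1
        if rise > tolerance:
            flags.append(f"CPA up {rise:.0%}")
    if previous.roas and current.roas is not None:
        drop = 1 - current.roas / previous.roas
        if drop > tolerance:
            flags.append(f"ROAS down {drop:.0%}")
    return flags


def pacing(spent, budget, days_elapsed, days_total):
    """Return actual spend divided by expected spend to date.

    Assumption: the budget is spread evenly and days_elapsed is positive.
    """
    expected = budget * days_elapsed / days_total
    return spent / expected


# Hypothetical placeholder figures, not real account data.
before = Period(spend=1000.0, conversions=50, revenue=3000.0)
after = Period(spend=1200.0, conversions=40, revenue=2400.0)
print(audit(before, after))           # ['CPA up 50%', 'ROAS down 33%']
print(pacing(600.0, 3000.0, 10, 30))  # 0.6
```

A pacing ratio below 1 means spend is behind the even schedule, and a ratio above 1 means it is ahead. Both functions return findings only and change no budgets.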

Other plugins

Small Business

Pre-built small business workflows to help you run and grow your business. Supports most of the tools you already use. You approve every step that touches money or customers. Install it, then ask Claude to help you get onboarded.

Canva

Auto-connect

Search, create, autofill, and export Canva designs

Figma

Auto-connect

Generate diagrams and better code from Figma context

Shopify

Build, manage, and analyze your Shopify store

Frontend Design

Frontend design skill for UI/UX implementation

vidIQ

Research and create for YouTube, Instagram & TikTok
