Facebook Posts Skills - Automations.app

12 Agent Skills for organic Facebook Page posts, covering editorial briefs, captions, calendars, link previews, accessible visuals, approval packets, post inventory, insights, format reviews, comment drafts, experiments and weekly reports.

What’s included

  • facebook-post-approval-packet: Prepare an exact organic Facebook Page post handoff that a human can review and publish in their authorized composer. For organic Page posts only; not Ads, Reels or publishing.
  • facebook-post-community-response-triage: Triage supplied comments on owned organic Facebook Page posts and draft human-reviewed, privacy-respecting replies. For organic Page posts only; not Ads, Reels or publishing.
  • facebook-post-content-calendar: Plan a realistic organic Facebook Page calendar with themes, timing hypotheses, owners and dependencies. For organic Page posts only; not Ads, Reels or publishing.
  • facebook-post-copy-variants: Write native organic Facebook Page post captions with clear hooks, specific proof and a truthful call to action. For organic Page posts only; not Ads, Reels or publishing.
  • facebook-post-editorial-brief: Turn a business goal into a focused organic Facebook Page post brief with one reader outcome and measurable evidence. For organic Page posts only; not Ads, Reels or publishing.
  • facebook-post-format-performance-review: Compare organic Facebook Page post formats and themes fairly using matched observation age and explicitly scoped outcomes. For organic Page posts only; not Ads, Reels or publishing.
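
The "matched observation age" idea behind facebook-post-format-performance-review can be illustrated with a minimal sketch. It assumes the phrase means measuring every post at the same number of days after publishing, and it scopes the outcome to link clicks divided by reach. The Post type, the click_rate_by_format function, the choice of metric and the sample numbers are all hypothetical; they are not taken from the skill or from any Facebook API.

```python
from collections import defaultdict
from dataclasses import dataclass
from statistics import median


@dataclass
class Post:
    # Hypothetical record, not a real Facebook or skill schema.
    post_format: str
    # Assumed shape: age in days -> cumulative (link_clicks, reach).
    snapshots: dict


def click_rate_by_format(posts, age_days):
    """Hypothetical helper: return {format: (median click rate, sample size)}."""
    rates = defaultdict(list)
    for post in posts:
        snapshot = post.snapshots.get(age_days)
        if snapshot is None:
            continue  # Not observed at this age, so it is left out.
        clicks, reach = snapshot
        if reach > 0:  # Skip zero reach to avoid dividing by zero.
            rates[post.post_format].append(clicks / reach)
    return {fmt: (median(values), len(values)) for fmt, values in rates.items()}


# Placeholder numbers for illustration only, not real results.
posts = [
    Post("photo", {2: (10, 400), 7: (20, 1000)}),
    Post("photo", {7: (40, 1000)}),
    Post("link", {7: (50, 1000), 30: (90, 1500)}),
    Post("link", {2: (30, 300)}),  # Too new for a 7-day comparison.
]

print(click_rate_by_format(posts, age_days=7))
```

Fixing the age keeps a two-day-old post from being judged against a month-old one, and reporting the sample size next to the median shows when a format has too few posts to support a conclusion.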