FactSet AI-Ready Data

Access institutional-quality financial data and analytics

Access comprehensive financial data and analytics through AI-powered tools. Bring FactSet global prices, fundamental analysis, earnings estimates, and research insights into Claude to enhance your financial analysis, earnings estimates, and investment research with trusted, institutional-quality data.

Tools

  • FactSet_CalendarEvents
  • FactSet_EntityReference
  • FactSet_EstimatesConsensus
  • FactSet_Fundamentals
  • FactSet_FundsETF
  • FactSet_FundsScreener
  • FactSet_GeoRev
  • FactSet_GlobalPrices
  • FactSet_MergersAcquisitions
  • FactSet_Metrics
  • FactSet_Ownership
  • FactSet_People
  • FactSet_PrivateEquityVC
  • FactSet_RBICS
  • FactSet_SupplyChain
  • FactSet_UnstructuredContent
  • FactSet_CompanyScreener
  • FactSet_TermsConditions
  • FactSet_PrivateCompany
  • FactSet_DebtCapitalStructure
  • FactSet_Macroeconomics
  • FactSet_QFL
  • FactSet_BondPrices
  • FactSet_CorporateActivismGovernance

Only use plugins from developers you trust. Anthropic does not control which tools developers make available and cannot verify that they will work as intended or that they won’t change.

Stripe

Payment processing and financial infrastructure tools

By Stripe

[Retiring] Intuit QuickBooks

Retiring January 2027. Send QuickBooks invoices, estimates, and payment links; get reports, bills, customers, leads, payroll, benchmarks, and loans. Move to Intuit QuickBooks to keep working in Claude.

By Intuit QuickBooks

Bigdata.com

Financial news, SEC filings, earnings call transcripts, fundamentals, sentiment, market data and stock research for AI, with every answer cited. The sources that move markets.

By RavenPack

PitchBook Premium

PitchBook data, embedded in the way you work.

By PitchBook

Financial Datasets

Access stock market data

By Financial Datasets, Inc.

Quartr

Financial data and AI infrastructure for company research.

By Quartr
