Fakechat

Localhost iMessage-style web chat for Claude Code: a test surface that supports file uploads and edits. No tokens, no access control.

  • Installs: 7,896

Localhost web chat for testing the channel notification flow. No tokens, no access control, no third-party service.
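
To make "no tokens, no access control" concrete, here is a minimal sketch of a localhost chat backend that accepts, lists, and edits messages without authenticating anyone. It is not Fakechat's code: the /messages routes, the JSON fields, and the names route, Handler, and make_server are all hypothetical, and file upload and the channel notification flow are left out.

```python
import json
from http.server import BaseHTTPRequestHandler, HTTPServer

# Loopback only: the bind address is the sole barrier in this sketch.
HOST = "127.0.0.1"

# In-memory history; a message's id is its index in this list.
messages = []


def route(method, path, body):
    """Return (status, payload). Routes and fields are hypothetical.

    No token or credential is checked on any branch.
    """
    parts = path.strip("/").split("/")
    if parts == ["messages"] and method == "GET":
        return 200, messages
    if parts == ["messages"] and method == "POST":
        msg = {"id": len(messages), "text": body.get("text", ""), "edited": False}
        messages.append(msg)
        return 201, msg
    if len(parts) == 2 and parts[0] == "messages" and method == "PUT":
        # Edit in place when the id refers to an existing message.
        if parts[1].isdecimal() and int(parts[1]) < len(messages):
            msg = messages[int(parts[1])]
            msg.update(text=body.get("text", ""), edited=True)
            return 200, msg
    return 404, {"error": "not found"}


class Handler(BaseHTTPRequestHandler):
    """Decode the JSON request, call route(), and encode the JSON reply."""

    def _serve(self):
        length = int(self.headers.get("Content-Length", 0))
        body = json.loads(self.rfile.read(length)) if length else {}
        status, payload = route(self.command, self.path, body)
        data = json.dumps(payload).encode()
        self.send_response(status)
        self.send_header("Content-Type", "application/json")
        self.send_header("Content-Length", str(len(data)))
        self.end_headers()
        self.wfile.write(data)

    do_GET = do_POST = do_PUT = _serve


def make_server(port):
    """Bind to loopback on the given port without starting the serve loop."""
    return HTTPServer((HOST, port), Handler)
```

Calling make_server(8000).serve_forever() starts it (port 8000 is an arbitrary choice). Binding to 127.0.0.1 keeps other machines from connecting directly, but any process on the same machine can still post or edit messages, which is why this design suits a test surface only.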

Other plugins

Frontend Design

Frontend design skill for UI/UX implementation.

Superpowers

Core skills library for Claude Code: test-driven development (TDD), debugging, collaboration patterns, and proven techniques.

Code Review

Automated code review for pull requests, using multiple specialized agents with confidence-based scoring.

Context7

Upstash Context7 MCP server for up-to-date documentation lookup. Connects to Context7's hosted remote MCP server (https://mcp.context7.com/mcp) to pull version-specific documentation and code examples directly from source repositories into your LLM context. No local Node.js or npx is required. Authenticate with Context7 when prompted.

Code Simplifier

Agent that simplifies and refines code for clarity, consistency, and maintainability while preserving functionality.

Playwright

Browser automation and end-to-end testing MCP server by Microsoft. Enables Claude to interact with web pages, take screenshots, fill forms, click elements, and perform automated browser testing workflows.
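
The Context7 entry above needs no local Node.js or npx because the client connects to a URL instead of launching a process. A minimal sketch of such a configuration follows. Only the URL comes from this page; the mcpServers, type, and url keys, the "http" transport value, and the server name context7 are assumptions about an .mcp.json-style layout, not the plugin's published configuration.

```python
import json

# Assumed .mcp.json-style layout; only the URL is taken from the listing.
config = {
    "mcpServers": {
        "context7": {  # hypothetical server name
            "type": "http",  # assumed transport for a remote server
            "url": "https://mcp.context7.com/mcp",
        }
    }
}

# Serialize to the JSON text a config file would contain.
config_json = json.dumps(config, indent=2)
print(config_json)
```

The entry holds no command to run and no credentials, consistent with authentication happening when Context7 prompts for it.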