Fantastical

Read events and tasks, create new items, make basic edits, and delete items from Fantastical for Mac.

Tools

  • queryCalendars
  • queryCalendarItems
  • createCalendarItem
  • deleteCalendarItem
  • modifyCalendarItem

Only use plugins from developers you trust. Anthropic does not control which tools developers make available and cannot verify that they will work as intended or that they won’t change.

Other plugins

Google Drive

Search, read, and upload files instantly

By Google

Gmail

Draft replies, summarize threads, and search your inbox

By Google

Google Calendar

Manage your schedule and coordinate meetings effortlessly

By Google

Microsoft 365

Access SharePoint, OneDrive, Outlook, and Teams directly in Claude

By Anthropic

Canva

Auto-connect

Search, create, autofill, and export Canva designs

By Canva

Slack

Auto-connect

Send messages, create canvases, and fetch Slack data

By Slack
