Faraday

Get the context you need to engage your customers effectively

Faraday is a customer context platform. This connector lets Claude configure and operate your Faraday account in natural language, from initial setup through deployment.

With it, Claude can:

- **Ingest** customer, order, and event data by wiring up Connections (warehouses, cloud storage, SaaS sources, hosted CSVs) and Datasets that map source columns into per-person Traits and event Streams.
- **Define populations** as Cohorts built from behavioral and demographic predicates, drawing on Faraday's consumer-data catalog.
- **Model behavior** by training Outcomes (propensity models for churn, conversion, LTV, lead scoring), discovering Persona Sets, and building Recommenders.
- **Deliver** per-person fields and predictions by assembling Scopes (population + payload) and Targets that send them to your destinations (ad platforms, ESPs, CRMs/CDPs, data warehouses, files, or webhooks).
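
To see how these resources fit together, here is a minimal in-memory sketch of the flow from ingestion to delivery. It does not call Faraday: the column names, data shapes, helper functions, and sample rows are all hypothetical, and a fixed formula stands in for a trained Outcome.

```python
import csv
import io
from dataclasses import dataclass, field

# Assumption: every name and shape below is illustrative, not Faraday's schema.

@dataclass
class Person:
    id: str
    traits: dict = field(default_factory=dict)   # per-person Traits
    orders: list = field(default_factory=list)   # one event Stream

def ingest(rows):
    """Dataset step: map source columns to a Trait and an event Stream."""
    people = {}
    for row in rows:
        person = people.setdefault(row["email"], Person(row["email"]))
        person.traits["state"] = row["state"]
        person.orders.append(row["total"])
    return list(people.values())

def repeat_buyer_in_vt(person):
    """Cohort step: one demographic and one behavioral predicate."""
    return person.traits["state"] == "VT" and len(person.orders) >= 2

def placeholder_score(person):
    """Stand-in for an Outcome: a fixed formula, not a trained model."""
    return min(1.0, len(person.orders) / 4)

def build_scope(people, cohort, payload):
    """Scope step: population (cohort) + payload (named per-person fields)."""
    return [
        {"id": p.id, **{name: fn(p) for name, fn in payload.items()}}
        for p in people if cohort(p)
    ]

def to_csv(records, columns):
    """Target step: render the scope as CSV text for a file destination."""
    buffer = io.StringIO()
    writer = csv.DictWriter(buffer, fieldnames=columns, lineterminator="\n")
    writer.writeheader()
    writer.writerows(records)
    return buffer.getvalue()

rows = [  # made-up sample data
    {"email": "a@example.com", "state": "VT", "total": 30},
    {"email": "a@example.com", "state": "VT", "total": 45},
    {"email": "b@example.com", "state": "NY", "total": 20},
]
payload = {"state": lambda p: p.traits["state"], "score": placeholder_score}
scope = build_scope(ingest(rows), repeat_buyer_in_vt, payload)
output = to_csv(scope, ["id", "state", "score"])
print(output)
```

Keeping the population separate from the payload means the same Cohort can be paired with different fields for different destinations.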

Every tool operates only within the Faraday account you authenticate as, over Faraday's own first-party API. Read tools (`list_*`, `get_*`) return configuration and statistics; write tools (`create_*`, `update_*`, `delete_*`) change your account. Catalog and configuration reads return field metadata and counts, not raw consumer records.
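
Because the prefix signals whether a tool changes state, a review step can sort tool calls by name alone. The sketch below shows one way to do that; the `needs_confirmation` helper and its policy are hypothetical and not part of the connector.

```python
# Read prefixes as described for this connector.
READ_PREFIXES = ("list_", "get_")

def needs_confirmation(tool_name: str) -> bool:
    """Hypothetical policy: confirm anything that is not a known read tool."""
    # Assumption: names outside the read prefixes may change the account.
    return not tool_name.startswith(READ_PREFIXES)

tools = ["get_account", "create_cohort", "delete_upload", "archive_resource"]
to_confirm = [name for name in tools if needs_confirmation(name)]
print(to_confirm)  # ['create_cohort', 'delete_upload', 'archive_resource']
```

Allow-listing the read prefixes is the more cautious choice here, since tools such as `archive_resource` and `force_update_resource` match none of the three write prefixes and would slip past a check that looked only for those.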

Authentication is OAuth 2.0: on first use, Claude opens a browser so you can sign in to Faraday and authorize access. No API keys are stored in Claude.

Requires a Faraday account. Learn more at https://faraday.ai.

Tools

  • archive_resource
  • archive_use_case
  • create_account
  • create_attribute
  • create_cohort
  • create_connection
  • create_dataset
  • create_market_opportunity_analysis
  • create_outcome
  • create_persona_set
  • create_place
  • create_recommender
  • create_scope
  • create_stream
  • create_target
  • create_trait
  • create_upload
  • create_use_case
  • create_webhook_endpoint
  • delete_resource
  • delete_upload
  • delete_webhook_endpoint
  • force_update_resource
  • get_account

Only use plugins from developers you trust. Anthropic does not control which tools developers make available and cannot verify that they will work as intended or that they won’t change.
