Fastly Agent Toolkit

Fastly development tools and platform skills

  • Made by Fastly
  • Installs 3,141

A collection of six specialized skills that give your coding agent deep knowledge of the Fastly edge cloud platform. Together they cover the full Fastly development lifecycle: writing and linting VCL, running Compute applications locally, and managing services, caching, security, and deployment via the Fastly CLI and API.

The toolkit includes skills for:

  • Fastly platform knowledge (services, caching, WAF, TLS, DDoS, purging, and API usage)
  • Fastly CLI operations
  • Falco (VCL linting, testing, simulation, and formatting)
  • Viceroy (local WASM-based Compute execution and testing for Rust projects)
  • Fastlike (Go-based local Compute execution)
  • XVCL (a VCL transpiler with metaprogramming features like loops, constants, and macros)

Each skill provides curated reference documentation that the agent consults when working on Fastly projects, helping it avoid common pitfalls like VCL scope violations, incorrect Vary header placement, missing local_server configuration, and deprecated syntax.
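
To make two of these pitfalls concrete, here is a minimal VCL sketch of variable scope and Vary placement. It is an illustration, not an excerpt from the skills' reference documentation, and it assumes a hypothetical service whose responses differ by the Accept-Language request header.

```vcl
sub vcl_fetch {
#FASTLY fetch

  # Scope: beresp.* (the backend response) is available here in vcl_fetch.
  # Referencing it in vcl_recv, before any backend response exists, would
  # be a scope violation.

  # Assumption: this hypothetical service varies content by Accept-Language.
  if (!beresp.http.Vary) {
    # The origin sent no Vary header, so create one.
    set beresp.http.Vary = "Accept-Language";
  } else if (beresp.http.Vary !~ "(?i)Accept-Language") {
    # Append rather than overwrite, keeping values the origin already set.
    set beresp.http.Vary = beresp.http.Vary + ", Accept-Language";
  }

  return(deliver);
}
```

Placement matters because vcl_fetch runs before the object is stored in the cache. Setting the same header on resp in vcl_deliver would change what the client receives, but not how that node stores and matches cached variants.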

How to use

Install individual skills based on your workflow — for example, add the falco and viceroy skills if you're developing Fastly Compute apps in Rust. Once installed, skills activate automatically based on context. Try prompts like: "Lint my VCL files and fix any errors", "Set up a local Viceroy dev server for this Compute app", "Configure a new Fastly service with caching and WAF rules", "Transpile my XVCL files to VCL and test them with Falco", or "Help me set up logging endpoints and purge strategies for this Fastly service".
