Fastmail

An MCP server for Fastmail customers and accounts

MCP (Model Context Protocol) is an open standard, not tied to any one AI provider, that defines how AI clients talk to external data and tools. Think of it as another API sitting alongside IMAP, CalDAV, and CardDAV, except that instead of being designed for mail, calendar, or contacts apps, it’s designed for AI models to use directly.
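
To give a feel for what that looks like on the wire, here is a minimal sketch of how a client might ask an MCP server which tools it offers. MCP messages are JSON-RPC 2.0, and `tools/list` is the standard method for this. The helper functions and the sample response are hypothetical, and the sketch leaves out the connection, authentication, the initial handshake, and pagination.

```python
import json


def tools_list_request(request_id: int) -> str:
    """Hypothetical helper: serialize a JSON-RPC 2.0 request for the tool list."""
    return json.dumps({"jsonrpc": "2.0", "id": request_id, "method": "tools/list"})


def tool_names(raw_response: str) -> list[str]:
    """Hypothetical helper: extract the tool names from a tools/list response."""
    response = json.loads(raw_response)
    # A JSON-RPC response carries either "result" or "error".
    if "error" in response:
        raise RuntimeError(response["error"]["message"])
    return [tool["name"] for tool in response["result"]["tools"]]


# Assumption: a made-up, trimmed response, not real server output.
sample_response = json.dumps({
    "jsonrpc": "2.0",
    "id": 1,
    "result": {
        "tools": [
            {"name": "list_folders", "inputSchema": {"type": "object"}},
            {"name": "search_email", "inputSchema": {"type": "object"}},
        ]
    },
})

print(tools_list_request(1))
print(tool_names(sample_response))
```

Because each tool comes with an input schema, the client can discover what a server offers at runtime instead of having it hard-coded.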

If you point Claude at our MCP server, you can ask it things like “what’s on my calendar tomorrow?”, “draft a reply to Sarah’s email about the Q3 budget”, or “find my dentist’s address in my contacts”, and it will carry out those requests against your real Fastmail account.

Tools

  • add_to_note
  • archive_email
  • compose_event
  • create_contact
  • create_event
  • create_note
  • delete_contact
  • delete_email
  • delete_event
  • delete_note
  • draft_email
  • list_calendars
  • list_folders
  • list_identities
  • read_email
  • read_note
  • read_thread
  • rsvp_event
  • search_contacts
  • search_email
  • search_events
  • search_notes
  • search_org_contacts
  • set_memo

Only use plugins from developers you trust. Anthropic does not control which tools developers make available and cannot verify that they will work as intended or that they won’t change.

Other plugins

ClickUp

Auto-connect

Project management & collaboration for teams & agents

By ClickUp

Wispr Flow

Auto-connect

Your meetings, notes, and tasks from Wispr Flow, now available as native context for Claude

By Wispr Flow

Gmail

Draft replies, summarize threads, & search your inbox

By Google

Microsoft 365

Access SharePoint, OneDrive, Outlook, and Teams directly in Claude

By Anthropic

Slack

Auto-connect

Send messages, create canvases, and fetch Slack data

By Slack

Notion

Auto-connect

Connect your Notion workspace to search, update, and power workflows across tools

By Notion
