Fathom – Your Meeting Intelligence Layer

Your meeting notes, transcripts, and context – now part of every Claude conversation

Access your meeting summaries, transcripts, and action items so you can ask questions and build deliverables grounded in what was actually said on your calls. No copy-pasting summaries. No context switching. Just better outputs, faster.

Tools

  • get_identity
  • list_teams
  • list_meetings
  • get_meeting_summary
  • get_meeting_transcript
  • find_person
  • search_meetings

Only use plugins from developers you trust. Anthropic does not control which tools developers make available and cannot verify that they will work as intended or that they won’t change.

Notion

Auto-connect

Connect your Notion workspace to search and update its content and power workflows across tools.

By Notion

Granola

Auto-connect

The AI notepad for meetings, now in Claude. Ask about your notes, transcripts, and meeting context.

By Granola

Zoom for Claude

Auto-connect

Search, recap, and act on your Zoom meetings.

By Zoom

Wispr Flow

Auto-connect

Your meetings, notes, and tasks from Wispr Flow, now native context for Claude.

By Wispr Flow

Plaud

Search and extract insights from your Plaud recordings.

By Plaud

Fireflies

Search, summarize, and act on your Fireflies meetings, and put Fred, the Fireflies AI assistant, to work across every call.

By Fireflies AI Corp
