Fax.Plus

Send and receive faxes securely from Claude

Fax.Plus brings secure, cloud-based faxing to Claude. Send faxes with attachments, check delivery status, and view received faxes, all through natural conversation. Trusted by healthcare, legal, and financial teams in 180+ countries, Fax.Plus handles compliant document transmission without a fax machine. Whether you're sending a signed contract, a patient referral, or an insurance form, you can manage your faxes directly from Claude without switching apps.

Tools

  • bulk-update-faxes
  • bulk-update-outbox-faxes
  • create-contact
  • create-contact-group
  • delete-contact
  • delete-contact-group
  • delete-fax
  • delete-outbox-fax
  • get-fax
  • get-fax-report
  • get-fax-thumbnail
  • get-file
  • get-file-page
  • get-member-details
  • get-number
  • get-outbox-fax
  • get-token-info
  • get-user
  • list-contact-groups
  • list-contacts
  • list-faxes
  • list-members
  • list-numbers
  • list-outbox-faxes
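
The tool names follow a verb-noun pattern, so they can be sorted by the kind of action they appear to perform. Here is a minimal sketch, assuming the verb in each name reflects its behavior: "get" and "list" are assumed to only read data, and every other verb is assumed to change it. The tool names come from the list above. The helpers verb_of, group_by_verb, and needs_confirmation are hypothetical and are not part of Fax.Plus or Claude.

```python
from collections import defaultdict

# Tool names copied from the Fax.Plus listing.
TOOLS = [
    "bulk-update-faxes", "bulk-update-outbox-faxes",
    "create-contact", "create-contact-group",
    "delete-contact", "delete-contact-group", "delete-fax", "delete-outbox-fax",
    "get-fax", "get-fax-report", "get-fax-thumbnail", "get-file",
    "get-file-page", "get-member-details", "get-number", "get-outbox-fax",
    "get-token-info", "get-user",
    "list-contact-groups", "list-contacts", "list-faxes", "list-members",
    "list-numbers", "list-outbox-faxes",
]

# Assumption: these verbs only read data. This is inferred from the names alone.
READ_ONLY_VERBS = {"get", "list"}


def verb_of(tool: str) -> str:
    """Hypothetical helper: return the action word, skipping a 'bulk' prefix."""
    parts = tool.split("-")
    return parts[1] if parts[0] == "bulk" else parts[0]


def group_by_verb(tools: list) -> dict:
    """Hypothetical helper: map each verb to the tools that use it."""
    groups = defaultdict(list)
    for tool in tools:
        groups[verb_of(tool)].append(tool)
    return dict(groups)


def needs_confirmation(tool: str) -> bool:
    """Hypothetical helper: flag any tool whose verb is not assumed read-only."""
    return verb_of(tool) not in READ_ONLY_VERBS


if __name__ == "__main__":
    # Print each verb with the number of tools that use it.
    for verb, names in group_by_verb(TOOLS).items():
        print(verb, len(names))
```

Under that assumption, 16 of the 24 tools only read data and 8 (update, create, delete) change it. Listing the read-only verbs, rather than the risky ones, means a tool with an unfamiliar verb is flagged by default.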

Only use plugins from developers you trust. Anthropic does not control which tools developers make available and cannot verify that they will work as intended or that they won’t change.

Other plugins

Wispr Flow

Auto-connect

Your meetings, notes, and tasks from Wispr Flow, now native context for Claude.

By Wispr Flow

Notion

Auto-connect

Connect your Notion workspace to search it, update it, and power workflows across tools.

By Notion

Atlassian

Auto-connect

Search, read, and update Jira, Confluence, Bitbucket, Loom, and other Atlassian apps with your existing Atlassian permissions.

By Atlassian

HubSpot

Auto-connect

CRM context for every answer, insight, and action.

By HubSpot

Linear

Auto-connect

Manage issues, projects, and team workflows in Linear.

By Linear (Linear Orbit, Inc.)

Granola

Auto-connect

The AI notepad for meetings, now in Claude. Ask about your notes, transcripts, and meeting context.

By Granola
