FeatPaper
Anthropic verified
Create documents and reports as desktop and mobile PDFs and register them on FeatPaper. You can create documents and download files without logging in; registering uploads requires a login.
- Made by FeatPaper
Other plugins
Frontend Design
Anthropic verified
Frontend design skill for UI/UX implementation.
Superpowers
Anthropic verified
Core skills library for Claude Code: TDD, debugging, collaboration patterns, and proven techniques.
Code Review
Anthropic verified
Automated code review for pull requests using multiple specialized agents with confidence-based scoring.
Context7
Anthropic verified
Upstash Context7 MCP server for up-to-date documentation lookup. Connects to Context7's hosted remote MCP server (https://mcp.context7.com/mcp) to pull version-specific documentation and code examples directly from source repositories into your LLM context. No local Node.js or npx is required. Authenticate with Context7 when prompted.
Code Simplifier
Anthropic verified
Agent that simplifies and refines code for clarity, consistency, and maintainability while preserving functionality.
Playwright
Anthropic verified
Browser automation and end-to-end testing MCP server by Microsoft. Enables Claude to interact with web pages, take screenshots, fill forms, click elements, and perform automated browser testing workflows.
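
The Context7 entry needs no local Node.js or npx because the client connects to a hosted URL instead of launching a local process. A minimal sketch of what a client-side registration for such a server could look like follows. Only the URL comes from the listing; the helper `remote_mcp_config`, the server name `context7`, and the `mcpServers`, `type`, and `url` keys are assumptions, not the plugin's confirmed configuration.

```python
import json

# Hosted endpoint given in the Context7 entry.
CONTEXT7_URL = "https://mcp.context7.com/mcp"


def remote_mcp_config(name: str, url: str) -> str:
    """Hypothetical helper: return JSON text registering one remote MCP server."""
    # Assumption: the client reads an "mcpServers" map whose remote entries
    # use "type" and "url" keys. No local command appears in the entry.
    entry = {"type": "http", "url": url}
    return json.dumps({"mcpServers": {name: entry}}, indent=2)


# "context7" is an assumed, user-chosen server name.
config_text = remote_mcp_config("context7", CONTEXT7_URL)
print(config_text)
```

The sketch stores no credentials, since the listing says authentication happens when Context7 prompts for it. Check your MCP client's documentation for the exact key names it expects.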