Feature Dev

Comprehensive feature development workflow with specialized agents for codebase exploration, architecture design, and quality review

  • Installs: 256,017

A structured 7-phase workflow for building features systematically. Instead of starting with code, you are guided through understanding the existing codebase, clarifying requirements, designing the architecture, and reviewing quality before and after implementation.

The plugin deploys three specialized agents:

  • code-explorer traces execution paths and maps architecture layers to understand existing patterns.
  • code-architect proposes multiple implementation approaches with clear trade-offs.
  • code-reviewer catches bugs, security issues, and convention violations with confidence-scored findings.
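
To illustrate why confidence scores are useful, here is a minimal sketch of how scored review findings could be filtered and ranked. It is not the plugin's implementation: the Finding record, the triage helper, and the sample findings are all made up for illustration. The 0-100 scale and the threshold of 80 are the values that the Code Review plugin documents.

```python
from dataclasses import dataclass


@dataclass(frozen=True)
class Finding:
    """Hypothetical review finding (not the plugin's real data model)."""
    category: str    # e.g. "bug", "security", or "convention"
    message: str
    confidence: int  # 0-100 scale, as in the Code Review plugin


def triage(findings, threshold=80):
    """Hypothetical helper: drop low-confidence findings, rank the rest.

    The default threshold of 80 matches the Code Review plugin's default.
    """
    kept = [f for f in findings if f.confidence >= threshold]
    return sorted(kept, key=lambda f: f.confidence, reverse=True)


# Invented sample findings, for illustration only.
findings = [
    Finding("convention", "Function name breaks the local naming style", 55),
    Finding("bug", "Token expiry is never checked", 85),
    Finding("security", "OAuth state parameter is not validated", 95),
]

for finding in triage(findings):
    print(f"[{finding.confidence}] {finding.category}: {finding.message}")
```

With this threshold, the security and bug findings surface in that order and the convention finding is held back. Lowering the threshold shows more findings at the cost of more likely false positives.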

How to use: Run /feature-dev followed by a description of what you want to build, for example /feature-dev Add user authentication with OAuth. You can also run /feature-dev on its own to start the guided workflow. The plugin walks you through seven phases: discovery, codebase exploration, clarifying questions, architecture design, implementation, quality review, and a final summary.
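
The two ways of invoking the command and the order of the phases can be modeled roughly as follows. This is a sketch, not the plugin's code: the Phase enum and the parse_command and next_phase helpers are hypothetical, the strictly linear progression is an assumption, and the agent-to-phase mapping is inferred from the agent descriptions.

```python
from enum import IntEnum
from typing import Optional


class Phase(IntEnum):
    """Hypothetical enum of the seven phases, in the order listed."""
    DISCOVERY = 1
    CODEBASE_EXPLORATION = 2
    CLARIFYING_QUESTIONS = 3
    ARCHITECTURE_DESIGN = 4
    IMPLEMENTATION = 5
    QUALITY_REVIEW = 6
    SUMMARY = 7


# Assumption: mapping inferred from what each agent is described as doing.
AGENT_FOR_PHASE = {
    Phase.CODEBASE_EXPLORATION: "code-explorer",
    Phase.ARCHITECTURE_DESIGN: "code-architect",
    Phase.QUALITY_REVIEW: "code-reviewer",
}


def parse_command(line: str) -> Optional[str]:
    """Hypothetical parser: return the description, or None if it is omitted."""
    command, _, description = line.strip().partition(" ")
    if command != "/feature-dev":
        raise ValueError(f"unexpected command: {command!r}")
    return description.strip() or None


def next_phase(current: Phase) -> Optional[Phase]:
    """Assumes a linear flow; returns None once the summary is reached."""
    return Phase(current + 1) if current < Phase.SUMMARY else None


feature = parse_command("/feature-dev Add user authentication with OAuth")
print(f"Feature: {feature}")

# Walk the phases in order, showing the inferred agent where there is one.
phase: Optional[Phase] = Phase.DISCOVERY
while phase is not None:
    print(phase.value, phase.name, AGENT_FOR_PHASE.get(phase, "-"))
    phase = next_phase(phase)
```

The ordering carries the main idea: implementation is the fifth phase, reached only after exploration, clarification, and design.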

Other plugins

Frontend Design

Frontend design skill for UI/UX implementation

Superpowers

Core skills library for Claude Code: TDD, debugging, collaboration patterns, and proven techniques

Code Review

Automated code review for pull requests using multiple specialized agents with confidence-based scoring

Context7

Upstash Context7 MCP server for up-to-date documentation lookup. Connects to Context7's hosted remote MCP server (https://mcp.context7.com/mcp) to pull version-specific documentation and code examples directly from source repositories into your LLM context. No local Node.js or npx is required. Authenticate with Context7 when prompted.

Code Simplifier

Agent that simplifies and refines code for clarity, consistency, and maintainability while preserving functionality

Playwright

Browser automation and end-to-end testing MCP server by Microsoft. Enables Claude to interact with web pages, take screenshots, fill forms, click elements, and run automated browser tests.