Featurebase

Connect Claude to Featurebase for customer support, feedback, CRM, tickets, and help center workflows.

What’s included

Featurebase (Connector): connects to mcp.featurebase.app

Other plugins and connectors

Small Business

Pre-built small business workflows to help you run and grow your business. Supports most of the tools you already use. You approve every step that touches money or customers. Install it, then ask Claude to help you get onboarded.

HubSpot

Auto-connect

CRM context for every answer, insight, and action

ClickUp

Auto-connect

Project management & collaboration for teams & agents

monday.com

Auto-connect

monday.com project management & CRM for projects, tasks, portfolios, boards, workflows, milestones, dependencies, forms, dashboards, cross-project portfolio status, and critical paths.

Gmail

Draft replies, summarize threads, and search your inbox

Microsoft 365

Access SharePoint, OneDrive, Outlook, and Teams directly in Claude
