Fellow.ai

Chat with your meetings to uncover actionable insights

Access your meeting knowledge instantly. Fellow connects Claude to your meetings so you can search transcripts, pull key insights from summaries, and track action items using natural-language queries.

Tools

  • get_action_items
  • get_meeting_participants
  • get_meeting_summary
  • get_meeting_transcript
  • search_meetings

Only use plugins from developers you trust. Anthropic does not control which tools developers make available and cannot verify that they will work as intended or that they won’t change.

Other plugins

Wispr Flow

Auto-connect

Your meetings, notes, and tasks from Wispr Flow, now available as native context for Claude.

By Wispr Flow

Notion

Auto-connect

Connect your Notion workspace to search and update its content and to power workflows across tools.

By Notion

Atlassian

Auto-connect

Search, read, and update Jira, Confluence, Bitbucket, Loom, and other Atlassian apps with your existing Atlassian permissions.

By Atlassian

HubSpot

Auto-connect

CRM context for every answer, insight, and action.

By HubSpot

Linear

Auto-connect

Manage issues, projects, and team workflows in Linear.

By Linear (Linear Orbit, Inc.)

Granola

Auto-connect

The AI notepad for meetings, now in Claude. Ask about your notes, transcripts, and meeting context.

By Granola
