Felt Maps

Map and analyze your geospatial data

Felt is a modern geographic information system (GIS) platform for creating, analyzing, and sharing interactive maps. The Felt Model Context Protocol (MCP) server lets Claude run geospatial analysis end to end. Claude can query connected databases and storage (Databricks, Snowflake, BigQuery, PostgreSQL, S3) with spatial SQL, build and style map layers with Felt Style Language (FSL), upload files, manage annotations such as pins and polygons, and share maps. It can also draw on Felt's curated library of public datasets covering boundaries, demographics, infrastructure, and climate.
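
To give a feel for what spatial SQL means, here is a minimal sketch of a "find everything within a radius" query. It does not use Felt or any of the connected sources: it swaps in an in-memory SQLite database and a hand-written haversine distance function so that it runs anywhere. The `sites` table, its placeholder rows, and the `haversine_km` and `sites_within` helpers are all hypothetical.

```python
import math
import sqlite3

EARTH_RADIUS_KM = 6371.0  # mean radius, treating the Earth as a sphere

# Hypothetical placeholder rows: (name, longitude, latitude) in degrees.
SITES = [("A", 0.0, 0.05), ("B", 0.0, 0.5), ("C", 0.02, 0.0)]


def haversine_km(lon1, lat1, lon2, lat2):
    """Great-circle distance in kilometers between two points."""
    phi1, phi2 = math.radians(lat1), math.radians(lat2)
    dphi = phi2 - phi1
    dlam = math.radians(lon2 - lon1)
    a = (math.sin(dphi / 2) ** 2
         + math.cos(phi1) * math.cos(phi2) * math.sin(dlam / 2) ** 2)
    # Clamp so that rounding error cannot push the asin argument above 1.
    return 2 * EARTH_RADIUS_KM * math.asin(min(1.0, math.sqrt(a)))


def sites_within(lon, lat, radius_km):
    """Hypothetical helper: names of sites inside the radius, nearest first."""
    conn = sqlite3.connect(":memory:")
    try:
        # Expose the Python function to SQL as a stand-in spatial function.
        conn.create_function("haversine_km", 4, haversine_km)
        conn.execute("CREATE TABLE sites (name TEXT, lon REAL, lat REAL)")
        conn.executemany("INSERT INTO sites VALUES (?, ?, ?)", SITES)
        rows = conn.execute(
            """
            SELECT name
            FROM sites
            WHERE haversine_km(lon, lat, :lon, :lat) <= :radius
            ORDER BY haversine_km(lon, lat, :lon, :lat)
            """,
            {"lon": lon, "lat": lat, "radius": radius_km},
        ).fetchall()
        return [name for (name,) in rows]
    finally:
        conn.close()


if __name__ == "__main__":
    print(sites_within(0.0, 0.0, 10.0))  # prints ['C', 'A']
```

Against a real source, the query would more likely use that database's own spatial functions. On PostgreSQL with PostGIS, for example, `ST_DWithin` on `geography` columns expresses the same radius filter, with the distance given in meters.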

Tools

  • who_am_i
  • create_map
  • get_map
  • update_map
  • delete_map
  • list_maps
  • share_map
  • get_map_layers
  • get_layer_properties
  • update_layer_properties
  • delete_layer
  • duplicate_layer_to_map
  • inspect_layer_columns
  • poll_layer_processing_status
  • upload_contents_to_map
  • prepare_file_upload
  • import_layer_from_url
  • refresh_url_layer
  • browse_data_sources
  • browse_data_source_tables
  • inspect_data_source_table_columns
  • get_tabular_data_from_data_source
  • add_data_source_table_to_map
  • create_layer_from_data_source

Only use plugins from developers you trust. Anthropic does not control which tools developers make available and cannot verify that they will work as intended or that they won’t change.
