Fever Event Discovery

Discover live entertainment events worldwide

Explore live entertainment experiences worldwide through Fever. Search concerts, shows, festivals, immersive experiences, and more by city, date, location, or keyword. Filter results by popularity, price, rating, or proximity, and get event details including schedules, venues, ratings, and pricing.

Tools

  • search_cities
  • search_events

Only use plugins from developers you trust. Anthropic does not control which tools developers make available and cannot verify that they will work as intended or that they won’t change.

Wispr Flow

Auto-connect

Your meetings, notes, and tasks from Wispr Flow, now available as native context for Claude.

By Wispr Flow

Notion

Auto-connect

Connect your Notion workspace to search it, update it, and power workflows across tools.

By Notion

Atlassian

Auto-connect

Search, read, and update Jira, Confluence, Bitbucket, Loom, and other Atlassian apps with your existing Atlassian permissions.

By Atlassian

HubSpot

Auto-connect

CRM context for every answer, insight, and action

By HubSpot

Linear

Auto-connect

Manage issues, projects, and team workflows in Linear.

By Linear (Linear Orbit, Inc.)

Granola

Auto-connect

The AI notepad for meetings, now in Claude. Ask about your notes, transcripts and meeting context.

By Granola
