Fibery

Describe how your company, team, shop or club works and get it running in Fibery, from sales and OKRs to repair orders, production queues and volunteer programs. The plugin also audits your workspace.

What’s included

  • fibery-architect: Design and build a ready-to-run Fibery Space for any process, directly in the connected workspace, or change one the team already runs: databases and fields, links to existing databases, workflows, fo…
  • fibery-health: Check the health of a Fibery workspace or Space: how it is built (copied, test and empty Spaces and databases, missing descriptions, status kept in selects, wrong state types, twin select options, for…

Supabase

Auto-connect

Manage databases, authentication, and storage.

Small Business

Pre-built small business workflows to help you run and grow your business. Supports most of the tools you already use. You approve every step that touches money or customers. Install it, then ask Claude to help you get onboarded.

Lovable

Auto-connect

Build, iterate on, inspect, and deploy Lovable apps.

Notion

Auto-connect

Connect your Notion workspace to search, update, and power workflows across tools.

Atlassian

Auto-connect

Search, read and update Jira, Confluence, Bitbucket, Loom and other Atlassian apps with your existing Atlassian permissions.

Vercel

Auto-connect

Analyze, debug, and manage projects and deployments.
