Fibery

Build your modular workspace with Claude: describe any process, from roadmaps and CRM to hiring and OKRs, and Claude sets it up in Fibery, a work platform for orgs run by nerds.

Fibery is an operating system for orgs run by nerds: a modular work platform where you build the tools your team runs on. Startups, agencies, enterprises and non-profits use it for everything from product roadmaps and customer feedback to sales CRM, hiring, OKRs and client projects. Everything can link to everything else, so work never gets lost between teams.

This plugin connects Claude to your workspace and teaches it how to build in Fibery.

Describe how your team works, and Claude builds it.

Sprints and bug tracking, a content calendar, a company wiki, or a process no template covers: explain it in your own words, or start from a process doc or a ready-made recipe like Shape Up. Claude asks what it needs to know, then sets up the databases, workflows, views and automations, with sample data to try it on. Want a priority field or a board grouped by stage? Just ask. Happy with the result? Save it as a recipe for the next team.

When views aren’t enough, ask for an app.

Claude can build a custom app on your Fibery data, like a step-by-step intake form or a dashboard your CEO actually reads. Your data stays in Fibery, with its permissions and history intact.

Ask the way you’d ask a colleague.

“Which customers asked for the features we shipped last month?” “What happened with the Acme deal this week?” “Who’s still waiting on interview feedback?” Claude searches records, documents, comments and activity history to answer, and turns the answers worth keeping into live reports.

Let routine work run itself.

Set up rules and buttons in plain words: when a deal is won, create the onboarding project; when a bug turns critical, assign it and set a due date.
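
For the curious, a rule like “when a bug turns critical, assign it and set a due date” boils down to a trigger plus an action. Here is a minimal sketch of that idea in plain Python, not Fibery’s API or its actual rule format. The Bug fields, the “Critical” value, the on-call assignee and the two-day deadline are all made-up assumptions.

```python
from dataclasses import dataclass, replace
from datetime import date, timedelta
from typing import Optional


# Hypothetical record: these field names are assumptions, not Fibery's schema.
@dataclass(frozen=True)
class Bug:
    name: str
    severity: str = "Normal"
    assignee: Optional[str] = None
    due: Optional[date] = None


def turned_critical(before: Bug, after: Bug) -> bool:
    """Trigger: true only when severity changes to Critical."""
    return before.severity != "Critical" and after.severity == "Critical"


def assign_and_schedule(bug: Bug, today: date) -> Bug:
    """Action: set an owner and a due date (both values are assumed)."""
    return replace(bug, assignee="on-call engineer", due=today + timedelta(days=2))


# Each rule is a (trigger, action) pair.
RULES = [(turned_critical, assign_and_schedule)]


def apply_rules(before: Bug, after: Bug, today: date) -> Bug:
    """Run the action of every rule whose trigger matches this edit."""
    result = after
    for trigger, action in RULES:
        if trigger(before, after):
            result = action(result, today)
    return result


bug = Bug("Login fails")
updated = apply_rules(bug, replace(bug, severity="Critical"), date(2025, 3, 3))
print(updated.assignee, updated.due)  # on-call engineer 2025-03-05
```

In this sketch the trigger compares the record before and after the edit, so the rule fires once when the bug turns critical instead of on every later change to an already critical bug.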

Put your data to work.

Draft release notes from what shipped this month, write a client update from open tasks, turn meeting notes into assigned tasks, or update a hundred records at once.

Tools

  • add_chart_tab
  • add_comment
  • add_file_from_url
  • add_inline_comments
  • add_metric_tab
  • add_suggestion_comments
  • add_table_tab
  • attach_files
  • convert_date_fields
  • convert_formula_field
  • convert_number_fields
  • convert_relation_fields
  • convert_select_fields
  • create_automation
  • create_custom_app
  • create_custom_app_dev_token
  • create_databases
  • create_entities
  • create_files_fields
  • create_formula_field
  • create_multi_select_fields
  • create_primitive_fields
  • create_relation_fields
  • create_report

Only use plugins from developers you trust. Anthropic does not control which tools developers make available and cannot verify that they will work as intended or that they won’t change.
