Fibtec DocuGen

From Claude Code, check your DocuGen credit and the status and delivery details of your documentation sessions. The plugin is read-only: it cannot upload, start sessions, spend credit, or download. DocuGen is in pilot, and access is by request.

Other plugins

Frontend Design

Frontend design skill for UI/UX implementation.

Superpowers

Core skills library for Claude Code: TDD, debugging, collaboration patterns, and proven techniques.

Code Review

Automated code review for pull requests, using multiple specialized agents with confidence-based scoring.
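With confidence-based scoring, each finding is scored independently on a 0 to 100 scale and only high-confidence findings (default threshold: 80) are reported. A minimal sketch of that filtering step follows. The Finding type, the filter_findings helper, and the sample findings are all hypothetical and are not taken from the plugin.

```python
from dataclasses import dataclass


@dataclass(frozen=True)
class Finding:
    """Hypothetical record for one issue raised by one review agent."""
    agent: str
    message: str
    confidence: int  # scale: 0 (false positive) to 100 (certain)


def filter_findings(findings: list[Finding], threshold: int = 80) -> list[Finding]:
    """Hypothetical helper: keep findings at or above the threshold."""
    kept = [f for f in findings if f.confidence >= threshold]
    # List the most confident findings first.
    return sorted(kept, key=lambda f: f.confidence, reverse=True)


if __name__ == "__main__":
    # Illustrative sample data, not real plugin output.
    sample = [
        Finding("style", "Variable name could be clearer", 40),
        Finding("bugs", "Possible off-by-one in loop bound", 85),
        Finding("security", "Unescaped user input in query", 95),
    ]
    for finding in filter_findings(sample):
        print(finding.confidence, finding.agent, finding.message)
```

Raising the threshold drops more low-confidence findings, at the risk of hiding real issues.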

Context7

Upstash Context7 MCP server for up-to-date documentation lookup. Connects to Context7's hosted remote MCP server (https://mcp.context7.com/mcp) to pull version-specific documentation and code examples directly from source repositories into your LLM context. No local Node.js or npx is required. Authenticate with Context7 when prompted.
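Because the server is hosted, a client entry for it needs a URL rather than a local command to launch. The sketch below generates such an entry as JSON. Only the URL comes from the listing. The remote_mcp_config helper is hypothetical, and the "mcpServers", "type", and "url" keys are assumptions about the client's config format, so the plugin's own configuration may differ.

```python
import json

# Endpoint given in the Context7 listing.
CONTEXT7_URL = "https://mcp.context7.com/mcp"


def remote_mcp_config(name: str, url: str) -> str:
    """Hypothetical helper: build a JSON entry for a remote MCP server."""
    # Assumed schema: "mcpServers" maps a server name to its transport and URL.
    # There is no "command" key because nothing is launched locally.
    config = {"mcpServers": {name: {"type": "http", "url": url}}}
    return json.dumps(config, indent=2)


if __name__ == "__main__":
    print(remote_mcp_config("context7", CONTEXT7_URL))
```

The entry holds no credentials, since authentication happens when Context7 prompts for it.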

Code Simplifier

Agent that simplifies and refines code for clarity, consistency, and maintainability while preserving functionality.

Playwright

Browser automation and end-to-end testing MCP server by Microsoft. Enables Claude to interact with web pages, take screenshots, fill forms, click elements, and perform automated browser testing workflows.