FiftyOne

Build high-quality datasets and computer vision models with FiftyOne, the open-source platform by Voxel51. This plugin provides 13 specialized skills that connect to the FiftyOne MCP Server, so you can manage datasets, run model inference, evaluate predictions, find duplicates, visualize embeddings, and develop custom plugins, all through natural language.
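To give a sense of how embeddings can help find duplicates, here is a minimal sketch in plain Python, assuming that near-duplicate images have embeddings with high cosine similarity. It does not use FiftyOne and is not the plugin's implementation; the function names, sample IDs, toy vectors, and 0.99 threshold are all hypothetical.

```python
import math


def cosine_similarity(a, b):
    """Cosine of the angle between two nonzero vectors."""
    dot = sum(x * y for x, y in zip(a, b))
    norm_a = math.sqrt(sum(x * x for x in a))
    norm_b = math.sqrt(sum(y * y for y in b))
    return dot / (norm_a * norm_b)


def find_near_duplicates(embeddings, threshold=0.99):
    """Hypothetical helper; the default threshold is an assumption."""
    kept, duplicates = [], {}
    for sample_id, vector in embeddings.items():
        # Look for an already kept sample that is similar enough.
        match = next(
            (k for k in kept
             if cosine_similarity(vector, embeddings[k]) >= threshold),
            None,
        )
        if match is None:
            kept.append(sample_id)
        else:
            duplicates[sample_id] = match  # duplicate -> sample it resembles
    return kept, duplicates


# Made-up toy vectors standing in for model embeddings.
embeddings = {
    "img_a": [1.0, 0.0, 0.0],
    "img_b": [0.99, 0.05, 0.0],
    "img_c": [0.0, 1.0, 0.0],
}
kept, duplicates = find_near_duplicates(embeddings)
print(kept)        # ['img_a', 'img_c']
print(duplicates)  # {'img_b': 'img_a'}
```

Lowering the threshold flags looser matches at the risk of discarding distinct images. This pairwise scan is quadratic in the worst case, so large datasets typically call for a nearest-neighbor index instead.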

Core data skills let you import datasets from local directories or the Hugging Face Hub (supporting COCO, YOLO, VOC, KITTI, and more), export to popular formats, and run an 8-phase dataset curation pipeline that includes quality checks, duplicate removal, class balance analysis, annotation audits, and train/val/test splitting. Model skills run Zoo models for detection, classification, and segmentation, then evaluate the results with mAP, precision, recall, and confusion matrices.
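For detection, precision and recall depend on how predicted boxes are matched to ground truth. The following is a minimal sketch for a single image, assuming greedy matching in descending confidence order, an intersection-over-union (IoU) threshold of 0.5, and boxes given as (x, y, width, height). The function names and toy boxes are hypothetical, and FiftyOne's own evaluation protocols may differ in their details.

```python
def iou(a, b):
    """Intersection over union of two (x, y, width, height) boxes."""
    inter_w = max(0, min(a[0] + a[2], b[0] + b[2]) - max(a[0], b[0]))
    inter_h = max(0, min(a[1] + a[3], b[1] + b[3]) - max(a[1], b[1]))
    inter = inter_w * inter_h
    union = a[2] * a[3] + b[2] * b[3] - inter
    return inter / union if union > 0 else 0.0


def precision_recall(predictions, ground_truth, iou_threshold=0.5):
    """Hypothetical helper; greedy matching and 0.5 are assumptions."""
    unmatched = list(ground_truth)
    true_positives = 0
    # Higher-confidence predictions get first pick of the ground truth.
    for label, box, _ in sorted(predictions, key=lambda p: p[2], reverse=True):
        candidates = [g for g in unmatched if g[0] == label]
        best = max(candidates, key=lambda g: iou(box, g[1]), default=None)
        if best is not None and iou(box, best[1]) >= iou_threshold:
            unmatched.remove(best)  # each object can be matched only once
            true_positives += 1
    precision = true_positives / len(predictions) if predictions else 0.0
    recall = true_positives / len(ground_truth) if ground_truth else 0.0
    return precision, recall


# Made-up toy data: (label, box) and (label, box, confidence).
ground_truth = [("cat", (0, 0, 10, 10)), ("dog", (20, 20, 10, 10))]
predictions = [
    ("cat", (1, 1, 10, 10), 0.9),    # IoU 81/119, a true positive
    ("dog", (50, 50, 10, 10), 0.8),  # no overlap, a false positive
    ("cat", (0, 0, 10, 10), 0.6),    # cat already matched, a false positive
]
precision, recall = precision_recall(predictions, ground_truth)
print(round(precision, 2), recall)  # 0.33 0.5
```

mAP builds on the same matching: average precision summarizes the precision-recall curve for each class as the confidence cutoff varies, and the per-class values are then averaged.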

Development skills help you scaffold custom FiftyOne plugins with operators and panels, build UIs with the VOODO design system, generate Jupyter notebooks, enforce FiftyOne code style conventions, and troubleshoot common persistence, connection, and performance issues.

How to use: The plugin requires the FiftyOne MCP Server (fiftyone-mcp) to be running for dataset operations. After installing, describe what you need in plain language. Try prompts like "Import my dataset from /path/to/data into FiftyOne", "Find and remove duplicate images in my dataset", "Run object detection on my dataset using a Zoo model", "Evaluate my model predictions against ground truth", "Curate my dataset for training", "Create an embeddings visualization of my dataset", or "Scaffold a new FiftyOne plugin".
