Figma

Figma integration: access design files, extract components, read design tokens, and translate designs to code. Bridges the design-development gap.

The Figma plugin connects Claude Code directly to your Figma design files. Use it to access design context, extract component information, retrieve design tokens, and translate designs into production-ready code with pixel-perfect fidelity.

Key features include extracting structured design data (layout, typography, colors) from Figma frames, fetching design variables and tokens, mapping Figma components to your existing codebase via Code Connect, and capturing visual references for validating the generated code. The plugin works with both Figma's cloud server and the Figma desktop app.
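To illustrate what translating design tokens into code can look like, here is a minimal sketch that turns a list of variables into CSS custom properties. The input shape (name, type, value), the 0 to 1 color channels, the treatment of numbers as pixels, and every function and token name are assumptions for illustration, not the plugin's actual output format.

```python
import re


def css_name(name: str) -> str:
    """Hypothetical helper: 'color/Brand Primary' becomes '--color-brand-primary'."""
    return "--" + re.sub(r"[^a-z0-9]+", "-", name.lower()).strip("-")


def to_hex(color: dict) -> str:
    """Hypothetical helper. Assumes r, g, b are floats in 0..1; alpha is ignored."""
    r, g, b = (round(color[c] * 255) for c in ("r", "g", "b"))
    return f"#{r:02x}{g:02x}{b:02x}"


def tokens_to_css(tokens: list) -> str:
    """Emit a :root block, skipping token types this sketch does not handle."""
    lines = []
    for token in tokens:
        if token["type"] == "COLOR":
            value = to_hex(token["value"])
        elif token["type"] == "FLOAT":
            value = f"{token['value']:g}px"  # assumption: numbers are pixel sizes
        else:
            continue
        lines.append(f"  {css_name(token['name'])}: {value};")
    return ":root {\n" + "\n".join(lines) + "\n}"


# Hypothetical tokens in an assumed shape.
tokens = [
    {"name": "color/Brand Primary", "type": "COLOR", "value": {"r": 0.2, "g": 0.4, "b": 1.0}},
    {"name": "spacing/md", "type": "FLOAT", "value": 16},
]
print(tokens_to_css(tokens))
# :root {
#   --color-brand-primary: #3366ff;
#   --spacing-md: 16px;
# }
```

Referencing named tokens instead of hard-coded values means a change to a variable in the design maps to a single change in the stylesheet.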

How to use: Share a Figma URL and ask Claude to implement the design. Use /implement-design to translate Figma frames into code that follows your project's design system. Use /create-design-system-rules to generate custom guidelines that encode your team's development conventions. Use /code-connect-components to map Figma components to their implementations in your codebase.
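The idea behind a component mapping can be sketched as a lookup from Figma properties to code props, so that a design instance resolves to an existing component rather than freshly generated markup. This is a conceptual sketch only and not Code Connect's file format or API; the mapping structure, the property names (Variant, Size, Label), and render_jsx are all hypothetical.

```python
# Hypothetical mapping: Figma property -> (code prop, Figma value -> code value).
BUTTON_MAPPING = {
    "component": "Button",
    "props": {
        "Variant": ("variant", {"Primary": "primary", "Secondary": "secondary"}),
        "Size": ("size", {"Small": "sm", "Large": "lg"}),
    },
    "children": "Label",  # Figma text property used as the element's content
}


def render_jsx(mapping: dict, figma_props: dict) -> str:
    """Hypothetical helper: build a JSX snippet for one Figma instance."""
    attrs = []
    for figma_prop, (code_prop, values) in mapping["props"].items():
        if figma_prop in figma_props:
            # An unmapped value raises KeyError, exposing design/code drift.
            value = values[figma_props[figma_prop]]
            attrs.append(f' {code_prop}="{value}"')
    name = mapping["component"]
    label = figma_props.get(mapping["children"], "")
    return f"<{name}{''.join(attrs)}>{label}</{name}>"


instance = {"Variant": "Primary", "Size": "Large", "Label": "Save"}
print(render_jsx(BUTTON_MAPPING, instance))
# <Button variant="primary" size="lg">Save</Button>
```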

Example prompts: "Implement this Figma design: [paste Figma URL]", "Create design system rules for my React project", "Connect my Button component to its Figma counterpart", "Extract the color variables from this design file".
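A pasted Figma URL can identify both a file and a specific frame within it. The minimal sketch below pulls those two pieces apart, assuming links of the form figma.com/design/KEY/NAME?node-id=A-B where the node ID corresponds to A:B. The URL layout is an assumption, the sample link and parse_figma_url are hypothetical, and this is not a description of how the plugin parses links.

```python
from typing import Optional, Tuple
from urllib.parse import parse_qs, urlparse


def parse_figma_url(url: str) -> Tuple[str, Optional[str]]:
    """Hypothetical helper: return (file_key, node_id); node_id is None if absent."""
    parsed = urlparse(url)
    host = parsed.hostname or ""
    if host != "figma.com" and not host.endswith(".figma.com"):
        raise ValueError("not a Figma URL")

    # Assumed path layout: /design/<file_key>/<name> or /file/<file_key>/<name>
    parts = [p for p in parsed.path.split("/") if p]
    if len(parts) < 2 or parts[0] not in ("design", "file"):
        raise ValueError("unrecognized Figma path")

    # Assumption: the URL writes node IDs with '-' in place of ':'.
    node = parse_qs(parsed.query).get("node-id", [None])[0]
    return parts[1], (node.replace("-", ":") if node else None)


# Hypothetical link, not a real file.
print(parse_figma_url("https://www.figma.com/design/abc123/Demo?node-id=12-34"))
# ('abc123', '12:34')
```

Under these assumptions, a link without node-id names only the file, so linking to a selected frame gives a more specific target.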

Other plugins

Frontend Design

Frontend design skill for UI/UX implementation

Superpowers

Core skills library for Claude Code: TDD, debugging, collaboration patterns, and proven techniques

Code Review

Automated code review for pull requests using multiple specialized agents with confidence-based scoring

Context7

Upstash Context7 MCP server for up-to-date documentation lookup. Connects to Context7's hosted MCP server (https://mcp.context7.com/mcp) to pull version-specific documentation and code examples directly from source repositories into your LLM context. No local Node.js or npx is required. Authenticate with Context7 when prompted.

Code Simplifier

Agent that simplifies and refines code for clarity, consistency, and maintainability while preserving functionality

Playwright

Browser automation and end-to-end testing MCP server by Microsoft. Enables Claude to interact with web pages, take screenshots, fill forms, click elements, and run automated browser tests.
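Context7 and Playwright are both MCP servers, but a hosted server is reached by URL while a local one is launched as a process. The sketch below shows that difference by building an MCP configuration as JSON. Only the Context7 URL comes from this page; the mcpServers, type, command, and args keys, the server labels, and the @playwright/mcp package name are assumptions, and the plugins may configure these servers differently.

```python
import json

# Assumed configuration schema; check your client's documentation for exact keys.
config = {
    "mcpServers": {
        # Hosted server: only a URL is needed, with no local Node.js or npx.
        "context7": {"type": "http", "url": "https://mcp.context7.com/mcp"},
        # Local server: launched as a subprocess (package name is an assumption).
        "playwright": {"command": "npx", "args": ["@playwright/mcp@latest"]},
    }
}

text = json.dumps(config, indent=2)
print(text)
```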