Figma

Generate diagrams and better code from Figma context

The Figma MCP server pulls in Figma context so you can generate high-quality code that aligns with your codebase and design intent. Use it to retrieve code resources from Figma Design or Make files and turn your ideas into production apps.
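MCP clients such as Claude invoke a server's tools with JSON-RPC 2.0 `tools/call` requests. As a minimal sketch, the code here builds such a request for the `get_design_context` tool. The `build_tool_call` helper is hypothetical, and the arguments are left empty, so check the tool's input schema for the real parameters.

```python
import json


def build_tool_call(request_id: int, tool: str, arguments: dict) -> str:
    """Hypothetical helper: serialize an MCP tools/call request as JSON."""
    message = {
        "jsonrpc": "2.0",
        "id": request_id,  # lets the client match the response to this request
        "method": "tools/call",
        "params": {"name": tool, "arguments": arguments},
    }
    return json.dumps(message)


# Arguments are left empty; fill them in from the tool's input schema.
request = build_tool_call(1, "get_design_context", {})
print(request)
```

The client normally builds and sends these messages for you; the sketch only shows what goes over the wire.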

**Key features:**

• **Generate code from selected frames or nodes** - Select a frame in Figma or provide a node URL to have an AI agent turn your design into code.

• **Extract design context from layers** - Pull out variables, components, and layouts from a design to ensure builds adhere to design patterns.

• **Code smarter with Code Connect** - Boost output quality by reusing your actual components. The MCP server uses Code Connect information to tell AI agents which components already exist.

• **Map your flows with diagrams** - The Figma MCP server can turn your Claude prompts into flow charts, Gantt charts, or other diagrams in FigJam.

**Note:** When called in Claude or Claude Code, the get_screenshot tool is currently limited to returning a description of the Figma screenshot. See the [developer terms](https://www.figma.com/legal/developer-terms/).

**Tools:**

  • generate_diagram
  • get_design_context
  • get_screenshot
  • get_metadata
  • create_design_system_rules
  • get_variable_defs
  • get_code_connect_map
  • get_figjam
  • whoami

Only use plugins from developers you trust. Anthropic does not control which tools developers make available and cannot verify that they will work as intended or that they won’t change.

View all plugins

Canva

Auto-connect

Search, create, autofill, and export Canva designs

By Canva

Add Canva in Claude (opens in new tab)

Adobe

Design, combine, and edit with Adobe pro tools

By Adobe Inc.

Add Adobe in Claude (opens in new tab)

Supabase

Auto-connect

Manage databases, authentication, and storage

By Supabase

Add Supabase in Claude (opens in new tab)

vidIQ

Research and create for YouTube, Instagram & TikTok

By vidIQ

Add vidIQ in Claude (opens in new tab)

Miro

Access and create new content on Miro boards

By Miro

Add Miro in Claude (opens in new tab)

Cloudflare

Build websites and applications, and manage your Cloudflare account

By Cloudflare

Add Cloudflare in Claude (opens in new tab)