Files.com

The Secure File Orchestration Platform

The Files.com MCP (Model Context Protocol) connector brings your Files.com site into Claude so you can find, access, upload, organize, and share business-critical files directly from your AI workflow. It uses your existing Files.com permissions and access controls, so Claude can work only with the files and folders your connected account is authorized to use.
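
To show roughly what happens on the wire, here is a minimal sketch of an MCP tools/call request and of how a client might read the reply. The JSON-RPC envelope and the isError flag come from the MCP specification. The argument name and value are placeholders, and the helper functions and the sample error reply are hypothetical.

```python
import json


def build_tool_call(request_id: int, tool: str, arguments: dict) -> str:
    """Hypothetical helper: serialize an MCP tools/call request (JSON-RPC 2.0)."""
    return json.dumps({
        "jsonrpc": "2.0",
        "id": request_id,
        "method": "tools/call",
        "params": {"name": tool, "arguments": arguments},
    })


def read_tool_result(raw: str) -> tuple[bool, str]:
    """Hypothetical helper: return (succeeded, text) for a tools/call reply."""
    response = json.loads(raw)
    if "error" in response:
        # Protocol-level failure, such as an unknown tool name.
        return False, response["error"]["message"]
    result = response["result"]
    # Keep only the text items from the content list.
    text = "\n".join(
        item["text"]
        for item in result.get("content", [])
        if item.get("type") == "text"
    )
    # Failures inside the tool itself are flagged with isError.
    return not result.get("isError", False), text


# The argument name and value are placeholders, not the real schema.
request = build_tool_call(1, "Find_File", {"ARGUMENT_NAME": "ARGUMENT_VALUE"})

# A hand-written stand-in reply, not real connector output.
sample_error = json.dumps({
    "jsonrpc": "2.0",
    "id": 1,
    "result": {
        "resultType": "complete",
        "content": [{"type": "text", "text": "sample error message"}],
        "isError": True,
    },
})

print(request)
print(read_tool_result(sample_error))
```

The client in this sketch makes no access decision of its own; it only relays what the server allows for the connected account. The real argument names for each tool come from the inputSchema field returned by an MCP tools/list request.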

Tools

  • Copy_File
  • Create_Bundle
  • Create_Bundle_Notification
  • Create_Bundle_Recipient
  • Create_Folder
  • Create_Group
  • Create_Permission
  • Create_User
  • Delete_Bundle
  • Delete_Bundle_Notification
  • Delete_File
  • Delete_Group
  • Delete_Permission
  • Delete_User
  • Find_Automation
  • Find_Bundle
  • Find_Bundle_Notification
  • Find_File
  • Find_Group
  • Find_Remote_Server
  • Find_User
  • List_Action_Log
  • List_Api_Request_Log
  • List_Automation

Only use plugins from developers you trust. Anthropic does not control which tools developers make available and cannot verify that they will work as intended or that they won’t change.

Other plugins

Google Drive

Search, read, and upload files instantly

By Google

Microsoft 365

Access SharePoint, OneDrive, Outlook, and Teams directly in Claude

By Anthropic

Slack

Auto-connect

Send messages, create canvases, and fetch Slack data

By Slack

Notion

Auto-connect

Connect your Notion workspace to search, update, and power workflows across tools

By Notion

Atlassian

Auto-connect

Search, read, and update Jira, Confluence, Bitbucket, Loom, and other Atlassian apps with your existing Atlassian permissions

By Atlassian

Linear

Auto-connect

Manage issues, projects, and team workflows in Linear

By Linear (Linear Orbit, Inc.)
