Filesystem

Let Claude access your filesystem to read and write files.

This extension lets Claude read and write files on your local filesystem directly, which is useful for managing files, processing data, and automating repetitive tasks. It provides tools to navigate directories, read file contents, create new files, and modify existing ones.
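To make those operations concrete, here is a minimal sketch of one repetitive task in plain Python: list a folder, read each file, modify it, and write a new file. It uses only the standard library and does not call the extension. The task, the function name, and the file names are hypothetical.

```python
import tempfile
from pathlib import Path


def strip_trailing_spaces(folder: Path) -> list[str]:
    """Hypothetical task: remove trailing whitespace from every .txt file."""
    changed = []
    for path in sorted(folder.glob("*.txt")):  # navigate the directory
        original = path.read_text(encoding="utf-8")  # read file contents
        cleaned = "".join(line.rstrip() + "\n" for line in original.splitlines())
        if cleaned != original:
            path.write_text(cleaned, encoding="utf-8")  # modify an existing file
            changed.append(path.name)
    # Write a new file listing what changed (the file name is hypothetical).
    (folder / "changed.log").write_text("\n".join(changed), encoding="utf-8")
    return changed


# Run against a throwaway folder so no real files are touched.
with tempfile.TemporaryDirectory() as tmp:
    root = Path(tmp)
    (root / "a.txt").write_text("hello   \n", encoding="utf-8")
    (root / "b.txt").write_text("clean\n", encoding="utf-8")
    print(strip_trailing_spaces(root))  # prints ['a.txt']
```

Each commented step roughly corresponds to a tool call that Claude could make through the extension.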

Under the hood, the extension uses @modelcontextprotocol/server-filesystem v2026.7.4.
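As a rough picture of how such a server is wired to a client, the sketch below builds a JSON config entry that launches the package at that version. Only the package name and version come from this page. The mcpServers layout, launching through npx, and passing allowed directories as trailing arguments are assumptions based on common MCP client configs, and the helper name and path are hypothetical. The extension may launch the server differently.

```python
import json

# Package name and version as listed on this page.
PACKAGE = "@modelcontextprotocol/server-filesystem@2026.7.4"


def filesystem_server_config(allowed_dirs: list[str]) -> dict:
    """Hypothetical helper: build a client config entry for the server."""
    return {
        "mcpServers": {  # assumed top-level key
            "filesystem": {
                "command": "npx",  # assumed launcher; -y skips the install prompt
                # Assumed: allowed directories follow the package name.
                "args": ["-y", PACKAGE, *allowed_dirs],
            }
        }
    }


config = filesystem_server_config(["/home/me/projects"])  # hypothetical path
print(json.dumps(config, indent=2))
```

Under these assumptions, listing one project folder rather than a whole home directory keeps the readable and writable area small.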

Tools

  • read_file
  • read_text_file
  • read_media_file
  • read_multiple_files
  • write_file
  • edit_file
  • create_directory
  • list_directory
  • list_directory_with_sizes
  • directory_tree
  • move_file
  • search_files
  • get_file_info
  • list_allowed_directories
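MCP clients invoke tools by name through JSON-RPC 2.0 tools/call requests. The sketch below only builds such messages for three of the tools above and does not send them. The argument names (path, content) are assumptions, since this page does not list tool parameters, and the helper name and file path are hypothetical.

```python
import itertools
import json

# Each JSON-RPC request needs an id so its response can be matched to it.
_ids = itertools.count(1)


def tool_call(name: str, **arguments: str) -> dict:
    """Hypothetical helper: build a tools/call request for the named tool."""
    return {
        "jsonrpc": "2.0",
        "id": next(_ids),
        "method": "tools/call",
        "params": {"name": name, "arguments": arguments},
    }


note = "/home/me/projects/note.txt"  # hypothetical path
messages = [
    tool_call("list_allowed_directories"),  # assumed to take no arguments
    tool_call("write_file", path=note, content="hello"),  # assumed argument names
    tool_call("read_text_file", path=note),  # assumed argument name
]

for message in messages:
    print(json.dumps(message))
```

Calling list_allowed_directories first is one way to check, going by its name, which folders the later calls can reach.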

Only use plugins from developers you trust. Anthropic does not control which tools developers make available and cannot verify that they will work as intended or that they won’t change.
