Filevine

Connect Claude to Filevine through the Filevine API to securely access and work with your Filevine data.

The Filevine API Connector gives Claude access to the Filevine API through an MCP (Model Context Protocol) server, so you can interact with Filevine directly from Claude. Use it to retrieve and work with projects, contacts, documents, notes, tasks, and other supported Filevine resources and workflows.

Because the connector is built on the Filevine API, Claude can perform only supported API operations, and only within the permissions and access granted to the connected user.
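
Claude handles this exchange for you, but a minimal sketch can show what a single tool call looks like, assuming the server follows the standard MCP JSON-RPC message format. The helper names build_tool_call and read_tool_result are hypothetical, the empty arguments are a placeholder, and the transport and authentication steps are left out.

```python
import json


def build_tool_call(request_id, tool_name, arguments):
    """Hypothetical helper: serialize an MCP "tools/call" request."""
    return json.dumps({
        "jsonrpc": "2.0",
        "id": request_id,
        "method": "tools/call",
        "params": {"name": tool_name, "arguments": arguments},
    })


def read_tool_result(raw_response):
    """Hypothetical helper: return the text of a result, or raise on failure."""
    response = json.loads(raw_response)

    # Protocol-level failures arrive as a JSON-RPC error object.
    if "error" in response:
        raise RuntimeError(response["error"]["message"])

    # Join the text items and skip any other content types.
    result = response["result"]
    text = "\n".join(
        item["text"]
        for item in result.get("content", [])
        if item.get("type") == "text"
    )

    # Tool-level failures are flagged with isError.
    if result.get("isError"):
        raise RuntimeError(text)
    return text


# Assumption: empty arguments are a placeholder, not this tool's real schema.
request = build_tool_call(1, "get_fv_app_Contacts", {})
print(request)
```

In MCP, each tool's accepted arguments are described by the inputSchema returned from a tools/list request, so that is the place to check before filling them in.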

Tools

  • delete_Collections_TaskflowButtons
  • delete_Projects_Forms_TaskflowButtons
  • delete_fv_app_tasks
  • get_Projects_Collections_TaskflowButtons
  • get_Projects_Forms_TaskflowButtons
  • get_deadlines_timely_calculations
  • get_fv_app_Appointments
  • get_fv_app_Contacts
  • get_fv_app_Contacts_2
  • get_fv_app_Contacts_Countries
  • get_fv_app_Contacts_PrimaryLanguages
  • get_fv_app_Contacts_addresses
  • get_fv_app_Contacts_emailaddresses
  • get_fv_app_Contacts_phones
  • get_fv_app_Contacts_projects
  • get_fv_app_DocumentSearch
  • get_fv_app_DocumentSeries
  • get_fv_app_Documents
  • get_fv_app_Documents_2
  • get_fv_app_Folders
  • get_fv_app_Folders_2
  • get_fv_app_Folders_children
  • get_fv_app_Folders_list
  • get_fv_app_Notes
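
Each tool name above starts with a verb, either get or delete. A minimal sketch of how you might use that pattern to flag tools for review. The helper split_by_risk is hypothetical and not part of the connector.

```python
def split_by_risk(tool_names):
    """Hypothetical helper: split tool names into (get_tools, needs_review)."""
    get_tools, needs_review = [], []
    for name in tool_names:
        # The verb is the text before the first underscore.
        verb = name.split("_", 1)[0]
        # Every verb other than "get", including ones not seen before,
        # is flagged for review.
        if verb == "get":
            get_tools.append(name)
        else:
            needs_review.append(name)
    return get_tools, needs_review


# A sample of names taken from the tool list.
tools = [
    "delete_fv_app_tasks",
    "get_fv_app_Contacts",
    "get_fv_app_Documents",
]

get_tools, needs_review = split_by_risk(tools)
print(needs_review)  # ['delete_fv_app_tasks']
```

Allowing only get, rather than blocking only delete, means any tool added later under a new verb is flagged by default.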

Only use plugins from developers you trust. Anthropic does not control which tools developers make available and cannot verify that they will work as intended or that they won’t change.

monday.com

Auto-connect

monday.com project management & CRM for projects, tasks, portfolios, boards, workflows, milestones, dependencies, forms, dashboards, cross-project portfolio status, and critical paths.

By monday.com

Notion

Auto-connect

Connect your Notion workspace to search, update, and power workflows across tools.

By Notion

Atlassian

Auto-connect

Search, read, and update Jira, Confluence, Bitbucket, Loom, and other Atlassian apps with your existing Atlassian permissions.

By Atlassian

HubSpot

Auto-connect

CRM context for every answer, insight, and action.

By HubSpot

Linear

Auto-connect

Manage issues, projects, and team workflows in Linear.

By Linear (Linear Orbit, Inc.)

ClickUp

Auto-connect

Project management and collaboration for teams and agents.

By ClickUp
