Finaloop
Anthropic verified. Work with your Finaloop books and business data from your AI assistant.
- Made by: Finaloop
Other plugins
Frontend Design
Anthropic verified. Frontend design skill for UI/UX implementation.
Superpowers
Anthropic verified. Core skills library for Claude Code: TDD, debugging, collaboration patterns, and proven techniques.
Code Review
Anthropic verified. Automated code review for pull requests using multiple specialized agents with confidence-based scoring.
Context7
Anthropic verified. Upstash Context7 MCP server for up-to-date documentation lookup. Connects to Context7's hosted remote MCP server (https://mcp.context7.com/mcp) to pull version-specific documentation and code examples directly from source repositories into your LLM context. No local Node.js or npx is required. Authenticate with Context7 when prompted.
Code Simplifier
Anthropic verified. Agent that simplifies and refines code for clarity, consistency, and maintainability while preserving functionality.
Playwright
Anthropic verified. Browser automation and end-to-end testing MCP server by Microsoft. Enables Claude to interact with web pages, take screenshots, fill forms, click elements, and perform automated browser testing workflows.
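
Context7 and Playwright are both MCP servers, but the Context7 listing describes a hosted remote server that needs no local Node.js or npx. The minimal sketch below shows how that difference might look in a client configuration. Only the Context7 URL comes from the listing. The "mcpServers" layout, the field names, running Playwright locally through npx, and the @playwright/mcp package name are assumptions, and the two helper functions are hypothetical. It is not either plugin's actual configuration.

```python
import json

# URL taken from the Context7 listing.
CONTEXT7_URL = "https://mcp.context7.com/mcp"


def remote_server(url):
    """Hypothetical helper: describe a hosted server reached over HTTP."""
    # Assumption: the client uses "type" and "url" fields for remote servers.
    return {"type": "http", "url": url}


def local_server(command, *args):
    """Hypothetical helper: describe a server launched as a local process."""
    # Assumption: the client uses "command" and "args" fields for local servers.
    return {"command": command, "args": list(args)}


# Assumption: servers are grouped under a top-level "mcpServers" key.
config = {
    "mcpServers": {
        # Remote entry: only a URL, so no local command is launched.
        "context7": remote_server(CONTEXT7_URL),
        # Assumption: Playwright runs locally via npx under this package name.
        "playwright": local_server("npx", "@playwright/mcp@latest"),
    }
}

# Serialize the configuration as indented JSON and print it.
config_json = json.dumps(config, indent=2)
print(config_json)
```

Under these assumptions, the remote entry carries no command to run, which is why it would not depend on a local Node.js install, while the npx-based entry would.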