Finance

Streamline finance and accounting workflows, from journal entries and reconciliation to financial statements and variance analysis. Speed up audit prep and month-end close, and keep your books clean.

  • Developer tier: Verified (verified plugins come from developers whose identity Anthropic has verified)
  • Install in: Claude
  • Categories: Finance, Finances
  • Installs: 0

Finance supports month-end close, journal entry preparation, account reconciliation, financial statement generation, variance analysis, and SOX audit workflows. It assists with the full close cycle from booking accruals to generating the P&L.
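
To show how a booked accrual ends up in the P&L, here is a minimal double-entry sketch. The account names, amounts, and the post and net_income helpers are hypothetical and do not describe how the plugin works internally.

```python
from collections import defaultdict
from decimal import Decimal

# Hypothetical chart of accounts (assumption, for illustration only).
ACCOUNT_TYPES = {
    "Accounts receivable": "asset",
    "Accrued liabilities": "liability",
    "Revenue": "revenue",
    "Utilities expense": "expense",
}


def post(ledger, lines):
    """Hypothetical helper: post (account, debit, credit) lines if they balance."""
    total_debits = sum(debit for _, debit, _ in lines)
    total_credits = sum(credit for _, _, credit in lines)
    if total_debits != total_credits:
        raise ValueError("entry does not balance")
    for account, debit, credit in lines:
        # Balances are stored debit-positive, credit-negative.
        ledger[account] += debit - credit


def net_income(ledger):
    """Hypothetical helper: revenue minus expenses."""
    # Revenue carries a credit (negative) balance, so flip its sign.
    revenue = -sum(b for a, b in ledger.items() if ACCOUNT_TYPES[a] == "revenue")
    expenses = sum(b for a, b in ledger.items() if ACCOUNT_TYPES[a] == "expense")
    return revenue - expenses


zero = Decimal("0")
ledger = defaultdict(Decimal)

# Revenue invoiced during the month.
post(ledger, [("Accounts receivable", Decimal("5000.00"), zero),
              ("Revenue", zero, Decimal("5000.00"))])

# Month-end accrual: utilities used but not yet billed.
post(ledger, [("Utilities expense", Decimal("800.00"), zero),
              ("Accrued liabilities", zero, Decimal("800.00"))])

print(net_income(ledger))  # 4200.00
```

Decimal is used instead of float so that the check that debits equal credits is exact to the cent.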

Use /journal-entry to prepare accrual, fixed asset, prepaid, and payroll entries with proper debits and credits. Use /reconciliation to compare general ledger (GL) balances to subledger, bank, or third-party balances and identify reconciling items.
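
A rough sketch of what identifying reconciling items can look like, assuming both sides share a unique reference per transaction and their opening balances already agree. The reconcile function, references, and amounts are hypothetical; the matching rules /reconciliation applies may differ.

```python
from decimal import Decimal


def reconcile(gl, external):
    """Hypothetical helper: list (reference, kind, GL minus external) differences."""
    items = []
    for ref in sorted(gl.keys() | external.keys()):
        diff = gl.get(ref, 0) - external.get(ref, 0)
        if ref not in external:
            kind = "GL only"          # e.g. a check that has not cleared yet
        elif ref not in gl:
            kind = "external only"    # e.g. a bank fee not yet booked
        elif diff != 0:
            kind = "amount mismatch"
        else:
            continue                  # matched, nothing to explain
        items.append((ref, kind, diff))
    return items


# Assumed sample data keyed by a shared transaction reference.
gl = {"DEP-1": Decimal("1000.00"), "CHK-7": Decimal("-250.00"),
      "DEP-2": Decimal("400.00")}
bank = {"DEP-1": Decimal("1000.00"), "DEP-2": Decimal("410.00"),
        "FEE-1": Decimal("-15.00")}

items = reconcile(gl, bank)
for ref, kind, diff in items:
    print(ref, kind, diff)

# The items together should account for the whole gap between the two totals.
unexplained = (sum(gl.values()) - sum(bank.values())) - sum(d for _, _, d in items)
```

Real bank data often lacks a shared reference, in which case matching would typically fall back to amount and date.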

Use /income-statement to generate income statements with period-over-period comparison, /variance-analysis to break variances down into their drivers with a waterfall analysis, and /sox-testing to create SOX compliance testing workpapers.
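
One common way to split a revenue variance into drivers is a price/volume decomposition, sketched here as waterfall steps. The choice of this method, the function name, and the figures are assumptions for illustration, not necessarily what /variance-analysis uses.

```python
from decimal import Decimal


def price_volume_waterfall(base_qty, base_price, actual_qty, actual_price):
    """Hypothetical helper: return (label, change, running total) steps."""
    start = base_qty * base_price
    # Volume effect: change in units, valued at the base price.
    volume = (actual_qty - base_qty) * base_price
    # Price effect: change in price, applied to actual units.
    price = (actual_price - base_price) * actual_qty

    steps = [("base", start, start)]
    running = start
    for label, change in (("volume", volume), ("price", price)):
        running += change
        steps.append((label, change, running))
    return steps


# Assumed figures: more units sold, at a lower price.
steps = price_volume_waterfall(1000, Decimal("10.00"), 1100, Decimal("9.50"))
for label, change, total in steps:
    print(label, change, total)
# base 10000.00 10000.00
# volume 1000.00 11000.00
# price -550.00 10450.00
```

Applying the price change to actual units folds the joint price-and-volume term into the price effect, so the two steps sum exactly to the total variance. Some teams report that joint term as its own bar instead.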

Connect your ERP, data warehouse, and spreadsheet tools via MCP (Model Context Protocol) for direct data access, or paste data and upload files for analysis. Qualified financial professionals should review all outputs before they are used in reporting or filings.

What’s included

  • audit-support: Support SOX 404 compliance with control testing methodology, sample selection, and documentation standards. Use when generating testing workpapers, selecting audit samples, classifying control deficie…
  • close-management: Manage the month-end close process with task sequencing, dependencies, and status tracking. Use when planning the close calendar, tracking close progress, identifying blockers, or sequencing close act…
  • financial-statements: Generate financial statements (income statement, balance sheet, cash flow) with period-over-period comparison and variance analysis. Use when preparing a monthly or quarterly P&L, closing the books an…
  • journal-entry: Prepare journal entries with proper debits, credits, and supporting detail. Use when booking month-end accruals (AP, payroll, prepaid), recording depreciation or amortization, posting revenue recognit…
  • journal-entry-prep: Prepare journal entries with proper debits, credits, and supporting documentation for month-end close. Use when booking accruals, prepaid amortization, fixed asset depreciation, payroll entries, reven…
  • reconciliation: Reconcile accounts by comparing GL balances to subledgers, bank statements, or third-party data. Use when performing bank reconciliations, GL-to-subledger recs, intercompany reconciliations, or identi…
  • sox-testing: Generate SOX sample selections, testing workpapers, and control assessments. Use when planning quarterly or annual SOX 404 testing, pulling a sample for a control (revenue, P2P, ITGC, close), building…
  • variance-analysis: Decompose financial variances into drivers with narrative explanations and waterfall analysis. Use when analyzing budget vs. actual, period-over-period changes, revenue or expense variances, or prepar…
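
The task sequencing and blocker tracking listed under close-management can be pictured as a dependency graph. This is a minimal sketch using a topological sort (Python 3.9+); the task names, dependencies, and helper functions are hypothetical, and the plugin may sequence work differently.

```python
from graphlib import TopologicalSorter

# Hypothetical close tasks, each mapped to the tasks it depends on.
DEPENDS_ON = {
    "book accruals": set(),
    "reconcile bank": set(),
    "reconcile subledgers": {"book accruals"},
    "financial statements": {"reconcile bank", "reconcile subledgers"},
    "variance analysis": {"financial statements"},
}


def close_waves(graph):
    """Hypothetical helper: group tasks into waves that can run in parallel."""
    sorter = TopologicalSorter(graph)
    sorter.prepare()  # raises graphlib.CycleError on circular dependencies
    waves = []
    while sorter.is_active():
        ready = sorted(sorter.get_ready())
        waves.append(ready)
        sorter.done(*ready)
    return waves


def blockers(graph, task, done):
    """Hypothetical helper: direct dependencies of a task not yet finished."""
    return sorted(graph[task] - done)


waves = close_waves(DEPENDS_ON)
for number, wave in enumerate(waves, start=1):
    print(number, wave)

print(blockers(DEPENDS_ON, "financial statements", {"reconcile bank"}))
# ['reconcile subledgers']
```

Each wave holds tasks whose dependencies all fall in earlier waves, which is one way to lay out a close calendar.
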

Stripe

Payment processing and financial infrastructure tools

[Retiring] Intuit QuickBooks

Retiring January 2027. Send QuickBooks invoices, estimates, and payment links; get reports, bills, customers, leads, payroll, benchmarks, and loans. Move to Intuit QuickBooks to keep working in Claude.

Small Business

Pre-built small business workflows to help you run and grow your business. Supports most of the tools you already use. You approve every step that touches money or customers. Install it, then ask Claude to help you get onboarded.

Xero

Access your Xero financials from any conversation

NetSuite

Connect Claude to NetSuite data for analysis & insights

freee

Draft data, register it automatically, and analyze registered data across freee products
