Finance Toolkit

Give AI assistants access to 200+ financial metrics calculated transparently from raw financial statements, not pulled from third-party endpoints.

The Finance Toolkit gives AI assistants access to 200+ financial metrics calculated transparently from raw financial statements. Coverage spans financial statements, historical prices, analyst estimates, 80+ fundamental ratios, 30+ technical indicators, 20+ risk and performance metrics, and 50+ macro and fixed income indicators.
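
To illustrate what calculating metrics from raw statements means, here is a minimal sketch that derives one liquidity, one profitability, and one solvency ratio using common textbook definitions. The `Statements` class, its field names, `compute_ratios`, and all figures are hypothetical; this is not the toolkit's API, and its exact formulas may differ.

```python
from dataclasses import dataclass


@dataclass(frozen=True)
class Statements:
    """Raw line items for one period (hypothetical class and field names)."""
    current_assets: float
    current_liabilities: float
    revenue: float
    net_income: float
    total_debt: float
    total_equity: float


def compute_ratios(s: Statements) -> dict[str, float]:
    """Hypothetical helper: assumes textbook definitions and nonzero denominators."""
    return {
        # Liquidity: short-term assets per unit of short-term obligations.
        "current_ratio": s.current_assets / s.current_liabilities,
        # Profitability: share of revenue kept as net income.
        "net_profit_margin": s.net_income / s.revenue,
        # Solvency: debt per unit of shareholder equity.
        "debt_to_equity": s.total_debt / s.total_equity,
    }


# Made-up figures for illustration only.
example = Statements(
    current_assets=300.0,
    current_liabilities=200.0,
    revenue=1000.0,
    net_income=250.0,
    total_debt=400.0,
    total_equity=800.0,
)
ratios = compute_ratios(example)
print(ratios)
# {'current_ratio': 1.5, 'net_profit_margin': 0.25, 'debt_to_equity': 0.5}
```

Because each ratio is derived from visible line items, every result can be traced back to its inputs and formula.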

A Financial Modeling Prep API key is required to access 30+ years of financial data. Obtain one at [jeroenbouma.com/fmp](https://jeroenbouma.com/fmp). Authenticate once via OAuth; no key is stored on the server. A fallback to Yahoo Finance is built in for when the rate limit is reached, and the OECD and GMDB macro databases are accessed independently.
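
The rate limit fallback can be sketched as a try-primary-then-secondary pattern, assuming the primary provider signals its limit with an exception. `RateLimitError`, `fetch_with_fallback`, both provider stubs, the ticker, and the prices are hypothetical stand-ins that make no network calls; the toolkit's actual fallback logic may differ.

```python
from typing import Callable

Provider = Callable[[str], list[float]]


class RateLimitError(Exception):
    """Hypothetical error raised when a provider's request quota is exhausted."""


def fetch_with_fallback(
    ticker: str, primary: Provider, fallback: Provider
) -> tuple[str, list[float]]:
    """Hypothetical helper: return (source label, prices) for a ticker."""
    try:
        return "primary", primary(ticker)
    except RateLimitError:
        # Only rate limits trigger the fallback; other errors propagate.
        return "fallback", fallback(ticker)


def limited_primary(ticker: str) -> list[float]:
    """Stub standing in for a rate-limited primary provider."""
    raise RateLimitError(f"quota exhausted while fetching {ticker}")


def stub_fallback(ticker: str) -> list[float]:
    """Stub standing in for the secondary provider (made-up prices)."""
    return [100.0, 101.5]


result = fetch_with_fallback("EXAMPLE", limited_primary, stub_fallback)
print(result)
# ('fallback', [100.0, 101.5])
```

Catching only the rate limit error keeps unrelated failures, such as an invalid key, visible, and the returned label records which source supplied the data.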

Tools

  • efficiency
  • liquidity
  • profitability
  • solvency
  • valuation
  • breadth
  • momentum
  • overlap
  • volatility
  • models
  • performance
  • risk
  • options
  • government
  • macroeconomics
  • environment
  • jobs
  • rates
  • fixed_income
  • discovery
  • market_data
  • search_categories
  • search_by_category
  • search_metrics

Only use plugins from developers you trust. Anthropic does not control which tools developers make available and cannot verify that they will work as intended or that they won’t change.
