Financial Advisors

Prep for client meetings, handle follow-up, and pull briefs together from the tools you already use.

  • Works with Claude and Claude Code

Prepare for client meetings, draft follow-ups, review portfolios for rebalancing, build estate and tax briefs, and run compliance checks using data from your custodian, CRM, and planning platforms.

You can use Financial Advisors for:

Pre-Meeting Prep: "Prep me for my 2pm review with the Nguyen family"

Post-Meeting Follow-Up: "Draft the recap email and CRM notes from today's meeting with Sarah Chen"

Portfolio Rebalance Review: "Show me which households have drifted from their target allocation this quarter"

Estate Brief: "Summarize the Johnson family's estate documents before their annual review"

Tax Brief: "Put together a year-end tax brief for the Martin household"

Compliance Check: "Review this client email for compliance issues before I send it"

Google Drive

Search, read, and upload files instantly

Gmail

Draft replies, summarize threads, and search your inbox

Google Calendar

Manage your schedule and coordinate meetings effortlessly

Microsoft 365

Access SharePoint, OneDrive, Outlook, and Teams directly in Claude

Canva (Auto-connect)

Search, create, autofill, and export Canva designs

Slack (Auto-connect)

Send messages, create canvases, and fetch Slack data
