Financial Analysis

Core financial modeling and analysis tools: DCF, comps, LBO, 3-statement models, competitive analysis, and deck QC

Build discounted cash flow (DCF) models, run comparable company analysis (comps), structure leveraged buyouts (LBOs), and review financial models and pitch decks.

You can use Financial Analysis for tasks like these, each shown with an example prompt:

DCF Model:
"Build a discounted cash flow model for Tesla with a 5-year projection"

Comps Analysis:
"Run a comparable company analysis for Stripe against public fintech peers"

LBO Model:
"Structure an LBO for a $2B enterprise software company at 6x EBITDA"

Deck Review:
"Review this pitch deck for errors, inconsistencies, and missing data"

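For a sense of the arithmetic behind the DCF prompt, here is a minimal sketch of a 5-year projection discounted at a constant rate, with a Gordon growth terminal value. It is not the plugin's implementation. The function name, the constant-growth simplification, and every input are hypothetical placeholders, not Tesla figures.

```python
def dcf_enterprise_value(fcf0, growth, wacc, terminal_growth, years=5):
    """Hypothetical helper: present value of projected FCF plus terminal value."""
    if wacc <= terminal_growth:
        raise ValueError("wacc must exceed terminal_growth")

    pv_fcf = 0.0
    fcf = fcf0
    for t in range(1, years + 1):
        fcf *= 1 + growth                # assumption: constant annual FCF growth
        pv_fcf += fcf / (1 + wacc) ** t  # assumption: cash flows arrive at year end

    # Gordon growth: the year after the projection, capitalized as a perpetuity
    terminal_value = fcf * (1 + terminal_growth) / (wacc - terminal_growth)
    return pv_fcf + terminal_value / (1 + wacc) ** years


# Placeholder inputs in $M, not real company data
ev = dcf_enterprise_value(fcf0=100.0, growth=0.10, wacc=0.10, terminal_growth=0.02)
print(f"Enterprise value: {ev:.1f}")  # Enterprise value: 1775.0
```

With these placeholder inputs, 1,275 of the 1,775 total comes from the terminal value, so the discount rate and terminal growth are usually the first assumptions worth stress-testing.
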
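The comps prompt boils down to applying peer valuation multiples to a target company. A rough sketch, assuming EV/revenue as the multiple and the peer median as the midpoint; the helper, peer names, and numbers are hypothetical and do not describe Stripe, its peers, or how the plugin works.

```python
from statistics import median


def implied_ev_range(peers, target_revenue):
    """Hypothetical helper: (low, median, high) implied enterprise value."""
    # Assumption: EV/revenue is the chosen multiple
    multiples = [ev / revenue for ev, revenue in peers.values()]
    return (
        min(multiples) * target_revenue,
        median(multiples) * target_revenue,
        max(multiples) * target_revenue,
    )


# Placeholder peers: name -> (enterprise value, revenue) in $M
peers = {
    "PeerA": (1200.0, 200.0),  # 6x
    "PeerB": (900.0, 100.0),   # 9x
    "PeerC": (2000.0, 250.0),  # 8x
}
low, mid, high = implied_ev_range(peers, target_revenue=150.0)
print(low, mid, high)  # 900.0 1200.0 1350.0
```

The median is used instead of the mean so that a single outlier peer moves the midpoint less.
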
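To illustrate the LBO prompt, this sketch reads $2B as the purchase enterprise value and 6x as the entry multiple, which implies EBITDA of about $333M. That reading is an assumption, as are the helper name, debt share, growth rate, debt paydown, exit multiple, and holding period. Fees, interest, and taxes are not modeled, and the plugin's own model may be structured differently.

```python
def lbo_returns(entry_ev, entry_multiple, debt_share, ebitda_growth,
                annual_paydown, exit_multiple, years=5):
    """Hypothetical helper: sponsor MOIC and IRR for a simplified LBO."""
    ebitda = entry_ev / entry_multiple
    debt = entry_ev * debt_share
    equity_in = entry_ev - debt

    exit_ebitda = ebitda * (1 + ebitda_growth) ** years
    # Assumption: a fixed amount of debt is repaid each year
    exit_debt = max(debt - annual_paydown * years, 0.0)
    equity_out = exit_ebitda * exit_multiple - exit_debt

    moic = equity_out / equity_in
    # With one outflow at entry and one inflow at exit, IRR has a closed form
    irr = moic ** (1 / years) - 1
    return moic, irr


# $M; 2000 and the 6x entry come from the prompt, the rest are placeholders
moic, irr = lbo_returns(entry_ev=2000.0, entry_multiple=6.0, debt_share=0.60,
                        ebitda_growth=0.05, annual_paydown=100.0,
                        exit_multiple=6.0)
print(f"MOIC {moic:.2f}x, IRR {irr:.1%}")  # MOIC 2.32x, IRR 18.3%
```

Holding the exit multiple equal to the entry multiple means the return here comes only from EBITDA growth and debt paydown.
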
Other plugins

Slack

Slack AI tools for users and developers: interact with your workspace via the Slack MCP server and use skills to develop Slack apps.

Data

Write SQL, explore datasets, and generate insights faster. Build visualizations and dashboards, and turn raw data into clear stories for stakeholders.

Adobe

Brings together Adobe Creative Cloud tools for images, vectors, design, and video. Edit multiple assets at once, adapt for different platforms, and complete multi-step creative workflows for polished results.

ZoomInfo

Search companies and contacts, enrich leads, find lookalikes, and get AI-ranked contact recommendations. Pre-built skills chain multiple ZoomInfo tools into complete B2B sales workflows.

Apollo

Prospect, enrich leads, load outreach sequences, and query sales analytics with Apollo.io through a one-click MCP server integration for Claude Code and Cowork.

BigQuery

Connect to BigQuery, query datasets, and generate insights from your data.