Financial Datasets

Access stock market data

Financial Datasets gives Claude access to structured stock market data for 27,000+ active and delisted U.S. tickers. Use it to research companies and markets with real-time and historical prices, primary-source SEC filings, financial statements and metrics, earnings, operating KPIs, news, insider and institutional ownership, index fund holdings, interest rates, and stock screening.

Tools

  • get_balance_sheet
  • get_beneficial_owners
  • get_beneficial_ownership
  • get_cash_flow_statement
  • get_company_facts
  • get_earnings
  • get_filing_items
  • get_filings
  • get_financial_metrics
  • get_financial_metrics_snapshot
  • get_income_statement
  • get_index_fund
  • get_insider_ownership
  • get_insider_trades
  • get_institutional_holdings
  • get_institutional_investors
  • get_interest_rates
  • get_kpi_guidance
  • get_kpi_metrics
  • get_kpi_non_gaap
  • get_macro_data
  • get_news
  • get_segmented_financials
  • get_stock_price

Only use plugins from developers you trust. Anthropic does not control which tools developers make available and cannot verify that they will work as intended or that they won’t change.

Other plugins

Stripe

Payment processing and financial infrastructure tools.

By Stripe

[Retiring] Intuit QuickBooks

Retiring January 2027. Send QuickBooks invoices, estimates, and payment links; get reports, bills, customers, leads, payroll, benchmarks, and loans. Move to Intuit QuickBooks to keep working in Claude.

By Intuit QuickBooks

Bigdata.com

Financial news, SEC filings, earnings call transcripts, fundamentals, sentiment, market data and stock research for AI, with every answer cited. The sources that move markets.

By RavenPack

PitchBook Premium

PitchBook data, embedded in the way you work.

By PitchBook

Quartr

Financial data and AI infrastructure for company research.

By Quartr

Pinegap

AI-powered equity research platform.

By PineGap
