Find Your Great

Understand the impact of your work: ask what you actually did, decided, and changed.

Find Your Great turns the work you already do into a record of what you have actually accomplished. It connects to Slack, GitHub, Linear, and your meetings, then identifies what you worked on, what you decided, and what changed as a result.

This connector gives Claude read-only access to that record, so you can ask about your own work in plain language instead of reconstructing it from memory.

Ask things like:

- "What did I work on this week?"

- "How are my evaluation scores trending?"

- "Draft an impact update for my manager covering the last two weeks."

- "What decisions did I make on the authentication project, and why?"

- "Where did my time actually go last quarter?"

What Claude can read depends on which of these scopes you grant on the consent screen:

• Work Activity: activities, projects, decisions, and meetings, including message content and meeting transcripts

• Career Signals: evaluations, scores against your level, the reasoning behind them, written daily, weekly, and monthly summaries, and the dated evidence each score rests on

• Patterns: recurring strengths, growth areas, reputational traits, and the dated moments that support them

• Plans & Goals: team goals, development plans, and personal narratives

• Impact Updates: stakeholder updates about your work and the status of each update

• Team: members, teams, and how work connects to business outcomes

All 44 tools are read-only: the connector never writes to your account on behalf of an AI client. Every tool is scoped to the account that authorized the connection, so no tool can read another member's data. You can revoke access at any time from Settings → Connections.

You will need a Find Your Great account and at least one connected work integration; the tools read the activity those integrations capture.

Tools (24 of the 44 are listed here)

  • get_activity_detail
  • get_company_research
  • get_decision_detail
  • get_episode_detail
  • get_evaluation_detail
  • get_feature_detail
  • get_great_detail
  • get_impact_feed_detail
  • get_impact_model
  • get_impact_stats
  • get_impact_summary
  • get_meeting_detail
  • get_meeting_feedback
  • get_member_detail
  • get_member_impact_chain
  • get_member_scores
  • get_plan_detail
  • get_project_detail
  • get_score_history
  • get_team_detail
  • get_team_goal_detail
  • get_value_barrier_detail
  • get_what_you_do_summary
  • list_activities

Only use plugins from developers you trust. Anthropic does not control which tools developers make available and cannot verify that they will work as intended or that they won’t change.
