Fingerprint

Fingerprint Device Intelligence

  • Developer tier: Verified. Verified plugins come from developers whose identity Anthropic has verified.

Google Drive

Search, read, and upload files instantly

Gmail

Draft replies, summarize threads, and search your inbox

Google Calendar

Manage your schedule and coordinate meetings effortlessly

Microsoft 365

Access SharePoint, OneDrive, Outlook, and Teams directly in Claude

Canva

Auto-connect

Search, create, autofill, and export Canva designs

Slack

Auto-connect

Send messages, create canvases, and fetch Slack data
