Fingerprint

Fraud prevention through device intelligence. Query identification events and manage your Fingerprint workspace to detect bots, account takeovers, and suspicious activity.

The Fingerprint MCP Server connects Claude directly to Fingerprint's device intelligence platform, enabling fraud analysts, developers, and security teams to investigate suspicious activity and understand traffic patterns more quickly.

Fingerprint captures device intelligence signals, including bot detection, VPN usage, browser tampering, and visitor behavior, on your highest-risk pages and actions, such as login, checkout, and account creation. With this connector, you can query that data conversationally, with no dashboards or manual correlation required.

Try prompts like:

- "Show me bot traffic from the last hour."

- "Is this signup spike part of a coordinated operation?"

- "Who are my most suspicious visitors and why?"

- "Help me implement Fingerprint to protect my site."

Claude queries your Fingerprint workspace and returns insights in seconds. Developers can also use the connector to integrate Fingerprint into their applications, getting guidance on setup, configuration, and best practices without leaving the conversation.
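
To get a feel for the correlation work behind a prompt like "Who are my most suspicious visitors and why?", here is a minimal sketch that groups events by visitor and tallies their signals. The field names (visitor_id, bot, tampering, vpn), the weights, the rank_visitors helper, and the sample events are all hypothetical. They are not Fingerprint's event schema or scoring method.

```python
from collections import Counter, defaultdict

# Assumption: hypothetical signal names and weights, not Fingerprint's scoring.
WEIGHTS = {"bot": 3, "tampering": 2, "vpn": 1}


def rank_visitors(events):
    """Hypothetical helper: return (visitor_id, score, signal counts), highest score first."""
    signals = defaultdict(Counter)
    for event in events:
        for name in WEIGHTS:
            if event.get(name):
                signals[event["visitor_id"]][name] += 1

    # Visitors with no flagged signals never enter `signals`, so they are left out.
    ranked = [
        (visitor_id, sum(WEIGHTS[n] * c for n, c in counts.items()), dict(counts))
        for visitor_id, counts in signals.items()
    ]
    return sorted(ranked, key=lambda row: row[1], reverse=True)


# Made-up events for illustration only.
events = [
    {"visitor_id": "a", "bot": True, "vpn": True},
    {"visitor_id": "b", "vpn": True},
    {"visitor_id": "a", "tampering": True},
    {"visitor_id": "c"},
]

for visitor_id, score, reasons in rank_visitors(events):
    print(visitor_id, score, reasons)
# a 6 {'bot': 1, 'vpn': 1, 'tampering': 1}
# b 1 {'vpn': 1}
```

Keeping the per-signal counts next to the score is what answers the "why" half of the question.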

Connect to your Fingerprint account to get started. New to Fingerprint? Sign up for free at fingerprint.com.

Tools

- create_api_key
- create_environment
- get_api_key
- get_current_time
- get_event
- list_api_keys
- list_environments
- search_events
- update_api_key
- update_environment

Only use plugins from developers you trust. Anthropic does not control which tools developers make available and cannot verify that they will work as intended or that they won’t change.
