FINNY

Your FINNY campaigns, website visitor tracking, and prospect uploads in Claude.

The FINNY connector lets you work with your FINNY account by asking Claude in plain language. With the connector, you can:

* See your campaigns, newest first, with each one’s status, channels, and launch date. You can also search campaigns by name.

* Review a campaign’s results as FINNY’s campaign page shows them: people contacted or scheduled, plus messages sent, opens, replies, clicks, and social connections, with rates by channel and by step.

* Upload prospects to FINNY. Claude previews the list first and shows which rows FINNY can use and which it can’t. Nothing is uploaded until you approve.

* Follow the progress of your recent uploads.

* Search the FINNY help center and read full articles.

Tools

* get_campaign_performance
* get_help_article
* get_upload_status
* list_campaigns
* preview_prospect_upload
* search_help_center
* upload_prospects

Only use plugins from developers you trust. Anthropic does not control which tools developers make available and cannot verify that they will work as intended or that they won’t change.

HubSpot

CRM context for every answer, insight, and action.

Metricool Social Media Management

Schedule posts, and analyze and manage social media with AI.

Windsor.ai

Instagram, Meta Ads, Google Ads, Google Analytics, Google Search Console, Google Business Profile, YouTube, TikTok, LinkedIn & 350+ sources. Report on them and manage ads and posts.

Windsor.ai for Social Media

Analyze and post organic social content across Instagram, Facebook, TikTok, YouTube, LinkedIn, Threads, and Google Business Profile. Reply to comments and reviews, and update videos and listings.

AnythingMCP

Connect Claude to SAP, weclapp, DATEV, Odoo, Etsy, Shopware, Billbee, Sendcloud, Deutsche Bahn, Telegram, Bundesbank & 180+ business APIs, or turn any REST, SOAP, GraphQL, or SQL API into MCP tools.

Zoho CRM

Connect Claude to Zoho CRM, the cloud sales and customer platform. Query, create, update, and delete records, customize modules and fields, and manage workflow rules in plain language.
