Firebase

Google Firebase MCP integration. Manage Firestore databases, Authentication, Cloud Functions, Hosting, and Storage, and build your Firebase backend directly from your development workflow.

  • Installs: 26,168

Connect Claude Code directly to Google Firebase to manage your backend. With this plugin you can work with Firestore databases, manage authentication users, deploy Cloud Functions, configure Hosting, and access Storage without leaving your development environment.

Key capabilities include:

  • Firestore document operations (get, delete, query)
  • User authentication management
  • Cloud Functions log retrieval
  • Cloud Messaging for sending notifications
  • Remote Config template management
  • Crashlytics issue tracking
  • Realtime Database read/write operations

The plugin also provides security rules validation and project configuration tools.
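
To make the Firestore get, delete, and query operations concrete, here is a minimal sketch of how they map onto Firestore's public REST API. It only builds the requests and sends nothing. The project ID, collection, field, and helper names are hypothetical, and the plugin may reach Firestore through a different path internally.

```python
import json

PROJECT_ID = "my-project"  # hypothetical project ID
# "(default)" is the ID of a project's default Firestore database.
BASE = (
    "https://firestore.googleapis.com/v1/"
    f"projects/{PROJECT_ID}/databases/(default)/documents"
)


# Each helper below is hypothetical and returns (HTTP method, URL, JSON body).
def get_document(path):
    """Describe a request that reads one document, e.g. 'users/alice'."""
    return ("GET", f"{BASE}/{path}", None)


def delete_document(path):
    """Describe a request that deletes one document."""
    return ("DELETE", f"{BASE}/{path}", None)


def query_equal(collection, field, value):
    """Describe a query for documents whose string field equals value."""
    body = {
        "structuredQuery": {
            "from": [{"collectionId": collection}],
            "where": {
                "fieldFilter": {
                    "field": {"fieldPath": field},
                    "op": "EQUAL",
                    # Firestore REST values carry an explicit type wrapper.
                    "value": {"stringValue": value},
                }
            },
        }
    }
    return ("POST", f"{BASE}:runQuery", body)


if __name__ == "__main__":
    # Hypothetical collection, field, and value.
    method, url, body = query_equal("users", "role", "admin")
    print(method, url)
    print(json.dumps(body, indent=2))
```

Get and delete address a single document by its path, while a query is posted against the parent path and names the collection in its body. Sending any of these would also require valid credentials.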

How to use: Once installed, Claude Code gains access to Firebase tools automatically. Try prompts like:

  • "Query all users from my Firestore collection"
  • "Show me the latest Cloud Functions logs"
  • "Send a test notification via Cloud Messaging"
  • "Get the Crashlytics issues from the last 24 hours"
  • "Deploy my Firebase hosting configuration"

You can also use built-in prompts like firebase:deploy to deploy resources, firebase:init to set up services, and crashlytics:connect to access crash data.
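
The difference between a free-form request and a built-in prompt can be sketched at the protocol level. MCP uses JSON-RPC 2.0, with tools/call for invoking a tool and prompts/get for fetching a named prompt. The sketch below requests the built-in prompt firebase:deploy; the tool name and its arguments are placeholders, and the helper functions are the sketch's own, not the plugin's actual definitions.

```python
import itertools
import json

_ids = itertools.count(1)  # each JSON-RPC request gets a fresh ID


def rpc(method, params):
    """Hypothetical helper: wrap params in a JSON-RPC 2.0 request."""
    return {"jsonrpc": "2.0", "id": next(_ids), "method": method, "params": params}


def call_tool(name, arguments):
    """Hypothetical helper: ask an MCP server to run one of its tools."""
    return rpc("tools/call", {"name": name, "arguments": arguments})


def get_prompt(name):
    """Hypothetical helper: fetch a named prompt from an MCP server."""
    return rpc("prompts/get", {"name": name})


if __name__ == "__main__":
    # "Query all users from my Firestore collection" might lead to a tool call.
    # The tool name and arguments are placeholders.
    print(json.dumps(call_tool("your_tool", {})))
    # The built-in prompt named in the listing.
    print(json.dumps(get_prompt("firebase:deploy")))
```

You should not need to write these messages by hand: with a free-form request Claude chooses which tool to call, while a built-in prompt is one you pick explicitly.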

Other plugins

Frontend Design

Frontend design skill for UI/UX implementation.

Superpowers

Core skills library for Claude Code: TDD, debugging, collaboration patterns, and proven techniques.

Code Review

Automated code review for pull requests, using multiple specialized agents with confidence-based scoring.

Context7

Upstash Context7 MCP server for up-to-date documentation lookup. Connects to Context7's hosted remote MCP server (https://mcp.context7.com/mcp) to pull version-specific documentation and code examples directly from source repositories into your LLM context. No local Node.js or npx is required. Authenticate with Context7 when prompted.

Code Simplifier

Agent that simplifies and refines code for clarity, consistency, and maintainability while preserving functionality.

Playwright

Browser automation and end-to-end testing MCP server by Microsoft. Lets Claude interact with web pages, take screenshots, fill forms, click elements, and run automated browser testing workflows.