Firecrawl

Search and extract web data

Firecrawl helps users search the web, extract page and document content, discover structured data providers, and research developer documentation and scientific papers. It also supports browser interactions, multi-page crawls, structured research jobs, website change monitoring, and account credit-usage checks.

Tools

  • firecrawl_developer_search
  • firecrawl_research_inspect_paper
  • firecrawl_research_read_paper
  • firecrawl_research_related_papers
  • firecrawl_research_search_papers
  • firecrawl_search
  • firecrawl_find_tools
  • firecrawl_scrape
  • firecrawl_search_feedback
  • firecrawl_gov_search
  • firecrawl_agent
  • firecrawl_agent_status
  • firecrawl_agent_activity

Only use plugins from developers you trust. Anthropic does not control which tools developers make available and cannot verify that they will work as intended or that they won’t change.

Other plugins

Shopify

Build, manage, and analyze your Shopify store

By Shopify

HubSpot

Auto-connect

CRM context for every answer, insight, and action

By HubSpot

PubMed

Search biomedical literature from PubMed

By Anthropic

Netlify

Create, deploy, manage, and secure websites on Netlify

By Netlify

Lovable

Auto-connect

Build, iterate, inspect, and deploy Lovable apps

By Lovable

Consensus

Explore scientific research

By Consensus
