Fireflies

Search, summarize and act on your Fireflies meetings, and send Fred, the Fireflies AI assistant, to work across every call.

Give Claude your Fireflies meetings from Zoom, Google Meet, Microsoft Teams and more: full transcripts with speakers and timestamps, AI summaries, action items, soundbites and meeting analytics, including meetings still in progress.

Claude can search by keyword, person, date or channel and pull exact quotes along with the moment they were said. It can also act on your meetings: share a meeting or revoke access to it, move it to a channel, change its privacy or title, clip a soundbite, or import a transcript from another app.
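
As a rough picture of that kind of search, here is a minimal sketch that filters an in-memory transcript by keyword, person, date or channel and returns timestamped quotes. The `Utterance` record, its fields, the `find_quotes` helper and the sample lines are all hypothetical; they are not the Fireflies data model or API.

```python
from dataclasses import dataclass
from datetime import date


# Hypothetical record shape, assumed for illustration only.
@dataclass(frozen=True)
class Utterance:
    meeting: str
    channel: str
    held_on: date
    speaker: str
    start_seconds: int  # offset from the start of the meeting
    text: str


def find_quotes(utterances, keyword=None, person=None, day=None, channel=None):
    """Hypothetical helper: return quotes that match every filter given."""
    quotes = []
    for u in utterances:
        # A filter left as None is skipped; keyword matching ignores case.
        if keyword is not None and keyword.lower() not in u.text.lower():
            continue
        if person is not None and u.speaker != person:
            continue
        if day is not None and u.held_on != day:
            continue
        if channel is not None and u.channel != channel:
            continue
        minutes, seconds = divmod(u.start_seconds, 60)
        quotes.append(f"{u.speaker} at {minutes:02d}:{seconds:02d}: {u.text}")
    return quotes


# Made-up sample lines.
transcript = [
    Utterance("Acme call", "sales", date(2025, 1, 6), "Dana", 754, "Pricing stays flat."),
    Utterance("Acme call", "sales", date(2025, 1, 6), "Lee", 801, "Send the contract."),
    Utterance("Standup", "eng", date(2025, 1, 7), "Dana", 65, "The pricing page ships today."),
]

print(find_quotes(transcript, keyword="pricing", channel="sales"))
# ['Dana at 12:34: Pricing stays flat.']
```

In this sketch the filters combine, so adding a person or a date can only narrow the results.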

For bigger jobs, Claude can hand the work to Fred, the Fireflies AI assistant, which comes with the connector. Give Fred a question or a task and it does the work itself:

- Reads dozens of meetings at a time and compares what was said across them.

- Pulls in the apps you have connected, such as Slack, Gmail and Notion, plus your calendar and the web.

- Returns finished work: an answer, a report, a brief, a follow-up draft or a PDF.

- Works in the background, so Claude can run several Fred sessions at once, ask follow-ups in the same session, and pick up a session you started in the Fred app.

- Acts when you ask it to: sends a message, books a meeting or updates a record in a connected app.
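
The background pattern (several sessions at once, with follow-ups going to the same session) can be sketched as below. `FakeFred`, its `ask` method and the integer session IDs are hypothetical stand-ins that only record prompts; they assume nothing about how the real Fred sessions are addressed.

```python
import asyncio
import itertools


class FakeFred:
    """Hypothetical stand-in for Fred; it records prompts and does no real work."""

    def __init__(self):
        self._ids = itertools.count(1)
        self.history = {}  # session ID -> prompts sent to that session

    async def ask(self, prompt, session_id=None):
        # With no ID, open a new session; otherwise continue the existing one.
        if session_id is None:
            session_id = next(self._ids)
            self.history[session_id] = []
        self.history[session_id].append(prompt)
        await asyncio.sleep(0.01)  # simulates time spent working in the background
        return session_id


async def main():
    fred = FakeFred()
    # Start two sessions concurrently and wait for both to finish.
    objections, _ = await asyncio.gather(
        fred.ask("List the top objections across sales calls."),
        fred.ask("List every feature request this month."),
    )
    # A follow-up reuses the first session's ID, so it joins that session's history.
    await fred.ask("Turn that into a report.", session_id=objections)
    return fred.history


history = asyncio.run(main())
print({sid: len(prompts) for sid, prompts in history.items()})
# {1: 2, 2: 1}
```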

Try asking:

- "What did we decide about pricing in yesterday's call with Acme?"

- "Catch me up on the standup I missed this morning."

- "Clip the part where the customer describes their onboarding problem."

- "What are the top objections across our sales calls this quarter? Give me a report."

- "Prepare me for tomorrow's call with Acme from our past meetings and Slack threads."

- "Go through this month's customer calls and list every feature request and who asked."

Claude works within your existing Fireflies permissions and sees only meetings you can already access. To use Fred, keep the Fred permissions checked when you connect. Some tools depend on your Fireflies plan, and Fred sessions can use your AI credits.

Tools

  • fireflies_get_transcript
  • fireflies_get_summary
  • fireflies_get_transcripts
  • fireflies_get_active_meetings
  • fireflies_get_user
  • fireflies_get_usergroups
  • fireflies_get_user_contacts
  • fireflies_share_meeting
  • fireflies_revoke_meeting_access
  • fireflies_move_meeting
  • fireflies_update_meeting_privacy
  • fireflies_list_channels
  • fireflies_get_channel
  • fireflies_get_analytics
  • fireflies_get_rule_executions
  • fireflies_create_soundbite
  • fireflies_update_meeting_title
  • fireflies_get_soundbites
  • fireflies_search
  • fireflies_fetch
  • fireflies_create_meeting_from_transcript
  • fireflies_add_transcript_part
  • fireflies_get_transcript_parts
  • fred_session_create

Only use plugins from developers you trust. Anthropic does not control which tools developers make available and cannot verify that they will work as intended or that they won’t change.
