Firefox Control

Control Mozilla Firefox: tabs, history, and web content (privacy-aware)

This Model Context Protocol (MCP) server gives AI assistants access to Firefox's tab management, browsing history, page search, and webpage text content over a local connection.

Before the server can read any webpage content, the user must explicitly consent to each domain through browser-side permissions.
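
The per-domain consent rule can be modeled as a default-deny allowlist. This is a minimal sketch, not the add-on's code: the real check relies on browser-side permissions, and `ConsentGate` and its methods are hypothetical names.

```python
from urllib.parse import urlsplit


class ConsentGate:
    """Hypothetical model of per-domain consent (default deny)."""

    def __init__(self) -> None:
        # Domains the user has explicitly approved; empty at first.
        self._granted: set[str] = set()

    def grant(self, domain: str) -> None:
        """Record the user's consent for one domain."""
        self._granted.add(domain.lower())

    def can_read(self, url: str) -> bool:
        """Return True only if the URL's host was approved."""
        # urlsplit lowercases the hostname and drops any port.
        host = urlsplit(url).hostname
        return host is not None and host in self._granted


gate = ConsentGate()
gate.grant("example.com")
print(gate.can_read("https://example.com/page"))  # True
print(gate.can_read("https://example.org/"))      # False
```

With a default-deny rule, a newly visited site stays unreadable until the user approves it.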

**Note:** This extension requires a separate Firefox add-on, available at [https://addons.mozilla.org/en-US/firefox/addon/browser-control-mcp/](https://addons.mozilla.org/en-US/firefox/addon/browser-control-mcp/). Install the add-on first, copy the secret key from its settings page (which opens automatically), and paste the key into this extension's configuration.

Tools

  • open-browser-tab
  • close-browser-tabs
  • get-list-of-open-tabs
  • get-recent-browser-history
  • get-tab-web-content
  • reorder-browser-tabs
  • group-browser-tabs
  • find-highlight-in-browser-tab
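
An MCP client invokes one of these tools by name with a JSON-RPC 2.0 `tools/call` request. This minimal sketch only builds the message; `build_tool_call` is a hypothetical helper, and each tool's real input schema comes from the server's `tools/list` response.

```python
from __future__ import annotations

import json

# Tool names as listed for this server.
TOOLS = {
    "open-browser-tab", "close-browser-tabs", "get-list-of-open-tabs",
    "get-recent-browser-history", "get-tab-web-content",
    "reorder-browser-tabs", "group-browser-tabs",
    "find-highlight-in-browser-tab",
}


def build_tool_call(request_id: int, name: str, arguments: dict | None = None) -> str:
    """Hypothetical helper: serialize an MCP tools/call request as JSON."""
    if name not in TOOLS:
        raise ValueError(f"unknown tool: {name}")
    return json.dumps({
        "jsonrpc": "2.0",
        "id": request_id,
        "method": "tools/call",
        "params": {"name": name, "arguments": arguments or {}},
    })


print(build_tool_call(1, "get-list-of-open-tabs"))
```

A real client would complete the MCP `initialize` handshake before sending this request.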

Only use plugins from developers you trust. Anthropic does not control which tools developers make available and cannot verify that they will work as intended or that they won’t change.
