Firestore Native
Anthropic verified
Connect and interact with Firestore databases, collections, and documents.
- Installs: 409
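The databases, collections, and documents named in the description form a hierarchy: a database holds collections, a collection holds documents, and a document can hold subcollections. Here is a minimal sketch of that hierarchy, using Firestore's resource-name format. The `document_name` helper and the sample IDs (`my-project`, `users`, `alice`, `orders`, `o1`) are hypothetical and are not part of the plugin's interface.

```python
def document_name(project: str, *segments: str, database: str = "(default)") -> str:
    """Hypothetical helper (not part of the plugin): build a document resource name."""
    # Segments alternate collection ID, document ID, so a document path
    # always has an even, non-zero number of segments.
    if not segments or len(segments) % 2 != 0:
        raise ValueError("expected alternating collection and document IDs")
    # Reject empty IDs and IDs containing the path separator.
    if any(not segment or "/" in segment for segment in segments):
        raise ValueError("IDs must be non-empty and must not contain '/'")
    return f"projects/{project}/databases/{database}/documents/" + "/".join(segments)


# All IDs below are hypothetical placeholders.
print(document_name("my-project", "users", "alice"))
# projects/my-project/databases/(default)/documents/users/alice

print(document_name("my-project", "users", "alice", "orders", "o1"))
# projects/my-project/databases/(default)/documents/users/alice/orders/o1
```

A path with an odd number of segments, such as `users/alice/orders`, names a collection rather than a document, so the helper rejects it.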
Other plugins
Frontend Design
Anthropic verified
Frontend design skill for UI/UX implementation.
Superpowers
Anthropic verified
Core skills library for Claude Code: TDD, debugging, collaboration patterns, and proven techniques.
Code Review
Anthropic verified
Automated code review for pull requests using multiple specialized agents with confidence-based scoring.
Context7
Anthropic verified
Upstash Context7 MCP server for up-to-date documentation lookup. Connects to Context7's hosted remote MCP server (https://mcp.context7.com/mcp) to pull version-specific documentation and code examples directly from source repositories into your LLM context. No local Node.js or npx is required. Authenticate with Context7 when prompted.
Code Simplifier
Anthropic verified
Agent that simplifies and refines code for clarity, consistency, and maintainability while preserving functionality.
Playwright
Anthropic verified
Browser automation and end-to-end testing MCP server by Microsoft. Enables Claude to interact with web pages, take screenshots, fill forms, click elements, and perform automated browser testing workflows.