Firetiger

Claude Code plugin for Firetiger observability workflows and MCP-powered investigations.

Firetiger brings autonomous observability workflows directly into Claude Code. Connect to Firetiger's MCP-powered platform to monitor your applications, investigate production issues, and query telemetry data without leaving your editor. The plugin provides six slash commands that cover the observability lifecycle, from setup and instrumentation to active monitoring and incident investigation.

Get started with /firetiger:setup, a single guided flow that auto-detects your stack (Vercel, AWS, GCP, Cloudflare), connects integrations, instruments your code with OpenTelemetry, and creates a monitoring agent. Use /firetiger:instrument to add OpenTelemetry instrumentation to Node.js, Python, Go, or Rust projects, with framework-specific templates and automatic credential management.
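
To give a feel for what stack auto-detection can involve, here is a minimal sketch, assuming the platform and language are inferred from well-known files in the project root. The marker file lists and the names match_markers and detect_stack are hypothetical; the plugin's actual detection logic is not described here and may work differently.

```python
import tempfile
from pathlib import Path

# Assumption: these marker files are illustrative guesses, not the plugin's rules.
PLATFORM_MARKERS = {
    "Vercel": ("vercel.json",),
    "AWS": ("cdk.json", "samconfig.toml"),
    "GCP": ("app.yaml", "cloudbuild.yaml"),
    "Cloudflare": ("wrangler.toml",),
}
LANGUAGE_MARKERS = {
    "Node.js": ("package.json",),
    "Python": ("pyproject.toml", "requirements.txt"),
    "Go": ("go.mod",),
    "Rust": ("Cargo.toml",),
}


def match_markers(root, markers):
    """Hypothetical helper: names with at least one marker file directly in root."""
    return [
        name
        for name, files in markers.items()
        if any((root / filename).is_file() for filename in files)
    ]


def detect_stack(project_dir):
    """Hypothetical helper: report every matching platform and language."""
    root = Path(project_dir)
    return {
        "platforms": match_markers(root, PLATFORM_MARKERS),
        "languages": match_markers(root, LANGUAGE_MARKERS),
    }


if __name__ == "__main__":
    # Simulate a Node.js project deployed to Vercel.
    with tempfile.TemporaryDirectory() as tmp:
        (Path(tmp) / "vercel.json").write_text("{}")
        (Path(tmp) / "package.json").write_text("{}")
        print(detect_stack(tmp))
        # {'platforms': ['Vercel'], 'languages': ['Node.js']}
```

The sketch returns lists rather than single values because one repository can target several platforms or mix languages.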

Create autonomous monitoring agents with /firetiger:create-agent by stating a goal in plain English, such as "monitor API routes for errors and slow responses" or "watch for authentication failures." Track deployments with /firetiger:monitor-deploy, which works through @firetiger comments on PRs: the agent monitors health from 10 minutes to 72 hours after the deploy and reports issues directly on the PR.
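
One simple form a post-deploy health check could take is sketched below, reading "10 minutes to 72 hours" as the window in which checks run. The comparison against a pre-deploy baseline error rate, the 2x threshold, the status strings, and the name check_deploy are all assumptions made for illustration, not Firetiger's method.

```python
from datetime import datetime, timedelta, timezone

# Monitoring window measured from the deploy time.
WINDOW_START = timedelta(minutes=10)
WINDOW_END = timedelta(hours=72)


def check_deploy(deployed_at, now, errors, requests, baseline_rate, factor=2.0):
    """Hypothetical check: compare the post-deploy error rate to a baseline."""
    elapsed = now - deployed_at
    if elapsed < WINDOW_START:
        return "waiting"  # too early to evaluate
    if elapsed > WINDOW_END:
        return "finished"  # monitoring window has closed
    if requests == 0:
        return "no traffic"  # no rate can be computed
    # Assumption: a rate above factor * baseline counts as a regression.
    if errors / requests > factor * baseline_rate:
        return "regression"
    return "healthy"


if __name__ == "__main__":
    # Made-up numbers: 3% errors one hour after deploy against a 1% baseline.
    deployed = datetime(2025, 1, 1, tzinfo=timezone.utc)
    later = deployed + timedelta(hours=1)
    print(check_deploy(deployed, later, errors=30, requests=1000, baseline_rate=0.01))
    # regression
```

A relative threshold adapts to services with different normal error rates, but with a baseline of zero it flags any single error, so a real check would likely add an absolute floor as well.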

How to use: Run /firetiger:setup to onboard your project. Use /firetiger:query to run SQL over your traces, logs, and metrics, starting from a request such as "show me the slowest API calls in the last hour." Use /firetiger:investigate to start a structured diagnosis session that tracks down error spikes, latency regressions, or missing data. Use /firetiger:create-agent to spin up always-on monitoring for any part of your system.
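
As a rough illustration of how "the slowest API calls in the last hour" maps to SQL, the sketch below runs such a query against an in-memory SQLite table. SQLite is only a stand-in: the spans table, its columns, the sample rows, and the helper names are hypothetical, and Firetiger's real schema and SQL dialect may differ.

```python
import sqlite3

# Assumption: a simplified span schema, not Firetiger's actual tables.
SLOWEST_CALLS_SQL = """
    SELECT name, duration_ms
    FROM spans
    WHERE start_unix >= ?
    ORDER BY duration_ms DESC
    LIMIT ?
"""


def build_demo_db(now):
    """Hypothetical helper: create a table of made-up spans relative to now."""
    conn = sqlite3.connect(":memory:")
    conn.execute("CREATE TABLE spans (name TEXT, start_unix INTEGER, duration_ms REAL)")
    conn.executemany(
        "INSERT INTO spans VALUES (?, ?, ?)",
        [
            ("GET /users", now - 60, 120.0),
            ("POST /orders", now - 600, 950.0),
            ("GET /search", now - 1800, 430.0),
            ("GET /report", now - 7200, 5000.0),  # two hours old, filtered out
        ],
    )
    return conn


def slowest_calls(conn, now, limit=10):
    """Return (name, duration_ms) rows from the last hour, slowest first."""
    return conn.execute(SLOWEST_CALLS_SQL, (now - 3600, limit)).fetchall()


if __name__ == "__main__":
    now = 1_700_000_000  # fixed Unix timestamp so the output is reproducible
    db = build_demo_db(now)
    print(slowest_calls(db, now, limit=2))
    # [('POST /orders', 950.0), ('GET /search', 430.0)]
    db.close()
```

The request splits into three clauses: "last hour" becomes the WHERE filter, "slowest" becomes the descending ORDER BY, and LIMIT keeps the result readable.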

Other plugins

Frontend Design

Frontend design skill for UI/UX implementation

Superpowers

Core skills library for Claude Code: TDD, debugging, collaboration patterns, and proven techniques

Code Review

Automated code review for pull requests using multiple specialized agents with confidence-based scoring

Context7

Upstash Context7 MCP server for up-to-date documentation lookup. Connects to Context7's hosted remote MCP server (https://mcp.context7.com/mcp) to pull version-specific documentation and code examples directly from source repositories into your LLM context. No local Node.js or npx is required. Authenticate with Context7 when prompted.

Code Simplifier

Agent that simplifies and refines code for clarity, consistency, and maintainability while preserving functionality

Playwright

Browser automation and end-to-end testing MCP server by Microsoft. Enables Claude to interact with web pages, take screenshots, fill forms, click elements, and run automated browser tests.