Fiscal.ai

Source-linked public-company financial data and research through the production Fiscal.ai MCP.

What’s included

  • fiscal: Uses the production Fiscal.ai MCP for source-linked public-company data and research, including company discovery, filings, financial statements, segments and KPIs, prices, capitalization, ratios, new…

Stripe

Payment processing and financial infrastructure tools.

Vercel

Auto-connect

Analyze, debug, and manage projects and deployments.

Context7

Up-to-date docs for LLMs and AI code editors.

Small Business

Pre-built small business workflows to help you run and grow your business. Supports most of the tools you already use. You approve every step that touches money or customers. Install it, then ask Claude to help you get onboarded.

Equibles

Stock research on live market data: prices, options, financials, filings with line citations, earnings calls, 13F and insider ownership, screens, and valuations, with every figure dated and sourced.

S&P Global

Financial data and analytics skills, including company tearsheets, earnings previews, and transaction summaries.
