Fiscal.ai

Clean Public Equity Fundamental Data

Access institutional-grade financial data directly within Claude. Fiscal.ai delivers fundamental metrics and ratios within minutes of an earnings report, and every figure links directly to its source filing for verification. Beyond core financials, the server provides company-specific KPIs, revenue segments, and adjusted metrics. Together with historical and current market quotes, this data enables fast, grounded, audit-ready equity research.

Tools

  • api_docs
  • execute_code

Only use plugins from developers you trust. Anthropic does not control which tools developers make available and cannot verify that they will work as intended or that they won’t change.

Small Business

Pre-built workflows to help you run and grow your small business. Supports most of the tools you already use. You approve every step that touches money or customers. Install it, then ask Claude to help you get onboarded.

Stripe

Payment processing and financial infrastructure tools.

[Retiring] Intuit QuickBooks

Retiring January 2027. Send QuickBooks invoices, estimates, and payment links; get reports, bills, customers, leads, payroll, benchmarks, and loans. Move to Intuit QuickBooks to keep working in Claude.

Bigdata.com

Financial news, SEC filings, earnings call transcripts, fundamentals, sentiment, market data, and stock research for AI, with every answer cited. The sources that move markets.

Intuit QuickBooks

Do your QuickBooks Online bookkeeping in Claude. New to QuickBooks? Create your company right in Claude and connect your bank to get started. Categorize and match transactions, reconcile accounts, and run reports such as P&L, balance sheet, cash flow, and A/R and A/P aging. Create and send invoices, estimates, and payment links, and record bills, expenses, and payments, always with a preview and your confirmation first. Switch between companies in one conversation.

PitchBook Premium

PitchBook data, embedded in the way you work.
