Fitch Solutions

Fitch credit intelligence, inside your AI workflow

Access trusted Fitch Ratings credit research and data, CreditSights intelligence, and BMI country and sector risk analysis through a single, governed Model Context Protocol (MCP) connection. Query ratings, financials, key rating drivers, research, and deal insights directly inside your AI workflows. The connection is built for regulated environments, with enterprise-grade authentication and entitlement controls. Fitch intelligence, where you work.

Tools

  • rdr-ask-research
  • rdr-get-financial
  • rdr-get-krd
  • rdr-get-peers
  • rdr-get-ratings
  • cs-get-article-headlines
  • cs-get-articles-content
  • cs-get-business-profile
  • cs-get-companies
  • cs-get-core-scores
  • cs-get-credit-views
  • cs-get-cs-views
  • cs-get-deals-and-tranches
  • cs-get-event-risk
  • cs-get-key-metrics
  • rdr-get-entities
  • rdr-get-issues
  • rdr-get-research-list
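
To illustrate how an MCP client reaches tools like these, here is a minimal sketch that builds the two standard JSON-RPC 2.0 messages involved: `tools/list` to discover each tool's input schema and `tools/call` to invoke one. The tool name `rdr-get-ratings` comes from the list above. The helper functions are hypothetical, and the arguments are left as a placeholder, since this page does not document the tools' parameters. The sketch only constructs the messages; transport, session initialization, and authentication are left out.

```python
import itertools
import json

# Each JSON-RPC request carries a unique id so its response can be matched to it.
_ids = itertools.count(1)


def mcp_request(method, params=None):
    """Hypothetical helper: build a JSON-RPC 2.0 request as a dict."""
    message = {"jsonrpc": "2.0", "id": next(_ids), "method": method}
    if params is not None:
        message["params"] = params
    return message


def call_tool(name, arguments):
    """Hypothetical helper: build an MCP tools/call request for one tool."""
    return mcp_request("tools/call", {"name": name, "arguments": arguments})


# Step 1: ask the server which tools it exposes and what inputs they accept.
list_request = mcp_request("tools/list")

# Step 2: invoke one tool. Replace the placeholder below;
# the real argument names come from the tools/list response.
ratings_request = call_tool("rdr-get-ratings", {"<argument-name>": "<value>"})

print(json.dumps(list_request))
print(json.dumps(ratings_request))
```

Reading argument names from the `tools/list` response, rather than hard-coding them, keeps a client working from the schema the server currently publishes.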

Only use plugins from developers you trust. Anthropic does not control which tools developers make available and cannot verify that they will work as intended or that they won’t change.

Other plugins

PubMed

Search biomedical literature from PubMed

By Anthropic

Firecrawl

Search and extract web data

By Firecrawl

Stripe

Payment processing and financial infrastructure tools

By Stripe

[Retiring] Intuit QuickBooks

Retiring January 2027. Send QuickBooks invoices, estimates, and payment links; get reports, bills, customers, leads, payroll, benchmarks, and loans. Move to Intuit QuickBooks to keep working in Claude.

By Intuit QuickBooks

Consensus

Explore scientific research

By Consensus

Bigdata.com

Financial news, SEC filings, earnings call transcripts, fundamentals, sentiment, market data and stock research for AI, with every answer cited. The sources that move markets.

By RavenPack
