Fiverr

Find and hire freelancers

Fiverr's MCP server helps you find and hire freelancers for any project, directly from the conversation. Search for talent by skill or project type, check ratings, read reviews, and browse gigs and pricing before you commit. For more complex or ambiguous projects, hand a brief to Mira, Fiverr's AI headhunter, and she'll match you with suitable freelancers or teams. Anyone can browse, evaluate talent, and talk to Mira; submitting a brief through Mira may require signing in to a Fiverr account. All payments and project checkout happen on fiverr.com, not through this MCP server.

Tools

  • find_freelancers
  • get_seller_profile
  • get_seller_reviews_summary
  • list_seller_gigs
  • list_seller_reviews
  • take_brief_to_mira
  • talk_to_mira

Only use plugins from developers you trust. Anthropic does not control which tools developers make available and cannot verify that they will work as intended or that they won’t change.

Wispr Flow

Auto-connect

Your meetings, notes, and tasks from Wispr Flow, now available as native context for Claude.

By Wispr Flow

Notion

Auto-connect

Connect your Notion workspace to search and update content and power workflows across tools.

By Notion

Atlassian

Auto-connect

Search, read, and update Jira, Confluence, Bitbucket, Loom, and other Atlassian apps with your existing Atlassian permissions.

By Atlassian

HubSpot

Auto-connect

CRM context for every answer, insight, and action

By HubSpot

Linear

Auto-connect

Manage issues, projects, and team workflows in Linear.

By Linear (Linear Orbit, Inc.)

Granola

Auto-connect

The AI notepad for meetings, now in Claude. Ask about your notes, transcripts, and meeting context.

By Granola
