Flai Google

Free, open-source Google Analytics and Google Ads analysis.

  • Developer tier: Verified (verified plugins come from developers whose identity Anthropic has verified)
  • Made by: FlaiData
  • Categories: Marketing, APIs

What’s included

  • Ads: Runs on your computer
  • Analytics: Runs on your computer

  • google-reporting: Analyze Google Analytics and Google Ads, compare campaign performance, and explain trends using the connected read-only tools.

Other plugins

Metricool Social Media Management

Schedule posts, analyze, and manage social media with AI.

Windsor.ai

Report on 350+ sources, including Instagram, Meta Ads, Google Ads, Google Analytics, Google Search Console, Google Business Profile, YouTube, TikTok, and LinkedIn, and manage ads and posts.

Small Business

Pre-built small business workflows to help you run and grow your business. Supports most of the tools you already use. You approve every step that touches money or customers. Install it, then ask Claude to help you get onboarded.

Windsor.ai for Social Media

Analyze and post organic social content across Instagram, Facebook, TikTok, YouTube, LinkedIn, Threads, and Google Business Profile. Reply to comments and reviews, and update videos and listings.

Windsor.ai Ads and Marketing Data

Analyze Instagram, Meta Ads (Facebook Ads), Google Ads, Google Analytics 4, YouTube, Search Console, TikTok, Google Business Profile, and Facebook Pages in Claude, Cowork, and Claude Code through Windsor.ai. You can also analyze LinkedIn, Shopify, Google Merchant Center, Amazon, Threads, Microsoft Ads, GoHighLevel, HubSpot, Salesforce, Stripe, and the rest of Windsor.ai's 350+ sources, and make changes on many of them. Report on campaigns, keywords, search terms, quality score, impression share, ROAS and

Adspirer

Cross-platform ad management for Google Ads, Meta Ads, TikTok Ads, and LinkedIn Ads. Includes 91 tools for keyword research, campaign creation, performance analysis, and budget optimization.
