Flexpa

All your health records, from your doctor's office to your health insurance, in one place

Bring your health records into one place and ask questions about your care in plain language. After you authorize access, Flexpa retrieves your records directly from their sources and returns them as one normalized FHIR (Fast Healthcare Interoperability Resources) record.

Ask about:

- Coverage: your plans, member IDs, group numbers, and plan type.

- Claims and costs: your medical and pharmacy claims, what you paid, and a spending summary.

- Clinical history: your conditions, medications and prescriptions, allergies, immunizations, procedures, visits, care plans, and care team.

- Results: your lab panels and individual observations, with reference ranges and abnormal flags.

- Documents: your clinical notes and other documents, with full-text search across your whole record.
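
The reference ranges and abnormal flags listed under Results can be sketched with standard FHIR Observation fields (valueQuantity, referenceRange, interpretation). This is one plausible reading, assuming results are exposed as Observations; the lab_flag helper, the test names, and the values are hypothetical, and Flexpa may derive its flags differently.

```python
def lab_flag(obs):
    """Hypothetical helper: return a flag code for an Observation, or None."""
    # Prefer a flag reported by the source, if there is one.
    for concept in obs.get("interpretation", []):
        for coding in concept.get("coding", []):
            if "code" in coding:
                return coding["code"]

    # Otherwise compare the value with the first reference range.
    # Assumption: the value and the range use the same unit.
    value = obs.get("valueQuantity", {}).get("value")
    ranges = obs.get("referenceRange", [])
    if value is None or not ranges:
        return None
    low = ranges[0].get("low", {}).get("value")
    high = ranges[0].get("high", {}).get("value")
    if low is None and high is None:
        return None  # text-only range, nothing to compare
    if low is not None and value < low:
        return "L"
    if high is not None and value > high:
        return "H"
    return "N"


# Assumption: placeholder tests and numbers, not real lab values.
sample_range = [{"low": {"value": 10}, "high": {"value": 20}}]
labs = [
    {"code": {"text": "Test A"}, "valueQuantity": {"value": 25},
     "referenceRange": sample_range},
    {"code": {"text": "Test B"}, "valueQuantity": {"value": 15},
     "referenceRange": sample_range},
    {"code": {"text": "Test C"}, "valueQuantity": {"value": 15},
     "interpretation": [{"coding": [{"code": "L"}]}]},
]

flags = {obs["code"]["text"]: lab_flag(obs) for obs in labs}
print(flags)  # {'Test A': 'H', 'Test B': 'N', 'Test C': 'L'}
```

The sketch trusts the source's own flag first because an Observation can list several ranges (by age or sex, for example), and the first one may not be the one that applies.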

Flexpa never writes to your record, and you can revoke access at any time. Your records come from major payers, provider organizations, and health information networks, and they are normalized so that the same questions work across sources.

Flexpa is a health data interoperability company. This connector is for reviewing your own records. It is not a clinical decision-making tool and does not provide medical advice.

Tools

  • fhir_read
  • find_in_record
  • get_allergies
  • get_care_team
  • get_claims
  • get_coverage
  • get_document_content
  • get_documents
  • get_financial_summary
  • get_health_summary
  • get_immunizations
  • get_labs
  • get_medications
  • get_patient
  • get_problems
  • get_procedures
  • get_visits
  • get_vitalsigns
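
Claude calls these tools for you, but it can help to see the rough shape of a call. The sketch assumes the connector speaks the Model Context Protocol (MCP), where a tool is invoked with a JSON-RPC 2.0 "tools/call" request. The listing does not give argument schemas, so the arguments are left empty, and build_tool_call is a hypothetical helper.

```python
import json


def build_tool_call(request_id, name, arguments=None):
    """Hypothetical helper: build an MCP tools/call request as a dict."""
    return {
        "jsonrpc": "2.0",
        "id": request_id,
        "method": "tools/call",
        "params": {"name": name, "arguments": arguments or {}},
    }


# Assumption: get_labs may take arguments that are not documented here.
request = build_tool_call(1, "get_labs")
print(json.dumps(request, indent=2))
```

An MCP client would normally send a "tools/list" request first to learn each tool's actual input schema.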

Only use plugins from developers you trust. Anthropic does not control which tools developers make available and cannot verify that they will work as intended or that they won’t change.

Other plugins

PubMed

Search biomedical literature from PubMed

By Anthropic

Strava

Analyze, summarize, and explore your Strava data

By Strava, Inc.

athletedata

Connect Garmin, WHOOP, Oura, Apple Health and 40+ apps so Claude can analyse your training, sleep and HRV and send workouts straight to your watch.

By HealthspanOS AG

Hevy

Hevy is a mobile app for tracking gym workouts. Analyse your workouts, build programs and save them to Hevy.

By Hevy Studios S.L.

Levels

Use your Levels glucose, meal, and lab data in Claude, and log entries from the chat.

By Levels

Vital Care Finder

Find and compare US doctors by specialty, medical need, location, and insurance plan.

By Vital Software Inc.
