Flexport

Make global trade so easy that there will be more of it.

Flexport helps users search logistics reference data, track and browse shipments, review quote requests and pricing, request rates, and create freight bookings through Anthropic.

Tools

  • browse_shipments
  • list_active_company_users
  • network_search_addresses
  • network_search_company_entities
  • network_search_google_addresses
  • network_search_hs_codes
  • network_search_ports
  • rates_book_without_rate
  • rates_browse_quote_requests
  • rates_evaluate_total_price_from_instant_price_search
  • rates_get_quote_details
  • rates_get_quote_request_details
  • rates_instant_book
  • rates_request_rate
  • rates_search_instant_price
  • track_shipment
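
The tool names line up with the capabilities in Flexport's description. Here is a minimal sketch of that mapping, assuming each tool's purpose can be inferred from its name alone. The tool names come from the list above. The grouping rules, the group labels, and the helpers `capability` and `group_tools` are hypothetical and are not part of Flexport's plugin.

```python
from collections import defaultdict

# Tool names copied from the listing.
TOOLS = [
    "browse_shipments",
    "list_active_company_users",
    "network_search_addresses",
    "network_search_company_entities",
    "network_search_google_addresses",
    "network_search_hs_codes",
    "network_search_ports",
    "rates_book_without_rate",
    "rates_browse_quote_requests",
    "rates_evaluate_total_price_from_instant_price_search",
    "rates_get_quote_details",
    "rates_get_quote_request_details",
    "rates_instant_book",
    "rates_request_rate",
    "rates_search_instant_price",
    "track_shipment",
]


def capability(tool: str) -> str:
    """Hypothetical helper: guess a tool's capability from its name."""
    # Assumption: these rules are inferred from names, not from Flexport's docs.
    if tool.startswith("network_search_"):
        return "reference data"
    if "shipment" in tool:
        return "shipments"
    # Check the narrower rates_ cases before the general rates_ prefix.
    if tool.startswith("rates_") and "book" in tool:
        return "bookings"
    if tool == "rates_request_rate":
        return "rate requests"
    if tool.startswith("rates_"):
        return "quotes and pricing"
    return "other"


def group_tools(tools: list[str]) -> dict[str, list[str]]:
    """Hypothetical helper: bucket tool names by guessed capability."""
    groups = defaultdict(list)
    for tool in tools:
        groups[capability(tool)].append(tool)
    return dict(groups)


for label, names in group_tools(TOOLS).items():
    print(f"{label}: {', '.join(names)}")
```

Under these assumed rules, the "bookings" and "rate requests" groups hold the tools whose names suggest they create or submit something, while the remaining names suggest lookups.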

Only use plugins from developers you trust. Anthropic does not control which tools developers make available and cannot verify that they will work as intended or that they won’t change.

Notion

Auto-connect

Connect your Notion workspace to search, update, and power workflows across tools

By Notion

ClickUp

Auto-connect

Project management & collaboration for teams & agents

By ClickUp

Wispr Flow

Auto-connect

Your meetings, notes, and tasks from Wispr Flow, now available to Claude as native context.

By Wispr Flow

Google Cloud BigQuery

BigQuery: Advanced analytical insights for agents

By Google

Gmail

Draft replies, summarize threads, & search your inbox

By Google

Microsoft 365

Access SharePoint, OneDrive, Outlook, and Teams directly in Claude

By Anthropic
