Flint

Build and manage websites with Flint's AI website builder through natural conversation.

This plugin connects to Flint's platform via MCP (Model Context Protocol), letting you create pages, update content, redesign sections, and publish sites without leaving your terminal. Describe what you want in plain language, and Flint handles the design and implementation.

The plugin runs background agents that make changes to your Flint-managed sites, monitors their progress, and returns preview links when edits are complete. You can view sites across multiple connected organizations, queue up several changes at once, and deploy to production when you're ready.
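
The queue, monitor, preview, and publish cycle can be pictured with a minimal Python sketch. It is a mental model rather than Flint's implementation or API: Site, run_agent, queue_edits, publish, and the preview URL format are all hypothetical.

```python
from dataclasses import dataclass, field


@dataclass
class Site:
    """Hypothetical stand-in for a Flint-managed site."""
    name: str
    previewed: list = field(default_factory=list)  # finished edits, not yet live
    published: list = field(default_factory=list)  # edits deployed to production


def run_agent(site_name, job_id):
    """Hypothetical agent: skips the real edit and returns a made-up preview link."""
    return f"https://preview.example.com/{site_name}/{job_id}"


def queue_edits(site, requests):
    """Hypothetical helper: queue every request and map each to its preview link."""
    links = {}
    jobs = list(enumerate(requests, start=1))
    # Monitor progress: record each job's preview link once it finishes.
    for job_id, request in jobs:
        links[request] = run_agent(site.name, job_id)
        site.previewed.append(request)
    return links


def publish(site):
    """Hypothetical deploy step: move previewed edits to production."""
    site.published.extend(site.previewed)
    site.previewed.clear()


site = Site("demo")
requests = ["Add a pricing page", "Update the hero section"]
links = queue_edits(site, requests)
for request in requests:
    print(request, "->", links[request])
publish(site)
```

In this sketch, publishing is a separate call, so nothing reaches production until you have had a chance to review the previews.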

How to use: After installing, run /mcp and select "Authenticate" for Flint. Then make requests conversationally or invoke the /flint:edit-site skill directly. For example:

/flint:edit-site Add a pricing page with three tiers to my site
Update the hero section to say 'Welcome to the Future'
Add a contact form with name, email, and message fields
Publish my site

For best results, describe your goals and intent rather than technical specifics, since Flint excels when given creative freedom. You can also provide code examples or reference materials, and state specific constraints, such as colors or layout preferences, when you have them.

Other plugins

Frontend Design

Frontend design skill for UI/UX implementation

Superpowers

Core skills library for Claude Code: TDD, debugging, collaboration patterns, and proven techniques

Code Review

Automated code review for pull requests using multiple specialized agents with confidence-based scoring

Context7

Upstash Context7 MCP server for up-to-date documentation lookup. Connects to Context7's hosted remote MCP server (https://mcp.context7.com/mcp) to pull version-specific documentation and code examples directly from source repositories into your LLM context. No local Node.js or npx is required. Authenticate with Context7 when prompted.

Code Simplifier

Agent that simplifies and refines code for clarity, consistency, and maintainability while preserving functionality

Playwright

Browser automation and end-to-end testing MCP server by Microsoft. Enables Claude to interact with web pages, take screenshots, fill forms, click elements, and run automated browser testing workflows.