Flipsnack

Find, create, update, share, embed, and get analytics for the flipbooks in your Flipsnack account.

Flipsnack is a platform for creating, publishing, and sharing digital flipbooks such as catalogs, magazines, brochures, and reports. This connector lets you work with the flipbook collections in your Flipsnack account from Claude.

What you can do:

- List and search your collections by status, folder, or keyword, and open the full details of any collection, including its direct link

- Create a new collection by importing a PDF from a public URL

- Update a collection's title, description, visibility, password, and display settings such as the player's look and feel, controls, background color, and auto-flip

- Control who can read a private collection: view or replace its list of allowed readers

- Share a published collection by email, using your workspace's brand settings

- Move a collection to the Flipsnack trash, from which it can later be restored

- Generate the HTML embed code for a collection, choosing fixed or responsive dimensions and the starting page

- Read analytics for a single collection (impressions, views, time spent, and downloads, with an optional date range and per-page breakdown), for a single reader of a collection, or as totals for your whole account

The connector uses Flipsnack's own API. You sign in with your Flipsnack account through OAuth, and every call is limited to that account. Updating a collection, replacing its reader permissions, and deleting it are marked as destructive actions, so Claude asks for your confirmation before running them.
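
The ask-first behavior can be pictured as a simple gate in front of each call. This is a minimal sketch, not Claude's actual implementation. The three tool names come from this page's Tools list, matched to the destructive actions by name; `run_tool`, the `execute` and `confirm` callbacks, and the return format are hypothetical.

```python
# Assumption: these tool names correspond to the three destructive actions.
DESTRUCTIVE_TOOLS = {
    "collection_update",
    "collection_set_permissions",
    "collection_delete",
}


def run_tool(name, arguments, execute, confirm):
    """Hypothetical gate: destructive tools run only after the user confirms."""
    if name in DESTRUCTIVE_TOOLS and not confirm(name, arguments):
        return {"status": "cancelled", "tool": name}
    return {"status": "done", "tool": name, "result": execute(name, arguments)}


executed = []  # Records which tools actually ran.


def fake_execute(name, arguments):
    """Hypothetical stand-in for the real call to Flipsnack."""
    executed.append(name)
    return arguments


def decline(name, arguments):
    """Hypothetical user who refuses every prompt."""
    return False


args = {}
read = run_tool("collection_get_stats", args, fake_execute, decline)
delete = run_tool("collection_delete", args, fake_execute, decline)
print(read["status"], delete["status"])  # prints: done cancelled
```

In this sketch the stats call goes through without a prompt, while the declined delete never reaches the account.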

The connector requires admin access to a Flipsnack workspace on a paid plan.

Tools

  • collection_create
  • collection_delete
  • collection_get_collection
  • collection_get_embed
  • collection_get_list
  • collection_get_permissions
  • collection_get_reader_stats
  • collection_get_stats
  • collection_send_email
  • collection_set_permissions
  • collection_update
  • user_get_stats

Only use plugins from developers you trust. Anthropic does not control which tools developers make available and cannot verify that they will work as intended or that they won’t change.
