FlitIQ — FMCSA Carrier Intelligence

Look up U.S. motor carriers, check CSA safety scores, verify insurance, and save carriers to your FlitIQ pipeline, all inside Claude. Requires a FlitIQ Pro or Team subscription.

FlitIQ is a Federal Motor Carrier Safety Administration (FMCSA) carrier intelligence tool that brokers, shippers, and third-party logistics providers (3PLs) use to vet motor carriers before booking a load. This Model Context Protocol (MCP) plugin gives Claude access to the same data the FlitIQ web and iOS apps use: carrier identity, CSA BASIC scores (Compliance, Safety, Accountability scores in the Behavior Analysis and Safety Improvement Categories), actual insurer names and policy details (primary and excess bodily injury and property damage (BIPD), cargo, trust), recent inspections, recent crashes, and per-docket operating authority. Pro and Team subscribers can also save carriers to their pipeline directly from a Claude conversation. The plugin supports per-carrier lookups only; it has no bulk export or list-all-carriers operation.

Tools

  • flitiq_search_carrier
  • flitiq_get_safety
  • flitiq_get_insurance
  • flitiq_get_inspections
  • flitiq_get_crashes
  • flitiq_get_authority
  • flitiq_save_carrier
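
Claude invokes these tools on your behalf, but it can help to see roughly what a per-carrier vetting pass looks like at the protocol level. The following is a minimal sketch that builds one MCP tools/call request (JSON-RPC 2.0) for each of the five flitiq_get_* tools. The tool names come from the list above. The helper functions are for illustration, and ARGUMENT_NAME and its value are placeholders.

```python
import json

# Lookup tool names, taken from the plugin's tool list.
LOOKUP_TOOLS = [
    "flitiq_get_safety",
    "flitiq_get_insurance",
    "flitiq_get_inspections",
    "flitiq_get_crashes",
    "flitiq_get_authority",
]


def tool_call(request_id, name, arguments):
    """Hypothetical helper: wrap one invocation in an MCP tools/call request."""
    return {
        "jsonrpc": "2.0",
        "id": request_id,
        "method": "tools/call",
        "params": {"name": name, "arguments": arguments},
    }


def vetting_requests(carrier):
    """Hypothetical helper: build one request per lookup tool for one carrier."""
    # Placeholder: replace "ARGUMENT_NAME" with the argument name from
    # each tool's input schema.
    return [
        tool_call(request_id, name, {"ARGUMENT_NAME": carrier})
        for request_id, name in enumerate(LOOKUP_TOOLS, start=1)
    ]


if __name__ == "__main__":
    # Placeholder identifier; the requests are printed, not sent.
    for request in vetting_requests("PLACEHOLDER"):
        print(json.dumps(request))
```

Every request targets a single carrier, which matches the per-carrier limit. An MCP client can read the real argument names from the input schemas returned by tools/list.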

Only use plugins from developers you trust. Anthropic does not control which tools developers make available and cannot verify that they will work as intended or that they won’t change.
