Floot

Build and host websites and mobile apps using your own Claude subscription.

Build and launch real apps from Claude. Describe what you want, and Claude writes the code in a Floot project and puts it online as a web app at its own address. Claude can also ship the project as an iOS and Android app to the App Store and Google Play.

Every project comes with a database, user sign-in, file storage, email and push notifications, so you don't need to set up any servers. A live preview updates while Claude works, and you publish when it looks right.

Claude does the building with your existing Claude subscription, so you don't buy any AI credits from Floot. Floot works in Claude, Claude Code and Cowork.

Tools

  • add_dependency
  • apply_patch
  • cancel_request
  • copy_file
  • create_project
  • delete_file
  • edit_file
  • execute_sql
  • fetch
  • generate_image
  • get_current_context
  • get_guide
  • get_guides
  • get_job_status
  • get_logs
  • get_preview_url
  • get_publish_status
  • list_files
  • list_projects
  • navigate_preview
  • provision_resource
  • publish_app
  • pull_database_schema
  • query_database
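
As a rough illustration, the build, preview and publish flow might map onto these tools as sketched here. Only the tool names come from the list. The call order, the round limit, and the helpers call_tool, looks_right and record are hypothetical, and real tool arguments and return values are left out because they aren't documented here.

```python
from typing import Callable


def build_and_publish(
    call_tool: Callable[[str], str],     # hypothetical: runs one tool by name
    looks_right: Callable[[str], bool],  # hypothetical: your review of the preview
    max_rounds: int = 3,                 # assumption: cap on edit/preview rounds
) -> bool:
    """Return True if the app was published, False if no preview was approved."""
    # Assumed order: create once, then alternate edits and previews.
    call_tool("create_project")
    for _ in range(max_rounds):
        call_tool("edit_file")
        preview = call_tool("get_preview_url")
        if looks_right(preview):
            # Publish only after the preview is approved.
            call_tool("publish_app")
            return True
    return False


calls: list[str] = []


def record(name: str) -> str:
    """Hypothetical stand-in that logs the tool name instead of calling Floot."""
    calls.append(name)
    return f"{name}-result"


# Reject the first preview and approve the second.
answers = iter([False, True])
published = build_and_publish(record, lambda preview: next(answers))
print(published, calls)
```

In this sketch nothing goes live until you approve a preview, which mirrors publishing when it looks right.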

Only use plugins from developers you trust. Anthropic does not control which tools developers make available and cannot verify that they will work as intended or that they won’t change.

Other plugins

Supabase

Auto-connect

Manage databases, authentication, and storage

By Supabase

Cloudflare

Build websites and applications, and manage your Cloudflare account

By Cloudflare

Lovable

Auto-connect

Build, iterate, inspect, and deploy Lovable apps

By Lovable

Vercel

Auto-connect

Analyze, debug, and manage projects and deployments

By Vercel

Netlify

Create, deploy, manage, and secure websites on Netlify.

By Netlify

Notion

Auto-connect

Connect your Notion workspace to search, update, and power workflows across tools

By Notion
