Flourish Financial

Securely access and analyze Flourish client data from Claude

The Flourish MCP Server lets financial advisors securely explore and analyze client data directly within Claude. Access client details, manage invitations, and review account information. Connecting Flourish to Claude helps you speed up routine analysis, prepare for client meetings, and handle recurring tasks. Permission-based access keeps client information protected while firms use AI to explore their data.

Tools

  • flourish_get_me
  • flourish_get_pending_invitations
  • flourish_get_rates
  • flourish_get_user
  • flourish_invite_user
  • flourish_list_users
  • flourish_search_users_by_email
  • flourish_search_users_by_id
  • flourish_search_users_by_name
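
Claude issues these calls for you, but it can help to see roughly what one looks like. The minimal sketch below builds the JSON-RPC 2.0 `tools/call` message that MCP clients use to invoke a tool by name. Only the tool names come from this listing. The `build_tool_call` helper is the example's own, and the argument name and the sample address are placeholders, since the tools' parameters are not documented here.

```python
import json

# Tool names as listed for the Flourish MCP Server.
FLOURISH_TOOLS = {
    "flourish_get_me",
    "flourish_get_pending_invitations",
    "flourish_get_rates",
    "flourish_get_user",
    "flourish_invite_user",
    "flourish_list_users",
    "flourish_search_users_by_email",
    "flourish_search_users_by_id",
    "flourish_search_users_by_name",
}


def build_tool_call(request_id, tool, arguments=None):
    """Hypothetical helper: build (but do not send) an MCP tools/call request."""
    # Reject names that are not in the listed tool set.
    if tool not in FLOURISH_TOOLS:
        raise ValueError(f"unknown tool: {tool}")
    return {
        "jsonrpc": "2.0",
        "id": request_id,
        "method": "tools/call",
        "params": {"name": tool, "arguments": arguments or {}},
    }


# The argument name and the address are placeholders.
request = build_tool_call(
    1, "flourish_search_users_by_email", {"<argument_name>": "client@example.com"}
)
print(json.dumps(request, indent=2))
```

In practice, a client would read each tool's actual argument names from the input schema returned by the server's `tools/list` response rather than hard-coding them.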

Only use plugins from developers you trust. Anthropic does not control which tools developers make available and cannot verify that they will work as intended or that they won’t change.

Other plugins

[Retiring] Intuit QuickBooks

Retiring January 2027. Send QuickBooks invoices, estimates, and payment links; get reports, bills, customers, leads, payroll, benchmarks, and loans. Move to Intuit QuickBooks to keep working in Claude.

By Intuit QuickBooks

Shopify

Build, manage, and analyze your Shopify store

By Shopify

HubSpot

Auto-connect

CRM context for every answer, insight, and action

By HubSpot

monday.com

Auto-connect

Project management and CRM for projects, tasks, portfolios, boards, workflows, milestones, dependencies, forms, dashboards, cross-project portfolio status, and critical paths

By monday.com

Stripe

Payment processing and financial infrastructure tools

By Stripe

Apollo.io

Auto-connect

Find leads by hiring and funding signals, enrich contacts, and manage outreach sequences

By Apollo.io
