Flourish

Turn data into interactive charts you can edit

Flourish Connector turns Claude into a chart-making assistant for real Flourish projects. Give Claude your data and describe the insight you want to highlight or the story you want to tell. It chooses a suitable template, prepares the data, creates the visualization in your Flourish account, and gives you an edit link.

You stay in control of the final polish and publishing in Flourish. Instead of screenshots or throwaway code, you get interactive, editable charts with the access, collaboration, branding, and publishing features your plan includes.

Tools

  • flourish_list_templates
  • flourish_list_visualisations
  • flourish_get_template_details
  • flourish_get_visualisation_data
  • flourish_get_visualisation_settings
  • flourish_create_visualisation
  • flourish_duplicate_visualisation
  • flourish_update_visualisation_data_bindings
  • flourish_update_visualisation_data
  • flourish_update_visualisation_settings

Only use plugins from developers you trust. Anthropic does not control which tools developers make available and cannot verify that they will work as intended or that they won’t change.

Other plugins

Canva

Auto-connect

Search, create, autofill, and export Canva designs

By Canva

Figma

Auto-connect

Generate diagrams and better code from Figma context

By Figma

vidIQ

Research and create for YouTube, Instagram & TikTok

By vidIQ

Adobe

Design, combine, and edit with Adobe pro tools

By Adobe Inc.

Miro

Access and create new content on Miro boards

By Miro

HyperFrames by HeyGen

Edit videos and build motion effects, hooks, and captions with Claude

By HeyGen Technologies
