Flume

Find and price ceramic and porcelain floor and wall tile, as well as vinyl flooring, for projects in the US. Look up products that resemble a photo, the tiles in a room photo, or alternatives to a pasted product link or product name. Get shortlists, product specs, details on where each product can go, and instant quotes to ZIP codes in the contiguous US. Price whole spec lists, finish schedules, and bid packages; save products and instant quotes to Flume projects; and send pricing requests and messages to Flume's sales team.

What’s included

  • Flume: Connects to mcp.tryflume.ai

  • flume-search: Use when someone wants to buy, source or price ceramic or porcelain floor and wall tile or vinyl flooring (LVT, LVP, SPC, WPC) for any project in the US, including tile or vinyl like a photo ("like th…

Small Business

Pre-built small business workflows to help you run and grow your business. Supports a majority of the tools you already use. You approve every step that touches money or customers. Install and then ask Claude to help you get onboarded.

Adobe

Design, combine, and edit with Adobe pro tools

Miro

Access and create new content on Miro boards

Google Drive

Search, read, and upload files instantly

Microsoft 365

Access SharePoint, OneDrive, Outlook, and Teams directly in Claude

Canva

Search, create, autofill, and export Canva designs
