FlyBest Hotels — AI Travel Booking

Search and book hotels for your trip. Compare live public rates and travel advisor rates at luxury hotels, including totals, cancellation terms, and Advisor Exclusive Benefits such as breakfast for two or a hotel credit. Free to use.

Other plugins

Frontend Design

Frontend design skill for UI/UX implementation

Superpowers

Core skills library for Claude Code: TDD, debugging, collaboration patterns, and proven techniques

Code Review

Automated code review for pull requests, using multiple specialized agents and confidence-based scoring
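
As a rough illustration of confidence-based scoring, the sketch below merges findings from several agents and keeps only the high-confidence ones. The 0 to 100 scale and the default threshold of 80 are the plugin's own. It is not the plugin's code: the Finding fields, the select_findings helper, the agent names, and the sample findings are all hypothetical.

```python
from dataclasses import dataclass


@dataclass(frozen=True)
class Finding:
    """Hypothetical record of one issue reported by one review agent."""
    agent: str
    location: str
    message: str
    confidence: int  # scale: 0 to 100


def select_findings(findings: list[Finding], threshold: int = 80) -> list[Finding]:
    """Hypothetical helper: deduplicate, filter by a threshold, and rank."""
    best: dict[tuple[str, str], Finding] = {}
    for f in findings:
        key = (f.location, f.message)
        # If several agents report the same issue, keep the most confident report.
        if key not in best or f.confidence > best[key].confidence:
            best[key] = f
    # Drop anything below the threshold, then order by descending confidence.
    kept = [f for f in best.values() if f.confidence >= threshold]
    return sorted(kept, key=lambda f: f.confidence, reverse=True)


# Made-up sample input for illustration only.
sample = [
    Finding("bugs", "app.py:10", "possible None dereference", 90),
    Finding("style", "app.py:22", "unclear name", 40),
    Finding("history", "app.py:10", "possible None dereference", 70),
]

for f in select_findings(sample):
    print(f.location, f.message, f.confidence)
# prints: app.py:10 possible None dereference 90
```

In a scheme like this, raising the threshold yields fewer comments at the risk of hiding real issues.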

Context7

Upstash Context7 MCP server for up-to-date documentation lookup. Connects to Context7's hosted remote MCP server (https://mcp.context7.com/mcp) to pull version-specific documentation and code examples directly from source repositories into your LLM context. No local Node.js or npx is required. Authenticate with Context7 when prompted.
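
To show why no local runtime is needed, here is a minimal sketch that builds a client config entry pointing at the hosted endpoint. Only the URL comes from the description; the remote_server_entry helper and the "context7" label are hypothetical, and the "mcpServers", "type", and "url" keys are an assumption about the client's config format, so check your client's documentation.

```python
import json

# Endpoint taken from the plugin description.
CONTEXT7_URL = "https://mcp.context7.com/mcp"


def remote_server_entry(name: str, url: str) -> dict:
    """Hypothetical helper: build a config entry for a remote MCP server."""
    # Assumption: the client reads an "mcpServers" map whose remote entries
    # carry a transport "type" and a "url" rather than a command to launch.
    return {"mcpServers": {name: {"type": "http", "url": url}}}


config = remote_server_entry("context7", CONTEXT7_URL)
print(json.dumps(config, indent=2))
```

The entry holds only an address, with no local command to run, and it stores no credentials because authentication happens when prompted.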

Code Simplifier

Agent that simplifies and refines code for clarity, consistency, and maintainability while preserving functionality

Playwright

Browser automation and end-to-end testing MCP server by Microsoft. Lets Claude interact with web pages, take screenshots, fill forms, click elements, and run automated browser tests.