FMP

Comprehensive financial market data

FMP provides real-time and historical financial data through a suite of tools covering stocks, ETFs, crypto, forex, commodities, SEC filings, economic indicators, and more. Users can look up company fundamentals, pull financial statements, screen stocks, read earnings transcripts, and track insider and congressional trades, among other tasks. Elevate your financial analysis and investment research with trusted, institutional-quality data.

Tools

  • ESG
  • Fundraisers
  • analyst
  • calendar
  • chart
  • commitmentOfTraders
  • commodity
  • company
  • crypto
  • directory
  • discountedCashFlow
  • earningsTranscript
  • economics
  • etfAndMutualFunds
  • forex
  • form13F
  • indexes
  • insiderTrades
  • marketHours
  • marketPerformance
  • news
  • quote
  • search
  • secFilings

Only use plugins from developers you trust. Anthropic does not control which tools developers make available and cannot verify that they will work as intended or that they won’t change.

Stripe

Payment processing and financial infrastructure tools

By Stripe

[Retiring] Intuit QuickBooks

Retiring January 2027. Send QuickBooks invoices, estimates, and payment links; get reports, bills, customers, leads, payroll, benchmarks, and loans. Move to Intuit QuickBooks to keep working in Claude.

By Intuit QuickBooks

Xero

Access your Xero financials from any conversation

By Xero Limited

Hostinger Connector

Manage your Hostinger services via Claude: deploy websites, launch eCommerce stores, configure domains and DNS, control virtual private servers (VPS), run email marketing campaigns, and manage your subscriptions.

By Hostinger

Interactive Brokers (IBKR)

Trade, invest, analyze, and manage global markets

By Interactive Brokers

NetSuite

Connect Claude to NetSuite data for analysis & insights

By Oracle NetSuite
