Folder

Find, read, save and edit files in your Folder folders.

What’s included

  • FolderConnects to mcp.folder.dev

  • folder-artifactsPublish a page you wrote to Folder as an artifact, share it, read the notes people leave on it, and change it with a new version. Use when the person asks to publish, keep or share a page you made, or…
  • folder-filesFind, read, save and edit files in Folder, bring in a file from a link or the computer, see a file's history and put a version back. Use when the person asks about one of their files, or asks to save,…
  • folder-onboardingStart with Folder: the folders this connection reaches, reading or changing, connecting again, guest folders, the apps, and undo. Use when the person first uses Folder here, asks what Folder can reach…
  • folder-sellingSell or give away files and folders from Folder: connect Stripe, what can be sold, prices, free downloads and emails, previews, changes, and how a product did. Use when the person asks to sell or give…
  • folder-sharingShare a file or a folder from Folder with a link: anyone with the link, a password, anyone, an end date; stop a link; and where company sharing and invites are set. Use when the person asks for a link…
  • folder-websitesPut a folder from Folder online as a website, at a free name on folder.dev or at a domain the person owns, and take it down. Use when the person asks to put a site, a portfolio or a folder of pages on…

Google Drive

Search, read, and upload files instantly.

Microsoft 365

Access SharePoint, OneDrive, Outlook, and Teams directly in Claude.

Slack

Auto-connect

Send messages, create canvases, and fetch Slack data.

Notion

Auto-connect

Connect your Notion workspace to search, update, and power workflows across tools.

Atlassian

Auto-connect

Search, read and update Jira, Confluence, Bitbucket, Loom and other Atlassian apps with your existing Atlassian permissions.

Shopify

Build, manage, and analyze your Shopify store.
