Followrabbit

GCP cost optimization: review changes for cost impact and auto-apply savings using the followrabbit CLI.

  • Installs: 1,313

Cloud cost optimization for GCP infrastructure. Review changes for cost impact and auto-apply savings recommendations using the followrabbit CLI.

Google Drive

Search, read, and upload files instantly

Gmail

Draft replies, summarize threads, and search your inbox

Google Calendar

Manage your schedule and coordinate meetings effortlessly

Microsoft 365

Access SharePoint, OneDrive, Outlook, and Teams directly in Claude

Canva

Auto-connect

Search, create, autofill, and export Canva designs

Slack

Auto-connect

Send messages, create canvases, and fetch Slack data
