Form Creator

Create Jotform forms and graded quizzes from a description or a file. Find an existing form, preview it, edit fields or notifications, and get a share link or embed code. Review responses, compare answers, and export selected submissions to CSV or Excel. Connect your Jotform account to work with forms you can access.

What’s included

  • analyze-submissions: Answer questions about a form's responses, such as counts, averages, ratings, trends, common themes or a summary, including this week's responses. Use when the user asks how many, how ofte…
  • create-form: Create a new form, survey, quiz, or registration, RSVP, feedback or order form from a description, an uploaded file or a web page, or copy or import an existing form. Use when the user wants a new…
  • display-form: Show an existing form so the user can see or try it. Use when the user asks to see, show, open, preview or view a specific form. Not for finding or listing forms (list-forms) or for sharing its link (…
  • edit-form: Change an existing form, for example by adding, removing or rewording questions and fields, or by changing its conditions, design, settings or notifications. Changes can also come from an uploaded file. Use when the user wants…
  • list-forms: Find or list the user's forms by name, topic or date, or tell the user which forms they have. Use when the user asks what forms they have or looks for a form. Not for showing one form (display-form) or its r…
  • list-submissions: Show the responses a form received, such as the latest entries or those from a date range. Use when the user wants to see or read individual submissions. For counts, averages, trends or a summary o…
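
The kinds of questions analyze-submissions covers (counts, averages, this week's responses) can be sketched over a CSV export of submissions. This is a minimal illustration, not how the plugin computes its answers. The column names, the sample rows, the ISO date format, the Monday week start and the summarize helper are all hypothetical; a real Jotform export may be laid out differently.

```python
import csv
import io
from collections import Counter
from datetime import date, timedelta

# Assumption: hypothetical columns and made-up rows, not real Jotform output.
SAMPLE_EXPORT = """submitted,rating,session
2024-05-06,4,Workshop
2024-05-13,5,Keynote
2024-05-14,3,Keynote
2024-05-15,,Workshop
"""


def summarize(csv_text, today):
    """Hypothetical helper: counts, average rating and this week's total."""
    rows = list(csv.DictReader(io.StringIO(csv_text)))

    # Skip unanswered ratings so they do not count toward the average.
    ratings = [int(row["rating"]) for row in rows if row["rating"]]
    average = sum(ratings) / len(ratings) if ratings else None

    # Assumption: "this week" runs from Monday through today.
    week_start = today - timedelta(days=today.weekday())
    this_week = sum(
        1
        for row in rows
        if week_start <= date.fromisoformat(row["submitted"]) <= today
    )

    return {
        "total": len(rows),
        "this_week": this_week,
        "average_rating": average,
        "by_session": Counter(row["session"] for row in rows),
    }


summary = summarize(SAMPLE_EXPORT, today=date(2024, 5, 15))
print(summary)
```

Reading the individual rows would fall under list-submissions, while aggregates like these fall under analyze-submissions.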

Atlassian

Auto-connect

Search, read and update Jira, Confluence, Bitbucket, Loom and other Atlassian apps with your existing Atlassian permissions.

Linear

Auto-connect

Manage issues, projects & team workflows in Linear

ClickUp

Auto-connect

Project management & collaboration for teams & agents

monday.com

Auto-connect

monday.com project management & CRM for projects, tasks, portfolios, boards, workflows, milestones, dependencies, forms, dashboards, cross-project portfolio status, and critical paths.

Small Business

Pre-built workflows to help you run and grow your small business. Supports most of the tools you already use. You approve every step that touches money or customers. Install it, then ask Claude to help you get onboarded.

Google Drive

Search, read, and upload files instantly
