Form Design & Copy - Automations.app

Design website forms and write conversion-focused form copy with 12 skills. Use your website URL and an optional brand kit to draft lead capture, email signup, contact, quote request, demo, booking, and event registration forms. Write field labels, CTAs, consent copy, validation error messages, and thank-you messages. Create responsive HTML form previews, design multi-step flows, improve mobile accessibility, and plan A/B tests aimed at more qualified leads. Includes optional guidance for Poptin embedded forms.
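
To show how these pieces of copy can fit together, here is a minimal sketch of a demo request form in which labels, consent copy, error messages, the CTA, and the thank-you message drive both an HTML preview and validation. It is an illustration, not the plugin's output or API: the names (Field, render_form, submit), the fields, the wording, and the simplified email pattern are all hypothetical.

```python
import re
from dataclasses import dataclass
from html import escape


@dataclass(frozen=True)
class Field:
    """Hypothetical field spec: the copy lives next to the input it describes."""
    name: str
    label: str
    kind: str   # HTML input type
    error: str  # message shown when validation fails


# Assumed example copy, not produced by the plugin.
FIELDS = [
    Field("name", "Full name", "text", "Enter your full name."),
    Field("email", "Work email", "email", "Enter an email like name@example.com."),
    Field("consent", "I agree to be contacted about my request.", "checkbox",
          "Check the box so we can reply to you."),
]
CTA = "Request a demo"
THANK_YOU = "Thanks! We will be in touch soon."

# Deliberately loose check (assumption): something@something.something
EMAIL = re.compile(r"[^@\s]+@[^@\s]+\.[^@\s]+")


def render_form() -> str:
    """Build an unstyled HTML preview, tying each label to its input by id."""
    rows = [
        f'<label for="{f.name}">{escape(f.label)}</label>'
        f'<input id="{f.name}" name="{f.name}" type="{f.kind}" required>'
        for f in FIELDS
    ]
    rows.append(f'<button type="submit">{escape(CTA)}</button>')
    return "<form>\n" + "\n".join(rows) + "\n</form>"


def submit(data: dict) -> dict:
    """Return per-field error copy, or the thank-you message if all fields pass."""
    errors = {}
    for f in FIELDS:
        value = data.get(f.name, "").strip()
        if not value or (f.kind == "email" and not EMAIL.fullmatch(value)):
            errors[f.name] = f.error
    return {"errors": errors} if errors else {"message": THANK_YOU}


print(render_form())
print(submit({"name": "Ada", "email": "ada@example.com", "consent": "on"}))
```

Keeping the wording in one place means an A/B variant could swap a label or the CTA without touching the validation logic.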

Other plugins

Frontend Design

Frontend design skill for UI/UX implementation

Superpowers

Core skills library for Claude Code: TDD, debugging, collaboration patterns, and proven techniques

Code Review

Automated code review for pull requests using multiple specialized agents with confidence-based scoring

Context7

Upstash Context7 MCP server for up-to-date documentation lookup. Connects to Context7's hosted remote MCP server (https://mcp.context7.com/mcp) to pull version-specific documentation and code examples directly from source repositories into your LLM context. No local Node.js or npx is required. Authenticate with Context7 when prompted.

Code Simplifier

Agent that simplifies and refines code for clarity, consistency, and maintainability while preserving functionality

Playwright

Browser automation and end-to-end testing MCP server by Microsoft. Lets Claude interact with web pages, take screenshots, fill forms, click elements, and run automated browser testing workflows.