Form.io

Bundles the Form.io MCP server with a skill library that covers every endpoint in the Form.io API, plus form JSON schema guidance for generating and editing Form.io forms and resources.
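
To make "form JSON" concrete, here is a minimal sketch of the kind of definition that schema guidance is concerned with, plus one simple sanity check to run after an edit. The property names (`title`, `path`, `display`, `components`, `key`, `validate`, and so on) are assumed from Form.io's commonly used form format rather than taken from this plugin. The contact form and the helpers `build_contact_form` and `duplicate_keys` are hypothetical.

```python
import json
from collections import Counter


def build_contact_form() -> dict:
    """Hypothetical helper: return a small form definition as a dict."""
    # Assumption: property names follow Form.io's usual form JSON layout.
    return {
        "title": "Contact",
        "name": "contact",
        "path": "contact",
        "type": "form",
        "display": "form",
        "components": [
            {"type": "textfield", "key": "name", "label": "Name",
             "input": True, "validate": {"required": True}},
            {"type": "email", "key": "email", "label": "Email", "input": True},
            {"type": "button", "key": "submit", "label": "Submit",
             "input": True, "action": "submit"},
        ],
    }


def duplicate_keys(form: dict) -> list:
    """Hypothetical helper: list keys used more than once at the top level."""
    # Nested components are not inspected in this sketch.
    counts = Counter(component["key"] for component in form["components"])
    return sorted(key for key, count in counts.items() if count > 1)


if __name__ == "__main__":
    print(json.dumps(build_contact_form(), indent=2))
```

The check targets `key` on the assumption that each input's key names its field in the submitted data, so two top-level inputs sharing a key would collide.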

What’s included

  • Formio MCP: Runs on your computer.

  • formio-actions: Deep reference for configuring Form.io actions, the server-side behavior layer that powers email notifications, authentication, webhooks, role assignment, and form-to-form saves. Use this skill whene…
  • formio-angular: Angular framework implementor for the Form.io skill library. Routes between two branches: build or extend an Angular application around a Form.io project with `@formio/angular` (a five-phase gated flo…
  • formio-angular-form: Embed a Form.io form in an Angular application with the `<formio>` component from `@formio/angular`. Covers mounting, the event surface, the live `Webform` instance, change detection under zone.js and zoneless, pr…
  • formio-angular-resources: Angular-specific extension sub-skill for the Form.io skill library. Adds, regenerates, or repairs one resource NgModule in an Angular workspace whose `AppModule` already has `FormioAppConfig` wired.
  • formio-api: Comprehensive Form.io API reference covering every endpoint in the Form.io API Postman collection across the platform admin, project admin, runtime/end-user, and PDF scopes. Use when the user asks to call, scrip…
  • formio-application: Default "build me an app" orchestrator. Builds a new application backed by a Form.io project from a plain-language idea, or extends an existing app with a new feature; the user never needs framework…
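
As a rough illustration of the runtime/end-user scope that formio-api covers, the sketch below builds (but does not send) a request that creates a form submission. The `/<form path>/submission` route, the `{"data": ...}` body, and the `x-jwt-token` header are assumptions about the Form.io API to confirm against its reference. The helper `build_submission_request`, the project URL, and the field names are hypothetical.

```python
import json
import urllib.request
from typing import Optional


def build_submission_request(
    project_url: str, form_path: str, data: dict, token: Optional[str] = None
) -> urllib.request.Request:
    """Hypothetical helper: prepare a POST request that creates a submission."""
    # Assumption: submissions are posted to <project>/<form path>/submission.
    url = f"{project_url.rstrip('/')}/{form_path.strip('/')}/submission"
    headers = {"Content-Type": "application/json"}
    if token is not None:
        # Assumption: authenticated calls send the user's JWT in this header.
        headers["x-jwt-token"] = token
    # Assumption: field values are wrapped in a top-level "data" object.
    body = json.dumps({"data": data}).encode("utf-8")
    return urllib.request.Request(url, data=body, headers=headers, method="POST")


# Placeholder URL and values; nothing is sent over the network here.
request = build_submission_request(
    "https://project.example.com/", "contact", {"name": "Ada"}, token="demo-token"
)
```

Building the request separately from sending it makes the URL and payload easy to inspect first; passing the object to `urllib.request.urlopen` would perform the call.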

Small Business

Pre-built workflows to help you run and grow a small business. Supports most of the tools you already use. You approve every step that touches money or customers. Install it, then ask Claude to help you get onboarded.

Google Drive

Search, read, and upload files instantly.

Microsoft 365

Access SharePoint, OneDrive, Outlook, and Teams directly in Claude.

Slack

Auto-connect

Send messages, create canvases, and fetch Slack data.

Notion

Auto-connect

Connect your Notion workspace to search and update content and to power workflows across tools.

Atlassian

Auto-connect

Search, read, and update Jira, Confluence, Bitbucket, Loom, and other Atlassian apps with your existing Atlassian permissions.
