Fourthwall

Make custom merch & streetwear

Make custom apparel, merch, and streetwear with Fourthwall, right inside Claude. Turn a logo or image into real products: t-shirts, hoodies, hats, mugs, stickers, plushies, or whatever other swag or apparel you can dream up. Describe your ideas and get live previews of different colors and design placements. Once you're happy with the result, place an order. No minimum order quantity required.

You can also sell your products online or run a campaign with Fourthwall: manage promotions, track orders, and see what's selling without leaving the chat. Fourthwall handles the hard parts: manufacturing, fulfillment, shipping, customer support, and sales tax. No upfront costs, no inventory, no monthly fees.

Tools

  • analyze-image
  • brand_analyze
  • brand_analyze_start
  • brand_analyze_status
  • brand_extract_assets
  • brand_extract_assets_start
  • brand_extract_assets_status
  • checkout_session
  • checkout_session_add_product
  • checkout_session_blanks
  • checkout_session_checkout
  • checkout_session_colors_save
  • checkout_session_detail_previews
  • checkout_session_editor_init
  • checkout_session_editor_save
  • checkout_session_payment_status
  • checkout_session_retry
  • checkout_session_status
  • confirm-image-upload
  • ecommerce_activate-promotion
  • ecommerce_add-design-region
  • ecommerce_add-draft-colors
  • ecommerce_add-draft-sizes
  • ecommerce_apply-draft-to-product

Only use plugins from developers you trust. Anthropic does not control which tools developers make available and cannot verify that they will work as intended or that they won’t change.
