Fragua Data Spain

Spanish real estate insights from Fragua by Atlas Real Estate Analytics.

What’s included

  • Fragua Data Spain: Connects to apiv2.atlas-reanalytics.com
  • fragua-data-spain-governance: Guides Spanish real-estate analyses using Fragua Data Spain, including valuations, comparables, cadastre, market metrics, demographics, demand, land developments, senior living, flex living, PBSA, and…
  • get-started: How to ask Fragua Data Spain for Spanish real estate market data, listings and demographics.

Vercel

Auto-connect

Analyze, debug, and manage projects and deployments

HubSpot

Auto-connect

CRM context for every answer, insight, and action

Context7

Up-to-date docs for LLMs and AI code editors

Stripe

Payment processing and financial infrastructure tools

Fragua Data USA

New

U.S. real estate market data from Fragua by Atlas Real Estate Analytics.

Equity Research

Equity research tools: earnings analysis, initiating coverage reports, and research workflows
