Fragua Data USA

U.S. real estate market data from Fragua by Atlas Real Estate Analytics.

What’s included

  • Fragua Data USA: Connects to apiv2.atlas-reanalytics.com

  • fragua-data-usa: Answer questions about U.S. real estate markets and demographics with the Fragua Data USA connector. Use when the user asks about home prices, price per square foot, supply, listings or comparables, a…

Vercel

Auto-connect

Analyze, debug, and manage projects and deployments

HubSpot

Auto-connect

CRM context for every answer, insight, and action

Context7

Up-to-date docs for LLMs and AI code editors

Stripe

Payment processing and financial infrastructure tools

Fragua Data Spain

Spanish real estate insights from Fragua by Atlas Real Estate Analytics.

Equity Research

Equity research tools: earnings analysis, initiating coverage reports, and research workflows
