Framer

Design, update, and publish websites with Framer

Design, update, and publish Framer websites from your chat. Connect your Framer account, share a project link, and describe what you want to build or change. Create pages using your existing styles and components, adjust layouts, update copy, and manage CMS collections.

Keep iterating with your agent, or open Framer to review and refine the result in the visual editor. When you’re ready, publish your changes yourself or ask your agent to publish them for you.

Tools

  • exec
  • open_project
  • read_docs
  • view_image
  • list_workspaces
  • list_projects
  • create_upload_url
  • create_project
  • submit_feedback

Only use plugins from developers you trust. Anthropic does not control which tools developers make available and cannot verify that they will work as intended or that they won’t change.

Other plugins

Canva

Auto-connect

Search, create, autofill, and export Canva designs

Figma

Auto-connect

Generate diagrams and better code from Figma context

Frontend Design

Frontend design skill for UI/UX implementation

Adobe

Design, combine, and edit with Adobe pro tools

Design

Accelerate design workflows from exploration to pixel-perfect specs: critique, design system management, UX writing, accessibility audits, research synthesis, and dev handoff.

Atlassian

Auto-connect

Search, read, and update content in Jira, Confluence, Bitbucket, Loom, and other Atlassian apps with your existing Atlassian permissions.
