Franklin Templeton Funds and Insights

Explore public Franklin Templeton fund information, document links and published investment insights.

Access public Franklin Templeton fund information, fund document links and published investment insights through two read-only tools. Ask about a fund or product, find available documents, or search recent investment research. If a fund name is ambiguous, the connector returns candidate matches so you can select the intended fund and share class before continuing. Responses include source links, dates and disclosures where available. Insights coverage currently focuses on the last three months.

The connector does not access client accounts, holdings or transactions, and it does not execute trades. Content is informational and is not personalized investment advice.
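The handling of ambiguous fund names can be pictured with a minimal sketch: a lookup either resolves to one fund and share class or returns candidates for you to choose from. This is an illustration of the pattern, not the connector's code. The Fund record, the placeholder catalog, the resolve function, the status strings and the case-insensitive substring match are all hypothetical.

```python
from dataclasses import dataclass
from typing import List, Optional, Tuple


@dataclass(frozen=True)
class Fund:
    # Hypothetical record; the connector's real response fields may differ.
    name: str
    share_class: str


# Placeholder entries for illustration only, not real funds.
CATALOG = [
    Fund("Example Growth Fund", "A"),
    Fund("Example Growth Fund", "C"),
    Fund("Example Income Fund", "A"),
]


def resolve(query: str, share_class: Optional[str] = None) -> Tuple[str, List[Fund]]:
    """Hypothetical lookup returning a status and the matching funds."""
    # Assumption: match by case-insensitive substring on the fund name.
    needle = query.casefold()
    matches = [f for f in CATALOG if needle in f.name.casefold()]

    # Narrow the matches when the user has already chosen a share class.
    if share_class is not None:
        matches = [f for f in matches if f.share_class == share_class]

    if not matches:
        return "not_found", []
    if len(matches) == 1:
        return "resolved", matches
    # Several matches: return the candidates instead of guessing.
    return "ambiguous", matches


status, candidates = resolve("growth")    # "ambiguous", two candidates
status, chosen = resolve("growth", "C")   # "resolved", one fund
```

Returning candidates rather than picking the first match keeps the follow-up request tied to the share class you actually meant.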

Tools

  • get_ft_query_funds
  • get_ft_search_insights

Only use plugins from developers you trust. Anthropic does not control which tools developers make available and cannot verify that they will work as intended or that they won’t change.

Other plugins

Intuit Accountant Suite (Beta)

Categorize, reconcile, close and report on QuickBooks client books. Built for accounting and bookkeeping firms.

Intuit QuickBooks

Categorize bank transactions, reconcile accounts, send invoices, and run reports with QuickBooks in Claude.

Pennylane

Ask Claude about your Pennylane data with read-only access: invoices, bank transactions, ledger, financial statements and VAT.

Gemini

Connect AI assistants to live crypto markets, prediction markets and your trading accounts, all through our secure, read-only plugin.

AnythingMCP

Connect Claude to SAP, weclapp, DATEV, Odoo, Etsy, Shopware, Billbee, Sendcloud, Deutsche Bahn, Telegram, Bundesbank and 180+ business APIs, or turn any REST, SOAP, GraphQL or SQL API into MCP tools.

etoro

etoro: where our collective intelligence meets your Claude.
