freee

Official freee plugin for working with freee Accounting, HR, Invoice, and other freee products through the freee Remote MCP server, with API references and task recipes. A skill for operating the freee API via MCP. Provides a detailed API reference and a guide to making API calls with freee-mcp.

What’s included

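  • freee-api-skill: A skill that works with freee-mcp / freee-sign-mcp. Provides detailed API references and usage guides for accounting, HR and labor, invoicing, work-hour management, sales, IT management, fixed assets, receivables management, accounts, outsourcing management, surveys, business startup, performance reviews, employee master data, tax filing, and Sign (electronic contracts). freee's expense reimbursement, transaction entry, attendance clock-in/out, pay slips, quotations, trial balances, journal entries, employee management, work-hour entry, sales management, SaaS accou…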

Small Business

Pre-built small business workflows to help you run and grow your business. Supports most of the tools you already use. You approve every step that touches money or customers. Install it, then ask Claude to help you get onboarded.

monday.com

Auto-connect

monday.com project management & CRM for projects, tasks, portfolios, boards, workflows, milestones, dependencies, forms, dashboards, cross-project portfolio status, and critical paths.

Atlassian

Auto-connect

Search, read and update Jira, Confluence, Bitbucket, Loom and other Atlassian apps with your existing Atlassian permissions.

HubSpot

Auto-connect

CRM context for every answer, insight, and action

Linear

Auto-connect

Manage issues, projects & team workflows in Linear

ClickUp

Auto-connect

Project management & collaboration for teams & agents
