freee
Draft data, register it automatically, and analyze registered data across freee products
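Connect freee products such as freee Accounting, HR, Invoicing, Project Management, Sales, IT Management, and Sign to Claude to register and analyze data. Just tell Claude what you want: it completes the freee operation for you, shows your data in the form you want to see it, and offers advice.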
Access freee's product suite, including Accounting, HR, Invoicing, Sales, and Project Management, through natural conversation. Draft journal entries, automate data registration, and get instant analysis of your business data. By simply describing what you need, you can generate financial reports in freee Accounting, calculate complex payroll allowances in freee HR, import spreadsheet-based estimates into freee Invoicing, compute client margins in freee Sales, or log work hours in freee Project Management. Turn everyday back-office tasks into effortless conversations.
Tools
- freee_api_delete
- freee_api_get
- freee_api_list_paths
- freee_api_patch
- freee_api_post
- freee_api_put
- freee_auth_status
- freee_clear_auth
- freee_current_user
- freee_get_current_company
- freee_list_companies
- freee_server_info
- freee_set_current_company
Only use plugins from developers you trust. Anthropic does not control which tools developers make available and cannot verify that they will work as intended or that they won’t change.

