FreshBooks

Ask Claude how your business is really doing, straight from your FreshBooks financials

FreshBooks: Ask Claude how your business is really doing

Skip the spreadsheets and logins. With the FreshBooks connector, you can ask Claude about your business finances in plain language and get clear, accurate answers pulled directly from your FreshBooks account.

Know Your Profitability, On Demand

Ask Claude how profitable your business was last month, last quarter, or over the full year. Get a clear breakdown of your revenue, expenses, and profit, with no reports to run and no dashboards to dig through.
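
The arithmetic behind a profitability question can be sketched as revenue minus expenses, summed over the period you ask about. This is a minimal sketch, not the connector's implementation: the monthly figures, the `MONTHS` layout, and `profit_summary` are all hypothetical.

```python
from decimal import Decimal

# Hypothetical monthly totals as (revenue, expenses); not real FreshBooks output.
MONTHS = {
    "Jan": (Decimal("12000"), Decimal("8500")),
    "Feb": (Decimal("9000"), Decimal("7000")),
    "Mar": (Decimal("15000"), Decimal("9500")),
}


def profit_summary(months, period):
    """Hypothetical helper: total revenue, expenses, and profit over `period`."""
    revenue = sum((months[m][0] for m in period), Decimal("0"))
    expenses = sum((months[m][1] for m in period), Decimal("0"))
    return {"revenue": revenue, "expenses": expenses, "profit": revenue - expenses}


# A quarter is three months; "last month" would be a one-item period.
quarter = profit_summary(MONTHS, ["Jan", "Feb", "Mar"])
print(quarter["profit"])  # 11000
```

The sketch uses `Decimal` rather than floats so that currency sums do not pick up binary rounding error.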

Understand Where Your Money Goes

Ask Claude to break your expenses down by category so you can see what's driving your costs and spot trends before they become problems.
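
A category breakdown amounts to grouping expenses and ranking the totals so the largest cost drivers come first. Here is a rough sketch, assuming each expense is a (category, amount) pair; the categories, amounts, and `totals_by_category` are hypothetical and do not reflect FreshBooks' data format.

```python
from collections import defaultdict
from decimal import Decimal

# Hypothetical expense records as (category, amount).
EXPENSES = [
    ("Software", Decimal("300")),
    ("Travel", Decimal("900")),
    ("Software", Decimal("200")),
    ("Rent", Decimal("1600")),
]


def totals_by_category(expenses):
    """Hypothetical helper: sum amounts per category, largest total first."""
    totals = defaultdict(Decimal)  # Decimal() is zero
    for category, amount in expenses:
        totals[category] += amount
    return sorted(totals.items(), key=lambda item: item[1], reverse=True)


for category, total in totals_by_category(EXPENSES):
    print(category, total)
```

Running the same grouping on two different periods and comparing the totals is one simple way to see which categories are growing.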

Track Revenue and Cash Position

Get a real-time read on money coming in and going out. Ask Claude to compare periods, flag slow months, or summarize your overall cash position.
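
One way to picture these questions is a running cash balance plus a rule for what counts as a slow month. This is only a sketch: the figures, the opening balance, both helper functions, and the rule (inflow below 80% of the average) are assumptions for illustration, not how the connector defines them.

```python
from decimal import Decimal

# Hypothetical monthly cash flows as (month, money in, money out).
FLOWS = [
    ("Jan", Decimal("12000"), Decimal("8500")),
    ("Feb", Decimal("6000"), Decimal("7000")),
    ("Mar", Decimal("15000"), Decimal("9500")),
]


def running_cash(flows, opening):
    """Hypothetical helper: cash position at the end of each month."""
    balance, positions = opening, {}
    for month, money_in, money_out in flows:
        balance += money_in - money_out
        positions[month] = balance
    return positions


def slow_months(flows, ratio=Decimal("0.8")):
    """Hypothetical rule: months whose inflow is below `ratio` times the average."""
    if not flows:
        return []
    average = sum(money_in for _, money_in, _ in flows) / len(flows)
    return [month for month, money_in, _ in flows if money_in < ratio * average]


print(running_cash(FLOWS, Decimal("5000"))["Mar"])  # 13000
print(slow_months(FLOWS))  # ['Feb']
```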

Your Data, Just Easier to Understand

The FreshBooks connector is read-only: it answers questions about your business but does not make changes on your behalf. Your financial data stays exactly where it is; Claude just helps you make sense of it faster.

Tools

  • accounting-reports__get_balance_sheet_report
  • accounting-reports__get_general_ledger_report
  • accounting-reports__get_profit_and_loss_report
  • accounting-reports__get_revenue_by_client_report
  • accounting-reports__get_trial_balance_report
  • accounting__get_client
  • accounting__get_estimate
  • accounting__get_expense
  • accounting__get_invoice
  • accounting__get_payment
  • accounting__get_recurring_template
  • accounting__list_clients
  • accounting__list_credits_for_client
  • accounting__list_estimates
  • accounting__list_expenses
  • accounting__list_invoices
  • accounting__list_item_and_services
  • accounting__list_payments
  • accounting__list_recurring_templates
  • business-profile__list_businesses
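
The tool names above appear to follow a group__verb_resource pattern, and every verb is either get or list, which is consistent with the connector being read-only. This minimal sketch checks that pattern on a few of the names. The pattern is inferred from the list rather than documented, and `parse_tool` and `READ_VERBS` are hypothetical.

```python
# A sample of tool names copied from the connector's tool list.
TOOLS = [
    "accounting-reports__get_profit_and_loss_report",
    "accounting__get_invoice",
    "accounting__list_expenses",
    "business-profile__list_businesses",
]

# Assumption: these verbs indicate operations that only read data.
READ_VERBS = {"get", "list"}


def parse_tool(name):
    """Hypothetical helper: split a name into (group, verb, resource)."""
    group, _, action = name.partition("__")
    verb, _, resource = action.partition("_")
    return group, verb, resource


print(parse_tool("accounting__get_invoice"))  # ('accounting', 'get', 'invoice')
print(all(parse_tool(t)[1] in READ_VERBS for t in TOOLS))  # True
```

A name check like this only shows what the tools are called; it does not verify what they do.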

Only use plugins from developers you trust. Anthropic does not control which tools developers make available and cannot verify that they will work as intended or that they won’t change.
