Freshservice

Manage tickets, assets, changes, and IT requests

Manage IT service requests, incidents, and assets directly from Claude. Browse, create, and update Freshservice tickets, incidents, and service requests without leaving your conversation. Fetch asset details, check ticket statuses, assign agents, and automate routine IT workflows using natural language. With Freshservice as a native part of your AI workflow, you get an IT service management agent that helps your team resolve issues faster and keep operations running smoothly.

Tools

  • fetchSolutionCategories
  • fetchSolutionCategory
  • updateSolutionArticle
  • createOnboardingRequest
  • fetchOnboardingRequests
  • fetchOnboardingRequestForm
  • createOffboardingRequest
  • fetchOffboardingRequestTickets
  • placeRequestServiceCatalogItem
  • fetchServiceCatalogItemSearch
  • fetchServiceCatalogCategories
  • fetchOffboardingRequests
  • fetchSolutionArticles
  • createSolutionArticle
  • fetchSolutionArticleSearch
  • fetchServiceCatalogItem
  • fetchServiceCatalogItems
  • createTicket
  • fetchTicket
  • updateTicket
  • fetchTickets
  • fetchAgent
  • fetchAgents
  • fetchAssets
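
Each tool name above starts with a verb: 17 begin with fetch, and the other 7 begin with create, update, or place. The sketch below uses that prefix to separate tools that likely only read data from tools that likely change it, for example to decide which calls deserve a confirmation step. Treating the prefix as a reliable signal is an assumption, and the helper names (access_level, needs_confirmation) are hypothetical.

```python
# Assumption: the verb prefix reflects whether a tool reads or modifies data.
READ_PREFIXES = ("fetch",)
WRITE_PREFIXES = ("create", "update", "place")


def access_level(tool_name: str) -> str:
    """Hypothetical helper: classify a tool as read, write, or unknown."""
    if tool_name.startswith(READ_PREFIXES):
        return "read"
    if tool_name.startswith(WRITE_PREFIXES):
        return "write"
    return "unknown"


def needs_confirmation(tool_name: str) -> bool:
    """Hypothetical helper: confirm anything not classified as read-only."""
    return access_level(tool_name) != "read"


for name in ("fetchTicket", "updateTicket", "placeRequestServiceCatalogItem"):
    print(name, access_level(name), needs_confirmation(name))
```

Unrecognized prefixes default to requiring confirmation, which is the safer choice if the developer later adds or renames tools.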

Only use plugins from developers you trust. Anthropic does not control which tools developers make available and cannot verify that they will work as intended or that they won’t change.

Other plugins

Atlassian

Auto-connect

Search, read, and update Jira, Confluence, Bitbucket, Loom, and other Atlassian apps with your existing Atlassian permissions.

HubSpot

Auto-connect

CRM context for every answer, insight, and action

Linear

Auto-connect

Manage issues, projects & team workflows in Linear

Asana

Auto-connect

Connect to Asana to coordinate tasks, projects, and goals

ClickUp

Auto-connect

Project management & collaboration for teams & agents

monday.com

Auto-connect

monday.com project management & CRM for projects, tasks, portfolios, boards, workflows, milestones, dependencies, forms, dashboards, cross-project portfolio status, and critical paths.
