Frontend Design

Frontend design skill for UI/UX implementation

  • Installs: 1,134,112

Generate production-grade frontend interfaces that stand out from generic AI-generated designs. This plugin enables Claude to write polished code with bold aesthetic choices, distinctive typography and color palettes, high-impact animations, and visual details suited to the context.

Before writing any code, the plugin establishes a design framework by identifying the purpose, the audience, and a specific aesthetic direction (brutalist, maximalist, retro-futuristic, luxury, playful, etc.). It intentionally avoids overused patterns such as generic system fonts, predictable purple gradients, and cookie-cutter components.
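One way to picture this framework is as a short brief that gets checked before implementation starts. The sketch below is only an illustration, not the plugin's internal format: DesignBrief, reviewBrief, the list of generic fonts, and the hue range treated as purple are all assumptions.

```typescript
// Hypothetical design brief; the field names are assumptions.
type Aesthetic =
  | "brutalist"
  | "maximalist"
  | "retro-futuristic"
  | "luxury"
  | "playful";

interface DesignBrief {
  purpose: string;
  audience: string;
  aesthetic: Aesthetic;
  fonts: string[];
  gradientHues: number[]; // HSL hue of each gradient stop, in degrees
}

// Assumed list of fonts that count as generic (lowercase for comparison).
const GENERIC_FONTS = ["system-ui", "arial", "helvetica", "sans-serif"];

// Assumed hue range for "purple".
const isPurple = (hue: number): boolean => hue >= 260 && hue <= 300;

// Returns one message per problem; an empty array means the brief passes.
function reviewBrief(brief: DesignBrief): string[] {
  const issues: string[] = [];
  if (brief.purpose.trim() === "") issues.push("purpose is missing");
  if (brief.audience.trim() === "") issues.push("audience is missing");
  for (const font of brief.fonts) {
    if (GENERIC_FONTS.indexOf(font.toLowerCase()) >= 0) {
      issues.push(`generic font: ${font}`);
    }
  }
  if (brief.gradientHues.some(isPurple)) {
    issues.push("gradient has a purple stop");
  }
  return issues;
}

// Example brief that falls back on both overused patterns.
const briefIssues = reviewBrief({
  purpose: "music streaming dashboard",
  audience: "casual listeners",
  aesthetic: "retro-futuristic",
  fonts: ["Arial"],
  gradientHues: [280, 200],
}); // ["generic font: Arial", "gradient has a purple stop"]
```

Because the aesthetic field accepts exactly one value, the brief has to commit to a single direction instead of blending several.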

Key design areas include thoughtful typography with unexpected font pairings, orchestrated motion and scroll-triggered interactions, spatial composition with asymmetry and grid-breaking elements, and visual depth through gradients, textures, and layered effects.
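As a small example of orchestrated, scroll-triggered motion, here is a minimal sketch that builds the CSS for a staggered reveal, where each child of a container animates in slightly after the previous one. It shows one common technique rather than the code the plugin generates; staggeredRevealCss, the rise keyframes, the is-visible class, the .cards selector, and the timing values are all assumptions.

```typescript
// Hypothetical helper; names, distances, and durations are assumptions.
// `selector` must be a single selector (no commas) for the container.
function staggeredRevealCss(
  selector: string,
  count: number,
  stepMs: number
): string {
  const visible = `${selector}.is-visible`;
  const rules: string[] = [
    // Fade in while sliding up into place.
    "@keyframes rise { from { opacity: 0; transform: translateY(24px); } to { opacity: 1; transform: none; } }",
    // Children stay hidden until the container is marked visible.
    `${selector} > * { opacity: 0; }`,
    // `forwards` keeps the final frame after the animation ends.
    `${visible} > * { animation: rise 600ms ease-out forwards; }`,
  ];

  // Each child starts stepMs later than the one before it.
  for (let i = 0; i < count; i++) {
    rules.push(
      `${visible} > :nth-child(${i + 1}) { animation-delay: ${i * stepMs}ms; }`
    );
  }

  // Show everything immediately for users who ask for reduced motion.
  rules.push(
    `@media (prefers-reduced-motion: reduce) { ${selector} > *, ${visible} > * { animation: none; opacity: 1; } }`
  );
  return rules.join("\n");
}

// Three cards, delayed by 0ms, 120ms, and 240ms.
const revealCss = staggeredRevealCss(".cards", 3, 120);
```

The scroll trigger would come from adding the is-visible class when the container enters the viewport, for example from an IntersectionObserver callback.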

How to use: Ask Claude to build a frontend interface, and this skill activates automatically. Try prompts like "Create a dashboard for a music streaming app", "Build a landing page for an AI security startup", or "Design a settings panel with dark mode support".

Other plugins

Superpowers

Core skills library for Claude Code: test-driven development (TDD), debugging, collaboration patterns, and proven techniques

Code Review

Automated code review for pull requests using multiple specialized agents with confidence-based scoring
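A rough sketch of what confidence-based scoring could mean when several agents review the same change: merge their findings, then report only the confident ones. This is not the plugin's actual logic; the Finding type, selectFindings, the 0 to 100 scale, the threshold, and the sample data are all assumptions.

```typescript
// Hypothetical finding reported by one review agent.
interface Finding {
  agent: string;
  file: string;
  line: number;
  confidence: number; // assumed scale: 0 to 100
}

// Keeps the most confident finding per location, drops those below the
// threshold, and returns the rest with the highest confidence first.
function selectFindings(findings: Finding[], threshold: number): Finding[] {
  const best: Record<string, Finding> = {};
  for (const finding of findings) {
    const key = `${finding.file}:${finding.line}`;
    if (!best[key] || finding.confidence > best[key].confidence) {
      best[key] = finding;
    }
  }
  return Object.keys(best)
    .map((key) => best[key])
    .filter((finding) => finding.confidence >= threshold)
    .sort((a, b) => b.confidence - a.confidence);
}

// Made-up findings and an assumed threshold of 80.
const reported = selectFindings(
  [
    { agent: "bugs", file: "app.ts", line: 10, confidence: 90 },
    { agent: "style", file: "app.ts", line: 10, confidence: 60 },
    { agent: "style", file: "ui.ts", line: 4, confidence: 40 },
  ],
  80
); // only the "bugs" finding at app.ts:10 remains
```

Merging by file and line is a simplification, since it would also collapse two unrelated issues on the same line.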

Context7

Upstash Context7 MCP server for up-to-date documentation lookup. Connects to Context7's hosted remote MCP server (https://mcp.context7.com/mcp) to pull version-specific documentation and code examples directly from source repositories into your LLM context. No local Node.js or npx is required. Authenticate with Context7 when prompted.
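To show what "remote" means here, this minimal sketch builds a client configuration entry that points at the hosted URL instead of launching a local process. Only the URL comes from the description; the mcpServers, type, and url keys and the context7 entry name are assumptions about the client's config format, not the plugin's actual configuration.

```typescript
// Assumed config shape for a remote MCP server; check your client's docs.
interface RemoteServer {
  type: "http";
  url: string;
}

const mcpConfig: { mcpServers: Record<string, RemoteServer> } = {
  mcpServers: {
    // Hypothetical entry name. There is no command to run, only a URL.
    context7: { type: "http", url: "https://mcp.context7.com/mcp" },
  },
};

// Serialized form, as it might be saved in a JSON config file.
const mcpJson = JSON.stringify(mcpConfig, null, 2);
```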

Code Simplifier

Agent that simplifies and refines code for clarity, consistency, and maintainability while preserving functionality

Playwright

Browser automation and end-to-end testing MCP server by Microsoft. Enables Claude to interact with web pages, take screenshots, fill forms, click elements, and perform automated browser testing workflows.

GitHub

Official GitHub MCP server for repository management. Create issues, manage pull requests, review code, search repositories, and interact with GitHub's full API directly from Claude Code.