Frontify

Access your brand guidelines, assets, and creative templates

The brand knowledge you store in Frontify is available wherever you work in Claude. Ask in plain language to search brand guidelines, assets, and templates. Generate on-brand creative from approved templates. Upload files, sort them into folders or collections, and apply metadata. Route assets straight through review workflows. The result is a faster, better-governed way to create and manage your brand content.

Tools

  • frontify_add_asset_revision
  • frontify_add_asset_revision_from_url
  • frontify_add_asset_tags
  • frontify_add_asset_targets
  • frontify_add_collection_assets
  • frontify_add_custom_metadata
  • frontify_add_workflow_checklist_item
  • frontify_cancel_creative_exports
  • frontify_create_asset
  • frontify_create_asset_comment
  • frontify_create_asset_from_url
  • frontify_create_collection
  • frontify_create_custom_metadata_property
  • frontify_create_folder
  • frontify_create_project
  • frontify_create_workflow_task
  • frontify_delete_workflow_task
  • frontify_display_assets
  • frontify_display_templates
  • frontify_export_creative
  • frontify_generate_url
  • frontify_get_asset_comments
  • frontify_get_assets_data
  • frontify_get_brand

Only use plugins from developers you trust. Anthropic does not control which tools developers make available and cannot verify that they will work as intended or that they won’t change.

Other plugins

Canva

Auto-connect

Search, create, autofill, and export Canva designs

By Canva

Figma

Auto-connect

Generate diagrams and better code from Figma context

By Figma

vidIQ

Research and create content for YouTube, Instagram, and TikTok

By vidIQ

Metricool Social Media Management

Schedule posts, and analyze and manage social media with AI

By Metricool

Adobe

Design, combine, and edit with Adobe pro tools

By Adobe Inc.

Windsor.ai

Report on Instagram, Meta Ads, Google Ads, Google Analytics, Google Search Console, Google Business Profile, YouTube, TikTok, LinkedIn, and 350+ sources, and manage ads and posts.

By Windsor.ai
