Fulfil

Ask questions and get work done in Fulfil, the ERP for growing e-commerce brands: orders, inventory, fulfillment, EDI and accounting.

Fulfil is the ERP for growing e-commerce brands. It runs orders (from Shopify, marketplaces, wholesale and retail), inventory across warehouses, fulfillment, EDI, purchasing and accounting in one system, so the operational record and the financial record are the same record.

This connector lets Claude work from those records. Examples of what you can ask:

• Inventory: "How many units of SKU-1042 are on hand in each warehouse, and how many are already allocated?"

• Orders: "Why hasn't order SO-8891 shipped?"

• Purchasing: "Which purchase orders are past their expected delivery date?"

• Reports: "Run the inventory valuation report as of month end and summarize the biggest movers." Claude can run any built-in Fulfil report and page through long results.

• Analysis: Claude can run read-only SQL against the data warehouse for questions the standard reports don't answer, such as gross margin by channel over the last four quarters.

• Integrations: Claude can read model schemas and the REST and JSON-RPC API docs to help write and debug integrations against your own instance.
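
To make the analysis example concrete, here is a minimal sketch of the kind of read-only query that answers "gross margin by channel over the last four quarters." SQLite stands in for the warehouse, and the sales table, its columns and its rows are hypothetical; Fulfil's real tables and SQL dialect may differ.

```python
import sqlite3

# Hypothetical schema and made-up rows; not Fulfil's warehouse tables.
conn = sqlite3.connect(":memory:")
conn.execute(
    "CREATE TABLE sales (channel TEXT, quarter TEXT, revenue REAL, cogs REAL)"
)
conn.executemany(
    "INSERT INTO sales VALUES (?, ?, ?, ?)",
    [
        ("shopify", "2024-Q4", 500.0, 450.0),  # older than the four-quarter window
        ("shopify", "2025-Q1", 100.0, 60.0),
        ("shopify", "2025-Q2", 300.0, 180.0),
        ("wholesale", "2025-Q3", 200.0, 150.0),
        ("wholesale", "2025-Q4", 200.0, 150.0),
    ],
)
conn.commit()

# From here on, SQLite rejects any statement that would modify data.
conn.execute("PRAGMA query_only = ON")

# Assumption: "last four quarters" means the four latest quarters in the table.
QUERY = """
SELECT channel,
       SUM(revenue) - SUM(cogs) AS gross_profit,
       (SUM(revenue) - SUM(cogs)) / NULLIF(SUM(revenue), 0) AS gross_margin
FROM sales
WHERE quarter IN (
    SELECT DISTINCT quarter FROM sales ORDER BY quarter DESC LIMIT 4
)
GROUP BY channel
ORDER BY channel
"""

margins = conn.execute(QUERY).fetchall()
for channel, profit, margin in margins:
    print(f"{channel}: gross profit {profit:.2f}, margin {margin:.0%}")
```

The margin is computed from summed revenue and cost rather than by averaging per-quarter margins, so larger quarters carry proportionally more weight.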

Claude can also make changes. It can confirm a sale, create or update a record, or move a document through its workflow. Writes follow the same permissions and workflow rules as the Fulfil app.
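
A rough sketch of what that means for a write: the action has to pass both a permission check and a workflow check. The states, action names, permission strings and order number here are hypothetical and do not describe Fulfil's actual sale workflow.

```python
from dataclasses import dataclass

# Hypothetical workflow: (current state, action) -> next state.
TRANSITIONS = {
    ("draft", "quote"): "quotation",
    ("quotation", "confirm"): "confirmed",
}


@dataclass
class Sale:
    number: str
    state: str = "draft"


def apply_action(sale: Sale, action: str, permissions: set[str]) -> Sale:
    """Move a sale to its next state if both checks pass."""
    # Check 1: the user must hold the (hypothetical) permission for this action.
    if f"sale.{action}" not in permissions:
        raise PermissionError(f"not allowed to {action} {sale.number}")
    # Check 2: the workflow must allow this action from the current state.
    next_state = TRANSITIONS.get((sale.state, action))
    if next_state is None:
        raise ValueError(f"cannot {action} a sale in state {sale.state!r}")
    sale.state = next_state
    return sale


sale = Sale("SO-0001")  # hypothetical order number
granted = {"sale.quote", "sale.confirm"}
apply_action(sale, "quote", granted)
apply_action(sale, "confirm", granted)
print(sale.state)
```

In this sketch, a user who holds the confirm permission still can't confirm a draft directly, because the workflow has no such transition.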

Access is scoped to the person asking. Each request runs as the signed-in user over OAuth, with that user's permissions, model access and record rules. Claude can't see or change anything that user couldn't already see or change in Fulfil.
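
One way to picture the layering, as a sketch only: model access decides whether a user can read a type of record at all, and record rules then decide which individual records they see. The User fields, the model names and the per-warehouse rule below are hypothetical, not Fulfil's access-control implementation.

```python
from dataclasses import dataclass


@dataclass(frozen=True)
class User:
    # Hypothetical stand-in for the signed-in user's access settings.
    name: str
    readable_models: frozenset[str]
    warehouses: frozenset[str]


def visible_records(user: User, model: str, records: list[dict]) -> list[dict]:
    """Return only the records this user may read."""
    # Model access: reject the whole request if the model is off limits.
    if model not in user.readable_models:
        raise PermissionError(f"{user.name} cannot read {model}")
    # Record rule (hypothetical): keep rows from the user's own warehouses.
    return [r for r in records if r["warehouse"] in user.warehouses]


# Made-up stock rows for illustration.
stock = [
    {"sku": "SKU-1042", "warehouse": "east", "on_hand": 30},
    {"sku": "SKU-1042", "warehouse": "west", "on_hand": 12},
]
clerk = User("clerk", frozenset({"stock"}), frozenset({"east"}))
seen = visible_records(clerk, "stock", stock)
print(seen)
```

Under rules like these, two people asking the same inventory question could get different answers, each limited to the records they are allowed to see.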

Each merchant connects to their own Fulfil subdomain.

Tools

  • discover_tables
  • execute_report
  • fetch
  • get_model_jsonrpc_api_docs
  • get_model_rest_api_docs
  • get_model_schema
  • get_report_page
  • get_report_schema
  • get_table_schema
  • list_models
  • list_reports
  • query_data_warehouse
  • rpc
  • search
  • search_fulfil_docs
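
The names execute_report and get_report_page suggest a run-then-page pattern for long reports. This sketch shows that pattern for a "biggest movers" summary. The fetch_page callable, its return shape, the page size and the rows are all hypothetical; they are not the tools' real arguments or output.

```python
import heapq
from typing import Callable, Iterator

# Assumption: a page fetcher returns (rows, has_more) for a 1-based page number.
PageFetcher = Callable[[int], tuple[list[dict], bool]]


def iter_report_rows(fetch_page: PageFetcher) -> Iterator[dict]:
    """Yield every row, requesting pages until none remain."""
    page = 1
    while True:
        rows, has_more = fetch_page(page)
        yield from rows
        if not has_more:
            return
        page += 1


# Made-up valuation changes standing in for a report result.
REPORT = [
    {"sku": f"SKU-{i}", "change": change}
    for i, change in enumerate([5, -40, 12, 3, -7, 25, 1], start=1)
]


def fake_fetch_page(page: int, size: int = 3) -> tuple[list[dict], bool]:
    """Hypothetical in-memory stand-in for a paging call."""
    start = (page - 1) * size
    return REPORT[start:start + size], start + size < len(REPORT)


# Rank by absolute change so large drops count as much as large gains.
movers = heapq.nlargest(
    2, iter_report_rows(fake_fetch_page), key=lambda row: abs(row["change"])
)
print(movers)
```

Because the rows are yielded one page at a time, the summary never needs to hold more than the current page and the running top results.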

Only use plugins from developers you trust. Anthropic does not control which tools developers make available and cannot verify that they will work as intended or that they won’t change.
