FullEnrich

FullEnrich MCP server providing search, enrichment, and CSV/JSON export for AI agents. Find prospects, enrich them with verified emails and phone numbers via waterfall enrichment (25+ data providers), and export the results. Includes 9 guided skills: prospecting, CSV enrichment, outreach, sequences, meeting prep, talent sourcing, lookalikes, org charts, and optional orchestration of a separately connected CRM MCP.
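
Waterfall enrichment generally means querying data providers one after another and stopping at the first acceptable result. A minimal sketch of that idea with CSV and JSON export follows, assuming a provider is simply a function that returns a result or nothing. The provider names, field names, `verified` flag, and helper functions are all hypothetical and are not FullEnrich's API.

```python
import csv
import io
import json


def waterfall_enrich(prospect, providers):
    """Hypothetical helper: try providers in order, keep the first verified email."""
    for name, lookup in providers:
        result = lookup(prospect)
        if result and result.get("verified"):
            return {**prospect, "email": result["email"], "source": name}
    # No provider returned a verified email, so leave both fields empty.
    return {**prospect, "email": "", "source": ""}


def to_csv(rows):
    """Hypothetical helper: serialize enriched rows to a CSV string."""
    buffer = io.StringIO()
    writer = csv.DictWriter(
        buffer, fieldnames=["name", "email", "source"], lineterminator="\n"
    )
    writer.writeheader()
    writer.writerows(rows)
    return buffer.getvalue()


# Hypothetical stub providers with made-up data, standing in for real sources.
def provider_a(prospect):
    if prospect["name"] == "Ada":
        return {"email": "guess@example.com", "verified": False}
    return None


def provider_b(prospect):
    if prospect["name"] == "Ada":
        return {"email": "ada@example.com", "verified": True}
    return None


providers = [("provider_a", provider_a), ("provider_b", provider_b)]
rows = [waterfall_enrich(p, providers) for p in [{"name": "Ada"}, {"name": "Bob"}]]

csv_export = to_csv(rows)
json_export = json.dumps(rows, indent=2)
print(csv_export)
```

Here the unverified result from the first stub is skipped and the second stub supplies Ada's address, while Bob's row stays empty. Stopping at the first verified hit avoids querying the remaining providers for that prospect.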

Other plugins

Frontend Design

Frontend design skill for implementing UI/UX.

Superpowers

Core skills library for Claude Code: TDD, debugging, collaboration patterns, and proven techniques.

Code Review

Automated code review for pull requests, using multiple specialized agents and confidence-based scoring.
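
One way confidence-based scoring across several agents could work is sketched here: merge the findings and drop anything below a threshold. The 0 to 100 scale and the default cutoff of 80 come from the plugin's documentation; the field names and the sample findings are made up for illustration.

```python
def filter_findings(findings, threshold=80):
    """Hypothetical helper using the plugin's 0-100 scale and default of 80."""
    kept = [f for f in findings if f["confidence"] >= threshold]
    # Report the most confident findings first.
    return sorted(kept, key=lambda f: f["confidence"], reverse=True)


# Made-up findings from hypothetical agents.
findings = [
    {"agent": "bugs", "file": "app.py", "line": 10, "confidence": 92},
    {"agent": "style", "file": "app.py", "line": 10, "confidence": 60},
    {"agent": "style", "file": "app.py", "line": 44, "confidence": 35},
    {"agent": "history", "file": "db.py", "line": 7, "confidence": 85},
]
reported = filter_findings(findings)
```

Raising the threshold yields fewer comments, at the risk of suppressing real issues that were scored low.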

Context7

Upstash Context7 MCP server for up-to-date documentation lookup. Connects to Context7's hosted remote MCP server (https://mcp.context7.com/mcp), so no local Node.js or npx is required, and pulls version-specific documentation and code examples directly from source repositories into your LLM context. Authenticate with Context7 when prompted.
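
To show what a hosted connection looks like in practice, this sketch builds a client configuration entry for the remote server. Only the URL comes from the listing; the `mcpServers`, `type`, and `url` keys and the server name `context7` are assumptions about the client's config format, so check your client's documentation.

```python
import json

# Assumed config shape: key names and the "context7" label may differ by client.
config = {
    "mcpServers": {
        "context7": {
            "type": "http",  # remote transport, so no local command is launched
            "url": "https://mcp.context7.com/mcp",
        }
    }
}

config_text = json.dumps(config, indent=2)
print(config_text)
```

The entry holds a URL rather than a command to run, which is why no local Node.js or npx is involved. It contains no credentials, since authentication happens when prompted.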

Code Simplifier

Agent that simplifies and refines code for clarity, consistency, and maintainability while preserving functionality.

Playwright

Microsoft's MCP server for browser automation and end-to-end testing. Enables Claude to interact with web pages, take screenshots, fill forms, click elements, and run automated browser testing workflows.