FullEnrich

Find B2B prospects and companies, enrich work emails and phone numbers, and export results.

From within Claude, find B2B contacts and companies, enrich selected contacts with work emails and phone numbers, and export results as CSV or JSON. Phone results can include personal mobile numbers associated with business professionals.

Data sources and roles

Waterfall Enrichment queries third-party contact-data providers in sequence, using the customer's configured provider selection. Published provider examples include ContactOut, Wiza and Hunter. FullEnrich processes these lookups on the customer's instructions under its Data Processing Agreement (DPA); the customer determines the purpose and the appropriate legal basis.

Search and Reverse Email Lookup use professional profile data obtained from data providers. For these services, FullEnrich acts as an independent controller and relies on legitimate interests under GDPR, as described in its Privacy Policy. Customers remain responsible for their own lawful use of results.

For Waterfall Enrichment, CCPA commitments are set out in DPA section 3.

Terms: https://fullenrich.com/tos

DPA: https://fullenrich.com/data-processing-agreement

Privacy Policy: https://fullenrich.com/privacy-policy

Your data rights

Individuals can request opt-out or deletion through our Do Not Sell My Information page at https://fullenrich.com/optout or by contacting support@fullenrich.com. No FullEnrich customer account is required. FullEnrich handles requests directly and, in response to a deletion request, removes the personal data it holds.

Credits

A FullEnrich account is required. Search previews are free; enrichment, reverse email lookup and search exports consume credits. Use get_credits to check your balance before a paid action; it returns your balance, not a cost estimate. The MCP tools do not enforce a separate confirmation step before spending credits, so review the scope and requested fields with your assistant before execution.
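
One way a client could add that review step itself is sketched here. The tool names come from this page; guarded_call, call_tool, get_balance and confirm are the example's own helpers.

```python
from typing import Any, Callable

# Tools this client runs without asking; all others need approval.
NO_APPROVAL = {"get_credits"}


def guarded_call(
    tool: str,
    args: dict,
    call_tool: Callable[[str, dict], Any],  # Hypothetical tool-call function.
    get_balance: Callable[[], Any],  # Hypothetical wrapper around get_credits.
    confirm: Callable[[str], bool],  # Hypothetical user prompt.
) -> Any:
    """Hypothetical helper: ask before running a tool that may spend credits."""
    if tool in NO_APPROVAL:
        return call_tool(tool, args)
    # get_credits gives a balance, not a cost estimate.
    balance = get_balance()
    if not confirm(f"Balance: {balance}. Run {tool} with {args}?"):
        return None  # Declined, so the tool is never called.
    return call_tool(tool, args)


# Hypothetical stubs that record calls instead of contacting FullEnrich.
calls = []


def fake_call_tool(name: str, args: dict) -> Any:
    calls.append(name)
    return "ok"


def fake_get_balance() -> Any:
    calls.append("get_credits")
    return 100


guarded_call("enrich_bulk", {}, fake_call_tool, fake_get_balance, confirm=lambda prompt: False)
print(calls)  # ['get_credits']
```

Listing the tools that skip approval rather than the paid ones means any tool not on the list defaults to asking first.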

Tools

  • enrich_bulk
  • enrich_search_contact
  • export_companies
  • export_contacts
  • export_enrichment_results
  • get_credits
  • get_enrichment_results
  • list_functions_subfunctions
  • list_industries
  • list_seniorities
  • search_companies
  • search_contact_by_email
  • search_people

Only use plugins from developers you trust. Anthropic does not control which tools developers make available and cannot verify that they will work as intended or that they won’t change.
