Fullstory

Connect Claude to Fullstory to query behavioral analytics, session replays, and customer experience insights.

  • Installs: 266

Other plugins

Frontend Design

Frontend design skill for UI/UX implementation

Superpowers

Core skills library for Claude Code: test-driven development (TDD), debugging, collaboration patterns, and proven techniques

Code Review

Automated code review for pull requests using multiple specialized agents with confidence-based scoring

Context7

Upstash Context7 MCP server for up-to-date documentation lookup. Connects to Context7's hosted remote MCP server (https://mcp.context7.com/mcp) to pull version-specific documentation and code examples directly from source repositories into your LLM context. No local Node.js or npx is required. Authenticate with Context7 when prompted.
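
To show why a hosted server needs no local runtime, here is a minimal sketch of a client configuration entry that points at the Context7 URL. Only the URL comes from the description. The "mcpServers", "type", and "url" keys, the entry name "context7", and the add_remote_server helper are assumptions for illustration and may not match the plugin's actual configuration.

```python
import json

# URL taken from the Context7 description.
CONTEXT7_URL = "https://mcp.context7.com/mcp"


def add_remote_server(config: dict, name: str, url: str) -> dict:
    """Hypothetical helper: return a copy of config with one remote server added."""
    # Assumption: the client reads a "mcpServers" map keyed by server name.
    servers = dict(config.get("mcpServers", {}))
    # Assumption: a remote entry needs only a transport type and a URL,
    # so there is no local command (such as npx) to launch.
    servers[name] = {"type": "http", "url": url}
    return {**config, "mcpServers": servers}


# "context7" is a hypothetical entry name.
config = add_remote_server({}, "context7", CONTEXT7_URL)
print(json.dumps(config, indent=2))
```

The entry holds no credentials, since authentication with Context7 happens when you are prompted.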

Code Simplifier

Agent that simplifies and refines code for clarity, consistency, and maintainability while preserving functionality

Playwright

Microsoft's MCP server for browser automation and end-to-end testing. Enables Claude to interact with web pages, take screenshots, fill forms, click elements, and run automated browser testing workflows.