Fullstory

Product analytics with receipts. Build segments, compute metrics, and analyze conversions from your Fullstory behavioral data, then pull the real sessions that back up the numbers.

See what actually happened behind every number.

Fullstory MCP gives Claude both halves of product investigation: (1) analytics to size a problem and (2) session replay to see why it happened.

Ask where checkout is leaking, why a metric moved, or how to reproduce a bug. Claude discovers your pages and elements, computes the metric or funnel, and opens the sessions behind the drop. Every answer links to Fullstory, so you can check the work in one click.

Analytics tools give you numbers; error logs catch only code exceptions.

Fullstory shows what users actually experienced - including silent failures that never threw an error - so "conversion dropped 12%" becomes "the coupon field fails 5x more for logged-out users."
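To show the arithmetic behind a finding like "5x more," here is a minimal sketch that compares failure rates across two segments. It assumes each coupon attempt is already labeled with a segment and an outcome. The function name, segment labels, and counts are hypothetical, chosen only to produce a 5x ratio; this is not Fullstory's API or data.

```python
from collections import Counter


def failure_rates(attempts):
    """Return failures / attempts per segment (hypothetical helper)."""
    totals, failures = Counter(), Counter()
    for segment, failed in attempts:
        totals[segment] += 1
        failures[segment] += int(failed)
    return {segment: failures[segment] / totals[segment] for segment in totals}


# Assumption: made-up (segment, failed) pairs for the coupon field.
attempts = (
    [("logged_out", True)] * 20 + [("logged_out", False)] * 80
    + [("logged_in", True)] * 8 + [("logged_in", False)] * 192
)

rates = failure_rates(attempts)
ratio = rates["logged_out"] / rates["logged_in"]
print(f"{ratio:.1f}x")  # 5.0x
```

Rates matter more than raw counts here: 20 failures against 8 looks like a 2.5x gap, but 20% against 4% is 5x once each segment's traffic is accounted for.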

Because every answer links to the proof, you can give Claude a standing job as a scheduled task:

(1) Silent-failure watch. Checks key flows hourly for frustration signals with no logged error and flags anything new.

(2) Bug scoping. Opens the session behind a new ticket, diffs the screen at the moment it broke, and counts how many other users hit the same bug.

(3) Opportunity engine. Compares converters with drop-offs every Monday and ranks fixes by the number of users each would recover.
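The logic behind the silent-failure watch and the opportunity engine could look roughly like the sketch below. It assumes sessions are plain lists of (kind, target) events, and it estimates users recovered as users affected times the conversion gap. The event kinds, selectors, helper names, numbers, and that scoring formula are all assumptions for illustration, not Fullstory's method.

```python
# Assumption: hypothetical event kind labels.
FRUSTRATION = {"rage_click", "dead_click"}
ERRORS = {"console_error", "network_error"}


def new_silent_failures(sessions, already_flagged):
    """Targets with frustration in error-free sessions, minus known ones."""
    found = set()
    for events in sessions.values():
        if any(kind in ERRORS for kind, _ in events):
            continue  # an error was logged, so this failure is not silent
        found.update(target for kind, target in events if kind in FRUSTRATION)
    return found - already_flagged


def rank_fixes(issues):
    """Sort issues by estimated users recovered, largest first."""
    # Assumption: a fix lifts affected users to the unaffected conversion rate.
    scored = [
        (name, round(users_hit * max(0.0, rate_unaffected - rate_affected)))
        for name, users_hit, rate_affected, rate_unaffected in issues
    ]
    return sorted(scored, key=lambda pair: pair[1], reverse=True)


# Assumption: made-up sessions and issue statistics.
sessions = {
    "s1": [("rage_click", "#apply-coupon")],
    "s2": [("dead_click", "#pay"), ("network_error", "/charge")],
    "s3": [("dead_click", "#shipping")],
}
fresh = new_silent_failures(sessions, already_flagged={"#shipping"})
ranking = rank_fixes([
    ("address lookup", 3000, 0.45, 0.50),
    ("coupon field", 1000, 0.30, 0.50),
])
print(fresh)    # {'#apply-coupon'}
print(ranking)  # [('coupon field', 200), ('address lookup', 150)]
```

Weighting by the conversion gap lets an issue that reaches fewer users but hurts them more rank first. The gap is a correlation, so the estimate is best read alongside the sessions behind it.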

What Claude can do:

(1) Map a session, then zoom to the moment. Read a compact timeline first, then jump to the timestamp where things broke and pull the screenshot, DOM, and before/after screen diff. Fetching detail only for that moment keeps context light.

(2) Review sessions at scale. Sessions load as compact structured data, so Claude can read dozens of replays in one run and surface why users gave up.

(3) Build segments, metrics, and funnels in your own words. Discover your pages, elements, and events so questions map to your product.

(4) Compute on demand. Run counts, rates, trends, funnels, journeys, dashboards, and friction breakdowns by device, browser, geography, or user property.
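As a rough picture of what a funnel broken down by device computes, here is a minimal sketch that counts sessions reaching each step in order and keeps the IDs of those that dropped off. The step names, session shape, sample data, and strict-order rule are assumptions; this is not how the build_funnel or compute_funnel tools are called or implemented.

```python
def funnel_by_device(sessions, steps):
    """Per-device counts for each step, plus session IDs lost at each step."""
    counts = {}
    dropped = {step: [] for step in steps}
    for session_id, (device, events) in sessions.items():
        reached = counts.setdefault(device, [0] * len(steps))
        # Membership tests consume the iterator, so steps must occur in order.
        remaining = iter(events)
        for index, step in enumerate(steps):
            if step not in remaining:
                dropped[step].append(session_id)
                break
            reached[index] += 1
    return counts, dropped


# Assumption: made-up sessions as id -> (device, ordered page events).
sessions = {
    "s1": ("desktop", ["cart", "shipping", "pay"]),
    "s2": ("mobile", ["cart", "shipping"]),
    "s3": ("mobile", ["cart"]),
    "s4": ("desktop", ["shipping", "cart"]),  # out of order: lost at shipping
}
counts, dropped = funnel_by_device(sessions, ["cart", "shipping", "pay"])
print(counts)   # {'desktop': [2, 1, 1], 'mobile': [2, 1, 0]}
print(dropped)  # {'cart': [], 'shipping': ['s3', 's4'], 'pay': ['s2']}
```

Keeping the dropped session IDs next to the counts is what connects a number to the replays that explain it.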

Fullstory autocaptures clicks, page views, form inputs, console and network errors, and frustration signals (rage clicks and dead clicks), so many questions need no instrumentation at all.
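To illustrate how a frustration signal can be derived from raw clicks alone, this sketch flags rage clicks with a sliding time window per element. The function name, selectors, and thresholds (three clicks within one second) are assumptions; Fullstory's own detection rules may differ.

```python
from collections import defaultdict, deque


def rage_clicked(clicks, min_clicks=3, window_ms=1000):
    """Elements clicked min_clicks times within window_ms (assumed thresholds)."""
    recent = defaultdict(deque)  # element -> timestamps inside the window
    flagged = set()
    for timestamp, element in sorted(clicks):
        window = recent[element]
        window.append(timestamp)
        # Discard clicks older than the window relative to this click.
        while timestamp - window[0] > window_ms:
            window.popleft()
        if len(window) >= min_clicks:
            flagged.add(element)
    return flagged


# Assumption: made-up (milliseconds, element) clicks from one session.
clicks = [
    (0, "#apply"), (250, "#apply"), (600, "#apply"),
    (1000, "#next"), (4000, "#next"), (9000, "#next"),
]
flagged = rage_clicked(clicks)
print(flagged)  # {'#apply'}
```

Both elements receive three clicks, but only the rapid burst is flagged.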

Tools

  • build_dashboard
  • build_funnel
  • build_journey
  • build_metric
  • build_multi_metric
  • build_segment
  • compute_dashboard
  • compute_funnel
  • compute_journey
  • compute_metric
  • discover_groups
  • discover_org_context
  • get_dashboard
  • get_funnel
  • get_funnel_sessions
  • get_journey
  • get_managed_funnels
  • get_metric
  • get_multi_metric_sessions
  • get_opportunities
  • get_opportunity
  • get_opportunity_stats
  • get_pages
  • get_segment

Only use plugins from developers you trust. Anthropic does not control which tools developers make available and cannot verify that they will work as intended or that they won’t change.
