Function Health

Lab test insights, health answers, nutrition plans

Function members can securely view lab test results, ask health questions, and get nutrition plans. Function includes 160+ lab tests per year to monitor 1,000+ diseases, help uncover possible causes of unexplained symptoms, and create a roadmap for feeling your best. Tests cover your heart, hormones, thyroid, liver, kidneys, toxins, nutrients, inflammation, autoimmunity, immunity, and more.

Tools

  • Health Summary
  • Biomarkers
  • Health Action Plan / Meal Plan

Only use plugins from developers you trust. Anthropic does not control which tools developers make available and cannot verify that they will work as intended or that they won’t change.

Strava

Analyze, summarize, and explore your Strava data

Alma

Your nutrition data, inside every Claude conversation

HealthEx

Connect your health records for personalized insights

Health Data Avatar (HDA)

Your complete health history, structured for Claude

Beckett

Save what you work on with Claude as projects, checklists, reminders, and more. Plan your week, organize notes, save recipes, build meal plans and grocery lists, or track your workouts. Open everything in Beckett on your phone or computer and keep working on it with Claude.

Elfcare

Explore your Elfcare test results
