Functionize MCP

Connects Claude to the hosted Functionize MCP server and bundles skills for using it effectively: test authoring, session management, and agent-orchestration workflows.

What’s included

  • Functionize: Connects to mcp.functionize.com

  • functionize: Operate and reference the Functionize Agentic Studio test platform and its conversational agent session. Activate whenever the user mentions Functionize, the Functionize agent session, the agent-sessi…
  • functionize-prompting

Other plugins

Atlassian

Auto-connect

Search, read and update Jira, Confluence, Bitbucket, Loom and other Atlassian apps with your existing Atlassian permissions.

Supabase

Auto-connect

Manage databases, authentication, and storage.

Vercel

Auto-connect

Analyze, debug, and manage projects and deployments.

Linear

Auto-connect

Manage issues, projects, and team workflows in Linear.

Netlify

Create, deploy, manage, and secure websites on Netlify.

Superpowers

Core skills library for Claude Code: test-driven development (TDD), debugging, collaboration patterns, and proven techniques.
