Fund Admin

Fund administration and finance operations skills: general ledger (GL) reconciliation, break tracing, accruals, roll-forwards, variance commentary, and net asset value (NAV) tie-out

What’s included

  • accrual-schedule: Build the period-end accrual schedule. For each accrual, compute the entry, cite the support, and draft the journal entry (JE). Use during month-end close; the JE is a draft for controller approval, not a posting.
  • break-trace: Root-cause a reconciliation break to its source transaction or posting. Follow the audit trail from the break row back to the originating entry on each side, and state what differs and why. Use after…
  • gl-recon: Reconcile the general ledger to a subledger for a trade date or period. Match at the position or transaction level, surface breaks, and classify each break by likely cause. Use for daily or month-end recon…
  • nav-tieout: Tie a limited partner (LP) statement to the fund's NAV pack. Recompute the LP's capital account from the NAV components and flag any line that doesn't agree. Use before LP statements are distributed.
  • roll-forward: Build a roll-forward schedule for a balance-sheet account: beginning balance plus activity less reversals equals ending balance, with each component tied to the GL. Use for month-end close packages and a…
  • variance-commentary: Write flux commentary for every P&L and balance-sheet line over threshold, comparing current vs. prior period and vs. budget, with the driver explained from underlying activity. Use for the month-end close packa…
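
The accrual-schedule steps (compute, cite support, draft the JE) can be pictured with a minimal sketch. It assumes a straight-line daily accrual on a 365-day year; that convention, the function and class names, the account names, and the amounts are all hypothetical and are not the skill's own logic.

```python
from dataclasses import dataclass
from datetime import date
from decimal import ROUND_HALF_UP, Decimal


@dataclass(frozen=True)
class DraftJE:
    """Hypothetical journal entry record awaiting controller approval."""
    debit_account: str
    credit_account: str
    amount: Decimal
    support: str
    status: str = "DRAFT"  # nothing in this sketch posts the entry


def draft_accrual(annual_amount: Decimal, start: date, end: date,
                  expense_account: str, liability_account: str,
                  support: str) -> DraftJE:
    # Assumption: straight-line daily accrual, 365-day year, both dates inclusive.
    days = (end - start).days + 1
    amount = (annual_amount * days / 365).quantize(
        Decimal("0.01"), rounding=ROUND_HALF_UP
    )
    # Debit the expense, credit the accrued liability, and keep the citation.
    return DraftJE(expense_account, liability_account, amount, support)


# Hypothetical inputs: 31 days of a 36,500 annual fee.
je = draft_accrual(Decimal("36500"), date(2025, 1, 1), date(2025, 1, 31),
                   "Audit fee expense", "Accrued liabilities",
                   "engagement letter (placeholder)")
print(je.amount, je.status)  # 3100.00 DRAFT
```

Decimal is used instead of float so that cent-level rounding is explicit.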
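
One way to read the break-trace description is as a walk up a chain of parent links on each side, followed by a field-by-field comparison of the two originating entries. This sketch assumes every entry stores the ID of its source entry; the `source` field, the IDs, the helper names, and the values are invented for illustration.

```python
def trace_to_origin(entries: dict, entry_id: str) -> list:
    """Follow hypothetical 'source' links until an entry has no parent."""
    path = [entry_id]
    while (parent := entries[path[-1]]["source"]) is not None:
        if parent in path:  # guard against a circular audit trail
            raise ValueError(f"cycle in audit trail at {parent}")
        path.append(parent)
    return path


def differing_fields(left: dict, right: dict) -> dict:
    """Return {field: (left value, right value)} for fields that disagree."""
    keys = sorted((left.keys() | right.keys()) - {"source"})
    return {k: (left.get(k), right.get(k))
            for k in keys if left.get(k) != right.get(k)}


# Hypothetical audit trails for the two sides of one break.
gl_trail = {
    "GL-2": {"source": "GL-1"},
    "GL-1": {"source": None, "quantity": 100, "price": "10.50"},
}
sub_trail = {
    "SL-1": {"source": None, "quantity": 100, "price": "10.05"},
}

gl_path = trace_to_origin(gl_trail, "GL-2")
sub_path = trace_to_origin(sub_trail, "SL-1")
diff = differing_fields(gl_trail[gl_path[-1]], sub_trail[sub_path[-1]])
print(diff)  # {'price': ('10.50', '10.05')}
```

The comparison states what differs; explaining why it differs still takes a look at the source documents.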
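
The match, surface, and classify flow of gl-recon might look roughly like this at the transaction level. It is a sketch that assumes both sides share a unique transaction ID; the one-cent tolerance, the break labels, and the data are assumptions, not the skill's actual rules.

```python
from decimal import Decimal


def reconcile(gl: dict, subledger: dict,
              tolerance: Decimal = Decimal("0.01")) -> list:
    """Return (id, hypothetical cause label, GL minus subledger) per break."""
    breaks = []
    # Take the union of IDs so one-sided items surface as breaks too.
    for key in sorted(gl.keys() | subledger.keys()):
        if key not in subledger:
            breaks.append((key, "missing in subledger", gl[key]))
        elif key not in gl:
            breaks.append((key, "missing in GL", -subledger[key]))
        else:
            diff = gl[key] - subledger[key]
            if abs(diff) <= tolerance:  # assumed tolerance: treat as matched
                continue
            # Equal magnitude with opposite sign suggests a flipped debit/credit.
            cause = ("sign reversal" if gl[key] == -subledger[key]
                     else "amount mismatch")
            breaks.append((key, cause, diff))
    return breaks


# Hypothetical balances keyed by transaction ID.
gl = {"T1": Decimal("100.00"), "T2": Decimal("250.00"),
      "T3": Decimal("75.00"), "T4": Decimal("-40.00")}
subledger = {"T1": Decimal("100.00"), "T2": Decimal("245.00"),
             "T4": Decimal("40.00"), "T5": Decimal("10.00")}

breaks = reconcile(gl, subledger)
for key, cause, diff in breaks:
    print(key, cause, diff)
```

With these inputs T1 matches, while T2 through T5 each land in a different break category.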
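
For nav-tieout, the core check is to rebuild the capital account independently and compare it line by line with the statement. The sketch assumes a simple pro-rata allocation of fund net income and ignores fee, carry, and waterfall terms; the line names, ownership share, and figures are hypothetical.

```python
from decimal import Decimal


def expected_capital_account(opening: Decimal, contributions: Decimal,
                             distributions: Decimal, fund_net_income: Decimal,
                             share: Decimal) -> dict:
    # Assumption: income is allocated pro rata by a single ownership share.
    allocated = (fund_net_income * share).quantize(Decimal("0.01"))
    return {
        "opening": opening,
        "contributions": contributions,
        "distributions": distributions,
        "allocated_income": allocated,
        "closing": opening + contributions - distributions + allocated,
    }


def flag_lines(statement: dict, expected: dict) -> dict:
    """Return {line: statement minus expected} for lines that don't agree."""
    return {line: statement[line] - value
            for line, value in expected.items() if statement[line] != value}


# Hypothetical NAV components and a 10% share.
expected = expected_capital_account(Decimal("1000000"), Decimal("200000"),
                                    Decimal("50000"), Decimal("400000"),
                                    Decimal("0.10"))
# Hypothetical LP statement whose income allocation is 1,000 too high.
statement = {"opening": Decimal("1000000"), "contributions": Decimal("200000"),
             "distributions": Decimal("50000"),
             "allocated_income": Decimal("41000"),
             "closing": Decimal("1191000")}

flags = flag_lines(statement, expected)
print(sorted(flags))  # ['allocated_income', 'closing']
```

Comparing every line, not just the closing balance, shows where the difference enters and catches offsetting errors.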
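
The roll-forward identity (beginning balance plus activity less reversals equals ending balance) is short enough to write out directly. In this sketch the function name and amounts are assumptions, reversals are entered as positive numbers, and only the ending balance is tied to the GL rather than each component.

```python
from decimal import Decimal


def roll_forward(beginning: Decimal, activity: list, reversals: list,
                 gl_ending: Decimal) -> dict:
    """Hypothetical schedule: beginning + activity - reversals = ending."""
    total_activity = sum(activity, Decimal("0"))
    total_reversals = sum(reversals, Decimal("0"))  # assumed positive amounts
    ending = beginning + total_activity - total_reversals
    return {
        "beginning": beginning,
        "activity": total_activity,
        "reversals": total_reversals,
        "ending": ending,
        # A nonzero value means the schedule does not tie to the GL.
        "unreconciled": ending - gl_ending,
    }


# Hypothetical account: 12,000 + 3,000 + 1,500 - 2,000 = 14,500.
schedule = roll_forward(Decimal("12000"),
                        [Decimal("3000"), Decimal("1500")],
                        [Decimal("2000")],
                        gl_ending=Decimal("14500"))
print(schedule["ending"], schedule["unreconciled"])  # 14500 0
```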
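
Before variance-commentary can explain a driver, it has to pick the lines over threshold. A possible selection step, following the skill's rule that a line is flagged if its variance reaches the materiality threshold (the firm's provided value, or by default 5% of the line or a fixed floor, whichever is greater) or if it is on the "always comment" list (the 5,000 floor here is a placeholder, as are the names and figures):

```python
from decimal import Decimal

# Default threshold: 5% or a fixed floor, whichever is greater. The floor amount is hypothetical.
MIN_AMOUNT = Decimal("5000")
MIN_PCT = Decimal("0.05")
ALWAYS_COMMENT = {"Revenue", "Headcount cost", "Cash"}


def over_threshold(current: Decimal, base: Decimal) -> bool:
    change = abs(current - base)
    if change < MIN_AMOUNT:
        return False
    # With a zero base the percentage is undefined, so the amount test decides.
    return base == 0 or change / abs(base) >= MIN_PCT


def lines_needing_commentary(lines: dict) -> dict:
    """Map each flagged line to the comparisons that tripped the threshold."""
    flagged = {}
    for name, (current, prior, budget) in lines.items():
        hits = [label for label, base in (("prior", prior), ("budget", budget))
                if over_threshold(current, base)]
        if hits or name in ALWAYS_COMMENT:
            flagged[name] = hits
    return flagged


# Hypothetical (current, prior period, budget) amounts.
lines = {
    "Management fees": (Decimal("120000"), Decimal("100000"), Decimal("118000")),
    "Custody fees": (Decimal("10500"), Decimal("10000"), Decimal("10200")),
}
flagged = lines_needing_commentary(lines)
print(flagged)  # {'Management fees': ['prior']}
```

Taking the greater of the two keeps small-dollar swings and immaterial moves on large balances out of the commentary, unless the line is on the "always comment" list.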

Small Business

Pre-built small-business workflows to help you run and grow your business. Supports most of the tools you already use. You approve every step that touches money or customers. Install it, then ask Claude to help you get onboarded.

Stripe

Payment processing and financial infrastructure tools

Notion

Auto-connect

Connect your Notion workspace to search, update, and power workflows across tools

Supabase

Auto-connect

Manage databases, authentication, and storage

Cloudflare

Build websites and applications, and manage your Cloudflare account

Airtable

Bring your structured data to Claude
