Fundraise Up for Donors
Give to a nonprofit without leaving the conversation
Fundraise Up for Donors gives your AI assistant access to nonprofits on the Fundraise Up platform. Name an organization or describe a cause. The assistant finds the nonprofit, lists its active campaigns, and initiates a donation through the nonprofit's own Fundraise Up checkout.
Tools
- confirm_donation_session
- create_donation_session
- get_campaigns
- get_donation_session_status
- get_organizations
- search_campaigns_by_intent
- update_donation_session
Only use plugins from developers you trust. Anthropic does not control which tools developers make available and cannot verify that they will work as intended or that they won’t change.



