Fundraise Up for Organizations

Turn your fundraising data into actionable insights, right in your AI chat

Bring your fundraising into the conversation. Fundraise Up connects your AI assistant to your organization's fundraising data, so you can explore results, understand your donors, and spot opportunities without exporting spreadsheets or switching between dashboards.

Get a quick fundraising pulse check or dig into the details. Compare giving across periods, discover your top supporters, track recurring giving and retention, and see which campaigns, countries, and traffic sources drive donations. Explore fundraising results, measure the contribution of Fundraise Up's AI features, and follow donations made or referred by AI assistants. From a leadership briefing to a closer look at a single donation, start with a question and build from there.

Tools

  • get_campaign
  • get_company_info
  • get_donation
  • get_donations
  • get_donations_stats
  • get_insights_agentic_giving
  • get_insights_breakdown
  • get_insights_day_time
  • get_insights_elements
  • get_insights_fundraisers
  • get_insights_performance
  • get_insights_retention
  • get_insights_timeseries
  • get_insights_url
  • get_insights_utm
  • get_recurring_plan
  • get_recurring_plans
  • get_recurring_plans_stats
  • get_supporter
  • get_supporters
  • get_supporters_stats
  • search_campaigns
  • search_designations
  • search_subaccounts

Only use plugins from developers you trust. Anthropic does not control which tools developers make available and cannot verify that they will work as intended or that they won’t change.

Other plugins

Jotform

Create forms, surveys, and quizzes, and analyze submissions.

Jotform App Builder

Build and manage no-code apps with AI. Create CRM apps, event apps, school apps, and internal tools. Customize layouts, automate workflows, and publish and share apps.

Military and Veteran Family Assistant

An assistant to help military and veteran families find and access resources.

Salesforce

Sell, serve, and operate at scale with Salesforce.

Blackthorn Forge MCP for Native Salesforce Event Management

Blackthorn's MCP server for Salesforce events: over 100 tools to create, query, and report on events, attendees, tickets, sessions, forms, and email campaigns, live against your org.

Community Funding NZ

Search 380+ New Zealand community grant funders, with deadlines, priorities and application questions, so your AI can find funders and draft applications.
