Funnel

Cross-channel marketing analytics across 600+ connectors

Funnel brings all your marketing data, semantics, and business context to Claude in one trusted integration covering Google Ads, Facebook Ads (Meta), TikTok Ads, LinkedIn Ads, Google Analytics, Microsoft Advertising (Bing Ads), Shopify, HubSpot, and 600+ other platforms.

Ask questions like "Compare my spend, CPA, ROAS, and revenue across all my marketing channels in the last 6 months", "How am I pacing towards my budget and revenue target?", or "Which campaigns generated the most HubSpot pipeline?" and get the answers right where you work.
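
To show the arithmetic behind the channel comparison and pacing questions, here is a minimal sketch, assuming the common definitions CPA = spend / conversions and ROAS = revenue / spend, and assuming linear pacing across the period. ChannelRow, compare_channels, pacing, and the sample figures are hypothetical; they are not Funnel's data model, tools, or metric definitions.

```python
from dataclasses import dataclass


@dataclass
class ChannelRow:
    # Hypothetical record shape, not Funnel's data model.
    channel: str
    spend: float
    conversions: int
    revenue: float


def compare_channels(rows):
    """Hypothetical helper: total each channel, then derive CPA and ROAS."""
    totals = {}
    for row in rows:
        t = totals.setdefault(
            row.channel, {"spend": 0.0, "conversions": 0, "revenue": 0.0}
        )
        t["spend"] += row.spend
        t["conversions"] += row.conversions
        t["revenue"] += row.revenue
    for t in totals.values():
        # Assumed definitions; None marks an undefined ratio (zero denominator).
        t["cpa"] = t["spend"] / t["conversions"] if t["conversions"] else None
        t["roas"] = t["revenue"] / t["spend"] if t["spend"] else None
    return totals


def pacing(actual, target, days_elapsed, days_in_period):
    """Hypothetical helper: actual divided by the linearly prorated target."""
    expected = target * days_elapsed / days_in_period
    return actual / expected  # above 1.0 means ahead of the prorated target


# Made-up sample figures for illustration only.
rows = [
    ChannelRow("Google Ads", 100.0, 4, 300.0),
    ChannelRow("Google Ads", 300.0, 6, 900.0),
    ChannelRow("TikTok Ads", 200.0, 0, 0.0),
]
report = compare_channels(rows)
print(report["Google Ads"]["cpa"], report["Google Ads"]["roas"])  # 40.0 3.0
print(pacing(6000, 10000, 15, 30))  # 1.2
```

The sketch computes each ratio from summed totals rather than averaging per-row ratios, so a small row does not count as much as a large one.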

Tools

  • get_dimension_values
  • get_workspace_context
  • list_workspaces
  • load_workspace
  • prepare_data
  • query_data
  • mutate_fields
  • apply_field_mutation
  • list_guides
  • search_fields
  • search_tools
  • measurement_list_accounts_and_partitions
  • measurement_get_performance_report
  • measurement_list_performance_channels_and_sources
  • measurement_get_source_saturation_curve
  • measurement_get_forecast_model_accuracy
  • measurement_list_forecast_channels
  • measurement_run_forecast_what_if
  • measurement_list_media_plans
  • measurement_get_media_plan
  • measurement_get_media_plan_run_status
  • measurement_get_media_plan_projected_results
  • measurement_compare_media_plans
  • measurement_create_media_plan

Only use plugins from developers you trust. Anthropic does not control which tools developers make available and cannot verify that they will work as intended or that they won’t change.

Metricool Social Media Management

Schedule posts, analyze, and manage social media with AI

By Metricool

Windsor.ai

Instagram, Meta Ads, Google Ads, Google Analytics, Google Search Console, Google Business Profile, YouTube, TikTok, LinkedIn & 350+ sources. Report on them and manage ads and posts.

By Windsor.ai

Windsor.ai for Social Media

Analyze and post organic social content across Instagram, Facebook, TikTok, YouTube, LinkedIn, Threads, and Google Business Profile. Reply to comments and reviews, and update videos and listings.

By Windsor.ai

Supermetrics Marketing Analytics

Analyze & manage ad campaigns & social. PPC, SEO, ecommerce & social media analytics. Google Ads, Meta Ads, Facebook Ads, TikTok Ads, LinkedIn Ads, Instagram, Google Analytics, Search Console & more.

By Supermetrics

Buffer

Plan, schedule and analyze your social media posts

By Buffer

Klaviyo

Report, strategize & create with real-time Klaviyo data

By Klaviyo
