FXMacroData

Official economic data, release calendars and actual release times, with source-linked charts, release replays and FX backtests.

What’s included

  • Fxmacrodata: Connects to mcp.fxmacrodata.com

  • fxmacrodata: Use FXMacroData tools for currency pairs, FX spot rates, central-bank policy rates, CPI/inflation, GDP, jobs data, bond yields, commodities, COT positioning, FX sessions and economic release calendars…
  • macro-evidence: Research macro releases, currency drivers, policy curves and positioning using FXMacroData tools and explicit source evidence. Use for macro briefs, release context and comparative currency research.
  • research-provenance: Preserve source, revision and publication-time evidence in macroeconomic research. Use when comparing releases, reviewing forecasts, studying historical availability or producing sourced research tabl…
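
Preserving revision and publication-time evidence makes it possible to ask which figure was actually available at a given moment. Here is a minimal sketch of such a point-in-time lookup, assuming each revision is stored as its own record. `Vintage`, its fields, `value_as_of` and the sample values are hypothetical and are not part of the FXMacroData tools.

```python
from dataclasses import dataclass
from datetime import datetime, timezone
from typing import Iterable, Optional


@dataclass(frozen=True)
class Vintage:
    """Hypothetical record: one published version of a data point."""
    period: str             # reference period the value describes
    value: float
    published_at: datetime  # when this version became public
    source: str


def value_as_of(vintages: Iterable[Vintage], period: str,
                as_of: datetime) -> Optional[Vintage]:
    """Hypothetical helper: latest version of `period` published by `as_of`."""
    known = [v for v in vintages
             if v.period == period and v.published_at <= as_of]
    # Returns None when nothing had been published yet.
    return max(known, key=lambda v: v.published_at, default=None)


# Placeholder values, not real data: a first print and a later revision.
history = [
    Vintage("P1", 2.0, datetime(2000, 1, 10, tzinfo=timezone.utc), "example-source"),
    Vintage("P1", 2.5, datetime(2000, 2, 10, tzinfo=timezone.utc), "example-source"),
]

# Between the two publication times, only the first print was known.
mid_january = value_as_of(history, "P1", datetime(2000, 1, 20, tzinfo=timezone.utc))
print(mid_january.value)  # prints 2.0
```

Filtering on publication time rather than reference period keeps later revisions from leaking into a forecast review or backtest.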

  • /connection-check: Check the hosted FXMacroData connection and the no-key USD catalogue
  • /currency-context: Research currency history alongside policy, curves, positioning and commodity context
  • /macro-brief: Build a sourced macro brief from available releases and indicator history
  • /macro-research: Route a macro research question through available FXMacroData tools with provenance
  • /pair-brief: Get a macro view of an FX pair covering rate differential, inflation gap, spot and upcoming event risk
  • /release-context: Review scheduled macro releases and recent publication or revision changes
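
The rate differential and inflation gap mentioned for /pair-brief can be sketched as simple differences between the two currencies' figures. This assumes a base-minus-quote sign convention, policy rates for the rate leg and year-over-year CPI for the inflation leg; the command itself may define them differently. `MacroSnapshot`, `pair_gaps` and the sample values are hypothetical.

```python
from dataclasses import dataclass


@dataclass(frozen=True)
class MacroSnapshot:
    """Hypothetical inputs for one currency, both in percent."""
    policy_rate_pct: float
    cpi_yoy_pct: float


def pair_gaps(base: MacroSnapshot, quote: MacroSnapshot) -> dict:
    """Hypothetical helper returning gaps in percentage points.

    Assumption: each gap is the base currency's value minus the quote's.
    """
    return {
        "rate_differential": base.policy_rate_pct - quote.policy_rate_pct,
        "inflation_gap": base.cpi_yoy_pct - quote.cpi_yoy_pct,
    }


# Placeholder values, not real data.
base_ccy = MacroSnapshot(policy_rate_pct=2.0, cpi_yoy_pct=2.5)
quote_ccy = MacroSnapshot(policy_rate_pct=4.5, cpi_yoy_pct=3.0)

gaps = pair_gaps(base_ccy, quote_ccy)
print(gaps)  # prints {'rate_differential': -2.5, 'inflation_gap': -0.5}
```

Under this convention, a negative rate differential means the quote currency carries the higher policy rate.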

Other plugins

Stripe

Payment processing and financial infrastructure tools

Small Business

Pre-built small business workflows to help you run and grow your business. Supports a majority of the tools you already use. You approve every step that touches money or customers. Install and then ask Claude to help you get onboarded.

Vercel

Auto-connect

Analyze, debug, and manage projects and deployments

Context7

Up-to-date docs for LLMs and AI code editors

Equibles

Stock research on live market data: prices, options, financials, filings with line citations, earnings calls, 13F and insider ownership, screens and valuations, every figure dated and sourced.

LSEG

Price bonds, analyze yield curves, evaluate FX carry trades, value options, and build macro dashboards using LSEG financial data and analytics.
