Fysigo

18+ only. Run your Fysigo coaching practice from Claude through the Fysigo MCP connector: training programs, clients and assignments, member-entered peptide and supplement logs and schedules, sleep and recovery, workout logs, recipes, and products. You sign in to Fysigo once; Claude sees only what you can see in the app.

What’s included

  • Fysigo: Connects to app.fysigo.com

  • fysigo-mcp: 18+ only. Run a Fysigo coaching practice through the Fysigo MCP server. Use when the Fysigo tools are connected and a coach or member asks to build, change, assign, review or log a training program, f…

Notion

Auto-connect

Connect your Notion workspace to search, update, and power workflows across tools.

Granola

Auto-connect

The AI notepad for meetings, now in Claude. Ask about your notes, transcripts, and meeting context.

Zoom for Claude

Auto-connect

Search, recap, and act on your Zoom meetings.

Strava

Analyze, summarize, and explore your Strava data.

Small Business

Pre-built workflows to help you run and grow your small business. Supports most of the tools you already use. You approve every step that touches money or customers. Install it, then ask Claude to help you get onboarded.

Wispr Flow

Auto-connect

Your meetings, notes, and tasks from Wispr Flow, now available as native context for Claude.
