Fyxer

Search your inbox and draft replies in your voice

Ask questions across your inbox and meeting notes to surface action items, decisions, and key discussions. Pull up meeting summaries and transcripts. Describe what you want to say and get a reply drafted in your voice, ready to send.

Tools

  • search_context
  • find_recordings
  • search_meetings
  • get_recording
  • get_meeting
  • get_transcript
  • draft_email
  • resolve_person

Only use plugins from developers you trust. Anthropic does not control which tools developers make available and cannot verify that they will work as intended or that they won’t change.

Gmail

Draft replies, summarize threads, and search your inbox

By Google

Microsoft 365

Access SharePoint, OneDrive, Outlook, and Teams directly in Claude

By Anthropic

Slack

Auto-connect

Send messages, create canvases, and fetch Slack data

By Slack

Notion

Auto-connect

Connect your Notion workspace to search, update, and power workflows across tools

By Notion

Granola

Auto-connect

The AI notepad for meetings, now in Claude. Ask about your notes, transcripts, and meeting context.

By Granola

ClickUp

Auto-connect

Project management and collaboration for teams and agents

By ClickUp
