G2

Bring real buyer signals into AI workflows

The G2 MCP (Model Context Protocol) server brings real-time Buyer Intent data and review insights into AI workflows. It lets an AI assistant summarize in-market buyer research, competitive interest, and customer sentiment from the G2 platform. Teams can use it to automatically prioritize accounts, personalize outreach, inform messaging, and uncover market trends, turning trusted, first-party buyer data into action.

Tools

  • browse_competitive_intelligence
  • browse_product_buyer_intent
  • list_categories
  • list_my_products
  • list_product_reviews
  • list_products
  • show_category
  • show_product
  • show_product_review
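
As a rough illustration of how a client might invoke the tools listed above, here is a minimal sketch that builds an MCP "tools/call" request, which is a JSON-RPC 2.0 message. Only the tool names come from this listing. The helper build_tool_call is the example's own, and the arguments are left empty, since the listing does not give each tool's input schema. Transport and authentication are left out.

```python
import itertools
import json

# Tool names exactly as they appear in the listing.
G2_TOOLS = frozenset({
    "browse_competitive_intelligence",
    "browse_product_buyer_intent",
    "list_categories",
    "list_my_products",
    "list_product_reviews",
    "list_products",
    "show_category",
    "show_product",
    "show_product_review",
})

# Each JSON-RPC request gets its own id so responses can be matched to it.
_request_ids = itertools.count(1)


def build_tool_call(name, arguments=None):
    """Hypothetical helper: return an MCP tools/call request as a dict."""
    if name not in G2_TOOLS:
        raise ValueError(f"unknown tool: {name}")
    return {
        "jsonrpc": "2.0",
        "id": next(_request_ids),
        "method": "tools/call",
        "params": {"name": name, "arguments": arguments or {}},
    }


if __name__ == "__main__":
    # Arguments are left empty; fill them in from the tool's input schema.
    request = build_tool_call("list_product_reviews")
    print(json.dumps(request, indent=2))
```

In practice, a client would first send a "tools/list" request and read the real argument names from the input schema the server returns for each tool.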

Only use plugins from developers you trust. Anthropic does not control which tools developers make available and cannot verify that they will work as intended or that they won’t change.

Ample Computer

Website and app hosting that Claude runs for you: deploy websites, web apps and APIs, publish them online with a live URL, and add databases, file storage and servers.

By Ample Computer

ChartMogul

Analyze subscribers, recurring revenue, and churn

By ChartMogul

Google Drive

Search, read, and upload files instantly

By Google

Gmail

Draft replies, summarize threads, and search your inbox

By Google

Google Calendar

Manage your schedule and coordinate meetings effortlessly

By Google

Microsoft 365

Access SharePoint, OneDrive, Outlook, and Teams directly in Claude

By Anthropic
