GA4 Audit by Markifact

Audit Google Analytics 4 (GA4) in Claude. Markifact's GA4 Audit runs 58 checks on a GA4 property, covering settings, retention, attribution, data streams, traffic quality, events, key events, ecommerce, integrations, and personal data in URLs. It scores each check Pass, Evaluate, or Fail, and fixes what it can once you approve.
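
A minimal sketch of how one such check, personal data in URLs, could map to the three scores and hold its fix until approval. This is not Markifact's implementation: the function names, the email pattern, the suspect parameter names, and the scoring rules are all hypothetical.

```python
import re
from enum import Enum
from urllib.parse import parse_qsl, unquote, urlsplit


class Score(Enum):
    PASS = "Pass"
    EVALUATE = "Evaluate"
    FAIL = "Fail"


# Assumption: a simplified email pattern and an illustrative list of risky keys.
EMAIL = re.compile(r"[\w.+-]+@[\w-]+\.[\w.-]+")
SUSPECT_KEYS = {"email", "phone", "name"}


def check_personal_data(urls):
    """Hypothetical check: score a list of page URLs for personal data."""
    score = Score.PASS
    for url in urls:
        parts = urlsplit(url)
        # Decode first so that "%40" is matched as "@".
        if EMAIL.search(unquote(parts.path + "?" + parts.query)):
            return Score.FAIL
        # A suspicious key alone proves nothing, so leave it for a person to judge.
        pairs = parse_qsl(parts.query, keep_blank_values=True)
        if {key.lower() for key, _ in pairs} & SUSPECT_KEYS:
            score = Score.EVALUATE
    return score


def apply_fix(score, fix, approved):
    """Hypothetical gate: run fix() only for a failed check the user approved."""
    if score is Score.FAIL and approved:
        fix()
        return True
    return False


print(check_personal_data(["https://example.com/?page=2"]).value)  # Pass
print(check_personal_data(["https://example.com/?phone=5550100"]).value)  # Evaluate
print(check_personal_data(["https://example.com/?u=jane%40example.com"]).value)  # Fail
```

In this sketch, the middle score keeps ambiguous findings away from the fix step.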

Other plugins

Frontend Design

Frontend design skill for UI/UX implementation

Superpowers

Core skills library for Claude Code: TDD, debugging, collaboration patterns, and proven techniques

Code Review

Automated code review for pull requests using multiple specialized agents with confidence-based scoring
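
A sketch of confidence-based scoring: each issue is independently scored from 0 to 100, and only findings at or above the threshold (default 80) are kept. The `Finding` type and the sample findings are illustrative.

```python
from dataclasses import dataclass


@dataclass(frozen=True)
class Finding:
    """Hypothetical record of one issue reported by one review agent."""
    agent: str
    location: str
    issue: str
    confidence: int  # 0 to 100


def select_findings(findings, threshold=80):  # default threshold of 80
    # Drop low-confidence findings and list the strongest first.
    kept = [f for f in findings if f.confidence >= threshold]
    return sorted(kept, key=lambda f: f.confidence, reverse=True)


# Illustrative input from three hypothetical agents.
reports = [
    Finding("bugs", "app.py:10", "unchecked None", 90),
    Finding("style", "app.py:22", "long line", 40),
    Finding("security", "db.py:5", "SQL injection", 95),
]
print([f.issue for f in select_findings(reports)])  # ['SQL injection', 'unchecked None']
```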

Context7

Upstash's Context7 MCP server for up-to-date documentation lookup. Connects to Context7's hosted remote MCP server (https://mcp.context7.com/mcp) to pull version-specific documentation and code examples directly from source repositories into your LLM context. No local Node.js or npx is required. Authenticate with Context7 when prompted.
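
To show why no local runtime is needed, here is a minimal sketch of a client entry for a remote server: it holds a URL rather than a command to launch. Only the URL comes from the description above; the `mcpServers`, `type`, and `url` keys are assumptions about the client's config format, and the `context7` label and helper name are hypothetical.

```python
import json


def remote_server_config(name, url):
    """Hypothetical helper: describe a remote MCP server reached over HTTP."""
    # Assumption: the client reads an "mcpServers" map with "type" and "url" keys.
    # There is no command to run, so nothing is started on the local machine.
    return {"mcpServers": {name: {"type": "http", "url": url}}}


config = remote_server_config("context7", "https://mcp.context7.com/mcp")
print(json.dumps(config, indent=2))
```

The sketch stores no credentials, since authentication happens when Context7 prompts for it.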

Code Simplifier

Agent that simplifies and refines code for clarity, consistency, and maintainability while preserving functionality

Playwright

Microsoft's MCP server for browser automation and end-to-end testing. Lets Claude interact with web pages, take screenshots, fill in forms, click elements, and run automated browser tests.
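
As a rough illustration of how browser actions reach an MCP server, the sketch below builds the JSON-RPC `tools/call` requests for opening a page and taking a screenshot. It only constructs the messages and sends nothing. The tool names and arguments are assumptions to check against the server's own tool list, and the helper name and URL are hypothetical.

```python
import json


def tool_call(request_id, name, arguments):
    """Hypothetical helper: wrap one tool invocation in a JSON-RPC 2.0 request."""
    return {
        "jsonrpc": "2.0",
        "id": request_id,
        "method": "tools/call",
        "params": {"name": name, "arguments": arguments},
    }


# Assumption: these tool names and arguments match what the server advertises.
steps = [
    ("browser_navigate", {"url": "https://example.com"}),
    ("browser_take_screenshot", {}),
]

# Give each request a distinct id so responses can be matched to requests.
messages = [tool_call(i, name, args) for i, (name, args) in enumerate(steps, start=1)]
for message in messages:
    print(json.dumps(message))
```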