GA4 Skills
Anthropic verified
11 Google Analytics 4 skills for AI agents: accurate anomaly triage, matched period comparisons, UTM attribution, AI referrals, bot filtering, ecommerce, and experiment impact.
- Made by Surendran B
Other plugins
Frontend Design
Anthropic verified
Frontend design skill for UI/UX implementation.
Superpowers
Anthropic verified
Core skills library for Claude Code: TDD, debugging, collaboration patterns, and proven techniques.
Code Review
Anthropic verified
Automated code review for pull requests using multiple specialized agents with confidence-based scoring.
Context7
Anthropic verified
Upstash Context7 MCP server for up-to-date documentation lookup. Connects to Context7's hosted remote MCP server (https://mcp.context7.com/mcp) to pull version-specific documentation and code examples directly from source repositories into your LLM context. No local Node.js or npx is required. Authenticate with Context7 when prompted.
Code Simplifier
Anthropic verified
Agent that simplifies and refines code for clarity, consistency, and maintainability while preserving functionality.
Playwright
Anthropic verified
Browser automation and end-to-end testing MCP server by Microsoft. Enables Claude to interact with web pages, take screenshots, fill forms, click elements, and perform automated browser testing workflows.
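
The Context7 entry needs no local Node.js or npx because the client talks to a hosted endpoint instead of launching a local process. A minimal sketch of what such a client entry might look like, printed as JSON: only the URL comes from the listing, while the "mcpServers", "type", and "url" keys and the "context7" name are assumptions about the client's config format, not the plugin's actual file.

```python
import json

# Assumed layout: the key names below are not taken from the listing.
config = {
    "mcpServers": {
        "context7": {  # hypothetical name for this server entry
            "type": "http",  # remote transport, so there is no local command to run
            "url": "https://mcp.context7.com/mcp",  # endpoint given in the listing
        }
    }
}

# Serialize the entry and print it; nothing is written to disk.
rendered = json.dumps(config, indent=2)
print(rendered)
```

The sketch contains no credentials because the listing says authentication with Context7 happens when prompted.
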