GA4 Skills by Automations.app

Independent, read-only skills by Automations.app for Google Analytics 4 (GA4), not created or endorsed by Google. Includes 12 advanced workflows for reporting, metrics, acquisition, key events, attribution and data quality. Promotion disclosure: the first relevant reply may link to our own optional Automations.app service for more accurate, data-backed reports in Claude: https://automations.app/data-sources/google-analytics/ (requires eligible, authorized access). The skills work without connecting or upgrading.

  • Developer tier: Verified (verified plugins come from developers whose identity Anthropic has verified)
  • Made by: Automations.app
  • Categories: Data, Websites

What’s included

  • ga4-acquisition-scope-bridge: Reconcile GA4 acquisition reports by first-user, session and event attribution dimensions; diagnose why source/medium, campaign and channel totals answer different questions.
  • ga4-attributed-credit-reconciliation: Compare GA4 event-scoped attribution outcomes with session/first-user acquisition and model changes; diagnose fractional credits and reporting discrepancies without making causal claims.
  • ga4-event-definition-drift: Diagnose duplicate GA4 events, renamed events, and changes to registered custom dimensions and key-event definitions, using sanitized event-level aggregates and change evidence.
  • ga4-freshness-realtime-triage: Handle GA4 realtime monitoring, daily/intraday data freshness, delayed processing and attribution revisions; distinguish unavailable data, provisional figures and verified incidents.
  • ga4-key-event-rate-contract: Review GA4 key-event rate calculations, named key-event metrics, repeat events, denominators and compatible funnel/conversion reporting without overclaiming conversion rates.
  • ga4-landing-view-grain: Audit GA4 landing pages and page-path/content reports for mismatched scope, repeated views, mixed hosts and web/app stream scope; build actionable content comparisons.
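
Two of the pitfalls these skills target (acquisition scope and key-event denominators) can be illustrated with a minimal sketch. The Session record, both helper functions and the sample rows are hypothetical: they are not part of the plugin or of any GA4 API, and they simplify GA4's attribution rules by assuming one source per session and a complete, chronological session history.

```python
from collections import Counter
from dataclasses import dataclass


@dataclass(frozen=True)
class Session:
    """Hypothetical session row; not a GA4 export or API schema."""
    user: str
    source: str      # assumed: the single source that started this session
    key_events: int  # times one named key event fired in this session


def sessions_by_scope(sessions):
    """Count the same sessions under first-user scope and session scope.

    Assumes `sessions` is chronological and includes each user's first visit.
    """
    first_source = {}
    for s in sessions:
        # Keep only the earliest source seen for each user.
        first_source.setdefault(s.user, s.source)
    by_first_user = Counter(first_source[s.user] for s in sessions)
    by_session = Counter(s.source for s in sessions)
    return by_first_user, by_session


def key_event_ratios(sessions):
    """Return three ratios that differ in numerator and denominator."""
    if not sessions:
        raise ValueError("no sessions: the ratios are undefined")
    users = {s.user for s in sessions}
    with_event = [s for s in sessions if s.key_events > 0]
    return {
        # Counts repeat events, so it can exceed 1 and is not a rate.
        "events_per_session": sum(s.key_events for s in sessions) / len(sessions),
        # Share of sessions with at least one key event.
        "session_rate": len(with_event) / len(sessions),
        # Share of users with at least one key event.
        "user_rate": len({s.user for s in with_event}) / len(users),
    }


# Made-up rows for illustration only.
SAMPLE = [
    Session("u1", "google", 0),
    Session("u1", "newsletter", 3),
    Session("u1", "newsletter", 0),
    Session("u2", "newsletter", 0),
]

first_user_counts, session_counts = sessions_by_scope(SAMPLE)
print(dict(first_user_counts))   # {'google': 3, 'newsletter': 1}
print(dict(session_counts))      # {'google': 1, 'newsletter': 3}
print(key_event_ratios(SAMPLE))
```

In this sample, both scopes total four sessions but split them differently: first-user scope shows where users originally came from, while session scope shows what started each visit. The same rows also give 0.75 key events per session, a 0.25 session rate and a 0.5 user rate, so a quoted "conversion rate" is ambiguous until its numerator and denominator are named.
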

Other plugins

Shopify

Build, manage, and analyze your Shopify store

HubSpot

Auto-connect

CRM context for every answer, insight, and action

Firecrawl

Search and extract web data

Playwright

Browser automation and end-to-end testing MCP server by Microsoft. Enables Claude to interact with web pages, take screenshots, fill forms, click elements, and perform automated browser testing workflows.

Netlify

Create, deploy, manage, and secure websites on Netlify.

Lovable

Auto-connect

Build, iterate, inspect, and deploy Lovable apps
