Gabbiere

What the AI is doing, in plain words, under every action

  • Developer tier: Verified (verified plugins come from developers whose identity Anthropic has verified)
  • Made by: GLP Labs
  • Categories: Claude history

What’s included

register.tsx (Hook)

Other plugins

Productivity

Manage tasks, plan your day, and build up memory of important context about your work. Syncs with your calendar, email, and chat to keep everything organized and on track.

Enterprise Search

Search all of your company's tools in one place. Find anything across email, chat, documents, and wikis without switching between apps.

Lovable

Build, run, and grow real apps from Claude with Lovable. Bundles the official Lovable MCP server (remote, OAuth 2.1) with 13 skills, covering launch pages, a CRM filled with lookalike customers, research and hiring trackers, plain-language answers from an app's live database, a workspace security review, root-cause fixes shipped live, and turning an idea, spreadsheet, or Claude Design into a working app. Every skill asks before spending credits and before publishing.

Ralph Loop

Continuous, self-referential AI loops for interactive, iterative development, implementing the Ralph Wiggum technique. Runs Claude in a while-true loop with the same prompt until the task is complete.
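
A minimal sketch of such a loop, not the plugin's own code. It assumes progress persists outside the prompt (here, in a list standing in for a workspace), so resending the same prompt still moves the work forward. The names ralph_loop, run_agent, is_done, max_iterations, and fake_agent, the "DONE" marker, and the iteration cap are all hypothetical.

```python
from typing import Callable


def ralph_loop(
    prompt: str,
    run_agent: Callable[[str], str],  # hypothetical: one agent run
    is_done: Callable[[str], bool],   # hypothetical: completion check
    max_iterations: int = 20,         # assumption: a safety cap on runs
) -> int:
    """Send the same prompt until is_done accepts the output; return the run count."""
    iterations = 0
    while True:
        output = run_agent(prompt)  # the prompt never changes between runs
        iterations += 1
        if is_done(output):
            return iterations
        if iterations >= max_iterations:
            raise RuntimeError(f"not done after {iterations} iterations")


# Made-up workspace state that survives between runs.
todo = ["write parser", "add tests", "fix lint"]


def fake_agent(prompt: str) -> str:
    """Hypothetical stand-in for Claude: finishes one item per run."""
    if todo:
        todo.pop(0)
    return "WORKING" if todo else "DONE"


runs = ralph_loop("Finish the to-do list.", fake_agent, lambda out: out == "DONE")
print(runs)  # prints 3
```

The cap keeps the loop from running forever if the completion check never passes.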

Session Report

Generate an explorable HTML report of Claude Code session usage (tokens, cache efficiency, subagents, skills, and the most expensive prompts) from local ~/.claude/projects transcripts.

Project Artifact

Generate and publish a project status artifact: an opinionated, tabbed status page covering the overview and success criteria, the workstream sequence, and next steps, plus background, plan, risks and open questions, and a decisions FAQ when they earn a tab. The page is published via the built-in Artifact tool to a claude.ai page that is private by default and can be shared with teammates. Each artifact is backed by a per-project config, so 'refresh the artifact' re-gathers live state, redeploys to the same URL, and reports only the delta.
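
One way the refresh step could work, as a minimal sketch rather than the plugin's implementation. It assumes the config stores a fixed URL and the last published state as a flat workstream-to-status mapping. ProjectConfig, refresh, gather, publish, the example.com URL, and the sample statuses are all hypothetical.

```python
from dataclasses import dataclass, field
from typing import Callable


@dataclass
class ProjectConfig:
    """Hypothetical per-project config."""
    url: str  # stays fixed so every refresh redeploys to the same page
    last_state: dict = field(default_factory=dict)


def refresh(
    config: ProjectConfig,
    gather: Callable[[], dict],            # hypothetical: reads live state
    publish: Callable[[str, dict], None],  # hypothetical: redeploys the page
) -> dict:
    """Republish the full state and return only what differs from last time."""
    previous, current = config.last_state, gather()
    publish(config.url, current)
    config.last_state = current
    return {
        "added": sorted(current.keys() - previous.keys()),
        "removed": sorted(previous.keys() - current.keys()),
        "changed": {
            key: (previous[key], current[key])
            for key in sorted(previous.keys() & current.keys())
            if previous[key] != current[key]
        },
    }


# Placeholder URL and made-up statuses.
config = ProjectConfig("https://example.com/status", {"api": "active", "docs": "done"})
published = []  # records each URL that publish was called with
changes = refresh(
    config,
    lambda: {"api": "done", "docs": "done", "launch": "planned"},
    lambda url, state: published.append(url),
)
print(changes["changed"])  # prints {'api': ('active', 'done')}
```

The stored state is updated only after publish returns, so a failed deploy leaves the previous baseline in place for the next comparison.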
