Gadget Flow

Find gadgets and gifts for anyone on any budget. Filter by category, brand or use case, compare top picks side by side, share them, and read the latest from the Gadget Flow blog.

What’s included

  • Gadgetflow: Connects to thegadgetflow.com

  • compare-gadgets: Compare two to five Gadget Flow products side by side on price, availability, brand, site score and specifications. Use when someone asks to compare gadgets, asks "which is better", "X vs Y", or wants…
  • filter-gadgets: Narrow Gadget Flow products by budget, price range, category, brand, collection, use case, must-have features, availability, or current discount. Use when a shopper adds a budget, says "under", "betwe…
  • find-gadgets: Find gadgets, products or gift ideas on Gadget Flow, or read a Gadget Flow product page, review or blog guide. Use when someone asks to find a gadget or gift, asks what Gadget Flow has, asks about a p…
  • share-gadgets: Put Gadget Flow products, a comparison or a blog guide into a short list with Gadget Flow links that someone can copy and share with another person. Use when someone asks to share, send, forward or sa…

Google Drive

Search, read, and upload files instantly

Microsoft 365

Access SharePoint, OneDrive, Outlook, and Teams directly in Claude

Slack

Auto-connect

Send messages, create canvases, and fetch Slack data

Notion

Auto-connect

Connect your Notion workspace to search, update, and power workflows across tools

Atlassian

Auto-connect

Search, read, and update Jira, Confluence, Bitbucket, Loom, and other Atlassian apps with your existing Atlassian permissions

Linear

Auto-connect

Manage issues, projects, and team workflows in Linear
