Gainsight (CS)

Query, write back, and automate with real-time customer success (CS) data

Connect Claude directly to Gainsight CS to query customer health scores, renewal timelines, and product usage in natural language. Take action by updating records, managing Calls to Action (CTAs), logging activities, and building success plans, with changes written back to Gainsight. Power autonomous, multi-step workflows for risk escalation, renewal playbooks, quarterly business review (QBR) prep, and expansion plays. With unified, real-time context from Gainsight CS, your AI workflows can identify and execute actions across your entire book of business.

Tools

  • manage_cockpit_actions
  • manage_success_plan_actions
  • resolve_user
  • resolve_company
  • resolve_relationship
  • get_records
  • create_timeline_activity
  • fetch_timeline_activity_list
  • get_activity_types_config
  • get_object_metadata
  • get_picklist_values
  • fetch_cta_list
  • fetch_success_plan_list
  • run_query

Only use plugins from developers you trust. Anthropic does not control which tools developers make available and cannot verify that they will work as intended or that they won’t change.

Other plugins

HubSpot

Auto-connect

CRM context for every answer, insight, and action

monday.com

Auto-connect

Project management and CRM in monday.com, covering projects, tasks, portfolios, boards, workflows, milestones, dependencies, forms, dashboards, cross-project portfolio status, and critical paths.

Small Business

Pre-built workflows to help you run and grow your small business. Supports most of the tools you already use. You approve every step that touches money or customers. Install it, then ask Claude to help you get set up.

Atlassian

Auto-connect

Search, read, and update content in Jira, Confluence, Bitbucket, Loom, and other Atlassian apps with your existing Atlassian permissions.

Shopify

Build, manage, and analyze your Shopify store

Linear

Auto-connect

Manage issues, projects, and team workflows in Linear
