Gainsight (Customer Communities)

Ask your AI for the community insights you need

The Gainsight Community MCP (Model Context Protocol) server connects your Customer Community to Claude. Use natural language to surface unanswered questions, identify content gaps, and pull engagement trends. Review moderation queues, browse leaderboards, and audit community structure without waiting on a custom export. It's purpose-built for community managers who'd rather ask their AI than navigate multiple dashboards.

Tools

  • admin_community_structure
  • admin_moderation_overview
  • admin_recognition_overview
  • admin_user_overview
  • analytics_audience
  • analytics_community_health
  • analytics_content_performance
  • analytics_individual_user_profile
  • analytics_product_ideas
  • analytics_user_trends
  • search_analytics
  • search_discussions
  • search_unified

Only use plugins from developers you trust. Anthropic does not control which tools developers make available and cannot verify that they will work as intended or that they won’t change.

Other plugins

Google Cloud BigQuery

BigQuery: Advanced analytical insights for agents

By Google

Notion

Auto-connect

Connect your Notion workspace to search, update, and power workflows across tools

By Notion

Supabase

Auto-connect

Manage databases, authentication, and storage

By Supabase

Airtable

Bring your structured data to Claude

By Airtable

Cloudflare

Build websites and applications, and manage your Cloudflare account

By Cloudflare

Lovable

Auto-connect

Build, iterate, inspect, and deploy Lovable apps

By Lovable
