Gainsight (Staircase AI)

Power AI Workflows with Customer Context

Bring in live customer intelligence from Gainsight's Staircase AI, including customer sentiment, risk, engagement, and insights, so every answer, insight, and recommendation is grounded in real customer context.

Tools

  • staircase_query
  • staircase_fetch_evidence

Only use plugins from developers you trust. Anthropic does not control which tools developers make available and cannot verify that they will work as intended or that they won’t change.

Intercom

Access to Intercom data for better customer insights

Zoho Desk

Zoho Desk MCP for Customer Support Automation

Pylon

Search and manage Pylon support issues

Gainsight (CS)

Query, write back, and automate with real-time customer success (CS) data

Customer Support

Triage tickets, draft responses, escalate issues, and build your knowledge base. Research customer context and turn resolved issues into self-service content.

Intercom

Intercom integration for Claude Code. Search conversations, analyze customer support patterns, look up contacts and companies, and install the Intercom Messenger. Connect your Intercom workspace to get real-time insights from customer data.
