Gamma

Create presentations, docs, socials, and sites with AI

Turn ideas into presentations, documents, social media posts, and websites directly from Claude. Gamma generates designed content from prompts or notes, with smart layouts, customizable themes, and AI visuals. You can work in 60+ languages, control the tone and level of detail, and export to PDF or PPTX, all without leaving Claude.

Tools

  • generate
  • get_themes
  • get_folders

Only use plugins from developers you trust. Anthropic does not control which tools developers make available and cannot verify that they will work as intended or that they won’t change.

Other plugins

Adobe

Design, combine, and edit with Adobe pro tools

By Adobe Inc.

Miro

Access and create new content on Miro boards

By Miro

Google Drive

Search, read, and upload files instantly

By Google

Microsoft 365

Access SharePoint, OneDrive, Outlook, and Teams directly in Claude

By Anthropic

Canva

Auto-connect

Search, create, autofill, and export Canva designs

By Canva

Slack

Auto-connect

Send messages, create canvases, and fetch Slack data

By Slack
