GC AI

Work in your GC AI legal knowledge base from Claude: upload documents, run review playbooks, and ask questions grounded in your own files, all while acting as yourself.

What’s included

  • GC AI: Connects to app.gc.ai

  • ask: Ask a legal question grounded in the user's GC AI knowledge base, optionally against specific documents. Use for legal research, summarization, or Q&A over the user's own files, playbooks, and skills…
  • organize-matter: Group documents into a GC AI project (matter) so later review and questions are scoped to it. Use when the user is starting a new matter, deal, or case, or wants a set of files kept and worked on toge…
  • review-document: Review one or more documents against a GC AI playbook and summarize the findings. Use when the user wants a contract or document checked, redlined, or run through a review playbook in their GC AI know…

  • gc-ai-analyst: Autonomously runs a complete GC AI legal task end to end (upload documents, run a review playbook, or ask grounded questions) and reports back with cited findings. Use to delegate a full document-revi…

Google Drive

Search, read, and upload files instantly

Microsoft 365

Access SharePoint, OneDrive, Outlook, and Teams directly in Claude

Slack

Auto-connect

Send messages, create canvases, and fetch Slack data

Notion

Auto-connect

Connect your Notion workspace to search, update, and power workflows across tools

Atlassian

Auto-connect

Search, read, and update Jira, Confluence, Bitbucket, Loom, and other Atlassian apps with your existing Atlassian permissions

Vercel

Auto-connect

Analyze, debug, and manage projects and deployments
