Geekbot

Run standups and polls

Run async standups, team updates, check-ins, polls, and surveys, and get progress summaries in Slack and Microsoft Teams.

Geekbot is an assistant for Slack and Microsoft Teams that helps remote and hybrid teams automate standups, daily updates, team check-ins, status reports, and any kind of poll or survey (e.g., employee feedback, developer pulse, leadership trust).

Connect Geekbot to Claude to submit standup reports, answer daily check-ins, create polls and surveys, review team updates, read status reports, and summarize weekly recaps.

Geekbot lets engineering managers, people/HR managers, team leads, and remote teams make requests such as 'Collect team blockers', 'Monitor employee engagement', 'Run a pulse survey', and 'Submit my daily update'.

This feature requires a Geekbot paid plan.

Tools

  • create_out_of_office
  • create_poll
  • create_standup
  • delete_out_of_office
  • delete_report
  • edit_out_of_office
  • edit_report
  • get_current_user
  • get_poll_participation
  • get_poll_results
  • get_standup_participation
  • list_out_of_office
  • list_polls
  • list_reports
  • list_standups
  • list_team_members
  • post_report

Only use plugins from developers you trust. Anthropic does not control which tools developers make available and cannot verify that they will work as intended or that they won’t change.
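
Because the available tools can change, one cautious approach is to pin the tool names you have reviewed and ask for confirmation before anything else runs. The needs_approval helper and the constant in this minimal sketch are hypothetical and are not a Geekbot or Claude setting.

```python
# Tool names copied from the Geekbot tool list at review time.
REVIEWED_TOOLS = frozenset({
    "create_out_of_office", "create_poll", "create_standup",
    "delete_out_of_office", "delete_report",
    "edit_out_of_office", "edit_report",
    "get_current_user", "get_poll_participation", "get_poll_results",
    "get_standup_participation",
    "list_out_of_office", "list_polls", "list_reports",
    "list_standups", "list_team_members",
    "post_report",
})


def needs_approval(tool_name: str) -> bool:
    """Hypothetical check: return True unless the tool is reviewed."""
    # A new or renamed tool has not been reviewed.
    return tool_name not in REVIEWED_TOOLS


print(needs_approval("list_polls"))     # False
print(needs_approval("some_new_tool"))  # True
```

A check on names alone catches added or renamed tools, but it cannot detect a change in the behavior of a tool that keeps its name.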
