Gem

Access, analyze, and manage your Gem data in Claude

Connect Gem to Claude to work with your recruiting data directly in your conversations. With the Gem MCP (Model Context Protocol) server, you can use natural language to query hiring analytics, pull applications, rediscover past talent, and take bulk actions.

Tools

  • add_note_to_person
  • archive_project
  • archive_sequence
  • delete_widget
  • edit_project_enrollment
  • edit_sequence_enrollment
  • edit_sequence_stages
  • get_application
  • get_dashboard
  • get_job
  • get_metrics_catalog
  • get_opening
  • get_person
  • get_project
  • get_saved_report
  • get_sequence
  • get_sequence_tokens
  • get_tasks
  • get_widget
  • query_metrics
  • save_dashboard
  • save_project
  • save_sequence
  • save_widget

Only use plugins from developers you trust. Anthropic does not control which tools developers make available and cannot verify that they will work as intended or that they won’t change.

Other plugins

Shopify

Build, manage, and analyze your Shopify store

By Shopify

HubSpot

Auto-connect

CRM context for every answer, insight, and action

By HubSpot

monday.com

Auto-connect

Project management and CRM covering projects, tasks, portfolios, boards, workflows, milestones, dependencies, forms, dashboards, cross-project portfolio status, and critical paths.

By monday.com

[Retiring] Intuit QuickBooks

Retiring January 2027. Send QuickBooks invoices, estimates, and payment links; get reports, bills, customers, leads, payroll, benchmarks, and loans. Move to Intuit QuickBooks to keep working in Claude.

By Intuit QuickBooks

Apollo.io

Auto-connect

Find leads by hiring and funding signals, enrich contacts, and manage outreach sequences

By Apollo.io

Metaview

The AI platform for recruiting.

By Metaview
