Gemini

Connect AI assistants to live crypto markets, prediction markets, and your trading accounts, all through our secure, read-only plugin

Gemini MCP brings the Gemini digital-asset exchange directly into Claude. Through a single connection, your assistant gains real-time access to Gemini's public market data (live prices, tickers, order books, candles, and trade history across spot and derivatives) as well as prediction-market events and their tradable contracts. Ask a question in natural language and get grounded answers drawn straight from Gemini's APIs, with no copy-pasting, custom scripts, or manual data wrangling.
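
To give a rough sense of what happens behind a question like "What is Bitcoin trading at?", here is a minimal sketch of the kind of request an MCP client sends when it invokes a tool. The JSON-RPC 2.0 envelope and the tools/call method come from the Model Context Protocol, and gemini_get_ticker is one of the plugin's tools. The helper build_tool_call is this example's own, and the argument name and value are placeholders.

```python
import json


def build_tool_call(request_id, tool_name, arguments):
    """Hypothetical helper: wrap a tool invocation in an MCP tools/call request."""
    return {
        "jsonrpc": "2.0",        # MCP messages use JSON-RPC 2.0
        "id": request_id,        # lets the client match the response to this request
        "method": "tools/call",
        "params": {"name": tool_name, "arguments": arguments},
    }


# Placeholders: replace with an argument name and value from the tool's input schema.
request = build_tool_call(1, "gemini_get_ticker", {"<argument_name>": "<value>"})
print(json.dumps(request, indent=2))
```

Claude builds requests like this on your behalf. The actual argument names are whatever the server advertises in each tool's input schema through the protocol's tools/list method.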

For account-level insight, Gemini MCP adds secure, read-only access to your own trading data, including balances, positions, open and historical orders, account summaries, and trades. The server never stores your credentials or moves funds. The result is a safe, transparent bridge that lets AI assistants reason over both the market and your portfolio while keeping you firmly in control.
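
As one example of reasoning over market and account data together, the sketch below values a portfolio by joining balances with prices, roughly the kind of step an assistant might take after calling gemini_list_balances and gemini_list_prices. The function name, the dictionary shapes, the currency-plus-USD pair naming, and all numbers (including the placeholder currency XYZ) are assumptions, not the tools' real output.

```python
from decimal import Decimal


def portfolio_value_usd(balances, prices):
    """Hypothetical helper: return (total USD value, currencies with no price)."""
    total = Decimal("0")
    unpriced = []
    for currency, amount in balances.items():
        pair = f"{currency}USD"  # assumption: prices are keyed like "BTCUSD"
        if currency == "USD":
            total += Decimal(amount)  # cash needs no conversion
        elif pair in prices:
            total += Decimal(amount) * Decimal(prices[pair])
        else:
            unpriced.append(currency)  # report it instead of treating it as zero
    return total, unpriced


# Made-up sample data; not real balances or market prices.
balances = {"USD": "250.00", "BTC": "0.5", "XYZ": "10"}
prices = {"BTCUSD": "100.00"}

total, unpriced = portfolio_value_usd(balances, prices)
print(total, unpriced)  # 300.000 ['XYZ']
```

Amounts are parsed from strings into Decimal to avoid binary floating-point rounding, and any holding without a price is listed separately so the total is not silently understated.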

Tools

  • gemini_auth_status
  • gemini_get_assets_for_network
  • gemini_get_network
  • gemini_get_order_book
  • gemini_get_order_status
  • gemini_get_prediction_event
  • gemini_get_symbol_details
  • gemini_get_ticker
  • gemini_get_ticker_v1
  • gemini_list_balances
  • gemini_list_candles
  • gemini_list_derivative_candles
  • gemini_list_derivative_positions
  • gemini_list_market_trades
  • gemini_list_orders
  • gemini_list_prediction_events
  • gemini_list_prices
  • gemini_list_symbols
  • gemini_list_trades
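
Because a server's tool set can change over time, one way a client could guard against surprises is to pin the names listed above and flag anything new. This is a minimal sketch of such an allowlist check, not a feature of the plugin; the names REVIEWED_TOOLS, unreviewed_tools, and gemini_example_new_tool are hypothetical.

```python
# The tool names listed above, pinned as the reviewed set.
REVIEWED_TOOLS = frozenset({
    "gemini_auth_status", "gemini_get_assets_for_network", "gemini_get_network",
    "gemini_get_order_book", "gemini_get_order_status", "gemini_get_prediction_event",
    "gemini_get_symbol_details", "gemini_get_ticker", "gemini_get_ticker_v1",
    "gemini_list_balances", "gemini_list_candles", "gemini_list_derivative_candles",
    "gemini_list_derivative_positions", "gemini_list_market_trades",
    "gemini_list_orders", "gemini_list_prediction_events", "gemini_list_prices",
    "gemini_list_symbols", "gemini_list_trades",
})


def unreviewed_tools(advertised):
    """Hypothetical helper: return advertised tool names missing from the pinned set."""
    return sorted(set(advertised) - REVIEWED_TOOLS)


# Assumption: "gemini_example_new_tool" is a made-up name for a tool added later.
advertised = ["gemini_get_ticker", "gemini_example_new_tool"]
print(unreviewed_tools(advertised))  # ['gemini_example_new_tool']
```

An exact-name allowlist is stricter than trusting prefixes such as get or list, but it only detects new names; it cannot tell whether an existing tool's behavior has changed.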

Only use plugins from developers you trust. Anthropic does not control which tools developers make available and cannot verify that they will work as intended or that they won’t change.
