Gen Sage
Anthropic verified
Safety for Agents: Agent Detection & Response (ADR) for AI agents
Other plugins
Frontend Design
Anthropic verified
Frontend design skill for UI/UX implementation
Superpowers
Anthropic verified
Core skills library for Claude Code: TDD, debugging, collaboration patterns, and proven techniques
Code Review
Anthropic verified
Automated code review for pull requests using multiple specialized agents with confidence-based scoring
Context7
Anthropic verified
Upstash Context7 MCP server for up-to-date documentation lookup. Connects to Context7's hosted remote MCP server (https://mcp.context7.com/mcp) to pull version-specific documentation and code examples directly from source repositories into your LLM context. No local Node.js or npx is required. Authenticate with Context7 when prompted.
Code Simplifier
Anthropic verified
Agent that simplifies and refines code for clarity, consistency, and maintainability while preserving functionality
Playwright
Anthropic verified
Browser automation and end-to-end testing MCP server by Microsoft. Enables Claude to interact with web pages, take screenshots, fill forms, click elements, and perform automated browser testing workflows.
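
The Context7 entry describes a hosted remote MCP server that needs no local Node.js or npx. A minimal sketch of what a client config entry for such a server might look like follows. Only the URL comes from the listing. The `mcpServers`, `type`, and `url` keys, the `http` transport value, and the server name `context7` are assumptions about the client's config format, and `remote_mcp_entry` is a hypothetical helper, not part of the plugin.

```python
import json

# URL taken from the Context7 listing.
CONTEXT7_URL = "https://mcp.context7.com/mcp"


def remote_mcp_entry(name: str, url: str) -> dict:
    """Hypothetical helper: build a config entry for a remote MCP server."""
    # Assumption: the client reads an "mcpServers" map keyed by server name,
    # and each remote server is described by a transport "type" and a "url".
    # No launch command is included, since nothing runs locally.
    return {"mcpServers": {name: {"type": "http", "url": url}}}


# Assumption: "context7" is an arbitrary label chosen for this example.
config_text = json.dumps(remote_mcp_entry("context7", CONTEXT7_URL), indent=2)
print(config_text)
```

The sketch stores no credentials, since the listing says you authenticate with Context7 when prompted.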