General Legal

Submit contracts for attorney review, answer your attorney's questions, and get redlined documents back, all without leaving Claude.

General Legal is a law firm that combines world-class attorneys with AI-native execution. With the General Legal connector, you can kick off new legal projects right from the conversations and workflows you're already in, working with the same elite counsel in a new, seamless package. Open matters, ask questions, respond to your attorney's comments, and download redlined documents, all through Claude.

You can:

• Start a matter from a question or a document

• Securely upload contracts and documents

• Track review status across your matters

• Message your attorney in the matter thread

• Download reviewed, released versions

Sign in with your General Legal account, or create one while connecting. Your documents are visible only to your own organization.

Tools

  • confirm_upload
  • download_contract
  • list_contracts
  • list_deals
  • list_thread_messages
  • reply_to_thread
  • start_deal
  • upload_document

Only use plugins from developers you trust. Anthropic does not control which tools developers make available and cannot verify that they will work as intended or that they won’t change.

Other plugins

Microsoft 365

Access SharePoint, OneDrive, Outlook, and Teams directly in Claude

Slack

Auto-connect

Send messages, create canvases, and fetch Slack data

ClickUp

Auto-connect

Project management and collaboration for teams and agents

Small Business

Pre-built workflows to help you run and grow your small business. Supports most of the tools you already use. You approve every step that touches money or customers. Install it, then ask Claude to help you get onboarded.

Google Drive

Search, read, and upload files instantly

Gmail

Draft replies, summarize threads, and search your inbox
