General Translation

Translate and localize your app, docs and files with General Translation: upload content, run translations, manage glossaries and publish to the CDN.

General Translation is an AI localization platform for software teams. This connector lets Claude work with your General Translation projects directly from a conversation.

With it, Claude can:

- Translate text on the spot, or upload source files and queue translations into your project's locales

- Check translation progress and download or review translated files

- Manage branches, file versions and tags in a project

- Build and edit context that guides translations: glossaries, term translations and custom instructions

- Publish or unpublish translations on the General Translation CDN

- Translate Google Docs, Slides and Sheets through the Google Drive integration

You sign in with your General Translation account and approve the access Claude receives. Claude can reach only the organizations and projects your account can reach, and tools that publish content or change files ask for confirmation before they run.

Tools

- assign_context_group
- create_asset_uploads
- create_branch
- create_context_group
- create_file_uploads
- create_project
- delete_context_custom_prompt
- delete_context_glossary_entry
- delete_context_glossary_translation
- delete_context_group
- export_context_content
- generate_project_context
- get_context_glossary_entry
- get_context_group
- get_file_content
- get_file_status
- get_google_drive_context
- get_google_drive_translation_status
- get_job
- get_project
- get_project_context_group
- import_context_content
- list_branch_files
- list_branches

Only use plugins from developers you trust. Anthropic does not control which tools developers make available and cannot verify that they will work as intended or that they won’t change.
