Genius Council

Put a real decision to a council of ten named problem-solving habits and get one call. Only the members whose habit changes the answer are seated, and each take is built on the supplied numbers. One member argues the other side, and each disagreement comes with what would settle it. The answer ends with one recommendation, its first step, and a tripwire. By Lex from SigmaStudioz.

What’s included

genius-council (Skill): Weigh a real decision through ten named problem-solving habits at once - seat only the members whose way of working changes the answer on the supplied facts, give each seated member a take built on th…

Other plugins

PostHog

Auto-connect

Query, analyze, and manage your PostHog insights

Product Management

Write feature specs, plan roadmaps, and synthesize user research faster. Keep stakeholders updated and stay ahead of the competitive landscape.

Amplitude

Auto-connect

Search, access, and get insights on your Amplitude data

Mixpanel

Auto-connect

Analyze, query, and manage your Mixpanel data

Pendo

Auto-connect

Connect to Pendo for product and user insights

Fullstory

Product analytics with receipts. Build segments, compute metrics, and analyze conversions from your Fullstory behavioral data. Then pull the real sessions to back it up.
