GetSearchablePDF
Anthropic verified
Turn scanned PDFs and images into searchable PDFs with selectable, copyable text.
- Made by Superdocs
Other plugins
Frontend Design
Anthropic verified
Frontend design skill for UI/UX implementation
Superpowers
Anthropic verified
Core skills library for Claude Code: TDD, debugging, collaboration patterns, and proven techniques
Code Review
Anthropic verified
Automated code review for pull requests using multiple specialized agents with confidence-based scoring
Context7
Anthropic verified
Upstash Context7 MCP server for up-to-date documentation lookup. Connects to Context7's hosted remote MCP server (https://mcp.context7.com/mcp) to pull version-specific documentation and code examples directly from source repositories into your LLM context. No local Node.js or npx is required. Authenticate with Context7 when prompted.
Code Simplifier
Anthropic verified
Agent that simplifies and refines code for clarity, consistency, and maintainability while preserving functionality
Playwright
Anthropic verified
Browser automation and end-to-end testing MCP server by Microsoft. Enables Claude to interact with web pages, take screenshots, fill forms, click elements, and perform automated browser testing workflows.
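
The Context7 entry describes a hosted server, so a client needs only a URL rather than a local command to launch. A minimal sketch of what such a client entry might look like follows. Only the URL comes from the listing; the `mcpServers`, `type`, and `url` keys, the server name `context7`, and the helper `remote_mcp_config` are assumptions for illustration, not the plugin's actual configuration.

```python
import json


def remote_mcp_config(name: str, url: str) -> str:
    """Hypothetical helper: return JSON text describing one hosted MCP server."""
    # Assumption: the client reads an "mcpServers" map whose remote entries
    # carry a transport "type" and a "url". Check your client's documentation.
    # There is no local command here, since the server runs remotely.
    entry = {"type": "http", "url": url}
    return json.dumps({"mcpServers": {name: entry}}, indent=2)


# The URL is from the listing; the name "context7" is an assumed label.
config_text = remote_mcp_config("context7", "https://mcp.context7.com/mcp")
print(config_text)
```

The sketch stores no credentials, because the listing says to authenticate with Context7 when prompted.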