GetSearchablePDF

Turn scanned PDFs into searchable PDFs without leaving the chat.

GetSearchablePDF adds a text layer to scanned PDFs and images (PNG, JPEG), so their text can be searched, selected and copied.

Attach a PDF and ask Claude to make it searchable. A panel in the conversation shows progress, then a Download button for each file. It handles up to 10 files at a time.

Files and their searchable versions are deleted after 60 minutes and are never used for training.

Tools

  • searchable_pdf_convert
  • searchable_pdf_pages_left
  • searchable_pdf_prepare_upload
  • searchable_pdf_redo_with_ocr
  • searchable_pdf_status

Only use plugins from developers you trust. Anthropic does not control which tools developers make available and cannot verify that they will work as intended or that they won’t change.

Wispr Flow

Auto-connect

Your meetings, notes, and tasks from Wispr Flow, now available as native context for Claude.

By Wispr Flow

Notion

Auto-connect

Connect your Notion workspace to search, update, and power workflows across tools.

By Notion

Atlassian

Auto-connect

Search, read and update Jira, Confluence, Bitbucket, Loom and other Atlassian apps with your existing Atlassian permissions.

By Atlassian

HubSpot

Auto-connect

CRM context for every answer, insight, and action.

By HubSpot

Linear

Auto-connect

Manage issues, projects, and team workflows in Linear.

By Linear (Linear Orbit, Inc.)

Granola

Auto-connect

The AI notepad for meetings, now in Claude. Ask about your notes, transcripts and meeting context.

By Granola
