Getty Images

Search, license, and use premium visuals with ease.

The Getty Images MCP server helps you find the right creative or editorial image or video for your project, confirm usage rights, and license premium, non-AI-generated, production-ready visual content directly from your Claude conversation.

Key features:

- Search editorial and creative content: Query Getty Images’ full library of photography, illustrations, and footage by keyword, event, date, or person to find imagery for real-world moments or brand-driven creative work.

- Match visuals to your brand: Share your brand guidelines and quickly find options that fit your palette, style, and tone.

- Review licensing before you commit: See usage rights and restrictions for any image or video directly in the conversation, so you know what’s cleared for use before you download.

- License and download in one step: Authenticate with your Getty Images account, then download a fully licensed file straight into your workflow, with no separate trip to gettyimages.com.

An existing Premium Access subscription or Editorial Subscription permission is required. Contact your Getty Images representative with any questions.

Tools

  • asset_grid_by_ids
  • build_brief
  • confirm_curated_set
  • get_available_download_sizes
  • get_comp_image
  • get_comp_video
  • get_images_details
  • get_rights_faq_answer
  • get_videos_details
  • license_image
  • license_video
  • list_my_products
  • search_for_creative_images_by_phrase
  • search_for_creative_videos_by_phrase
  • search_for_editorial_images_by_phrase
  • search_for_editorial_videos_by_phrase
  • show_selection

Only use plugins from developers you trust. Anthropic does not control which tools developers make available and cannot verify that they will work as intended or that they won’t change.
