GetWhys

Ground marketing, sales, and go-to-market work in what real buyers said, using your GetWhys interviews, personas, and messaging frameworks.

What’s included

  • Getwhys: Connects to api.getwhys.io

  • validate-gtm-output: Ground go-to-market work in real buyer interviews, personas, brand voice, and messaging frameworks (GetWhys). Use for ANY GTM task or question (marketing, sales, product, or customer-facing), even if…

Shopify

Build, manage, and analyze your Shopify store

Vercel

Auto-connect

Analyze, debug, and manage projects and deployments

HubSpot

Auto-connect

CRM context for every answer, insight, and action

Metricool Social Media Management

Schedule posts, analyze, and manage social media with AI

Context7

Up-to-date docs for LLMs and AI code editors

monday.com

Auto-connect

monday.com project management & CRM for projects, tasks, portfolios, boards, workflows, milestones, dependencies, forms, dashboards, cross-project portfolio status, and critical paths.
