GetYourGuide

Book Tours & Activities

Plan your trip with ease: build your itinerary, find inspiration, and organize everything in one place. Whether you’re booking ahead or looking for last-minute ideas, explore experiences across culture, food, adventure, nature, and more.

From iconic landmarks like the Colosseum and the Eiffel Tower to hidden local gems, we help you make the most of every destination. Enjoy expert-guided tours in Paris, Dubai, New York, Berlin, and beyond, with insider access and flexible booking options.

Tools

  • search_activities

Only use plugins from developers you trust. Anthropic does not control which tools developers make available and cannot verify that they will work as intended or that they won’t change.

Booking.com

Find hotels, homes and more

By Booking BV

Expedia

Plan travel: search flights and hotels with real-time prices and maps

By Expedia Group

Kiwi.com

Search flights in Claude

By Kiwi.com

AccuWeather®

Hyper-local forecasts & alerts

By AccuWeather Inc.

lastminute.com

Search, compare and book flights, dynamic packages (flight + hotel) and hotels across global airlines and hotel suppliers.

By lastminute.com

SlickTrip

Search flights, hotels and seats, then get alerted the moment a price drops.

By SlickTrip
