Gift Finder by Supraise

Find the right gift for anyone: describe the person and your budget to get real products from major retailers, then send a gift once or set up a recurring surprise. You review and pay on Supraise.

Other plugins

Frontend Design

Frontend design skill for UI/UX implementation.

Superpowers

Core skills library for Claude Code: TDD, debugging, collaboration patterns, and proven techniques.

Code Review

Automated code review for pull requests, using multiple specialized agents and confidence-based scoring.
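
A minimal sketch of one way confidence-based scoring could combine findings from several agents: drop low-confidence findings, merge duplicates, and rank the rest. This is not the plugin's actual implementation. The 0 to 100 scale and the default threshold of 80 match the plugin's scoring system. The Finding type, the filter_findings helper, and the sample findings are all hypothetical.

```python
from dataclasses import dataclass

# The plugin scores each issue 0-100, with a default threshold of 80.
CONFIDENCE_THRESHOLD = 80


@dataclass(frozen=True)
class Finding:
    """Hypothetical record of one issue reported by one review agent."""
    agent: str
    location: str
    message: str
    confidence: int


def filter_findings(findings, threshold=CONFIDENCE_THRESHOLD):
    """Hypothetical helper: keep confident findings, highest score first."""
    best = {}
    for finding in findings:
        if finding.confidence < threshold:
            continue  # Discard findings below the cutoff.
        key = (finding.location, finding.message)
        # If several agents report the same issue, keep the highest score.
        if key not in best or finding.confidence > best[key].confidence:
            best[key] = finding
    return sorted(best.values(), key=lambda f: f.confidence, reverse=True)


# Made-up sample findings, for illustration only.
sample = [
    Finding("bugs", "app.py:10", "possible None dereference", 85),
    Finding("types", "app.py:10", "possible None dereference", 92),
    Finding("style", "app.py:22", "unclear variable name", 40),
    Finding("security", "db.py:7", "unparameterized query", 95),
]

reported = filter_findings(sample)
for item in reported:
    print(item.confidence, item.location, item.message)
```

Raising the threshold produces fewer comments at the cost of possibly hiding real issues; lowering it does the reverse.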

Context7

Upstash Context7 MCP server for up-to-date documentation lookup. Connects to Context7's hosted remote MCP server (https://mcp.context7.com/mcp) to pull version-specific documentation and code examples directly from source repositories into your LLM context. No local Node.js or npx is required. Authenticate with Context7 when prompted.
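
A minimal sketch of what a client entry for a hosted server like this might look like, showing why nothing needs to run locally: the entry holds only a URL. The URL comes from the description above. The mcpServers, type, and url keys assume a Claude Code style .mcp.json layout, and the add_remote_server helper and the server name "context7" are hypothetical. Installing the plugin may handle this registration for you.

```python
import json


def add_remote_server(config, name, url):
    """Hypothetical helper: return a copy of config with an HTTP server added."""
    servers = dict(config.get("mcpServers", {}))
    # Assumption: remote servers are declared with "type": "http" and a "url".
    servers[name] = {"type": "http", "url": url}
    return {**config, "mcpServers": servers}


# "context7" is an assumed name; no command or args are set, so nothing is launched locally.
context7_config = add_remote_server({}, "context7", "https://mcp.context7.com/mcp")
print(json.dumps(context7_config, indent=2))
```

No credentials appear in the entry because, per the description, authentication happens when Context7 prompts for it.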

Code Simplifier

Agent that simplifies and refines code for clarity, consistency, and maintainability while preserving functionality.

Playwright

Browser automation and end-to-end testing MCP server by Microsoft. Enables Claude to interact with web pages, take screenshots, fill forms, click elements, and run automated browser testing workflows.
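
A minimal sketch of how a client might register this server, assuming it runs as a local process started with npx. The package name @playwright/mcp, the server name "playwright", and the mcpServers, command, and args keys (a Claude Code style .mcp.json layout) are assumptions not stated in the listing, and add_local_server is a hypothetical helper. Installing the plugin may handle this registration for you.

```python
import json


def add_local_server(config, name, command, args):
    """Hypothetical helper: return a copy of config with a local server added."""
    servers = dict(config.get("mcpServers", {}))
    # Assumption: local servers are declared with the command and args the client launches.
    servers[name] = {"command": command, "args": list(args)}
    return {**config, "mcpServers": servers}


# Assumption: the server is published on npm as @playwright/mcp.
playwright_config = add_local_server({}, "playwright", "npx", ["@playwright/mcp@latest"])
print(json.dumps(playwright_config, indent=2))
```

Under these assumptions the machine needs Node.js so that npx can start the server. Pinning a specific version instead of @latest would make test runs more reproducible.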