GIS Cloud

Run your entire GIS workflow in plain language: maps, data, analysis, field apps, and reports

GIS Cloud is an AI-native cloud GIS platform. Instead of clicking through a desktop GIS, you describe what you want and Claude carries it out across your whole account, from field data capture to maps, analysis, apps, and reports.

The GIS Cloud MCP server lets Claude create and style maps and layers; add, edit, and query features; run spatial analysis and structured SQL over your data; build Mobile Data Collection forms for field teams; import files into PostGIS tables; manage tables, datasources, and bookmarks; render live interactive maps; and generate PDF and Excel reports.

It works through a propose-confirm model: you approve every write, and destructive actions are clearly flagged. Access uses account-scoped OAuth. GIS Cloud is ISO 27001 certified and serves organizations in 60+ countries.
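
A minimal sketch of what a propose-confirm gate can look like, not GIS Cloud's actual implementation. It assumes tools can be classified by name prefix (get_ for reads, delete_ for destructive actions, anything else a plain write). The tool names come from the Tools list; Proposal, run_tool, and the execute and confirm callbacks are hypothetical.

```python
from dataclasses import dataclass

# Assumption: a tool's name prefix tells us what kind of action it is.
READ_PREFIXES = ("get_",)
DESTRUCTIVE_PREFIXES = ("delete_",)


@dataclass(frozen=True)
class Proposal:
    """Hypothetical record of a pending write, shown to the user for approval."""
    tool: str
    args: dict
    destructive: bool


def run_tool(tool, args, execute, confirm):
    """Run reads directly; run writes only if confirm() approves the proposal."""
    if tool.startswith(READ_PREFIXES):
        return execute(tool, args)
    proposal = Proposal(tool, args, tool.startswith(DESTRUCTIVE_PREFIXES))
    if not confirm(proposal):
        return None  # rejected: nothing is executed
    return execute(proposal.tool, proposal.args)


executed = []


def execute(tool, args):
    """Hypothetical stand-in for the server call; it only records the tool name."""
    executed.append(tool)
    return "ok"


def confirm(proposal):
    """Hypothetical user who approves ordinary writes and declines destructive ones."""
    return not proposal.destructive


run_tool("get_feature", {}, execute, confirm)
run_tool("create_layer", {}, execute, confirm)
run_tool("delete_layer", {}, execute, confirm)
print(executed)  # ['get_feature', 'create_layer']
```

In this sketch anything not recognized as a read counts as a write, so an unfamiliar tool still needs approval before it runs.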

Where GIS Cloud fits your workflow:

In the field: "Create a Mobile Data Collection form for pothole inspections with severity, surface type, and photo fields, then bind it to a new layer so my crew can start collecting today."

On the map: "Import this CSV of asset locations, put it on a new layer, and color the points by condition rating."

Through analysis: "Find every parcel within 200 meters of the flood zone, then list the ten largest by area."

End to end, in one ask: "Map last month's bridge inspections, flag anything rated poor, and generate a PDF report with the inspector photos and notes."
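
The flood-zone request above comes down to a distance filter followed by a sort on area. Here is a minimal sketch of that logic, not how GIS Cloud computes it. It assumes planar coordinates in meters and simplifies every parcel and the flood zone to an axis-aligned rectangle; Box, gap, largest_near, and the sample coordinates are all hypothetical.

```python
import math
from typing import NamedTuple


class Box(NamedTuple):
    """Assumption: a geometry simplified to a rectangle in planar meters."""
    xmin: float
    ymin: float
    xmax: float
    ymax: float


def area(b):
    return (b.xmax - b.xmin) * (b.ymax - b.ymin)


def gap(a, b):
    """Shortest distance between two rectangles; 0 if they touch or overlap."""
    dx = max(a.xmin - b.xmax, b.xmin - a.xmax, 0.0)
    dy = max(a.ymin - b.ymax, b.ymin - a.ymax, 0.0)
    return math.hypot(dx, dy)


def largest_near(parcels, zone, max_dist=200.0, limit=10):
    """Names of the largest parcels within max_dist of zone, biggest first."""
    near = [name for name, box in parcels.items() if gap(box, zone) <= max_dist]
    near.sort(key=lambda name: area(parcels[name]), reverse=True)
    return near[:limit]


# Hypothetical sample geometry.
flood_zone = Box(0, 0, 1000, 500)
parcels = {
    "A": Box(1100, 0, 1200, 100),    # 100 m away
    "B": Box(900, 400, 1200, 700),   # overlaps the zone
    "C": Box(1300, 0, 1800, 500),    # 300 m away, excluded
    "D": Box(1150, 650, 1250, 750),  # about 212 m away diagonally, excluded
}
print(largest_near(parcels, flood_zone))  # ['B', 'A']
```

For real polygons in a PostGIS table, the same two steps correspond to an ST_DWithin filter and an ORDER BY ST_Area(...) DESC LIMIT 10, provided distances are measured in meters (a metric projection or the geography type).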

Tools

  • add_table_columns
  • bind_form_to_layer
  • bulk_update_features
  • create_bookmark
  • create_feature
  • create_form
  • create_layer
  • create_map
  • create_table
  • create_table_row
  • delete_bookmark
  • delete_feature
  • delete_file
  • delete_form
  • delete_layer
  • delete_map
  • delete_table
  • delete_table_row
  • get_attribute_stats
  • get_bookmark
  • get_current_user
  • get_datasource
  • get_feature
  • get_form

Only use plugins from developers you trust. Anthropic does not control which tools developers make available and cannot verify that they will work as intended or that they won’t change.
