GitBook

Comprehensive skill for GitBook documentation: create, manage, and author GitBook sites end-to-end via the GitBook MCP, REST API, and Git Sync, and work with OpenAPI reference docs and integrations.

What’s included

  • GitBook: Connects to mcp.gitbook.com

  • build-integration: Build, develop, and publish GitBook integrations, which are apps that run inside GitBook to add custom blocks, react to events, connect external services via OAuth, and extend the editor. Use this skill whenev…
  • configure-site: Create and maintain GitBook documentation sites end-to-end. Design structure from source content, scaffold a Git monorepo, set up the GitHub/GitLab remote, drive the GitBook API (REST or MCP) to crea…
  • cr-create: Drive an end-to-end GitBook docs review flow from the agent through the GitBook MCP server. Create a change request, push content (update an existing page AND create a new page), request reviewers, n…
  • cr-review: Review GitBook change requests from the agent through the GitBook MCP server. This is the reviewer-side companion to cr-create (the authoring side over the same operations). Discover the change requests that…
  • document-code-change: Automatically document a change in your product's code. Point it at a ticket, pull request, thread, pasted context, or an existing docs draft, and it finds everything else in the GitBook site that has…
  • write-docs: Write, author, edit, and format GitBook documentation pages in Git-synced repos, IDEs, or any text editor. Use whenever a task involves creating or editing a GitBook markdown page, writing or updating…
  • write-openapi: Author, configure, structure, and troubleshoot OpenAPI/Swagger API reference documentation in GitBook. Use this whenever a task involves a GitBook OpenAPI block or `{% openapi %}` block, adding or upd…

Atlassian

Auto-connect

Search, read and update Jira, Confluence, Bitbucket, Loom and other Atlassian apps with your existing Atlassian permissions.

Superpowers

Core skills library for Claude Code: TDD, debugging, collaboration patterns, and proven techniques

Supabase

Auto-connect

Manage databases, authentication, and storage

Vercel

Auto-connect

Analyze, debug, and manage projects and deployments

Linear

Auto-connect

Manage issues, projects & team workflows in Linear

Context7

Up-to-date docs for LLMs and AI code editors
