GitHub

Official GitHub MCP server for repository management. Create issues, manage pull requests, review code, search repositories, and interact with GitHub's full API directly from Claude Code.

  • Installs: 319,381

The GitHub plugin connects Claude Code to GitHub through the official GitHub MCP server. Manage repositories, issues, pull requests, and workflows without leaving your development environment. Browse code, analyze commits, and explore project structure in any repository your account can access.
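To give a rough sense of what travels over that connection: MCP messages use JSON-RPC 2.0, and a client invokes a server tool with a `tools/call` request. Here is a minimal sketch of building one such message. The helper `make_tool_call` is hypothetical, and the tool name `list_commits`, its argument names, and the `example-user/my-app` repository are assumptions, so the server's real tool names and schemas may differ.

```python
import json


def make_tool_call(request_id: int, tool: str, arguments: dict) -> str:
    """Hypothetical helper: serialize an MCP tools/call request as JSON-RPC 2.0."""
    return json.dumps({
        "jsonrpc": "2.0",
        "id": request_id,        # lets the client match the response to this request
        "method": "tools/call",
        "params": {"name": tool, "arguments": arguments},
    })


# Assumption: the tool name, argument names, and repository are illustrative only.
message = make_tool_call(1, "list_commits", {"owner": "example-user", "repo": "my-app"})
print(message)
```

In practice the client discovers the available tools and their input schemas with a `tools/list` request, so you would not normally write these messages by hand.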

Key capabilities include creating and updating issues and pull requests, reviewing code with AI assistance, monitoring GitHub Actions workflows, analyzing build failures, and managing releases. On the security side, the plugin can examine code scanning findings and review Dependabot alerts.
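As one illustration of what reviewing Dependabot alerts might involve, this sketch keeps only the open alerts and orders them from most to least severe. It assumes alerts shaped like those from GitHub's REST API (`number`, `state`, `security_advisory.severity`). The `triage` helper and the sample alerts are hypothetical, and this is not the plugin's own logic.

```python
# Lower rank means more urgent.
SEVERITY_RANK = {"critical": 0, "high": 1, "medium": 2, "low": 3}


def triage(alerts: list[dict]) -> list[tuple[int, str]]:
    """Hypothetical helper: return (number, severity) for open alerts, worst first."""
    open_alerts = [
        (alert["number"], alert["security_advisory"]["severity"])
        for alert in alerts
        if alert["state"] == "open"
    ]
    # Unrecognized severities sort after all known ones.
    return sorted(open_alerts, key=lambda item: SEVERITY_RANK.get(item[1], len(SEVERITY_RANK)))


# Assumption: made-up alerts, trimmed to the fields used above.
sample_alerts = [
    {"number": 1, "state": "open", "security_advisory": {"severity": "low"}},
    {"number": 2, "state": "fixed", "security_advisory": {"severity": "critical"}},
    {"number": 3, "state": "open", "security_advisory": {"severity": "high"}},
]
print(triage(sample_alerts))  # [(3, 'high'), (1, 'low')]
```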

How to use: After connecting your GitHub account, describe what you want in plain language. The plugin handles authentication and API calls for you. Try prompts like:

  • "Create an issue for the login bug in my-app repo"
  • "Review the latest PR on my project"
  • "Show me failed GitHub Actions runs"
  • "Search for repositories about machine learning"
  • "List open issues assigned to me"
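For a sense of the API work behind those prompts, here is a minimal sketch that builds (but does not send) GitHub REST requests roughly matching four of them. The mapping from prompt to endpoint is an assumption, since the plugin may use different calls internally. The `build_request` helper, the owner `example-user`, the issue title, and the `GITHUB_TOKEN` environment variable are hypothetical.

```python
import json
import os
from urllib.parse import urlencode
from urllib.request import Request

API = "https://api.github.com"
TOKEN = os.environ.get("GITHUB_TOKEN", "")  # assumption: token supplied via this variable
REPO = "example-user/my-app"                # hypothetical owner/repository


def build_request(method, path, params=None, body=None):
    """Hypothetical helper: assemble an authenticated request without sending it."""
    url = API + path + ("?" + urlencode(params) if params else "")
    headers = {
        "Accept": "application/vnd.github+json",
        "Authorization": f"Bearer {TOKEN}",
    }
    data = None
    if body is not None:
        data = json.dumps(body).encode("utf-8")
        headers["Content-Type"] = "application/json"
    return Request(url, data=data, headers=headers, method=method)


# "Create an issue for the login bug in my-app repo"
create_issue = build_request("POST", f"/repos/{REPO}/issues", body={"title": "Login bug"})
# "Show me failed GitHub Actions runs"
failed_runs = build_request("GET", f"/repos/{REPO}/actions/runs", {"status": "failure"})
# "Search for repositories about machine learning"
search_repos = build_request("GET", "/search/repositories", {"q": "machine learning"})
# "List open issues assigned to me"
my_issues = build_request("GET", "/issues", {"filter": "assigned", "state": "open"})

for request in (create_issue, failed_runs, search_repos, my_issues):
    print(request.get_method(), request.full_url)
```

Passing one of these objects to `urllib.request.urlopen` would send it. The PR review prompt is left out because it likely takes several calls, such as finding the latest pull request and then fetching its changes.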

Other plugins

Frontend Design

Frontend design skill for UI/UX implementation

Superpowers

Core skills library for Claude Code: TDD, debugging, collaboration patterns, and proven techniques

Code Review

Automated code review for pull requests using multiple specialized agents with confidence-based scoring

Context7

Upstash Context7 MCP server for up-to-date documentation lookup. Connects to Context7's hosted remote MCP server (https://mcp.context7.com/mcp) to pull version-specific documentation and code examples directly from source repositories into your LLM context. No local Node.js or npx is required. Authenticate with Context7 when prompted.

Code Simplifier

Agent that simplifies and refines code for clarity, consistency, and maintainability while preserving functionality

Playwright

Browser automation and end-to-end testing MCP server by Microsoft. Enables Claude to interact with web pages, take screenshots, fill forms, click elements, and perform automated browser testing workflows.