GitHub SEO Skill by Devkind
Anthropic verified
Agent Skill for GitHub SEO: repo audit, search-ready README, pre-publish secret scan, launch order, and MCP registry submissions.
- Made by Devkind
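The listing does not say how the pre-publish secret scan works. As a rough illustration of what such a step can look like, here is a minimal sketch assuming a line-by-line regular-expression match. The names `PATTERNS` and `scan_text` are hypothetical, and the three patterns are illustrative assumptions, not the skill's actual rules.

```python
import re

# Assumption: a small, illustrative set of credential shapes (not the skill's rules).
PATTERNS = {
    "aws_access_key_id": re.compile(r"\bAKIA[0-9A-Z]{16}\b"),
    "github_token": re.compile(r"\bghp_[A-Za-z0-9]{36}\b"),
    "private_key": re.compile(r"-----BEGIN [A-Z ]*PRIVATE KEY-----"),
}


def scan_text(text):
    """Hypothetical helper: return (line number, pattern name) for each match."""
    findings = []
    for number, line in enumerate(text.splitlines(), start=1):
        for name, pattern in PATTERNS.items():
            if pattern.search(line):
                # Record only the location and type, never the secret itself.
                findings.append((number, name))
    return findings


# A fake key assembled at runtime so no credential-shaped literal is committed.
sample = "region = us-east-1\nkey = AKIA" + "X" * 16
print(scan_text(sample))  # [(2, 'aws_access_key_id')]
```

Reporting only the line number and pattern name keeps the scan's own output from leaking the secret it found.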
Other plugins
Frontend Design
Anthropic verified
Frontend design skill for UI/UX implementation
Superpowers
Anthropic verified
Core skills library for Claude Code: TDD, debugging, collaboration patterns, and proven techniques
Code Review
Anthropic verified
Automated code review for pull requests using multiple specialized agents with confidence-based scoring
Context7
Anthropic verified
Upstash Context7 MCP server for up-to-date documentation lookup. Connects to Context7's hosted remote MCP server (https://mcp.context7.com/mcp) to pull version-specific documentation and code examples directly from source repositories into your LLM context. No local Node.js or npx is required. Authenticate with Context7 when prompted.
Code Simplifier
Anthropic verified
Agent that simplifies and refines code for clarity, consistency, and maintainability while preserving functionality
Playwright
Anthropic verified
Browser automation and end-to-end testing MCP server by Microsoft. Enables Claude to interact with web pages, take screenshots, fill forms, click elements, and perform automated browser testing workflows.
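Context7 and Playwright are both MCP servers, and the Context7 entry notes that it needs no local Node.js or npx because it is hosted remotely. A minimal sketch of that difference, assuming a client that reads an `mcpServers` JSON object: only the Context7 URL comes from the listing. The key names, the `@playwright/mcp@latest` package, running Playwright locally through npx, and the `needs_local_runtime` helper are assumptions, and the plugins' own configuration may differ.

```python
import json

# Assumption: the client accepts an "mcpServers" object with these keys.
config = {
    "mcpServers": {
        # Remote server: the client only needs a URL (taken from the listing).
        "context7": {"type": "http", "url": "https://mcp.context7.com/mcp"},
        # Local server: the client launches a process (assumed command and package).
        "playwright": {"command": "npx", "args": ["@playwright/mcp@latest"]},
    }
}


def needs_local_runtime(server):
    """Hypothetical helper: True if the entry starts a local process."""
    return "command" in server


# Print the configuration as JSON, ready to be saved to a config file.
print(json.dumps(config, indent=2))
```

Under these assumptions, the remote entry depends only on network access and authentication, while the local entry also depends on the launch command being installed.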