GitKraken

This plugin gives Claude access to your real Git and project context: commits, branches, pull requests, and issues across every repo you work in. Ask Claude a question about your work, and it answers from what's actually in your history and trackers, not from what it can guess from the open file. Works with GitHub, GitLab, Azure DevOps, Bitbucket, and Jira.

  • Installs: 98

The GitKraken plugin connects Claude to your Git and project management data (commits, branches, pull requests, and issues) across every repository you work in. Instead of guessing from the currently open file, Claude can answer questions from your actual commit history and issue trackers. It works with GitHub, GitLab, Azure DevOps, Bitbucket, and Jira.

Powered by the GitKraken MCP (Model Context Protocol) server, the plugin gives Claude access to Git data across these platforms, so you can query project status, review history, and track work items without switching tools. It's built by the team behind GitKraken Desktop, GitLens, and the GitKraken CLI, trusted by over 50 million developers.
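To give a feel for what happens between Claude and an MCP server, here is a minimal sketch of two JSON-RPC 2.0 requests an MCP client typically sends: "tools/list" to discover what the server offers, then "tools/call" to run one tool. The tool name "example_list_issues", its "assignee" argument, and the helper mcp_request are hypothetical; the GitKraken server's real tool names and arguments may differ. The initialization handshake and the transport are left out.

```python
import json
from typing import Any, Dict, Optional


# Hypothetical helper, for illustration only.
def mcp_request(request_id: int, method: str,
                params: Optional[Dict[str, Any]] = None) -> str:
    """Serialize one JSON-RPC 2.0 request as a single-line JSON string."""
    message: Dict[str, Any] = {"jsonrpc": "2.0", "id": request_id, "method": method}
    if params is not None:
        message["params"] = params
    return json.dumps(message)


# Step 1: ask the server which tools it exposes.
discover = mcp_request(1, "tools/list")

# Step 2: invoke one tool by name.
# ASSUMPTION: "example_list_issues" and "assignee" are made-up names,
# not confirmed parts of the GitKraken MCP server.
call = mcp_request(2, "tools/call", {
    "name": "example_list_issues",
    "arguments": {"assignee": "me"},
})

print(discover)  # {"jsonrpc": "2.0", "id": 1, "method": "tools/list"}
print(call)
```

You don't write these messages yourself: the client sends them on your behalf, and Claude turns the tool's result into its answer.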

How to use: Once the plugin is installed, ask Claude about your repositories and project management data. Try prompts like:

  • "Show me issues assigned to me"
  • "Show me pull requests in progress"
  • "Who last modified this file?"
  • "Summarize recent commits on the main branch"
  • "What's the status of my open pull requests across all repos?"
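Two of these prompts (who last modified a file, and recent commits on main) can be answered from local Git history alone. As a rough picture of the data involved, here is a minimal sketch using the plain git log command, assuming git is on your PATH. It is not how the plugin is implemented; the helper names and the default of 10 commits are hypothetical.

```python
import subprocess
from typing import List, NamedTuple, Optional

SEP = "\x1f"  # ASCII unit separator, unlikely to appear in names or subjects
LOG_FORMAT = "--format=%h%x1f%an%x1f%s"  # short hash, author name, subject


class Commit(NamedTuple):
    short_hash: str
    author: str
    subject: str


# All helpers below are hypothetical, for illustration only.
def parse_log(output: str) -> List[Commit]:
    """Turn LOG_FORMAT output (one commit per line) into Commit records."""
    return [Commit(*line.split(SEP, 2)) for line in output.split("\n") if line]


def git_log(repo: str, *args: str) -> List[Commit]:
    """Run git log inside repo; raises CalledProcessError if git fails."""
    result = subprocess.run(
        ["git", "-C", repo, "log", LOG_FORMAT, *args],
        capture_output=True, text=True, check=True,
    )
    return parse_log(result.stdout)


def last_modified_by(repo: str, path: str) -> Optional[str]:
    """Author of the newest commit touching path, or None if there is none."""
    commits = git_log(repo, "-n", "1", "--", path)
    return commits[0].author if commits else None


def recent_commits(repo: str, branch: str = "main", count: int = 10) -> List[Commit]:
    """Latest commits on branch (ASSUMPTION: 10 counts as "recent")."""
    # The trailing "--" tells git that branch is a revision, not a file name.
    return git_log(repo, "-n", str(count), branch, "--")
```

For example, last_modified_by(".", "README.md") would return an author name when run inside a repository that tracks that (assumed) file. Issues and pull requests are not part of the commit history; they live on the hosting platform or tracker, which is where the plugin's integrations come in.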

Other plugins

Frontend Design

Frontend design skill for UI/UX implementation

Superpowers

Core skills library for Claude Code: TDD, debugging, collaboration patterns, and proven techniques

Code Review

Automated code review for pull requests using multiple specialized agents with confidence-based scoring

Context7

Upstash Context7 MCP server for up-to-date documentation lookup. Connects to Context7's hosted remote MCP server (https://mcp.context7.com/mcp) to pull version-specific documentation and code examples directly from source repositories into your LLM context. No local Node.js or npx is required. Authenticate with Context7 when prompted.

Code Simplifier

Agent that simplifies and refines code for clarity, consistency, and maintainability while preserving functionality

Playwright

Microsoft's MCP server for browser automation and end-to-end testing. Enables Claude to interact with web pages, take screenshots, fill forms, click elements, and run automated browser testing workflows.