GitLab

GitLab DevOps platform integration. Manage repositories, merge requests, CI/CD pipelines, issues, and wikis, with full access to GitLab's DevOps lifecycle tools.

  • Installs: 40,805

Connect Claude Code directly to your GitLab instance. This plugin gives you full access to the GitLab platform, so you can manage repositories, work with merge requests, monitor CI/CD pipelines, track issues, and edit wiki documentation without leaving your Claude Code workflow.
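
To give a rough idea of what connecting to an instance involves, here is a minimal sketch that builds an MCP server entry from a GitLab base URL. The helper name gitlab_mcp_config is hypothetical. The /api/v4/mcp endpoint path and the "mcpServers" / "type" / "url" layout are assumptions, not the plugin's confirmed configuration, so check them against your GitLab and Claude Code versions.

```python
import json
from urllib.parse import urlparse


def gitlab_mcp_config(base_url: str) -> dict:
    """Hypothetical helper: build an MCP server entry for one GitLab instance."""
    # Reject anything that is not an HTTPS URL, since credentials travel over it.
    if urlparse(base_url).scheme != "https":
        raise ValueError("expected an https:// base URL")
    # Assumption: the instance exposes its MCP endpoint at /api/v4/mcp.
    url = base_url.rstrip("/") + "/api/v4/mcp"
    # Assumption: this layout describes a remote MCP server reached over HTTP.
    return {"mcpServers": {"gitlab": {"type": "http", "url": url}}}


config = gitlab_mcp_config("https://gitlab.com")
print(json.dumps(config, indent=2))
```

Under these assumptions, only the base URL changes when you point at a different instance.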

Key capabilities include browsing and managing Git repositories, creating and reviewing merge requests, viewing pipeline status and job logs, managing project issues and milestones, and working with project wikis. The integration talks to GitLab natively through its official Model Context Protocol (MCP) API.
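
MCP messages are JSON-RPC 2.0, so each capability typically reaches the client as a tool it can discover (tools/list) and invoke (tools/call). The sketch below only builds those two messages; it skips the initialization handshake, transport, and authentication. The helper mcp_request is this sketch's own and your_tool is a placeholder; the real tool names come from the server's tools/list response.

```python
import itertools
import json
from typing import Optional

# Each JSON-RPC request needs an id so its response can be matched to it.
_ids = itertools.count(1)


def mcp_request(method: str, params: Optional[dict] = None) -> str:
    """Hypothetical helper: serialize one JSON-RPC 2.0 request."""
    message = {"jsonrpc": "2.0", "id": next(_ids), "method": method}
    if params is not None:
        message["params"] = params
    return json.dumps(message)


# Step 1: ask the server which tools it offers.
list_tools = mcp_request("tools/list")

# Step 2: call one of them. Replace your_tool with a name from tools/list.
call_tool = mcp_request(
    "tools/call",
    {
        "name": "your_tool",
        "arguments": {},
    },
)

print(list_tools)
print(call_tool)
```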

How to use: After you install the plugin and authenticate with your GitLab account, you can work with your GitLab projects in natural language. Try prompts like "show me open merge requests in my project," "what's the status of the latest pipeline," "create an issue for the authentication bug," or "list recent commits on the main branch." The plugin works with both GitLab.com and self-managed GitLab instances.
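
For a sense of what those four prompts ask GitLab for, this sketch maps each one to a comparable GitLab REST API v4 request. The mapping is an illustration only: the plugin itself goes through MCP and may not issue these exact calls. The helper gitlab_request, the project path, and the issue title are hypothetical, and the requests are built but never sent.

```python
from urllib.parse import quote, urlencode
from urllib.request import Request


def gitlab_request(base_url, project, path, method="GET", **params):
    """Hypothetical helper: build (but do not send) a GitLab REST v4 request."""
    # A "group/project" path must be URL-encoded to be used as the project id.
    project_id = quote(project, safe="")
    url = f"{base_url.rstrip('/')}/api/v4/projects/{project_id}/{path}"
    if params:
        url += "?" + urlencode(params)
    return Request(url, method=method)


BASE = "https://gitlab.com"  # or the URL of a self-managed instance
PROJECT = "my-group/my-project"  # hypothetical project path

# Assumed mapping from each example prompt to a comparable REST request.
calls = {
    "open merge requests": gitlab_request(BASE, PROJECT, "merge_requests", state="opened"),
    "latest pipeline": gitlab_request(BASE, PROJECT, "pipelines/latest"),
    "create issue": gitlab_request(BASE, PROJECT, "issues", method="POST", title="Authentication bug"),
    "recent commits": gitlab_request(BASE, PROJECT, "repository/commits", ref_name="main"),
}

for name, request in calls.items():
    print(f"{name}: {request.get_method()} {request.full_url}")
```

Sending these requests would also require credentials, such as an access token. Note that only the "create issue" prompt changes data; the other three are read-only.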

Other plugins

Frontend Design

Frontend design skill for UI/UX implementation

Superpowers

Core skills library for Claude Code: TDD, debugging, collaboration patterns, and proven techniques

Code Review

Automated code review for pull requests using multiple specialized agents with confidence-based scoring

Context7

Upstash Context7 MCP server for up-to-date documentation lookup. Connects to Context7's hosted remote MCP server (https://mcp.context7.com/mcp) to pull version-specific documentation and code examples directly from source repositories into your LLM context. No local Node.js or npx is required. Authenticate with Context7 when prompted.

Code Simplifier

Agent that simplifies and refines code for clarity, consistency, and maintainability while preserving functionality

Playwright

Browser automation and end-to-end testing MCP server by Microsoft. Enables Claude to interact with web pages, take screenshots, fill forms, click elements, and perform automated browser testing workflows.