Givebutter

Manage your fundraising

Givebutter is the fundraising and donor management platform trusted by tens of thousands of nonprofits. This app connects your Givebutter account to Claude so your team can work with your fundraising data conversationally, without exporting files, opening dashboards, or switching tabs.

Use it to:

- Look up donations, transactions, and payout activity across your campaigns

- Find and summarize donor and contact records, giving history, and engagement

- Check how a campaign, event, or fundraising page is performing

- Pull the numbers you need for board updates, grant reports, and end-of-month reconciliation

Ask things like:

- "How much did we raise in our spring appeal?"

- "Who are our top recurring donors this year?"

- "Summarize new donors from last week."

Claude retrieves answers directly from your live Givebutter data and respects your existing account permissions: it can access only what your connected account can see.

Built and maintained by Givebutter. Authentication is handled securely through OAuth; you stay in control of access and can disconnect at any time.

Tools

- givebutter_help_center
- givebutter_load_entity_context
- givebutter_query
- givebutter_who_am_i
- givebutter_widget_helper

Only use plugins from developers you trust. Anthropic does not control which tools developers make available and cannot verify that they will work as intended or that they won’t change.

Other plugins

Jotform

Create forms, surveys, and quizzes, and analyze submissions

By Jotform

Jotform App Builder

Build and manage no-code apps with AI. Create CRM apps, event apps, school apps, and internal tools. Customize layouts, automate workflows, and publish and share apps.

By Jotform Inc.

Candid

Research nonprofits and funders using Candid's data

By Candid

Blackbaud

Search, explore, and query Blackbaud data

By Blackbaud

Granted

Discover every grant opportunity in existence.

By Granted AI

Instrumentl

Find, evaluate, and manage your grants

By Instrumentl
