GL Reconciler

Finds breaks, traces root cause, routes for sign-off

What’s included

  • audit-xls: Audit a spreadsheet for formula accuracy, errors, and common mistakes. Scopes to a selected range, a single sheet, or the entire model (including financial-model integrity checks like BS balance, cash…
  • break-trace: Root-cause a reconciliation break to its source transaction or posting. Follow the audit trail from the break row back to the originating entry on each side and state what differs and why. Use after…
  • gl-recon: Reconcile general ledger to subledger for a trade date or period. Match at the position or transaction level, surface breaks, and classify each break by likely cause. Use for daily or month-end recon…
  • xlsx-author: Produce a .xlsx file on disk (headless) instead of driving a live Excel workbook, for managed-agent sessions with no open Office app.

  • gl-reconciler: Reconciles general ledger to subledger across asset classes for a trade date. Finds breaks, traces root cause, and routes the exception report for sign-off. Use for daily or month-end recon runs; not…
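
The match, surface, and classify steps listed for gl-recon can be pictured with a minimal sketch of a transaction-level reconciliation. This is an illustration, not the plugin's own logic: the (transaction id, amount) row shape, the one-cent tolerance, the cause labels and rules, the function names, and the sample rows are all hypothetical.

```python
from collections import defaultdict
from decimal import Decimal

# Hypothetical tolerance: differences of one cent or less count as a match.
TOLERANCE = Decimal("0.01")


def totals(rows):
    """Sum amounts per transaction id (assumed row shape: (id, amount))."""
    summed = defaultdict(Decimal)
    for txn_id, amount in rows:
        summed[txn_id] += Decimal(amount)
    return dict(summed)


def reconcile(gl_rows, sub_rows):
    """Return (id, GL minus subledger, likely cause) for each break."""
    gl, sub = totals(gl_rows), totals(sub_rows)
    found = []
    for txn_id in sorted(gl.keys() | sub.keys()):
        # Hypothetical classification rules, checked in order.
        if txn_id not in sub:
            cause = "missing in subledger"
        elif txn_id not in gl:
            cause = "missing in GL"
        elif abs(gl[txn_id] - sub[txn_id]) <= TOLERANCE:
            continue  # Matched within tolerance, so not a break.
        elif abs(gl[txn_id] + sub[txn_id]) <= TOLERANCE:
            cause = "possible sign reversal"
        elif abs(gl[txn_id] - 2 * sub[txn_id]) <= TOLERANCE:
            cause = "possible duplicate GL posting"
        else:
            cause = "amount difference"
        # Treat a missing side as zero when sizing the break.
        diff = gl.get(txn_id, Decimal(0)) - sub.get(txn_id, Decimal(0))
        found.append((txn_id, diff, cause))
    return found


# Made-up sample rows for a single trade date.
gl_rows = [("T1", "100.00"), ("T2", "250.00"), ("T3", "75.00"),
           ("T3", "75.00"), ("T4", "-40.00")]
sub_rows = [("T1", "100.00"), ("T2", "245.00"), ("T3", "75.00"),
            ("T4", "40.00"), ("T5", "10.00")]

breaks = reconcile(gl_rows, sub_rows)
for txn_id, diff, cause in breaks:
    print(txn_id, diff, cause)
# T2 5.00 amount difference
# T3 75.00 possible duplicate GL posting
# T4 -80.00 possible sign reversal
# T5 -10.00 missing in GL
```

Amounts are parsed as Decimal rather than float so binary rounding cannot create false breaks. The labels here are only likely causes; confirming one means following the audit trail back to the originating entry on each side, which is the job described for break-trace.
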

Small Business

Pre-built workflows to help you run and grow your small business. Supports most of the tools you already use. You approve every step that touches money or customers. Install it, then ask Claude to help you get onboarded.

Notion

Auto-connect

Connect your Notion workspace to search, update, and power workflows across tools

Stripe

Payment processing and financial infrastructure tools

[Retiring] Intuit QuickBooks

Retiring January 2027. Send QuickBooks invoices, estimates, and payment links; get reports, bills, customers, leads, payroll, benchmarks, and loans. Move to Intuit QuickBooks to keep working in Claude.

Google Drive

Search, read, and upload files instantly

Microsoft 365

Access SharePoint, OneDrive, Outlook, and Teams directly in Claude
