Glean

Use Glean to search your company's knowledge, chat with Glean Assistant, and discover and use the skills and connected tools available to your organization.

What’s included

  • Glean Plugin: Runs on your computer

  • catch-up: Catch up on what you missed while away (meetings, decisions, action items, mentions, and important threads from a defined time window). Trigger phrases include "what did I miss", "catch me up", "I was…
  • code-owners: Identify who owns, maintains, or has expertise in a specific code area. Use when asked who to talk to about a system, who to request a code review from, or who has been actively working in a codebase…
  • codebase-context: Gather architectural context about an internal system from code and documentation across the organization. Use when asked to understand a system's architecture, find its repos, or get an overview bef…
  • find-examples: Find usage examples of an API, library, or code pattern across internal repositories. Use when looking for how other teams use an internal API, library, or pattern before implementing something new.
  • find-expert: Find subject matter experts on a topic, technology, or internal system by combining real expertise signals (code contributions, document authorship, and meeting or discussion activity) rather than rel…
  • glean_run: Discover and run Glean skills for enterprise app tasks

  • activity-analyzer: Analyzes user activity data to categorize by priority, identify patterns, and extract accomplishments
  • codebase-navigator: Navigates internal code repositories to find implementations, understand patterns, and trace dependencies across systems via Glean code search
  • doc-reader: Reads and analyzes enterprise documents to extract key information, requirements, or structured summaries
  • enterprise-searcher: Searches enterprise knowledge across documents, Slack, email, and other sources to find relevant information on a topic
  • meeting-analyzer: Searches and analyzes meeting transcripts to extract decisions, action items, and key discussion points
  • people-finder: Finds people by role, expertise, activity, or organizational relationship using employee search and activity signals

  • PreToolUse: Runs before a tool call
  • SessionStart: Runs when a session starts
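
The timing of these two hooks can be illustrated with a minimal sketch, in which SessionStart runs when a session starts and PreToolUse runs before a tool call. Only the two event names and their timing come from the list above; the registry, the helper functions, the payload shape, and the tool names are hypothetical and do not reflect the Glean plugin's code or any Claude API.

```python
from collections import defaultdict
from typing import Callable

# Hypothetical registry mapping an event name to its handlers (not a real API).
handlers: dict[str, list[Callable[[dict], None]]] = defaultdict(list)
log: list[str] = []  # Records the order in which things happen.


def register(event: str, handler: Callable[[dict], None]) -> None:
    """Hypothetical helper: attach a handler to an event."""
    handlers[event].append(handler)


def fire(event: str, payload: dict) -> None:
    """Hypothetical helper: call every handler registered for the event."""
    for handler in handlers[event]:
        handler(payload)


def run_session(tool_names: list[str]) -> None:
    """Simulate one session that makes a sequence of tool calls."""
    fire("SessionStart", {})  # Runs when the session starts.
    for name in tool_names:
        fire("PreToolUse", {"tool": name})  # Runs before the tool call.
        log.append(f"tool call: {name}")  # Stand-in for the actual tool call.


register("SessionStart", lambda _: log.append("SessionStart hook"))
register("PreToolUse", lambda p: log.append(f"PreToolUse hook: {p['tool']}"))

run_session(["search", "chat"])  # Hypothetical tool names.
print("\n".join(log))
```

In this sketch, the SessionStart handler runs once while the PreToolUse handler runs twice, each time immediately ahead of the call it precedes.
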

Superpowers

Core skills library for Claude Code: TDD, debugging, collaboration patterns, and proven techniques

Supabase

Auto-connect

Manage databases, authentication, and storage

Vercel

Auto-connect

Analyze, debug, and manage projects and deployments

Context7

Up-to-date docs for LLMs and AI code editors

Cloudflare

Build websites and applications, and manage your Cloudflare account

Playwright

MCP server by Microsoft for browser automation and end-to-end testing. Enables Claude to interact with web pages, take screenshots, fill forms, click elements, and run automated browser testing workflows.
