Glean

Bring enterprise context to Claude and your AI tools

Bring enterprise context to Claude and your AI tools with Glean's Remote MCP server. Search across all of your organization's connected data sources, including documents, wikis, and code repositories. Find employees by name, role, or expertise. Read specific documents, access Gmail and Outlook emails, and look up meeting details. Use custom agent workflows to build automation tailored to your organization. Make Glean your AI assistant's enterprise memory, so that Claude and other MCP-enabled applications have deep knowledge of your company's context wherever you work.

Tools

  • search
  • code_search
  • employee_search
  • chat
  • gmail_search
  • outlook_search
  • meeting_lookup
  • read_document
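
An MCP client invokes a tool by sending a JSON-RPC 2.0 `tools/call` request. The minimal sketch below builds such a request for one of the tools listed above, without sending it. The tool names come from this page. The helper `build_tool_call` is for illustration, and `<argument_name>` is a placeholder, since the page does not list each tool's parameters.

```python
import itertools
import json

# Tool names as listed on this page.
GLEAN_TOOLS = {
    "search", "code_search", "employee_search", "chat",
    "gmail_search", "outlook_search", "meeting_lookup", "read_document",
}

# Each JSON-RPC request gets its own id so responses can be matched to it.
_request_ids = itertools.count(1)


def build_tool_call(name: str, arguments: dict) -> str:
    """Hypothetical helper: serialize an MCP tools/call request."""
    if name not in GLEAN_TOOLS:
        raise ValueError(f"unknown tool: {name}")
    return json.dumps({
        "jsonrpc": "2.0",
        "id": next(_request_ids),
        "method": "tools/call",
        "params": {"name": name, "arguments": arguments},
    })


# Replace <argument_name> with a name from the tool's inputSchema.
print(build_tool_call("search", {"<argument_name>": "onboarding guide"}))
```

The actual argument names should be read from the `inputSchema` that the server returns for each tool in its `tools/list` response.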

Only use plugins from developers you trust. Anthropic does not control which tools developers make available and cannot verify that they will work as intended or that they won’t change.
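
Because the available tools can change, one possible safeguard is to compare the server's current `tools/list` result against the names you previously reviewed. This is a minimal sketch, not a feature of Glean or Claude. The helper `diff_tools` and the sample result, including `hypothetical_new_tool`, are made up for illustration.

```python
# Tool names as listed on this page, treated here as the reviewed set.
REVIEWED_TOOLS = {
    "search", "code_search", "employee_search", "chat",
    "gmail_search", "outlook_search", "meeting_lookup", "read_document",
}


def diff_tools(result: dict) -> tuple:
    """Hypothetical helper: return (added, removed) tool names, each sorted."""
    current = {tool["name"] for tool in result["tools"]}
    return sorted(current - REVIEWED_TOOLS), sorted(REVIEWED_TOOLS - current)


# Made-up tools/list result: "chat" is gone and one unreviewed tool has appeared.
sample_names = (REVIEWED_TOOLS - {"chat"}) | {"hypothetical_new_tool"}
sample_result = {"tools": [{"name": name} for name in sample_names]}

print(diff_tools(sample_result))  # (['hypothetical_new_tool'], ['chat'])
```

This check compares names only, so it would not detect a tool whose description, schema, or behavior changed under the same name.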

Wispr Flow

Auto-connect

Your meetings, notes, and tasks from Wispr Flow, now available as native context for Claude.

By Wispr Flow

Notion

Auto-connect

Connect your Notion workspace to search it, update it, and power workflows across tools.

By Notion

Atlassian

Auto-connect

Search, read, and update Jira, Confluence, Bitbucket, Loom, and other Atlassian apps with your existing Atlassian permissions.

By Atlassian

HubSpot

Auto-connect

CRM context for every answer, insight, and action.

By HubSpot

Linear

Auto-connect

Manage issues, projects, and team workflows in Linear.

By Linear (Linear Orbit, Inc.)

Granola

Auto-connect

The AI notepad for meetings, now in Claude. Ask about your notes, transcripts, and meeting context.

By Granola
