Glean Dev Docs
Anthropic verified
Search the public Glean developer documentation: APIs, SDKs, MCP, and integration guides for building with Glean.
Other plugins
Frontend Design
Anthropic verified
Frontend design skill for UI/UX implementation.
Superpowers
Anthropic verified
Core skills library for Claude Code: TDD, debugging, collaboration patterns, and proven techniques.
Code Review
Anthropic verified
Automated code review for pull requests using multiple specialized agents with confidence-based scoring.
Context7
Anthropic verified
Upstash Context7 MCP server for up-to-date documentation lookup. Connects to Context7's hosted remote MCP server (https://mcp.context7.com/mcp) to pull version-specific documentation and code examples directly from source repositories into your LLM context. No local Node.js or npx is required. Authenticate with Context7 when prompted.
Code Simplifier
Anthropic verified
Agent that simplifies and refines code for clarity, consistency, and maintainability while preserving functionality.
Playwright
Anthropic verified
Browser automation and end-to-end testing MCP server by Microsoft. Enables Claude to interact with web pages, take screenshots, fill forms, click elements, and perform automated browser testing workflows.
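
Context7 and Playwright are both MCP servers, but Context7 is reached over a hosted URL, which is why it needs no local Node.js or npx. A minimal sketch of that difference, assuming an mcpServers-style JSON client config: only the Context7 URL comes from the listing. The config keys, the server names, the npx launch of @playwright/mcp@latest, and both helper functions are assumptions for illustration, not the plugins' actual packaging.

```python
import json

# Hosted endpoint, taken from the Context7 listing.
CONTEXT7_URL = "https://mcp.context7.com/mcp"


def build_mcp_config() -> dict:
    """Hypothetical helper: build a client config with one remote and one local server."""
    return {
        # Assumption: the client reads servers from an "mcpServers" mapping.
        "mcpServers": {
            # Remote server: the client only needs a URL, so nothing runs locally.
            "context7": {"type": "http", "url": CONTEXT7_URL},
            # Assumption: a local server that the client starts as a subprocess via npx.
            "playwright": {"command": "npx", "args": ["@playwright/mcp@latest"]},
        }
    }


def needs_local_runtime(entry: dict) -> bool:
    """Hypothetical helper: an entry with a launch command must run on this machine."""
    return "command" in entry


if __name__ == "__main__":
    # Print the config as formatted JSON.
    print(json.dumps(build_mcp_config(), indent=2))
```

The sketch stores no credentials for Context7, since the listing says to authenticate when prompted.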