GleanMark

Live USPTO trademark search, conflict screening, and TTAB and office-action research across 14M records.

GleanMark gives Claude live access to the U.S. trademark record: over 14 million USPTO filings, plus TTAB (Trademark Trial and Appeal Board) proceedings and Board opinions. Ask questions such as:

  • whether a name is already taken in a category
  • who owns a mark
  • how often an owner opposes other applications
  • why an application was refused
  • how many applications were filed in a given year
  • who the top filers are in a class

Results cite real USPTO serial and registration numbers and link back to gleanmark.com.

Public research needs no account. When the user is signed in with a GleanMark account, Claude can also run knockout searches (preliminary screens for obvious conflicts) and read the user's own portfolios, clients, and deadlines, within the limits of the user's plan.

Nothing is filed, edited, deleted, or paid for. Four research tools (prosecution history analysis, TTAB proceeding analysis, Office Action research, and TTAB pleading research) save their analysis to the user's GleanMark account so it can be reopened. Every other tool only reads.

Built for trademark attorneys, paralegals, brand owners, and researchers.

Tools

  • analyze_portfolio_risk
  • analyze_prosecution_history
  • analyze_ttab_proceeding
  • check_brand_availability
  • check_domain_availability
  • compare_marks
  • count_filings_by_period
  • count_trademarks_by_attributes
  • fetch
  • get_chain_of_title
  • get_cited_mark_history
  • get_class_relationships
  • get_client_portfolios
  • get_client_ttab_activity
  • get_coexistence_evidence
  • get_cohort_event_intervals
  • get_correspondent_marks
  • get_correspondent_specialization
  • get_crowded_field_evidence
  • get_deadline_satisfaction_mapping
  • get_disclaimer_evidence
  • get_event_code_reference
  • get_event_status_mapping
  • get_fame_profile
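The split between read-only tools and tools that save analysis can be sketched as a small client-side check, for example to ask for confirmation before a call that writes to the user's account. This is a minimal sketch, not GleanMark's API: `Effect`, `classify`, and `needs_confirmation` are hypothetical names. It assumes that `analyze_prosecution_history` and `analyze_ttab_proceeding` are the prosecution history and TTAB proceeding analysis tools, and that none of the other listed names is the Office Action or TTAB pleading research tool.

```python
from enum import Enum


class Effect(Enum):
    """Hypothetical labels for what a tool call does to the user's account."""
    READ_ONLY = "read-only"
    SAVES_ANALYSIS = "saves analysis"
    UNKNOWN = "unknown"


# Assumption: these two names are two of the four tools that save analysis.
SAVING_TOOLS = frozenset({
    "analyze_prosecution_history",
    "analyze_ttab_proceeding",
})

# Assumption: every other listed tool only reads.
READ_ONLY_TOOLS = frozenset({
    "analyze_portfolio_risk", "check_brand_availability",
    "check_domain_availability", "compare_marks",
    "count_filings_by_period", "count_trademarks_by_attributes",
    "fetch", "get_chain_of_title", "get_cited_mark_history",
    "get_class_relationships", "get_client_portfolios",
    "get_client_ttab_activity", "get_coexistence_evidence",
    "get_cohort_event_intervals", "get_correspondent_marks",
    "get_correspondent_specialization", "get_crowded_field_evidence",
    "get_deadline_satisfaction_mapping", "get_disclaimer_evidence",
    "get_event_code_reference", "get_event_status_mapping",
    "get_fame_profile",
})


def classify(tool_name: str) -> Effect:
    """Hypothetical helper: look up a tool's effect by exact name."""
    if tool_name in SAVING_TOOLS:
        return Effect.SAVES_ANALYSIS
    if tool_name in READ_ONLY_TOOLS:
        return Effect.READ_ONLY
    return Effect.UNKNOWN


def needs_confirmation(tool_name: str) -> bool:
    """Hypothetical policy: confirm anything not known to be read-only."""
    return classify(tool_name) is not Effect.READ_ONLY


if __name__ == "__main__":
    # "some_unlisted_tool" is a made-up name standing in for an unlisted tool.
    for name in ("compare_marks", "analyze_ttab_proceeding", "some_unlisted_tool"):
        print(name, classify(name).value, needs_confirmation(name))
```

Matching exact names rather than prefixes matters here: `analyze_portfolio_risk` shares the `analyze_` prefix but is not among the four saving tools. Unlisted names default to confirmation because two of the saving tools have no obvious counterpart in the list.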

Only use plugins from developers you trust. Anthropic does not control which tools developers make available and cannot verify that they will work as intended or that they won’t change.
