Gleap

Work your Gleap support queue from Claude: triage the inbox and draft grounded replies to tickets, sent only after you approve them.

What’s included

  • Gleap: Connects to mcp.gleap.ai

  • draft-support-reply: Draft a reply to a Gleap support ticket, grounded in the help center and the customer's history. Use when asked to answer, reply to, or respond to a ticket, or to write a customer response.
  • triage-inbox: Triage the Gleap support inbox by finding what needs attention now, grouping it by theme, and proposing an assignment and priority for each ticket. Use when asked to triage, review the queue, check what's wait…

Atlassian

Auto-connect

Search, read and update Jira, Confluence, Bitbucket, Loom and other Atlassian apps with your existing Atlassian permissions.

HubSpot

Auto-connect

CRM context for every answer, insight, and action

Linear

Auto-connect

Manage issues, projects & team workflows in Linear

Asana

Auto-connect

Connect to Asana to coordinate tasks, projects, and goals

ClickUp

Auto-connect

Project management & collaboration for teams & agents

monday.com

Auto-connect

monday.com project management & CRM covering projects, tasks, portfolios, boards, workflows, milestones, dependencies, forms, dashboards, cross-project portfolio status, and critical paths.
