GLG

Expert intelligence, instantly in your workflow

GLG gives you instant access to the world's largest expert network directly in Claude. Search thousands of expert transcripts, explore insights across industries, and review content from your own research calls, all without leaving your workflow. Every response is grounded in moderated, GLG-hosted conversations with named, verified experts, giving you the primary intelligence you need to make faster, more confident decisions.

Tools

  • Download Call Transcript
  • Download Library Transcript
  • RSVP to Event
  • Expert Profile
  • Search Experts
  • Get Call Transcript
  • Library Event Details
  • Library Transcript
  • My Calls
  • Search Library
  • My Projects
  • Search My Calls
  • My Account

Only use plugins from developers you trust. Anthropic does not control which tools developers make available and cannot verify that they will work as intended or that they won’t change.

Google Drive

Search, read, and upload files instantly

By Google

Microsoft 365

Access SharePoint, OneDrive, Outlook, and Teams directly in Claude

By Anthropic

Slack

Auto-connect

Send messages, create canvases, and fetch Slack data

By Slack

Notion

Auto-connect

Connect your Notion workspace to search, update, and power workflows across tools

By Notion

Atlassian

Auto-connect

Search, read, and update Jira, Confluence, Bitbucket, Loom, and other Atlassian apps with your existing Atlassian permissions

By Atlassian

Linear

Auto-connect

Manage issues, projects, and team workflows in Linear

By Linear (Linear Orbit, Inc.)
