Glovo

Anything delivered in minutes

Glovo in Claude helps you find anything you need in your city and get it delivered in minutes, wherever you are. Just ask in your own words: skincare, gifts, clothes, electronics, pet supplies, supermarket items, or even flowers.

You can also refine results by budget, brand, features, ratings, and preferred stores, then view live availability, prices, and store details.

When you're ready to order, Claude takes you directly to the Glovo app or website to complete your purchase. As easy as that.

Tools

  • search_products
  • render_products_carousel

Only use plugins from developers you trust. Anthropic does not control which tools developers make available and cannot verify that they will work as intended or that they won’t change.

Other plugins

Zillow

Search homes, rentals, and neighborhoods, and check affordability.

By Zillow Inc.

Squarespace

Find a domain name for your next idea and manage your Squarespace store's orders, products, and customers, all from Claude.

By Squarespace

SlickTrip

Search flights, hotels, and seats, then get alerted the moment a price drops.

By SlickTrip

Kajabi

Build and grow your Kajabi business with Claude.

By Kajabi

Bling MCP

Access and manage your Bling account directly in Claude.

By Bling

Adspirer Search Ads

PPC and paid search agent for Google Ads and Microsoft Advertising (Bing Ads). It researches competitor ads, then plans, launches, and autonomously runs your search advertising campaigns.

By Adspirer
