Gmail

Draft replies, summarize threads, and search your inbox

Connect Gmail to Claude to find important emails quickly and understand long conversations. Claude can search your messages, read entire threads for context, and help you stay on top of your inbox. Use it to find a message you remember sending, catch up on email chains you missed, or prepare for meetings.

Tools

  • apply_sensitive_message_label
  • apply_sensitive_thread_label
  • create_draft
  • create_filter
  • create_label
  • delete_label
  • forward
  • get_message
  • get_thread
  • label_message
  • label_thread
  • list_drafts
  • list_filters
  • list_labels
  • mark_message_spam
  • mark_thread_spam
  • reply
  • search_threads
  • send_message
  • trash_message
  • trash_thread
  • unlabel_message
  • unlabel_thread
  • unmark_message_spam

Only use plugins from developers you trust. Anthropic does not control which tools developers make available and cannot verify that they will work as intended or that they won’t change.
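
Because a plugin's tools can change, one possible safeguard is to save the tool names you reviewed and compare them with what the plugin offers later. This rough sketch uses a plain set difference. The diff_tools helper and the delete_everything tool are hypothetical, and how you obtain the current list depends on your setup.

```python
from typing import Iterable


def diff_tools(reviewed: Iterable[str], current: Iterable[str]) -> dict[str, list[str]]:
    """Hypothetical helper: report tool names added or removed since the review."""
    reviewed_set, current_set = set(reviewed), set(current)
    return {
        "added": sorted(current_set - reviewed_set),    # new since the review
        "removed": sorted(reviewed_set - current_set),  # no longer offered
    }


# A few real names from the Gmail tool list, saved at review time.
reviewed_tools = ["create_draft", "get_thread", "search_threads"]

# Made-up later snapshot: "delete_everything" is not a real tool.
current_tools = ["get_thread", "search_threads", "delete_everything"]

changes = diff_tools(reviewed_tools, current_tools)
print(changes)  # {'added': ['delete_everything'], 'removed': ['create_draft']}
```

A name check like this only catches added or removed tools; it cannot tell when an existing tool starts behaving differently.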

Other plugins

Microsoft 365

Access SharePoint, OneDrive, Outlook, and Teams directly in Claude

By Anthropic

Granola

The AI notepad for meetings, now in Claude. Ask about your notes, transcripts, and meeting context.

By Granola

Wispr Flow

Your meetings, notes, and tasks from Wispr Flow, now available as native context for Claude.

By Wispr Flow

ClickUp

Project management and collaboration for teams and agents

By ClickUp

Metricool Social Media Management

Schedule posts, and analyze and manage your social media with AI

By Metricool

PlaceCall

Make phone calls to US businesses with an AI caller: book an appointment, reserve a restaurant table, or ask a question. You confirm each call and get back what the business said.

By VOYGR
