GoCardless

Build GoCardless payment API integrations

Get context-aware guidance for building GoCardless payment integrations directly in Claude. The GoCardless MCP (Model Context Protocol) server covers API endpoints, integration patterns, webhooks, and code samples for all supported languages. Use it to generate integration code, set up payment pages, handle recurring billing, and follow best practices for error handling and security.
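To make the webhook and security guidance concrete, here is a minimal sketch of the kind of integration code involved: verifying a webhook signature and skipping events that were already processed. It assumes the sender signs the raw request body with HMAC-SHA256 using a shared secret, sends the hex digest in a request header, and wraps events in an "events" array where each event has an "id". The function names, the sample secret, and the sample payload are hypothetical, and this is not output from the plugin; check the details against the GoCardless documentation.

```python
import hashlib
import hmac
import json


def verify_signature(raw_body: bytes, secret: str, signature: str) -> bool:
    """Hypothetical helper: check a hex HMAC-SHA256 signature of the raw body."""
    # Assumption: the signature covers the exact bytes received, so the body
    # must be hashed before it is parsed or re-serialized.
    expected = hmac.new(secret.encode("utf-8"), raw_body, hashlib.sha256).hexdigest()
    # compare_digest is designed to resist timing attacks on the comparison.
    return hmac.compare_digest(expected.encode("utf-8"), signature.encode("utf-8"))


def new_events(raw_body: bytes, secret: str, signature: str, seen_ids: set) -> list:
    """Hypothetical helper: return events whose ids are not yet in seen_ids."""
    if not verify_signature(raw_body, secret, signature):
        raise ValueError("invalid webhook signature")
    fresh = []
    # Assumption: the payload has the shape {"events": [{"id": ...}, ...]}.
    for event in json.loads(raw_body)["events"]:
        if event["id"] not in seen_ids:
            seen_ids.add(event["id"])  # record the id so a redelivery is skipped
            fresh.append(event)
    return fresh


# Hypothetical secret and payload; the signature is computed locally to
# stand in for the header value a real request would carry.
demo_secret = "hypothetical-webhook-secret"
demo_body = b'{"events": [{"id": "EV_DEMO_1"}]}'
demo_signature = hmac.new(
    demo_secret.encode("utf-8"), demo_body, hashlib.sha256
).hexdigest()

seen = set()
first_delivery = new_events(demo_body, demo_secret, demo_signature, seen)
second_delivery = new_events(demo_body, demo_secret, demo_signature, seen)
```

The second call returns no events because the id was recorded on the first. A production handler would likely keep seen ids in durable storage rather than an in-memory set, and mark an event as seen only once it has been handled successfully.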

Tools

  • integrate_with_gocardless
  • read_gocardless_resource

Only use plugins from developers you trust. Anthropic does not control which tools developers make available and cannot verify that they will work as intended or that they won’t change.

Other plugins

Vercel

Auto-connect

Analyze, debug, and manage projects and deployments

By Vercel

Context7

Up-to-date docs for LLMs and AI code editors

By Context7

Microsoft Learn

Search trusted Microsoft docs to power your development

By Microsoft

Atlassian

Auto-connect

Search, read, and update Jira, Confluence, Bitbucket, Loom, and other Atlassian apps with your existing Atlassian permissions

By Atlassian

Supabase

Auto-connect

Manage databases, authentication, and storage

By Supabase

Linear

Auto-connect

Manage issues, projects & team workflows in Linear

By Linear (Linear Orbit, Inc.)
