GoDaddy

Find domains, explore products, set up email, and manage your GoDaddy store, all from chat.

Start with a business idea to see available domains and explore services that can get your small business running. No account is required. Build a cart, then pay on GoDaddy.com.

If you're already a customer, you can manage an existing storefront or set up new mailboxes.

Tools

  • check_domain_availability
  • suggest_domains
  • add_store_collection_products
  • add_store_product_media
  • add_store_product_to_collections
  • add_store_variant_attribute_values
  • adjust_store_inventory
  • archive_store_collection
  • archive_store_product
  • archive_store_variant
  • archive_store_variants
  • check_mailbox_eligibility
  • commit_store_inventory
  • create_cart
  • get_cart
  • update_cart
  • create_mailbox
  • create_store_collection
  • create_store_location
  • create_store_product
  • create_store_products
  • create_store_variant
  • create_store_variant_price
  • create_store_variants

Only use plugins from developers you trust. Anthropic does not control which tools developers make available and cannot verify that they will work as intended or that they won’t change.

Shopify

Build, manage, and analyze your Shopify store.

HubSpot

Auto-connect

CRM context for every answer, insight, and action.

Firecrawl

Search and extract web data.

Playwright

Microsoft's MCP server for browser automation and end-to-end testing. It lets Claude interact with web pages, take screenshots, fill forms, click elements, and run automated browser testing workflows.

Netlify

Create, deploy, manage, and secure websites on Netlify.

Lovable

Auto-connect

Build, iterate, inspect, and deploy Lovable apps.
