Godot Game Design

Describe a game and get it built in Godot as a Windows program, an Android app or a web page you can send to friends.

What’s included

  • Pagespool Game Builder for Godot: Connects to api.pagespool.com

  • godot-game-designUse when someone wants a game, a mechanic or a script made with Godot or GDScript, asks how to do or fix something in a Godot project, or pastes GDScript or a Godot error, also with C# or an add-on. A…
View all plugins

Figma

Auto-connect

Generate diagrams and better code from Figma context

Design

Accelerate design workflows: critique, design system management, UX writing, accessibility audits, research synthesis, and dev handoff. From exploration to pixel-perfect specs.

Canva

Auto-connect

Search, create, autofill, and export Canva designs

Superpowers

Core skills library for Claude Code: TDD, debugging, collaboration patterns, and proven techniques

Supabase

Auto-connect

Manage databases, authentication, and storage

Frontend Design

Frontend design skill for UI/UX implementation
