GoMarble

GoMarble's paid media agent inside Claude. Connect Meta, Google, TikTok, LinkedIn, and Microsoft Ads with GA4, Shopify, Klaviyo, and Search Console, then ask what changed and why.

Diagnose performance, analyze winning creative, research competitor ads, write creative briefs, cut wasted spend, shift budget, launch and edit Meta and Google campaigns, build reports, and set up agents that watch your accounts on a schedule.

Changes are proposed first and applied only after you approve them, within

Other plugins

Frontend Design

Frontend design skill for UI/UX implementation

Superpowers

Core skills library for Claude Code: TDD, debugging, collaboration patterns, and proven techniques

Code Review

Automated code review for pull requests using multiple specialized agents with confidence-based scoring
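In confidence-based scoring, a separate confidence scorer rates each finding on a 0 to 100 scale, and only high-scoring findings (default threshold: 80) are reported. This is a minimal sketch of that idea, not the plugin's code: the `Finding` type, the `filter_findings` helper, and the sample data are all hypothetical.

```python
from dataclasses import dataclass


# Hypothetical record of one issue raised by one review agent.
@dataclass(frozen=True)
class Finding:
    agent: str
    location: str
    message: str
    confidence: int  # scale: 0 to 100


def filter_findings(findings, threshold=80):
    """Hypothetical helper; 80 is the plugin's default threshold."""
    kept = []
    for finding in findings:
        # Drop findings that scored below the threshold.
        if finding.confidence < threshold:
            continue
        kept.append(finding)
    # List the most confident findings first.
    return sorted(kept, key=lambda f: f.confidence, reverse=True)


# Illustrative sample data only.
sample = [
    Finding("bugs", "app.py:10", "possible None dereference", 85),
    Finding("security", "app.py:15", "unvalidated input", 92),
    Finding("style", "app.py:22", "rename variable", 40),
]
reported = filter_findings(sample)
```

Raising the threshold reduces false positives at the cost of missing some real issues.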

Context7

Upstash Context7 MCP server for up-to-date documentation lookup. Connects to Context7's hosted remote MCP server (https://mcp.context7.com/mcp) to pull version-specific documentation and code examples directly from source repositories into your LLM context. No local Node.js or npx is required. Authenticate with Context7 when prompted.
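Because the server is hosted, a client entry needs only a URL rather than a local command to launch. The sketch here builds such an entry. The URL comes from the description; the `mcpServers`, `type`, and `url` keys are assumed to match your client's config format, and the `remote_server_config` helper and the `context7` entry name are hypothetical.

```python
import json


def remote_server_config(name, url):
    """Hypothetical helper: return a JSON config entry for a remote MCP server."""
    # Assumption: the client reads an "mcpServers" map whose HTTP entries
    # use "type" and "url". There is no local "command" to run.
    entry = {"type": "http", "url": url}
    return json.dumps({"mcpServers": {name: entry}}, indent=2)


# "context7" is an arbitrary entry name chosen for illustration.
config = remote_server_config("context7", "https://mcp.context7.com/mcp")
print(config)
```

No credentials appear in the entry, on the assumption that authentication happens at the Context7 prompt.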

Code Simplifier

Agent that simplifies and refines code for clarity, consistency, and maintainability while preserving functionality

Playwright

Browser automation and end-to-end testing MCP server by Microsoft. Lets Claude interact with web pages, take screenshots, fill forms, click elements, and run automated browser testing workflows.