Gong brings revenue insights into your Claude workflows. Teams can ask questions, generate briefs, and surface risks, objections, next steps, and stakeholder context from Gong AI OS data.

Tools

  • ask_account
  • ask_deal
  • generate_brief

Only use plugins from developers you trust. Anthropic does not control which tools developers make available and cannot verify that they will work as intended or that they won’t change.

HubSpot

Auto-connect

CRM context for every answer, insight, and action

By HubSpot

Apollo.io

Auto-connect

Find leads by hiring and funding signals, enrich contacts, and manage outreach sequences

By Apollo.io

Shopify

Build, manage, and analyze your Shopify store

By Shopify

monday.com

Auto-connect

Project management and CRM covering projects, tasks, portfolios, boards, workflows, milestones, dependencies, forms, dashboards, cross-project portfolio status, and critical paths.

By monday.com

[Retiring] Intuit QuickBooks

Retiring January 2027. Send QuickBooks invoices, estimates, and payment links; get reports, bills, customers, leads, payroll, benchmarks, and loans. Move to Intuit QuickBooks to keep working in Claude.

By Intuit QuickBooks

Salesforce - Beta

Sell, serve, and operate at scale with Salesforce.

By Salesforce
