GoodMem

GoodMem: AI memory infrastructure. A Python SDK and MCP tools for managing embedders, spaces, and memories via natural language.

GoodMem provides memory infrastructure for AI agents: storage, retrieval, and semantic search over vector embeddings. The plugin exposes 41 MCP tools across 10 functional namespaces, covering embedder management, memory spaces, semantic retrieval, LLM and reranker registration, OCR, and administration. A built-in registry of 79 models (29 embedders, 34 LLMs, 16 rerankers) infers the provider type, endpoint, and dimensionality from a model identifier, which reduces manual setup.
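
To show what inferring settings from a model identifier can look like, here is a minimal sketch of a lookup-table registry. It is not GoodMem's code: the names EmbedderSpec, REGISTRY, and resolve_embedder, the table layout, and the override behavior are all assumptions. The two entries use OpenAI's default dimensions for those models.

```python
from dataclasses import dataclass, replace


# Hypothetical record of the settings a registry could fill in for you.
@dataclass(frozen=True)
class EmbedderSpec:
    provider: str
    endpoint: str
    dimensions: int


# Hypothetical two-entry table; not the actual GoodMem registry.
REGISTRY = {
    "text-embedding-3-small": EmbedderSpec("openai", "https://api.openai.com/v1", 1536),
    "text-embedding-3-large": EmbedderSpec("openai", "https://api.openai.com/v1", 3072),
}


def resolve_embedder(model_id: str, **overrides) -> EmbedderSpec:
    """Look up defaults for a model, then apply any explicit overrides (hypothetical helper)."""
    try:
        spec = REGISTRY[model_id]
    except KeyError:
        raise ValueError(f"Unknown model {model_id!r}; configure it manually") from None
    # replace() returns a new object, so the registry entry is left unchanged.
    return replace(spec, **overrides)


print(resolve_embedder("text-embedding-3-small").dimensions)  # 1536
```

With a table like this, the identifier alone is enough in the common case, and an override covers situations such as routing requests through a proxy endpoint.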

The plugin supports two usage modes. You can perform GoodMem operations directly through natural language, and Claude invokes the underlying MCP tools to create embedders, manage memory spaces, store documents, and run semantic searches. Alternatively, you can ask Claude to generate Python scripts that use the GoodMem SDK to build complete retrieval-augmented generation (RAG) pipelines and retrieval applications.
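
The store, search, and prompt-assembly steps of a RAG pipeline can be sketched without any server. This toy version does not use the GoodMem SDK: embed, ToySpace, and build_prompt are hypothetical names, and a bag-of-words count with cosine similarity stands in for a real embedding model, so it matches on shared words rather than on meaning.

```python
import math
import re
from collections import Counter


def embed(text: str) -> Counter:
    """Hypothetical stand-in for an embedder: lowercase word counts."""
    return Counter(re.findall(r"[a-z0-9]+", text.lower()))


def cosine(a: Counter, b: Counter) -> float:
    """Cosine similarity of two sparse count vectors (0.0 if either is empty)."""
    dot = sum(count * b[word] for word, count in a.items())
    norm = math.sqrt(sum(v * v for v in a.values())) * math.sqrt(sum(v * v for v in b.values()))
    return dot / norm if norm else 0.0


class ToySpace:
    """Hypothetical in-memory memory space; not a GoodMem SDK class."""

    def __init__(self) -> None:
        self.memories = []  # (text, vector) pairs

    def store(self, text: str) -> None:
        self.memories.append((text, embed(text)))

    def search(self, query: str, top_k: int = 1) -> list:
        """Return the top_k stored texts most similar to the query."""
        query_vec = embed(query)
        ranked = sorted(self.memories, key=lambda m: cosine(query_vec, m[1]), reverse=True)
        return [text for text, _ in ranked[:top_k]]


def build_prompt(space: ToySpace, question: str) -> str:
    """Place the retrieved context ahead of the question for an LLM call."""
    context = "\n".join(space.search(question))
    return f"Context:\n{context}\n\nQuestion: {question}"


space = ToySpace()
space.store("Retry authentication errors once after refreshing the token.")
space.store("Deploys run every Friday from the main branch.")
print(build_prompt(space, "authentication error handling"))
```

In a real pipeline, a registered embedder and a memory space would replace embed and ToySpace, and the assembled prompt would be sent to an LLM.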

Supported providers for embeddings, language models, and rerankers include OpenAI, Cohere, Voyage, Google, Jina, Anthropic, and Mistral. Credentials for SaaS providers are validated before API calls are made, and missing keys produce clear error messages. You can configure the plugin through environment variables or interactively in chat.
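
One plausible form of such a pre-call check is sketched here, assuming it only confirms that a key is present and non-empty. The provider-to-variable mapping, MissingCredentialError, and require_credential are hypothetical, and GoodMem's own validation may work differently.

```python
import os
from typing import Mapping, Optional

# Assumed variable names, for illustration only.
PROVIDER_KEY_VARS = {
    "openai": "OPENAI_API_KEY",
    "cohere": "COHERE_API_KEY",
}


class MissingCredentialError(RuntimeError):
    """Hypothetical error raised before any network request is attempted."""


def require_credential(provider: str, env: Optional[Mapping[str, str]] = None) -> str:
    """Return the provider's API key, or fail with a message naming the missing variable."""
    env = os.environ if env is None else env
    var = PROVIDER_KEY_VARS[provider]
    key = env.get(var, "").strip()
    if not key:
        raise MissingCredentialError(f"{provider} requires an API key: set {var}")
    return key


try:
    require_credential("openai", env={})  # an empty mapping simulates an unset key
except MissingCredentialError as err:
    print(err)  # openai requires an API key: set OPENAI_API_KEY
```

Failing early and naming the variable tells the user what to fix, whereas a missing key discovered mid-request tends to surface as a generic authorization error.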

How to use: After installing, configure your GoodMem credentials by setting the GOODMEM_BASE_URL and GOODMEM_API_KEY environment variables, or say "configure GoodMem" to set them interactively.

Then try prompts such as "Create an embedder using OpenAI text-embedding-3-small", "Create a memory space called 'project-docs' and ingest this file", "Search my memories for authentication error handling", or "Write a Python RAG pipeline using the GoodMem SDK".

Use /goodmem:help for setup guidance, /goodmem:mcp for the full MCP tools reference, and /goodmem:python for the Python SDK documentation.
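
A standalone script can read the environment first and ask only for what is missing. In this minimal sketch, the two variable names come from the setup instructions; load_settings, the terminal prompt (used here instead of the in-chat flow), the URL check, and the sample values are assumptions.

```python
import os
from getpass import getpass
from urllib.parse import urlparse


def terminal_ask(name: str) -> str:
    """Hypothetical prompt: hide input for the API key, echo it for the URL."""
    label = f"{name}: "
    return getpass(label) if name.endswith("_KEY") else input(label)


def load_settings(env=None, ask=terminal_ask) -> dict:
    """Read both GoodMem variables, calling ask() for any that are unset or empty."""
    env = os.environ if env is None else env
    settings = {
        name: env.get(name) or ask(name)
        for name in ("GOODMEM_BASE_URL", "GOODMEM_API_KEY")
    }
    # Assumed sanity check: the base URL must be an http(s) URL with a host.
    url = urlparse(settings["GOODMEM_BASE_URL"])
    if url.scheme not in ("http", "https") or not url.netloc:
        raise ValueError("GOODMEM_BASE_URL must look like https://host")
    return settings


# Placeholder values; a stub replaces the prompt so the example runs unattended.
demo = load_settings(
    env={"GOODMEM_BASE_URL": "https://goodmem.example.com"},
    ask=lambda name: "placeholder-key",
)
print(demo["GOODMEM_BASE_URL"])  # https://goodmem.example.com
```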

Other plugins

Frontend Design

Frontend design skill for UI/UX implementation

Superpowers

Core skills library for Claude Code: TDD, debugging, collaboration patterns, and proven techniques

Code Review

Automated code review for pull requests using multiple specialized agents with confidence-based scoring

Context7

Upstash Context7 MCP server for up-to-date documentation lookup. Connects to Context7's hosted remote MCP server (https://mcp.context7.com/mcp) to pull version-specific documentation and code examples directly from source repositories into your LLM context. No local Node.js or npx is required. Authenticate with Context7 when prompted.

Code Simplifier

Agent that simplifies and refines code for clarity, consistency, and maintainability while preserving functionality

Playwright

Browser automation and end-to-end testing MCP server by Microsoft. Enables Claude to interact with web pages, take screenshots, fill forms, click elements, and perform automated browser testing workflows.