Goodnotes

Turn AI insights into documents

Goodnotes instantly converts AI conversations into editable Goodnotes files. Turn SVG code into custom vector graphics and illustrations, such as freeform drawings, icons, logos, and artistic designs. Generate structured diagrams from Mermaid syntax, including flowcharts, mindmaps, and timelines. Render Markdown content as formatted rich text documents. Whether you're working with text, flowcharts, or images, move your ideas from the chat to the page, then refine, annotate, and share them in the Goodnotes app.
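
To give a feel for the three input formats, here is a minimal sketch with one small sample of each. The variable names and sample content are hypothetical, and it is an assumption that the plugin accepts these exact snippets. The code only builds the text and checks that the SVG is well-formed XML; it does not call Goodnotes.

```python
import xml.etree.ElementTree as ET

SVG_NS = "http://www.w3.org/2000/svg"

# Hypothetical sample content; assumed, not confirmed, to suit the plugin.

# SVG: a simple icon made of a single outlined circle.
svg_icon = f"""<svg xmlns="{SVG_NS}" viewBox="0 0 100 100" width="100" height="100">
  <circle cx="50" cy="50" r="40" fill="gold" stroke="black" stroke-width="2"/>
</svg>"""

# Mermaid: a left-to-right flowchart with four nodes and three edges.
mermaid_flowchart = """flowchart LR
    A[Chat] --> B[Goodnotes file]
    B --> C[Annotate]
    B --> D[Share]"""

# Markdown: a heading followed by a short bulleted list.
markdown_notes = """# Meeting notes

- **Decision:** ship the draft
- **Next step:** annotate the diagram"""

# Parsing raises ET.ParseError if the SVG is not well-formed XML.
svg_root = ET.fromstring(svg_icon)
print(svg_root.tag)  # → {http://www.w3.org/2000/svg}svg
```

All three formats are plain text, so you can read and adjust them in the chat before moving them to the page.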

Tools

  • draw_svg_image
  • generate_mermaid_diagram
  • create_markdown_text_document
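
Judging by their names, each tool appears to handle one input format. The sketch below illustrates that assumed mapping with a simple heuristic. The pick_tool helper and its keyword set are hypothetical and are not part of the plugin; only the three tool names come from the list above.

```python
# Hypothetical, non-exhaustive set of keywords that open a Mermaid diagram.
MERMAID_KEYWORDS = {"flowchart", "graph", "mindmap", "timeline"}


def pick_tool(content: str) -> str:
    """Hypothetical helper: guess which tool suits a piece of content."""
    text = content.lstrip()
    # SVG starts with an <svg> element, optionally after an XML declaration.
    if text.startswith("<svg") or (text.startswith("<?xml") and "<svg" in text):
        return "draw_svg_image"
    # Assume a Mermaid diagram names its diagram type as the first word.
    words = text.split(maxsplit=1)
    if words and words[0] in MERMAID_KEYWORDS:
        return "generate_mermaid_diagram"
    # Treat anything else as Markdown text.
    return "create_markdown_text_document"


print(pick_tool("mindmap\n  root((Ideas))"))  # → generate_mermaid_diagram
print(pick_tool("# Meeting notes"))  # → create_markdown_text_document
```

The heuristic is deliberately rough: ordinary text that happens to begin with a lowercase word like "timeline" would be mistaken for Mermaid.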

Only use plugins from developers you trust. Anthropic does not control which tools developers make available and cannot verify that they will work as intended or that they won’t change.

Other plugins

Google Calendar

Manage your schedule and coordinate meetings effortlessly

By Google

Google Drive

Search, read, and upload files instantly

By Google

Microsoft 365

Access SharePoint, OneDrive, Outlook, and Teams directly in Claude

By Anthropic

monday.com

Project management and CRM covering projects, tasks, portfolios, boards, workflows, milestones, dependencies, forms, dashboards, cross-project portfolio status, and critical paths

By monday.com

Zoom for Claude

Search, recap, and act on your Zoom meetings

By Zoom

ElevenLabs

Manage your ElevenAgents voice agents from the chat

By ElevenLabs
