Google Ads by Markifact

Create, manage and report on Google Ads in Claude. Markifact's Google Ads MCP builds Search and Performance Max campaigns and responsive search ads; manages budgets, bids, keywords and negative keywords; and runs reports and audits. Every change waits for your approval.
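
The approval step can be pictured as a gate between a proposed change and the account it affects. Here is a minimal sketch of that pattern, assuming budget edits held in memory. ProposedChange, apply_if_approved, the campaign names and the amounts are all hypothetical; none of them come from Markifact's API.

```python
from dataclasses import dataclass
from typing import Callable


@dataclass(frozen=True)
class ProposedChange:
    """Hypothetical record of one budget edit awaiting approval."""
    campaign: str
    new_budget: float


def apply_if_approved(
    changes: list[ProposedChange],
    budgets: dict[str, float],
    approve: Callable[[ProposedChange], bool],
) -> list[ProposedChange]:
    """Hypothetical helper: write a change only after approve() returns True."""
    applied = []
    for change in changes:
        if approve(change):  # a rejected change leaves the budget untouched
            budgets[change.campaign] = change.new_budget
            applied.append(change)
    return applied


# Illustrative values only, not real account data.
budgets = {"search-brand": 20.0, "pmax-all": 50.0}
proposed = [ProposedChange("search-brand", 25.0), ProposedChange("pmax-all", 500.0)]

# Stand-in for a person's answers: approve the first change, reject the second.
decisions = {"search-brand": True, "pmax-all": False}
applied = apply_if_approved(proposed, budgets, lambda c: decisions[c.campaign])

print(budgets)  # {'search-brand': 25.0, 'pmax-all': 50.0}
```

Asking once per change, rather than once per batch, lets a reviewer accept a small budget increase while rejecting a large one proposed alongside it.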

  • Developer tier: Verified (verified plugins come from developers whose identity Anthropic has verified)
  • Made by: Markifact
  • Categories: Marketing, APIs

What’s included

  • Markifact: Connects to api.markifact.com

  • getting-started: Learn how to use the Markifact plugin to discover and run marketing operations, select connections and accounts, and work with files. Use for onboarding or guidance on the plugin's workflow.
  • google-ads: Work with Google Ads through Markifact. Use for Google Ads reports, account audits, search term and wasted spend reviews, keyword research, and changes to campaigns, ad groups, keywords, budgets, bids…
  • google-ads-audit: Run a full Google Ads audit through Markifact. Use when the user asks to audit a Google Ads account. Scores 52 Google Ads audit checks as Pass, Evaluate or Fail across account settings, conversion tra…
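
The google-ads-audit entry grades each check as Pass, Evaluate or Fail within an area of the account. One way such results might be rolled up per area is sketched here. Only the three status labels and the "account settings" area come from the listing; the summarize helper, the check names, the "other area" placeholder and the sample results are assumptions, not Markifact's checks or scoring method.

```python
from collections import Counter
from enum import Enum


class Status(Enum):
    """The three grades named in the listing."""
    PASS = "Pass"
    EVALUATE = "Evaluate"
    FAIL = "Fail"


def summarize(results: list[tuple[str, str, Status]]) -> dict[str, Counter]:
    """Hypothetical helper: count each status within each area."""
    summary: dict[str, Counter] = {}
    for area, _check, status in results:
        summary.setdefault(area, Counter())[status.value] += 1
    return summary


# Hypothetical (area, check, status) rows; not real audit output.
results = [
    ("account settings", "check-1", Status.PASS),
    ("account settings", "check-2", Status.FAIL),
    ("account settings", "check-3", Status.PASS),
    ("other area", "check-4", Status.EVALUATE),
]

summary = summarize(results)

# Collect every check that did not pass, keeping the input order.
follow_up = [check for _area, check, status in results if status is not Status.PASS]

print(summary["account settings"]["Pass"])  # 2
print(follow_up)  # ['check-2', 'check-4']
```
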

Metricool Social Media Management

Schedule posts, and analyze and manage social media, with AI.

Windsor.ai

Instagram, Meta Ads, Google Ads, Google Analytics, Google Search Console, Google Business Profile, YouTube, TikTok, LinkedIn & 350+ sources. Report on them and manage ads and posts.

Small Business

Pre-built small business workflows to help you run and grow your business. Supports a majority of the tools you already use. You approve every step that touches money or customers. Install and then ask Claude to help you get onboarded.

Windsor.ai for Social Media

Analyze and post organic social content across Instagram, Facebook, TikTok, YouTube, LinkedIn, Threads and Google Business Profile. Reply to comments and reviews, update videos and listings.

Windsor.ai Ads and Marketing Data

Analyze Instagram, Meta Ads (Facebook Ads), Google Ads, Google Analytics 4, YouTube, Search Console, TikTok, Google Business Profile and Facebook Pages in Claude, Cowork and Claude Code through Windsor.ai, along with LinkedIn, Shopify, Google Merchant Center, Amazon, Threads, Microsoft Ads, GoHighLevel, HubSpot, Salesforce, Stripe and the rest of Windsor.ai's 350+ sources, and make changes on many of them. Report on campaigns, keywords, search terms, quality score, impression share, ROAS and

Adspirer

Cross-platform ad management for Google Ads, Meta Ads, TikTok Ads, and LinkedIn Ads. 91 tools for keyword research, campaign creation, performance analysis, and budget optimization.
