Google Ads Optimizer - Automations.app

Audit Google Ads campaigns, validate conversion tracking, and prioritize profitable improvements from exports or authorized read-only reports. Includes 10 instruction-only skills.

  • Developer tier: Verified (verified plugins come from developers whose identity Anthropic has verified)
  • Made by: Automations.app
  • Categories: Marketing, APIs

What’s included

  • google-ads-action-plan: Turn a Google Ads audit into a prioritized, review-ready optimization plan with evidence, owners and guardrails.
  • google-ads-audit: Run a Google Ads audit or triage an account-wide performance drop and prioritize fixes across campaigns.
  • google-ads-budget-bidding: Review Google Ads budget pacing, impression share, bid strategies, target CPA or target ROAS, and reallocation options.
  • google-ads-conversion-qa: Diagnose inaccurate or missing Google Ads conversions, duplicate actions, tracking lag, and poor lead quality.
  • google-ads-creative-landing-pages: Review Google Ads Search ad relevance, draft responsive search ad concepts, and diagnose post-click friction.
  • google-ads-experiments: Design or interpret a Google Ads experiment, including test split, decision threshold, guardrails and conversion lag.
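
The skills are instruction-only, so the code here is not part of the plugin. It is a minimal sketch of the arithmetic a budget and bidding review might apply to an export: budget pacing, CPA (cost / conversions), and ROAS (conversion value / cost). The column names, sample figures, targets, linear pacing model, 10% tolerance, and the review function are all hypothetical.

```python
import csv
import io

# Hypothetical export: column names and figures are made up for illustration.
SAMPLE_EXPORT = """campaign,cost,conversions,conversion_value,monthly_budget
Brand,400,40,2000,1000
Generic,900,15,1350,1200
"""


def review(export_text, day, days_in_month, target_cpa, target_roas, tolerance=0.1):
    """Hypothetical helper: compute pacing, CPA and ROAS per campaign and flag misses."""
    findings = []
    for row in csv.DictReader(io.StringIO(export_text)):
        cost = float(row["cost"])
        conversions = float(row["conversions"])
        value = float(row["conversion_value"])

        # Assumption: spend should accrue evenly across the month.
        expected_spend = float(row["monthly_budget"]) * day / days_in_month
        pacing = cost / expected_spend
        # CPA is undefined without conversions; ROAS is undefined without cost.
        cpa = cost / conversions if conversions else None
        roas = value / cost if cost else None

        flags = []
        if pacing > 1 + tolerance:
            flags.append("over-pacing")
        elif pacing < 1 - tolerance:
            flags.append("under-pacing")
        if cpa is None and cost > 0:
            flags.append("spend with no conversions")
        elif cpa is not None and cpa > target_cpa:
            flags.append("CPA above target")
        if roas is not None and roas < target_roas:
            flags.append("ROAS below target")

        findings.append({"campaign": row["campaign"], "pacing": pacing,
                         "cpa": cpa, "roas": roas, "flags": flags})
    return findings


# Hypothetical targets, checked on day 15 of a 30-day month.
findings = review(SAMPLE_EXPORT, day=15, days_in_month=30, target_cpa=30, target_roas=3)
for finding in findings:
    print(finding["campaign"], finding["flags"])
# Brand ['under-pacing']
# Generic ['over-pacing', 'CPA above target', 'ROAS below target']
```

In this made-up sample, Brand beats both targets while underspending and Generic misses both while overspending, which is the pattern that would suggest a reallocation. The sketch ignores conversion lag, so recent days may overstate CPA and understate ROAS.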

Metricool Social Media Management

Schedule posts, analyze, and manage social media with AI.

Windsor.ai

Report on Instagram, Meta Ads, Google Ads, Google Analytics, Google Search Console, Google Business Profile, YouTube, TikTok, LinkedIn and 350+ sources, and manage ads and posts.

Small Business

Pre-built workflows to help you run and grow your small business. Supports most of the tools you already use. You approve every step that touches money or customers. Install it, then ask Claude to help you get onboarded.

Windsor.ai for Social Media

Analyze and post organic social content across Instagram, Facebook, TikTok, YouTube, LinkedIn, Threads and Google Business Profile. Reply to comments and reviews, and update videos and listings.

Windsor.ai Ads and Marketing Data

Analyze Instagram, Meta Ads (Facebook Ads), Google Ads, Google Analytics 4, YouTube, Search Console, TikTok, Google Business Profile and Facebook Pages in Claude, Cowork and Claude Code through Windsor.ai. It also covers LinkedIn, Shopify, Google Merchant Center, Amazon, Threads, Microsoft Ads, GoHighLevel, HubSpot, Salesforce, Stripe and the rest of Windsor.ai's 350+ sources, and lets you make changes on many of them. Report on campaigns, keywords, search terms, quality score, impression share, ROAS and

Adspirer

Cross-platform ad management for Google Ads, Meta Ads, TikTok Ads, and LinkedIn Ads. 91 tools for keyword research, campaign creation, performance analysis, and budget optimization.
