Google Analytics by Markifact

Report on and configure Google Analytics in Claude. Markifact's Google Analytics MCP pulls GA4 traffic, conversion, funnel and real-time reports, audits tracking, and manages key events, custom dimensions, audiences and property settings. Every change waits for your approval.
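
The split between reports and approval-gated changes can be sketched as a small gate. This is a minimal illustration under assumptions, not Markifact's implementation: the operation names, the `ApprovalGate` class, and the `approve` callback are all hypothetical, and nothing here contacts GA4.

```python
from dataclasses import dataclass, field
from typing import Callable

# Hypothetical operation names, not Markifact's actual tool names.
READ_ONLY = {"run_report", "run_funnel_report", "run_realtime_report", "audit_tracking"}


@dataclass
class ApprovalGate:
    """Hypothetical gate: reads run directly, anything else needs approval."""

    approve: Callable[[str, dict], bool]  # stands in for asking the user
    executed: list = field(default_factory=list)  # record of what ran

    def run(self, operation: str, params: dict) -> str:
        # Operations outside the read-only set are treated as changes.
        if operation not in READ_ONLY and not self.approve(operation, params):
            return "rejected"
        # A real client would make its API call here; this sketch only records it.
        self.executed.append((operation, params))
        return "executed"


# A user who declines every change.
gate = ApprovalGate(approve=lambda operation, params: False)
print(gate.run("run_report", {"metric": "sessions"}))       # executed
print(gate.run("create_key_event", {"event": "sign_up"}))   # rejected
```

Listing the read-only operations, rather than the changing ones, means an unrecognized operation defaults to asking for approval.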

  • Developer tier: Verified (verified plugins come from developers whose identity Anthropic has verified)
  • Made by: Markifact
  • Categories: Marketing, Websites

What’s included

  • Markifact: Connects to api.markifact.com

  • getting-started: Learn how to use the Markifact plugin to discover and run marketing operations, select connections and accounts, and work with files. Use for onboarding or guidance on the plugin's workflow.
  • google-analytics: Work with Google Analytics 4 (GA4) through Markifact. Use for GA4 reports, funnels, real-time data, tracking audits, and changes to key events, custom dimensions and metrics, audiences, data streams a…

Other plugins

Shopify

Build, manage, and analyze your Shopify store

HubSpot (Auto-connect)

CRM context for every answer, insight, and action

Firecrawl

Search and extract web data

Metricool Social Media Management

Schedule posts, analyze, and manage social media with AI

Windsor.ai

Report on Instagram, Meta Ads, Google Ads, Google Analytics, Google Search Console, Google Business Profile, YouTube, TikTok, LinkedIn & 350+ sources, and manage ads and posts.

Playwright

Browser automation and end-to-end testing MCP server by Microsoft. Enables Claude to interact with web pages, take screenshots, fill forms, click elements, and perform automated browser testing workflows.
