Google Analytics Skills – Automations.app

12 Google Analytics 4 (GA4) skills covering traffic and attribution, key events, funnels, ecommerce, tagging audits, report QA, the Data API, and BigQuery reconciliation.

  • Developer tier: Verified (verified plugins come from developers whose identity Anthropic has verified)
  • Made by: Automations.app
  • Categories: Data, APIs, Databases

What’s included

  • ga4-attribution-comparison: Explain differences among GA4 event attribution, session acquisition, first-touch acquisition, and Ads reporting. Use to reconcile credit, not to equate conversions across platforms.
  • ga4-bigquery-reconciliation: Plan aggregate GA4 BigQuery export queries, then reconcile export metrics with the GA4 interface or Data API. Use for read-only comparison, not to change export configuration.
  • ga4-campaign-tagging-audit: Audit existing URLs and draft a consistent UTM scheme for GA4 acquisition reporting. Use for attribution hygiene, not for automatically changing active links.
  • ga4-data-api-report-planning: Draft read-only Google Analytics Data API report requests and validate dimension/metric compatibility, aggregation, pagination, and quota. Use for API query specs and response QA.
  • ga4-ecommerce-reporting: Analyze GA4 purchases, checkout, products, and revenue using aggregate data. Use for ecommerce KPI reviews, reconciliation, or instrumentation QA.
  • ga4-events-and-key-events: Audit GA4 event counts, taxonomy, parameter availability, and key-event trends. Use to diagnose count changes or draft measurement specifications without changing settings.
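
To give a sense of the check that ga4-campaign-tagging-audit describes, here is a minimal sketch of a read-only UTM audit. It is not the plugin's code. The function audit_url, the required-parameter list, the lowercase rule, the approved medium values, and the sample URL are all hypothetical choices for illustration.

```python
from urllib.parse import parse_qs, urlsplit

# Assumption: hypothetical house rules, not the plugin's UTM scheme.
REQUIRED = ("utm_source", "utm_medium", "utm_campaign")
ALLOWED_MEDIUMS = {"cpc", "email", "social", "referral"}


def audit_url(url: str) -> list:
    """Hypothetical helper: list tagging issues without modifying the URL."""
    # keep_blank_values=True retains empty tags such as "utm_source=".
    params = parse_qs(urlsplit(url).query, keep_blank_values=True)
    issues = []
    for key in REQUIRED:
        values = params.get(key, [])
        if not any(values):  # absent or empty
            issues.append(f"missing {key}")
            continue
        if len(values) > 1:
            issues.append(f"duplicate {key}")
        if any(v != v.lower() for v in values):
            issues.append(f"uppercase in {key}")
    # Compare each medium, ignoring case, against the approved vocabulary.
    for medium in params.get("utm_medium", []):
        if medium and medium.lower() not in ALLOWED_MEDIUMS:
            issues.append(f"unapproved utm_medium: {medium}")
    return issues


# Hypothetical sample link.
print(audit_url("https://example.com/?utm_source=Newsletter&utm_medium=e-mail"))
# ['uppercase in utm_source', 'missing utm_campaign', 'unapproved utm_medium: e-mail']
```

The function only reports findings and never rewrites the link, which keeps any change to active links a manual decision.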
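
The request planning and pagination QA that ga4-data-api-report-planning describes might look roughly like the following sketch, which assumes the JSON shape of the Data API's runReport method (limit, offset, rows, rowCount). It is not the plugin's code. The helpers build_request and fetch_all, the chosen dimension, metric, and date range, and the fake_run_report stub that stands in for a real API call are hypothetical.

```python
from typing import Callable


def build_request(offset: int, page_size: int) -> dict:
    """Hypothetical helper: draft a read-only runReport request body."""
    return {
        # Assumption: example date range, dimension, and metric.
        "dateRanges": [{"startDate": "28daysAgo", "endDate": "yesterday"}],
        "dimensions": [{"name": "sessionSource"}],
        "metrics": [{"name": "sessions"}],
        # An explicit sort order keeps rows in a consistent order across pages.
        "orderBys": [{"dimension": {"dimensionName": "sessionSource"}}],
        "limit": str(page_size),
        "offset": str(offset),
        "returnPropertyQuota": True,  # ask for quota status in the response
    }


def fetch_all(run_report: Callable[[dict], dict], page_size: int) -> list:
    """Hypothetical helper: page through results and verify the row total."""
    rows = []
    while True:
        response = run_report(build_request(len(rows), page_size))
        page = response.get("rows", [])
        total = response.get("rowCount", 0)
        rows.extend(page)
        if not page or len(rows) >= total:
            break
    # Response QA: collected rows should match the reported total.
    if len(rows) != total:
        raise ValueError(f"expected {total} rows, got {len(rows)}")
    return rows


def fake_run_report(body: dict) -> dict:
    """Hypothetical stub serving five placeholder rows; makes no network call."""
    data = [{"id": i} for i in range(5)]
    start, size = int(body["offset"]), int(body["limit"])
    return {"rows": data[start:start + size], "rowCount": len(data)}


print(len(fetch_all(fake_run_report, page_size=2)))  # 5
```

Passing the transport in as a callable lets the paging logic be checked without credentials or quota use.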

Small Business

Pre-built workflows to help you run and grow your small business. Supports most of the tools you already use. You approve every step that touches money or customers. Install it, then ask Claude to help you get onboarded.

Notion

Auto-connect

Connect your Notion workspace to search, update, and power workflows across tools

Supabase

Auto-connect

Manage databases, authentication, and storage

Cloudflare

Build websites and applications, and manage your Cloudflare account

Airtable

Bring your structured data to Claude

Lovable

Auto-connect

Build, iterate, inspect, and deploy Lovable apps
