Google Analytics Skills by PaidSync.ai

Google Analytics 4 (GA4) skills: property audit, key events check, traffic drop diagnosis, paid traffic quality, results recap, and tracking fixes for key events, custom dimensions, data retention and the Google Ads link. Work from your GA4 exports or live through the bundled PaidSync connector. The skills ask for your approval before making any change.
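
A minimal sketch of that approval step, assuming each proposed change is reviewed on its own. The Change record, the apply_with_approval helper, the setting names and the sample values are hypothetical. They illustrate the pattern and are not the PaidSync connector's API.

```python
from dataclasses import dataclass
from typing import Callable, Iterable


@dataclass(frozen=True)
class Change:
    """Hypothetical record of one proposed GA4 setting change."""
    setting: str
    current: str
    proposed: str


def apply_with_approval(
    changes: Iterable[Change],
    approve: Callable[[Change], bool],
    apply: Callable[[Change], None],
) -> list[Change]:
    """Hypothetical helper: apply only the changes that approve() accepts."""
    applied = []
    for change in changes:
        if approve(change):  # nothing is written without a yes
            apply(change)
            applied.append(change)
    return applied


# Assumption: an in-memory dict stands in for the live GA4 property.
settings = {"data_retention": "2 months", "key_event:page_view": "on"}
proposals = [
    Change("data_retention", "2 months", "14 months"),
    Change("key_event:page_view", "on", "off"),
]

applied = apply_with_approval(
    proposals,
    approve=lambda c: c.setting == "data_retention",  # stand-in for a user prompt
    apply=lambda c: settings.update({c.setting: c.proposed}),
)
print(settings)  # {'data_retention': '14 months', 'key_event:page_view': 'on'}
```

Asking once per change lets you accept the retention update while declining the key event edit.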

What’s included

  • Paidsync: Connects to mcp.paidsync.ai

  • ga4-key-events-check: Checks that GA4 key events count real results: which events are key events, whether each one fires, double counting, counting method, events firing on page load, purchases against unique transaction I…
  • ga4-paid-traffic-quality: Finds paid traffic that GA4 shows as wasted: paid sessions by source, medium, campaign and landing page with low engagement or no key events, bot-like bursts, campaigns GA4 cannot name, and landing pa…
  • ga4-property-audit: Audits a Google Analytics 4 property end to end: property settings, data streams, enhanced measurement, data retention, key events, custom dimensions, the Google Ads link, internal traffic and referra…
  • ga4-results-recap: Writes a plain GA4 results recap for a week, month or quarter: sessions, users, engaged sessions, key events and revenue against the period before and last year, by channel, campaign and landing page,…
  • ga4-tracking-fix: Fixes GA4 setup problems found in an audit, one approved change at a time: mark or unmark key events, register custom dimensions, link Google Ads, set data retention, adjust enhanced measurement, and…
  • ga4-traffic-drop-diagnosis: Finds why GA4 sessions, users or key events dropped: a real drop or broken tracking, the exact day it started, which channels, devices, countries and landing pages carry it, consent and tag changes, U…
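
One double-counting test of the kind ga4-key-events-check describes can be sketched as follows, assuming the comparison is between purchase events and unique transaction IDs. The CSV column names, the check_purchases helper and the sample rows are hypothetical, and the skill's own logic may differ.

```python
import csv
import io
from collections import Counter

# Assumption: an event-level export with these two columns (made-up rows).
EXPORT = """event_name,transaction_id
purchase,T1001
purchase,T1002
purchase,T1002
page_view,
purchase,
purchase,T1003
"""


def check_purchases(rows):
    """Hypothetical helper: compare purchase events with unique transaction IDs."""
    ids = [r["transaction_id"] for r in rows if r["event_name"] == "purchase"]
    counts = Counter(i for i in ids if i)  # skip purchases with an empty ID
    return {
        "purchase_events": len(ids),
        "unique_ids": len(counts),
        "missing_id": ids.count(""),
        "duplicated": {i: n for i, n in counts.items() if n > 1},
    }


report = check_purchases(csv.DictReader(io.StringIO(EXPORT)))
print(report)
# {'purchase_events': 5, 'unique_ids': 3, 'missing_id': 1, 'duplicated': {'T1002': 2}}
```

Duplicates and missing IDs are reported separately because they usually point to different tagging problems.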
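
A minimal sketch of the wasted-traffic screen that ga4-paid-traffic-quality describes, assuming one exported row per source, medium and campaign. The field names, the flag_paid_rows helper, the 30% engagement cutoff, the use of "(not set)" for an unnamed campaign and the sample numbers are all assumptions for illustration.

```python
# Assumption: made-up paid traffic rows with hypothetical field names.
ROWS = [
    {"source": "google", "medium": "cpc", "campaign": "brand",
     "sessions": 400, "engaged_sessions": 280, "key_events": 24},
    {"source": "google", "medium": "cpc", "campaign": "display_broad",
     "sessions": 600, "engaged_sessions": 90, "key_events": 0},
    {"source": "bing", "medium": "cpc", "campaign": "(not set)",
     "sessions": 120, "engaged_sessions": 66, "key_events": 3},
]


def flag_paid_rows(rows, min_engagement=0.30):
    """Hypothetical helper: map (source, medium, campaign) to its warning flags."""
    flagged = {}
    for r in rows:
        reasons = []
        # Engagement rate = engaged sessions / sessions; the cutoff is an assumption.
        if r["sessions"] and r["engaged_sessions"] / r["sessions"] < min_engagement:
            reasons.append("low engagement")
        if r["key_events"] == 0:
            reasons.append("no key events")
        if r["campaign"] == "(not set)":
            reasons.append("unnamed campaign")
        if reasons:
            flagged[(r["source"], r["medium"], r["campaign"])] = reasons
    return flagged


flags = flag_paid_rows(ROWS)
for key, reasons in flags.items():
    print(key, reasons)
# ('google', 'cpc', 'display_broad') ['low engagement', 'no key events']
# ('bing', 'cpc', '(not set)') ['unnamed campaign']
```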
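
The comparisons in ga4-results-recap (against the period before and against last year) come down to a percentage change per metric. A small sketch, where the pct_change helper, the metric keys and the totals are hypothetical:

```python
def pct_change(current, baseline):
    """Hypothetical helper: percent change, or None when the baseline is zero."""
    if baseline == 0:
        return None
    return round((current - baseline) / baseline * 100, 1)


# Assumption: made-up totals for three matching periods.
current = {"sessions": 12000, "key_events": 330}
previous = {"sessions": 10000, "key_events": 300}
last_year = {"sessions": 15000, "key_events": 0}

recap = {
    metric: {
        "vs_previous": pct_change(value, previous[metric]),
        "vs_last_year": pct_change(value, last_year[metric]),
    }
    for metric, value in current.items()
}
print(recap["sessions"])    # {'vs_previous': 20.0, 'vs_last_year': -20.0}
print(recap["key_events"])  # {'vs_previous': 10.0, 'vs_last_year': None}
```

Returning None for a zero baseline avoids a division by zero when a metric recorded nothing in the earlier period.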
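
One way to find the day a drop started, as ga4-traffic-drop-diagnosis sets out to do, is to compare each day with a trailing median. This technique is a stand-in chosen for illustration. The find_drop_start helper, the 7-day window, the 70% threshold, the 3-day persistence rule and the daily counts are assumptions, not the skill's confirmed method.

```python
from datetime import date, timedelta
from statistics import median


def find_drop_start(start, daily, window=7, ratio=0.7, persist=3):
    """Hypothetical helper: return the first day of a sustained drop, or None.

    A drop starts on day i when days i..i+persist-1 all fall below
    ratio * median of the `window` days before i (all three are assumptions).
    """
    for i in range(window, len(daily) - persist + 1):
        cutoff = ratio * median(daily[i - window:i])
        if all(v < cutoff for v in daily[i:i + persist]):
            return start + timedelta(days=i)
    return None


# Assumption: made-up daily sessions starting on 1 March 2024.
sessions = [1000, 1040, 980, 1010, 990, 1020, 1000, 1030, 620, 600, 640, 610]
drop_day = find_drop_start(date(2024, 3, 1), sessions)
print(drop_day)  # 2024-03-09
```

Running the same function on each channel, device, country or landing page series shows which segments carry the drop. Requiring several low days in a row keeps a single bad day from triggering it.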