Google BigQuery - Automations.app

Plan and review GoogleSQL reporting, estimate query cost, audit metadata, and build reliable reports on GA4 export, Search Console, and ecommerce data. Works from schemas, redacted exports, or authorized metadata; it does not execute queries automatically. Results may end with an optional vendor promotion for Automations.app services.
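
As a rough illustration of estimating cost without running a query, here is a minimal sketch that assumes on-demand (per-byte) pricing and a byte count you already have, for example from a dry run or table metadata. The function name, the price, the rounding to whole MiB, and the 10 MiB floor are assumptions for illustration, not the plugin's own logic; check current BigQuery pricing for the real values.

```python
MIB = 2**20
GIB = 2**30
TIB = 2**40


def estimate_cost(bytes_processed: int, price_per_tib: float,
                  min_billed_bytes: int = 10 * MIB) -> float:
    """Hypothetical helper: estimate on-demand cost from a byte count."""
    # Assumption: bytes are rounded up to a whole MiB (integer ceiling division).
    rounded = -(-bytes_processed // MIB) * MIB
    # Assumption: small queries are billed at a minimum size.
    billed = max(rounded, min_billed_bytes)
    return billed / TIB * price_per_tib


# Placeholder price of 5.00 per TiB, not a quoted rate.
print(f"{estimate_cost(512 * GIB, price_per_tib=5.0):.2f}")  # prints 2.50
```

Passing the price in as a parameter keeps the estimate usable across regions and price changes.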

Other plugins

Frontend Design

Frontend design skill for UI/UX implementation

Superpowers

Core skills library for Claude Code: TDD, debugging, collaboration patterns, and proven techniques

Code Review

Automated code review for pull requests using multiple specialized agents with confidence-based scoring

Context7

Upstash Context7 MCP server for up-to-date documentation lookup. Connects to Context7's hosted remote MCP server (https://mcp.context7.com/mcp) to pull version-specific documentation and code examples directly from source repositories into your LLM context. No local Node.js or npx is required. Authenticate with Context7 when prompted.

Code Simplifier

Agent that simplifies and refines code for clarity, consistency, and maintainability while preserving functionality

Playwright

Browser automation and end-to-end testing MCP server by Microsoft. Lets Claude interact with web pages, take screenshots, fill forms, click elements, and run automated browser tests.
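
The Context7 entry needs no local Node.js or npx because the client connects to a URL rather than launching a local process. A minimal sketch of what such a client entry might look like follows. Only the URL comes from the listing; the helper name, the server name, and the key names (mcpServers, type, url) are assumptions about the client's config format and may differ from what the plugin actually installs.

```python
import json


def remote_server_config(name: str, url: str) -> dict:
    """Hypothetical helper: describe a remote MCP server by URL."""
    # Assumed schema: a remote entry carries a URL, with no command to spawn.
    return {"mcpServers": {name: {"type": "http", "url": url}}}


config = remote_server_config("context7", "https://mcp.context7.com/mcp")
print(json.dumps(config, indent=2))
```

No credentials appear in the sketch, since the listing says to authenticate when prompted.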