Google Business Profile by Markifact

Manage reviews, posts and profiles in Claude. Markifact's Google Business Profile MCP server replies to reviews, publishes posts and photos, updates hours and business details, and reports on calls, directions and views for each location. Every change waits for your approval before it is applied.
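
To illustrate the approval step, here is a minimal sketch of one way to hold changes until a person confirms them. It is not Markifact's implementation: the ApprovalQueue class, its methods, and the in-memory profile dictionary are all hypothetical.

```python
from dataclasses import dataclass, field
from typing import Callable


@dataclass
class ApprovalQueue:
    """Hypothetical queue that defers each change until it is approved."""

    pending: dict[int, tuple[str, Callable[[], None]]] = field(default_factory=dict)
    next_id: int = 1

    def propose(self, summary: str, action: Callable[[], None]) -> int:
        # Store the change without running it and return an ID for review.
        change_id = self.next_id
        self.pending[change_id] = (summary, action)
        self.next_id += 1
        return change_id

    def approve(self, change_id: int) -> None:
        # Remove the change from the queue, then run it.
        _, action = self.pending.pop(change_id)
        action()

    def reject(self, change_id: int) -> None:
        # Discard the change without running it.
        del self.pending[change_id]


# Hypothetical stand-in for a location's business details.
profile = {"hours": "9:00-17:00"}
queue = ApprovalQueue()

change = queue.propose("Extend hours", lambda: profile.update(hours="9:00-18:00"))
print(profile["hours"])  # 9:00-17:00 (still waiting for approval)
queue.approve(change)
print(profile["hours"])  # 9:00-18:00
```

Because approving removes the entry from the queue, the same change cannot be applied twice.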

Other plugins

Frontend Design

Frontend design skill for UI/UX implementation

Superpowers

Core skills library for Claude Code: TDD, debugging, collaboration patterns, and proven techniques

Code Review

Automated code review for pull requests using multiple specialized agents with confidence-based scoring
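
As a rough sketch of what confidence-based scoring can mean, the example below collects findings from several agents and keeps only those that meet a threshold. The 0 to 100 scale and the default threshold of 80 are the plugin's documented values; the Finding class and the sample findings are for illustration.

```python
from dataclasses import dataclass


@dataclass(frozen=True)
class Finding:
    """Hypothetical review comment produced by one agent."""

    agent: str
    location: str
    message: str
    confidence: int  # scale: 0 to 100


def filter_findings(findings: list[Finding], threshold: int = 80) -> list[Finding]:
    # Drop findings below the threshold, most confident first.
    kept = [f for f in findings if f.confidence >= threshold]
    return sorted(kept, key=lambda f: f.confidence, reverse=True)


# Made-up sample findings from three hypothetical agents.
sample = [
    Finding("bugs", "app.py:10", "Possible None dereference", 90),
    Finding("style", "app.py:10", "Unclear variable name", 40),
    Finding("tests", "app.py:25", "Branch may be untested", 60),
]
report = filter_findings(sample)
print([f.message for f in report])  # ['Possible None dereference']
```

A higher threshold yields fewer false positives at the cost of missing some real issues.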

Context7

Upstash's Context7 MCP server for up-to-date documentation lookup. Connects to Context7's hosted remote MCP server (https://mcp.context7.com/mcp) to pull version-specific documentation and code examples directly from source repositories into your LLM context. No local Node.js or npx installation is required. Authenticate with Context7 when prompted.
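
A remote server is addressed by URL rather than launched as a local command, which is why no Node.js is needed. The sketch below prints what such an entry might look like. Only the URL comes from the listing; the mcpServers, type, and url keys assume the layout of a Claude Code .mcp.json file, and the server name context7 is an arbitrary label.

```python
import json

# Assumed layout: a Claude Code style .mcp.json entry for an HTTP server.
config = {
    "mcpServers": {
        "context7": {  # arbitrary label chosen for this sketch
            "type": "http",
            "url": "https://mcp.context7.com/mcp",
        }
    }
}

# Serialize the entry; it has no "command" key because nothing runs locally.
rendered = json.dumps(config, indent=2)
print(rendered)
```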

Code Simplifier

Agent that simplifies and refines code for clarity, consistency, and maintainability while preserving functionality

Playwright

Microsoft's MCP server for browser automation and end-to-end testing. Lets Claude interact with web pages, take screenshots, fill in forms, click elements, and run automated browser testing workflows.