Google Calendar

Manage your schedule and coordinate meetings effortlessly

Connect Google Calendar to Claude to view your schedule, manage events, and coordinate meetings. Claude can search your calendar for events, check your availability, find free time slots, create and update events, respond to invitations, and help you prepare for meetings. Use it to see what's coming up, schedule new meetings at times when everyone is available, keep your calendar current by creating or updating events, coordinate schedules across multiple people, or prepare for a meeting by reviewing its attendee list and details.
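
Finding mutual availability comes down to combining everyone's busy times and looking for gaps that are long enough. Here is a minimal sketch of one common approach, a sorted sweep over busy intervals. It is an illustration only, not how the plugin is known to work: the function name mutual_free_slots, its parameters, the (start, end) tuple format, and the sample calendars are all hypothetical, and it assumes every time is in the same time zone.

```python
from datetime import datetime, timedelta


# Hypothetical helper: not part of the plugin or the Google Calendar API.
# Assumes each calendar is a list of (start, end) busy intervals in one time zone.
def mutual_free_slots(calendars, window_start, window_end, min_length):
    # Pool every attendee's busy intervals and order them by start time.
    busy = sorted(interval for calendar in calendars for interval in calendar)
    slots = []
    cursor = window_start  # earliest time not yet known to be busy
    for start, end in busy:
        if start >= window_end:
            break  # the remaining intervals begin after the search window
        if start - cursor >= min_length:
            slots.append((cursor, start))  # gap before this busy interval
        cursor = max(cursor, end)  # max() absorbs overlapping intervals
    if window_end - cursor >= min_length:
        slots.append((cursor, window_end))  # gap after the last busy interval
    return slots


# Hypothetical sample data: two attendees on an arbitrary day.
def at(hour, minute=0):
    return datetime(2025, 1, 6, hour, minute)


first_attendee = [(at(9), at(10)), (at(13), at(14))]
second_attendee = [(at(9, 30), at(11)), (at(15), at(16, 45))]

free = mutual_free_slots(
    [first_attendee, second_attendee], at(9), at(17), timedelta(minutes=30)
)
for start, end in free:
    print(f"{start:%H:%M}-{end:%H:%M}")
# 11:00-13:00
# 14:00-15:00
```

In this sample, the 15-minute gap from 16:45 to 17:00 is skipped because it is shorter than the 30-minute minimum.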

Tools

  • create_event
  • delete_event
  • get_event
  • list_calendars
  • list_events
  • respond_to_event
  • search_events
  • suggest_time
  • update_event

Only use plugins from developers you trust. Anthropic does not control which tools developers make available and cannot verify that they will work as intended or that they won’t change.

Microsoft 365

Access SharePoint, OneDrive, Outlook, and Teams directly in Claude

By Anthropic

Wispr Flow

Auto-connect

Your meetings, notes, and tasks from Wispr Flow, now available as native context for Claude.

By Wispr Flow

Calendly

Manage scheduling and access meeting recaps

By Calendly

Superhuman Mail

Auto-connect

The best email & calendar assistant for Gmail & Outlook

By Superhuman Mail

Affinity

Search, update, and prep deals without switching tabs.

By Affinity

Circleback

Search and access context from meetings

By Circleback
