Google Compute Engine

MCP server for Google Compute Engine

Lets an AI agent manage your cloud compute infrastructure, from deployment through ongoing operations.

Tools

  • create_instance
  • delete_instance
  • start_instance
  • stop_instance
  • reset_instance
  • get_instance_basic_info
  • set_instance_machine_type
  • list_instance_attached_disks
  • list_instances
  • get_instance_group_manager_basic_info
  • list_instance_group_managers
  • list_managed_instances
  • list_instance_templates
  • get_instance_template_basic_info
  • get_instance_template_properties
  • get_disk_basic_info
  • get_disk_performance_config
  • list_disks
  • list_accelerator_types
  • list_machine_types
  • list_images
  • get_zone_operation
  • get_reservation_basic_info
  • get_reservation_details

Only use plugins from developers you trust. Anthropic does not control which tools developers make available and cannot verify that they will work as intended or that they won’t change.

Other plugins

Supabase

Auto-connect

Manage databases, authentication, and storage

By Supabase

Vercel

Auto-connect

Analyze, debug, and manage projects and deployments

By Vercel

Cloudflare

Build websites and applications, and manage your Cloudflare account

By Cloudflare

Datadog

Auto-connect

Debug and resolve issues using Datadog telemetry

By Datadog

Netlify

Create, deploy, manage, and secure websites on Netlify

By Netlify

Atlassian

Auto-connect

Search, read, and update Jira, Confluence, Bitbucket, Loom, and other Atlassian apps with your existing Atlassian permissions

By Atlassian
