Google Docs

Edit, comment on, and summarize your documents

Connect Google Docs to Claude to read and edit your documents. Claude can summarize a document, rewrite or add sections, fix formatting, work with tables, images, headers, and tabs, leave comments, and respond to suggestions. The connector is useful for revising reports, turning rough notes into a polished draft, reviewing a document someone shared with you, or applying feedback across a long document. Claude works on the documents you link to; to find documents by name or create new ones, connect Google Drive as well.

Google Drive

Search, read, and upload files instantly

Microsoft 365

Access SharePoint, OneDrive, Outlook, and Teams directly in Claude

Slack

Auto-connect

Send messages, create canvases, and fetch Slack data

Notion

Auto-connect

Connect your Notion workspace to search and update content and power workflows across tools

Atlassian

Auto-connect

Search, read, and update content in Jira, Confluence, Bitbucket, Loom, and other Atlassian apps with your existing Atlassian permissions

Linear

Auto-connect

Manage issues, projects, and team workflows in Linear
