Google Docs Skills - Automations.app

12 Google Docs skills for briefs, SOPs, templates, meeting notes, client reports, tabs, review, sharing, accessibility, and read-only Docs API planning.

  • Developer tier: Verified. Verified plugins come from developers whose identity Anthropic has verified.
  • Made by Automations.app

What’s included

  • google-docs-accessibility-and-export: Check a Google Docs document for readable structure, accessibility and usable PDF or DOCX export.
  • google-docs-api-read-planning: Plan or debug authorized Google Docs API reads, including tab traversal, suggestions view and export boundaries.
  • google-docs-brief-builder: Turn rough notes into a Google Docs project brief with testable outcomes, boundaries, owners and open decisions.
  • google-docs-client-report: Build concise Google Docs performance reports from supplied metrics and evidence.
  • google-docs-meeting-decisions: Extract decisions, proposals and follow-up actions from Google Docs meeting notes.
  • google-docs-research-synthesis: Synthesize sources into a Google Docs research memo with evidence links and clear uncertainty.
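
To make tab traversal, suggestions view, and structure checks concrete, here is a minimal sketch rather than the plugin's own code. It assumes the public Google Docs API v1 documents.get endpoint, its includeTabsContent and suggestionsViewMode query parameters, and a response whose tabs nest through childTabs. The helper names, the document ID, and the sample data are hypothetical, the skipped-heading rule is just one possible structure check, and no request is sent.

```python
from urllib.parse import quote, urlencode

# Assumption: Google Docs API v1 documents.get endpoint.
DOCS_ENDPOINT = "https://docs.googleapis.com/v1/documents/"


def build_read_url(document_id, suggestions_mode="PREVIEW_WITHOUT_SUGGESTIONS"):
    """Hypothetical helper: build a read-only URL that requests every tab."""
    query = urlencode({
        "includeTabsContent": "true",
        "suggestionsViewMode": suggestions_mode,
    })
    return f"{DOCS_ENDPOINT}{quote(document_id, safe='')}?{query}"


def walk_tabs(tabs, depth=0):
    """Hypothetical helper: yield (depth, tab) depth-first, including child tabs."""
    for tab in tabs:
        yield depth, tab
        yield from walk_tabs(tab.get("childTabs", []), depth + 1)


def paragraphs(tab):
    """Hypothetical helper: yield (style, text) for top-level body paragraphs."""
    content = tab.get("documentTab", {}).get("body", {}).get("content", [])
    for element in content:
        paragraph = element.get("paragraph")
        if paragraph is None:
            continue  # Tables, section breaks, and other elements are skipped.
        style = paragraph.get("paragraphStyle", {}).get("namedStyleType", "NORMAL_TEXT")
        text = "".join(
            part.get("textRun", {}).get("content", "")
            for part in paragraph.get("elements", [])
        )
        yield style, text.rstrip("\n")


def skipped_headings(tab):
    """Hypothetical check: headings that jump down more than one level."""
    flagged, previous = [], None
    for style, text in paragraphs(tab):
        if not style.startswith("HEADING_"):
            continue
        level = int(style.split("_")[1])
        if previous is not None and level > previous + 1:
            flagged.append(text)
        previous = level
    return flagged


def make_tab(title, items, children=()):
    """Build hypothetical sample data in the assumed response shape."""
    content = [
        {"paragraph": {
            "paragraphStyle": {"namedStyleType": style},
            "elements": [{"textRun": {"content": text + "\n"}}],
        }}
        for style, text in items
    ]
    return {
        "tabProperties": {"title": title},
        "documentTab": {"body": {"content": content}},
        "childTabs": list(children),
    }


# Hypothetical document: one parent tab with one nested child tab.
sample = {"tabs": [make_tab(
    "Brief",
    [("HEADING_1", "Goals"), ("HEADING_3", "Owners")],
    children=[make_tab("Notes", [("NORMAL_TEXT", "Draft")])],
)]}

print(build_read_url("example-id"))
for depth, tab in walk_tabs(sample["tabs"]):
    print("  " * depth + tab["tabProperties"]["title"], skipped_headings(tab))
```

The walk is recursive because tabs can contain child tabs, so a loop over the top-level list alone would miss "Notes". In this sample, "Owners" is flagged because it jumps from heading level 1 to level 3. A real read would also need an authorized access token.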

Google Drive

Search, read, and upload files instantly.

Microsoft 365

Access SharePoint, OneDrive, Outlook, and Teams directly in Claude.

Slack

Auto-connect

Send messages, create canvases, and fetch Slack data.

Notion

Auto-connect

Connect your Notion workspace to search and update it and to run workflows across tools.

Atlassian

Auto-connect

Search, read, and update Jira, Confluence, Bitbucket, Loom, and other Atlassian apps with your existing Atlassian permissions.

Linear

Auto-connect

Manage issues, projects, and team workflows in Linear.
