Google Drive

Search, read, and upload files instantly

Connect Google Drive to Claude to search your documents, read file contents, upload new files, and analyze your data. Claude can find a specific document even when you don't remember its exact name, read and analyze Google Docs, Sheets, Slides, and PDFs, and upload files directly to your Drive. Use it to find project notes, extract data from spreadsheets, prepare meeting materials, or organize files scattered across your Drive.

Tools

  • copy_file
  • create_file
  • download_file_content
  • get_file_metadata
  • get_file_permissions
  • list_recent_files
  • read_file_content
  • search_files
  • share_file
  • trash_file
  • update_file

Only use plugins from developers you trust. Anthropic does not control which tools developers make available and cannot verify that they will work as intended or that they won’t change.
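
Because a plugin's tools can change, one cautious pattern is an allowlist: let known read-only tools run and ask for confirmation on everything else. This minimal sketch assumes the read-only set can be inferred from the tool names alone, which is a guess rather than documented behavior, and needs_confirmation is a hypothetical helper, not part of Claude or the plugin.

```python
# Assumption: these tools are read-only, inferred only from their names.
READ_ONLY_TOOLS = frozenset({
    "download_file_content",
    "get_file_metadata",
    "get_file_permissions",
    "list_recent_files",
    "read_file_content",
    "search_files",
})


def needs_confirmation(tool_name):
    """Hypothetical check: True for any tool that is not on the read-only allowlist."""
    return tool_name not in READ_ONLY_TOOLS


# "some_new_tool" is a made-up name standing in for a tool added later.
for tool in ("search_files", "trash_file", "some_new_tool"):
    print(tool, needs_confirmation(tool))
```

An allowlist treats an unfamiliar tool the same way as share_file or trash_file, so a newly added tool requires confirmation by default. It cannot catch an existing tool whose behavior changes under the same name.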

Microsoft 365

Access SharePoint, OneDrive, Outlook, and Teams directly in Claude

By Anthropic

Slack

Auto-connect

Send messages, create canvases, and fetch Slack data

By Slack

Notion

Auto-connect

Connect your Notion workspace to search it, update it, and power workflows across tools

By Notion

Atlassian

Auto-connect

Search, read, and update Jira, Confluence, Bitbucket, Loom, and other Atlassian apps with your existing Atlassian permissions

By Atlassian

Linear

Auto-connect

Manage issues, projects, and team workflows in Linear

By Linear (Linear Orbit, Inc.)

Dropbox

Auto-connect

Search, organize, and take action on your Dropbox content

By Dropbox
