Google Merchant Center - Automations.app

Working from Merchant Center exports or authorized read-only reports, audit product feeds, diagnose disapprovals and missing free-listing visibility, and prioritize catalog, shipping, and promotion fixes. Includes 9 instruction-only skills.
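
As a rough illustration of prioritizing fixes from an export, here is a minimal sketch that groups flagged products by issue and ranks the groups by a severity score. It is not the plugin's method (its skills are instruction-only). The column names, sample rows, weights, and the severity and prioritize helpers are all hypothetical, and a real Merchant Center export may use a different layout.

```python
import csv
import io
from collections import Counter

# Hypothetical export: the column names and rows are made up for illustration.
SAMPLE_EXPORT = """id,status,free_listing_visible,issue,fix_area
sku-1,disapproved,no,missing price,catalog
sku-2,approved,no,missing shipping rate,shipping
sku-3,disapproved,no,missing price,catalog
sku-4,approved,yes,expired promotion,promotion
sku-5,approved,yes,,
"""


def severity(row):
    """Hypothetical weights: disapproval > hidden free listing > other issue."""
    if row["status"] == "disapproved":
        return 3
    if row["free_listing_visible"] == "no":
        return 2
    return 1


def prioritize(export_text):
    """Hypothetical helper: sum severity per (fix area, issue), highest first."""
    scores = Counter()
    for row in csv.DictReader(io.StringIO(export_text)):
        if row["issue"]:  # skip products with no reported issue
            scores[(row["fix_area"], row["issue"])] += severity(row)
    return scores.most_common()


ranked = prioritize(SAMPLE_EXPORT)
for (area, issue), score in ranked:
    print(f"{score} {area}: {issue}")
# 6 catalog: missing price
# 2 shipping: missing shipping rate
# 1 promotion: expired promotion
```

Summing per issue rather than per product pushes a single fix that clears many disapprovals toward the top. The script only reads the export and changes nothing in the account.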

Other plugins

Frontend Design

Frontend design skill for UI/UX implementation.

Superpowers

Core skills library for Claude Code: TDD, debugging, collaboration patterns, and proven techniques.

Code Review

Automated code review for pull requests, performed by multiple specialized agents with confidence-based scoring.

Context7

Upstash Context7 MCP server for up-to-date documentation lookup. Connects to Context7's hosted remote MCP server (https://mcp.context7.com/mcp) to pull version-specific documentation and code examples directly from source repositories into your LLM context. No local Node.js or npx is required. Authenticate with Context7 when prompted.

Code Simplifier

Agent that simplifies and refines code for clarity, consistency, and maintainability while preserving functionality.

Playwright

Browser automation and end-to-end testing MCP server by Microsoft. Enables Claude to interact with web pages, take screenshots, fill forms, click elements, and run automated browser tests.
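
Two of the plugins above, Context7 and Playwright, are MCP servers. The sketch below builds a client configuration to show why a hosted server needs no local Node.js or npx: its entry is just a URL, whereas a locally launched server needs a command to run. Only the Context7 URL comes from this listing. The mcpServers layout, the type, command, and args keys, the local launch of Playwright, and the @playwright/mcp package name are assumptions, and the plugins may configure themselves differently.

```python
import json

# Assumed layout: a top-level "mcpServers" map keyed by server name.
config = {
    "mcpServers": {
        # Remote server: the client only needs the hosted URL.
        "context7": {
            "type": "http",  # assumed transport key and value
            "url": "https://mcp.context7.com/mcp",
        },
        # Assumed local server: the client would start it through npx.
        "playwright": {
            "command": "npx",
            "args": ["@playwright/mcp@latest"],  # assumed package name
        },
    }
}

# Servers whose entry has a command would have to be launched locally.
local_servers = [
    name for name, entry in config["mcpServers"].items() if "command" in entry
]

config_text = json.dumps(config, indent=2)
print(config_text)
print(local_servers)  # ['playwright']
```

No credentials appear in the sketch, since the listing says Context7 prompts for authentication.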