Google Merchant Center by Markifact

Fix, manage and report on Merchant Center in Claude. Markifact's Google Merchant Center MCP finds disapproved products; updates products, promotions and shipping; and reports on product performance, price benchmarks and best sellers. Every change waits for your approval.

What’s included

  • Markifact: Connects to api.markifact.com

  • getting-started: Learn how to use the Markifact plugin to discover and run marketing operations, select connections and accounts, and work with files. Use for onboarding or guidance on the plugin's workflow.
  • google-merchant-center: Start any Google Merchant Center task through Markifact. Use to pick the Merchant Center account and to find the right Google Merchant Center skill for disapprovals, products, promotions and shipping,…
  • google-merchant-center-audit: Run a Google Merchant Center audit through Markifact. Use to review a whole Google Merchant Center account at once, covering disapprovals, product data quality, prices against benchmarks, missed best…
  • google-merchant-center-disapprovals: Find and fix Google Merchant Center disapprovals through Markifact. Use for disapproved or limited products, item issues, account-level problems and the countries each Google Merchant Center issue aff…
  • google-merchant-center-products: Add, update and remove Google Merchant Center products through Markifact. Use for product data such as titles, prices, availability and identifiers, regional and local inventory, and Google Merchant C…
  • google-merchant-center-promotions-shipping: Manage Google Merchant Center promotions, shipping and returns through Markifact. Use for promotion setup and checks, shipping rates and delivery times, return policies and regions in Google Merchant…
  • google-merchant-center-reports: Report on Google Merchant Center performance through Markifact. Use for product clicks and impressions, price benchmarks and price suggestions, best-selling products and brands, and Google Merchant Ce…

Small Business

Pre-built small business workflows to help you run and grow your business. Supports most of the tools you already use. You approve every step that touches money or customers. Install it, then ask Claude to help you get started.

Google Drive

Search, read, and upload files instantly.

Microsoft 365

Access SharePoint, OneDrive, Outlook, and Teams directly in Claude.

Slack

Auto-connect

Send messages, create canvases, and fetch Slack data.

Notion

Auto-connect

Connect your Notion workspace to search, update, and power workflows across tools.

Atlassian

Auto-connect

Search, read and update Jira, Confluence, Bitbucket, Loom and other Atlassian apps with your existing Atlassian permissions.
