Google Search Console – Automations.app

12 read-only Search Console skills for SEO reporting, click-drop diagnosis, CTR opportunities, URL inspection, indexing and sitemaps.

What’s included

  • gsc-click-drop-diagnosis: Investigate a decline in Google Search clicks or impressions, checking for post-migration effects and for shifts in demand, rankings, CTR and coverage.
  • gsc-ctr-opportunities: Prioritize high-impression, low-CTR pages or query–page pairs in Search Console, and draft testable title or snippet improvements.
  • gsc-device-country-segments: Compare Search Console performance by device, country and locale without misreading traffic-mix shifts or inferring language from country.
  • gsc-page-indexing-triage: Interpret trends and exclusions in the Search Console Page indexing report by template, distinguishing expected exclusions from indexing problems.
  • gsc-page-query-overlap: Use Search Console query-by-page evidence to investigate possible keyword cannibalization, URL swaps or unhelpful duplicate landing pages.
  • gsc-performance-baseline: Summarize Search Console clicks, impressions, CTR and average position over comparable periods, using a Performance export or an authorized report.
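
One way to start the kind of diagnosis gsc-click-drop-diagnosis describes is to split a click change into an impression part and a CTR part, since clicks = impressions × CTR. This is a minimal sketch using a midpoint decomposition, not the skill's own method; the function name and the figures are hypothetical.

```python
def split_click_change(clicks_before, impr_before, clicks_after, impr_after):
    """Hypothetical helper: split a click change into (impression effect, CTR effect).

    Assumes both periods have non-zero impressions.
    """
    ctr_before = clicks_before / impr_before
    ctr_after = clicks_after / impr_after
    # Midpoint weights make the two effects sum to the total click change.
    impression_effect = (impr_after - impr_before) * (ctr_before + ctr_after) / 2
    ctr_effect = (ctr_after - ctr_before) * (impr_before + impr_after) / 2
    return impression_effect, ctr_effect


# Made-up figures: clicks fall from 500 to 240.
impression_effect, ctr_effect = split_click_change(500, 10_000, 240, 8_000)
print(round(impression_effect), round(ctr_effect))  # -80 -180
```

A large impression effect suggests looking at demand or coverage first, while a large CTR effect suggests rankings or snippets. The split narrows the search but does not prove a cause.
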
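
The prioritization in gsc-ctr-opportunities could look roughly like the sketch below, which ranks pages by the clicks they miss relative to other pages at a similar position. The row layout, the impression threshold, the rounded-position benchmark and the sample data are all assumptions, not the skill's actual logic.

```python
from collections import defaultdict


def ctr_opportunities(rows, min_impressions=500):
    """Hypothetical helper. rows: (page, clicks, impressions, position) tuples."""
    # Assumed threshold: ignore pages with too few impressions to judge.
    eligible = [row for row in rows if row[2] >= min_impressions]

    # Pool clicks and impressions per rounded position to form a benchmark CTR.
    totals = defaultdict(lambda: [0, 0])
    for _, clicks, impressions, position in eligible:
        totals[round(position)][0] += clicks
        totals[round(position)][1] += impressions

    ranked = []
    for page, clicks, impressions, position in eligible:
        bucket_clicks, bucket_impressions = totals[round(position)]
        missed = impressions * bucket_clicks / bucket_impressions - clicks
        if missed >= 1:  # keep pages at least one click below the benchmark
            ranked.append((page, round(missed)))
    return sorted(ranked, key=lambda item: item[1], reverse=True)


# Made-up rows for illustration.
sample = [
    ("/a", 100, 2000, 3.1),
    ("/b", 20, 2000, 2.9),
    ("/c", 10, 1000, 9.0),
    ("/d", 0, 50, 9.0),
]
print(ctr_opportunities(sample))  # [('/b', 40)]
```

Comparing within a position bucket avoids flagging pages whose CTR is low simply because they rank lower.
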
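
The traffic-mix pitfall that gsc-device-country-segments mentions is easy to reproduce: overall CTR can fall even when no segment's CTR changes. A minimal sketch, assuming hypothetical segment names, helper names and figures, holds the earlier impression mix fixed to check for this.

```python
def overall_ctr(segments):
    """Hypothetical helper. segments: {name: (clicks, impressions)}."""
    clicks = sum(c for c, _ in segments.values())
    impressions = sum(i for _, i in segments.values())
    return clicks / impressions


def fixed_mix_ctr(before, after):
    """Later per-segment CTRs weighted by the earlier impression shares.

    Assumes both periods contain the same segments with non-zero impressions.
    """
    total_before = sum(i for _, i in before.values())
    return sum(
        (before[name][1] / total_before) * (clicks / impressions)
        for name, (clicks, impressions) in after.items()
    )


# Made-up figures: desktop stays at 6% CTR and mobile stays at 2%.
before = {"desktop": (600, 10_000), "mobile": (200, 10_000)}
after = {"desktop": (300, 5_000), "mobile": (300, 15_000)}

print(f"{overall_ctr(before):.1%}")           # 4.0%
print(f"{overall_ctr(after):.1%}")            # 3.0%
print(f"{fixed_mix_ctr(before, after):.1%}")  # 4.0%
```

In this example the fixed-mix CTR matches the earlier value, so the drop comes entirely from impressions moving toward mobile.
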
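
For gsc-page-indexing-triage, separating expected exclusions from problems might be sketched as follows. Treating the first path segment as the template, the allow-list of expected exclusions, the short reason labels and the URLs are all assumptions; they are not Search Console's exact wording or the skill's implementation.

```python
from collections import Counter
from urllib.parse import urlparse

# Hypothetical allow-list of (template, reason) pairs excluded on purpose.
EXPECTED = {("tag", "noindex")}


def template_of(url):
    """Assumption: the first path segment identifies the page template."""
    return urlparse(url).path.strip("/").split("/")[0]


def unexpected_exclusions(rows):
    """Count (template, reason) pairs not on the allow-list, largest first."""
    pairs = ((template_of(url), reason) for url, reason in rows)
    return Counter(p for p in pairs if p not in EXPECTED).most_common()


# Made-up URLs and placeholder reason labels.
exclusions = [
    ("https://example.com/tag/a", "noindex"),
    ("https://example.com/tag/b", "noindex"),
    ("https://example.com/product/1", "noindex"),
    ("https://example.com/product/2", "noindex"),
    ("https://example.com/product/3", "crawled-not-indexed"),
]
for (template, reason), count in unexpected_exclusions(exclusions):
    print(template, reason, count)
# product noindex 2
# product crawled-not-indexed 1
```
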
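
The query-by-page evidence behind gsc-page-query-overlap can be screened with a simple share test: flag queries where more than one URL holds a meaningful share of impressions. This is a rough sketch; the 20% threshold, the function name and the sample rows are assumptions.

```python
from collections import defaultdict


def overlapping_queries(rows, min_share=0.2):
    """Hypothetical helper. rows: (query, page, impressions) tuples."""
    by_query = defaultdict(lambda: defaultdict(int))
    for query, page, impressions in rows:
        by_query[query][page] += impressions

    flagged = {}
    for query, pages in by_query.items():
        total = sum(pages.values())
        if total == 0:
            continue
        # Keep pages holding at least the assumed share of this query's impressions.
        contenders = sorted(p for p, n in pages.items() if n / total >= min_share)
        if len(contenders) > 1:
            flagged[query] = contenders
    return flagged


# Made-up rows for illustration.
pairs = [
    ("running shoes", "/shoes", 600),
    ("running shoes", "/blog/shoes", 400),
    ("trail shoes", "/trail", 950),
    ("trail shoes", "/shoes", 50),
]
print(overlapping_queries(pairs))  # {'running shoes': ['/blog/shoes', '/shoes']}
```

A flagged query is only a candidate for review, since two pages can legitimately serve different intents for the same query.
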
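
A period summary like the one gsc-performance-baseline produces should recompute CTR from totals rather than average per-row CTRs. The sketch below assumes one row per day and weights position by impressions; the `Row` type, the `summarize` helper, the weighting and the figures are illustrative assumptions, not the skill's code.

```python
from dataclasses import dataclass


@dataclass(frozen=True)
class Row:
    """Hypothetical shape for one day of a Performance export."""
    clicks: int
    impressions: int
    position: float


def summarize(rows):
    """Hypothetical helper: totals, pooled CTR and impression-weighted position."""
    clicks = sum(r.clicks for r in rows)
    impressions = sum(r.impressions for r in rows)
    if impressions == 0:
        # CTR and position are undefined without impressions.
        return {"clicks": clicks, "impressions": 0, "ctr": None, "position": None}
    return {
        "clicks": clicks,
        "impressions": impressions,
        "ctr": clicks / impressions,
        # Assumption: weight each row's position by its impressions.
        "position": sum(r.position * r.impressions for r in rows) / impressions,
    }


# Made-up periods of equal length, so the totals are comparable.
previous = [Row(50, 1000, 4.0), Row(10, 1000, 8.0)]
current = [Row(30, 1000, 5.0), Row(30, 3000, 9.0)]

print(summarize(previous))
# {'clicks': 60, 'impressions': 2000, 'ctr': 0.03, 'position': 6.0}
print(summarize(current))
# {'clicks': 60, 'impressions': 4000, 'ctr': 0.015, 'position': 8.0}
```
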