Google Search Console by Markifact

Track rankings, clicks and indexing in Claude. Markifact's Google Search Console MCP (Model Context Protocol) server pulls queries, pages, clicks and positions (including AI Overviews and AI Mode results), inspects URLs for indexing issues, and manages sitemaps. Every change waits for your approval.

  • Developer tier: Verified (verified plugins come from developers whose identity Anthropic has verified)
  • Made by: Markifact
  • Categories: Marketing, APIs, Websites

What’s included

  • Markifact: Connects to api.markifact.com

  • getting-started: Learn how to use the Markifact plugin to discover and run marketing operations, select connections and accounts, and work with files. Use for onboarding or guidance on the plugin's workflow.
  • google-search-console: Work with Google Search Console through Markifact. Use for search performance reports (queries, pages, clicks, impressions, CTR and position), AI search results, URL indexing checks, and sitemap manag…

Other plugins

Shopify

Build, manage, and analyze your Shopify store

HubSpot

CRM context for every answer, insight, and action

Firecrawl

Search and extract web data

Metricool Social Media Management

Schedule posts, analyze, and manage social media with AI

Windsor.ai

Report on Instagram, Meta Ads, Google Ads, Google Analytics, Google Search Console, Google Business Profile, YouTube, TikTok, LinkedIn & 350+ sources, and manage ads and posts.

Small Business

Pre-built workflows to help you run and grow your small business. Supports most of the tools you already use. You approve every step that touches money or customers. Install it, then ask Claude to help you get onboarded.
