Google Search Console by PaidSync.ai

Google Search Console skills for site owners and SEOs. Find out why pages are not on Google, which queries and pages are losing clicks, and which pages earn too few clicks for their rankings (with title and description fixes), and check your sitemap and robots.txt. Work from your Search Console exports, or live through the bundled PaidSync connector. The connector also manages ad accounts; it shows you every change first and makes it only after you approve.
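
As a rough illustration of working from exports, here is a minimal sketch of two of these checks: pages losing clicks, and pages earning too few clicks for their ranking. It is not the plugin's own method. The column names, the function names, the thresholds (ratio and min_impressions), and the sample rows are all assumptions made for this example, and "too few clicks" is taken to mean a click-through rate (CTR) well below that of your own pages at the same rounded position.

```python
import csv
import io
from collections import defaultdict


def load_pages(csv_text):
    """Parse a pages export into {url: metrics} (hypothetical helper)."""
    # Assumption: the export uses these column names; adjust to match yours.
    return {
        row["Top pages"]: {
            "clicks": int(row["Clicks"]),
            "impressions": int(row["Impressions"]),
            "position": float(row["Position"]),
        }
        for row in csv.DictReader(io.StringIO(csv_text))
    }


def losing_clicks(previous, current):
    """Return (url, change in clicks) for pages that dropped, worst first."""
    drops = []
    for url, old in previous.items():
        # Assumption: a page missing from the newer export earned zero clicks.
        new_clicks = current[url]["clicks"] if url in current else 0
        if new_clicks < old["clicks"]:
            drops.append((url, new_clicks - old["clicks"]))
    return sorted(drops, key=lambda item: item[1])


def low_ctr_for_rank(pages, ratio=0.5, min_impressions=100):
    """Return URLs whose CTR is below ratio times the pooled CTR at their rank."""
    # Pool clicks and impressions for each rounded position.
    totals = defaultdict(lambda: [0, 0])
    for page in pages.values():
        bucket = totals[round(page["position"])]
        bucket[0] += page["clicks"]
        bucket[1] += page["impressions"]

    flagged = []
    for url, page in pages.items():
        # Skip low-traffic pages, where CTR is too noisy to compare.
        if page["impressions"] < min_impressions:
            continue
        clicks, impressions = totals[round(page["position"])]
        if page["clicks"] / page["impressions"] < ratio * clicks / impressions:
            flagged.append(url)
    return flagged


# Made-up sample rows for two periods, for illustration only.
HEADER = "Top pages,Clicks,Impressions,Position\n"
previous = load_pages(HEADER + "/a,120,1000,3.1\n/b,90,1000,2.9\n/c,10,500,8.0\n")
current = load_pages(HEADER + "/a,110,1000,3.2\n/b,20,1000,2.8\n/c,12,500,8.1\n")

print(losing_clicks(previous, current))  # [('/b', -70), ('/a', -10)]
print(low_ctr_for_rank(current))  # ['/b']
```

Comparing each page with your own pages at the same position avoids relying on an outside CTR benchmark, but a page alone at its position can never be flagged. In the sample, /b ranks about as well as /a yet earns far fewer clicks, which makes it a candidate for a new title and description.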

Other plugins

Frontend Design

Frontend design skill for UI/UX implementation

Superpowers

Core skills library for Claude Code: TDD, debugging, collaboration patterns, and proven techniques

Code Review

Automated code review for pull requests using multiple specialized agents with confidence-based scoring

Context7

Upstash Context7 MCP server for up-to-date documentation lookup. Connects to Context7's hosted remote MCP server (https://mcp.context7.com/mcp) to pull version-specific documentation and code examples directly from source repositories into your LLM context. No local Node.js or npx required. Authenticate with Context7 when prompted.

Code Simplifier

Agent that simplifies and refines code for clarity, consistency, and maintainability while preserving functionality

Playwright

Browser automation and end-to-end testing MCP server by Microsoft. Lets Claude interact with web pages, take screenshots, fill forms, click elements, and run automated browser tests.