Google Sheets

Read, analyze, and update your spreadsheets

Connect Google Sheets to Claude to read, analyze, and update your spreadsheets. Claude can look up values; summarize and analyze your data; update cells; write formulas; add rows, columns, and tabs; build charts and filters; and apply formatting. Use it to analyze survey results, keep trackers and planning sheets up to date, pull numbers into reports, or ask questions about your data in plain language.

Claude works on the spreadsheets you link to. To find spreadsheets by name or create new ones, connect Google Drive as well.

Notion

Auto-connect

Connect your Notion workspace to search and update its content and power workflows across tools

Small Business

Pre-built workflows to help you run and grow your small business. Supports most of the tools you already use. You approve every step that touches money or customers. Install it, then ask Claude to help you get onboarded.

Google Drive

Search, read, and upload files instantly

Microsoft 365

Access SharePoint, OneDrive, Outlook, and Teams directly in Claude

Slack

Auto-connect

Send messages, create canvases, and fetch Slack data

Atlassian

Auto-connect

Search, read, and update Jira, Confluence, Bitbucket, Loom, and other Atlassian apps using your existing Atlassian permissions.
