Google Sheets Skills - Automations.app

12 Google Sheets skills for formulas, QUERY, lookups, cleanup, pivots, dashboards, forecasts, validation, imports, audits, and read-only Sheets API planning.

  • Developer tier: Verified (verified plugins come from developers whose identity Anthropic has verified)
  • Made by: Automations.app
  • Categories: Databases

What’s included

  • google-sheets-api-read-planning: Plan Google Sheets API range reads and debug authorized reporting when values, formulas, or ranges differ.
  • google-sheets-array-formulas: Design and troubleshoot spilling formulas in Google Sheets using ARRAYFORMULA, FILTER, MAP, or simple scalar formulas.
  • google-sheets-budget-forecasting: Build transparent Google Sheets forecasting, budget pacing, and scenario models.
  • google-sheets-csv-import-and-reconciliation: Plan Google Sheets imports and reconcile new and prior exports while keeping an auditable raw snapshot.
  • google-sheets-data-cleaning: Clean messy Google Sheets exports using reproducible rules for types, dates, blanks, and duplicate rows.
  • google-sheets-data-validation: Design Google Sheets trackers with validation rules, dropdowns, and conditional formatting.
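
The kind of task the import-and-reconciliation and data-cleaning skills describe can be sketched as follows: keep the raw export untouched, apply fixed cleaning rules, then compare the new export with the prior one. This is a minimal sketch, not the plugin's own code. The column names (order_id, date, amount), the accepted date formats, the keep-first duplicate rule, the helper functions, and the sample rows are all hypothetical.

```python
import csv
import hashlib
import io
from datetime import datetime
from decimal import Decimal

# Assumption: hypothetical date formats that might appear in an export.
DATE_FORMATS = ("%Y-%m-%d", "%m/%d/%Y")


def snapshot(raw):
    """Keep the raw text unchanged, with a hash for later audit."""
    digest = hashlib.sha256(raw.encode("utf-8")).hexdigest()
    return {"sha256": digest, "raw": raw}


def parse_date(text):
    """Normalize a date to ISO format; raise on an unknown format."""
    for fmt in DATE_FORMATS:
        try:
            return datetime.strptime(text, fmt).date().isoformat()
        except ValueError:
            continue
    raise ValueError(f"unrecognized date: {text!r}")


def clean(raw):
    """Apply fixed rules for types, dates, blanks, and duplicate rows."""
    rows = {}
    for row in csv.DictReader(io.StringIO(raw)):
        # Assumption: order_id, date, and amount are hypothetical columns.
        key, date, amount = (
            (row.get(col) or "").strip() for col in ("order_id", "date", "amount")
        )
        if not key:
            continue  # Drop rows with a blank key.
        record = {
            "date": parse_date(date) if date else None,
            "amount": Decimal(amount.replace(",", "")) if amount else None,
        }
        rows.setdefault(key, record)  # Assumption: keep the first duplicate.
    return rows


def reconcile(prior, new):
    """List keys that were added, removed, or changed between two exports."""
    shared = prior.keys() & new.keys()
    return {
        "added": sorted(new.keys() - prior.keys()),
        "removed": sorted(prior.keys() - new.keys()),
        "changed": sorted(k for k in shared if prior[k] != new[k]),
    }


# Hypothetical sample exports.
prior_csv = (
    "order_id,date,amount\n"
    "A1,2024-01-05,100\n"
    'A2,2024-01-06,"1,200.00"\n'
    "A3,2024-01-07,50\n"
)
new_csv = (
    "order_id,date,amount\n"
    "A1,01/05/2024,100.00\n"
    "A2,2024-01-06,1250\n"
    "A2,2024-01-06,1250\n"
    ",,\n"
    "A4,2024-01-08,\n"
)

snapshots = [snapshot(prior_csv), snapshot(new_csv)]
report = reconcile(clean(prior_csv), clean(new_csv))
print(report)  # {'added': ['A4'], 'removed': ['A3'], 'changed': ['A2']}
```

Cleaning runs before the comparison, so formatting-only differences (A1's date style and trailing zeros) are not reported as changes. The stored hash lets you check later that a raw snapshot was not edited.
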

Other plugins

Notion

Auto-connect

Connect your Notion workspace to search, update, and power workflows across tools

Supabase

Auto-connect

Manage databases, authentication, and storage

Small Business

Pre-built workflows to help you run and grow your small business. Supports most of the tools you already use. You approve every step that touches money or customers. Install it, then ask Claude to help you get onboarded.

Cloudflare

Build websites and applications, and manage your Cloudflare account

Airtable

Bring your structured data to Claude

Lovable

Auto-connect

Build, iterate, inspect, and deploy Lovable apps
