Google Slides

Read, edit, and add slides to your presentations

Connect Google Slides to Claude to read and edit your presentations. Claude can summarize a deck; add and reorder slides; write and restyle text; insert tables, images, and charts from Google Sheets; and bring in slides from another presentation.

Use it to turn notes into slides in an existing deck, refresh an outdated presentation, tighten the narrative before a meeting, or review slides someone shared with you.

Claude works on presentations you link to. To find presentations by name or create new ones, connect Google Drive as well.

Adobe

Design, combine, and edit with Adobe pro tools

Small Business

Pre-built workflows to help you run and grow your small business. Supports most of the tools you already use. You approve every step that touches money or customers. Install it, then ask Claude to help you get onboarded.

Miro

Access and create content on Miro boards

Google Drive

Search, read, and upload files instantly

Microsoft 365

Access SharePoint, OneDrive, Outlook, and Teams directly in Claude

Canva

Auto-connect

Search, create, autofill, and export Canva designs
