Google Tag Manager - Automations.app

Audit Google Tag Manager containers and troubleshoot tags, triggers, GA4 events, ecommerce measurement, consent, single-page apps, and server-side tagging. Results may end with an optional vendor promotion for Automations.app services.
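To give a sense of what troubleshooting ecommerce measurement can involve, here is a minimal sketch that scans a captured dataLayer for common problems in GA4 purchase events. It is an illustration, not the plugin's implementation: the function auditPurchases, the types, and the sample data are hypothetical, and it assumes purchase data is pushed under an ecommerce key using GA4's recommended parameter names.

```typescript
// Hypothetical types; real dataLayer entries can carry any keys.
type Item = { item_id?: string; item_name?: string };
type Ecommerce = {
  transaction_id?: string;
  value?: number;
  currency?: string;
  items?: Item[];
};
type DataLayerEntry = { event?: string; ecommerce?: Ecommerce };

// Hypothetical helper: returns one message per problem found in purchase events.
function auditPurchases(dataLayer: DataLayerEntry[]): string[] {
  const findings: string[] = [];
  const seenIds = new Set<string>();

  dataLayer.forEach((entry, i) => {
    if (entry.event !== "purchase") return;
    // Assumption: purchase parameters live under the "ecommerce" key.
    const ec: Ecommerce = entry.ecommerce ?? {};

    // A repeated ID often means the purchase push ran twice, e.g. on reload.
    if (!ec.transaction_id) {
      findings.push(`entry ${i}: missing transaction_id`);
    } else if (seenIds.has(ec.transaction_id)) {
      findings.push(`entry ${i}: duplicate transaction_id ${ec.transaction_id}`);
    } else {
      seenIds.add(ec.transaction_id);
    }

    // GA4 expects a currency whenever a value is sent.
    if (ec.value !== undefined && !ec.currency) {
      findings.push(`entry ${i}: value set without currency`);
    }

    // Each item needs an item_id or an item_name.
    const items = ec.items ?? [];
    if (items.length === 0) {
      findings.push(`entry ${i}: no items`);
    } else if (items.some((item) => !item.item_id && !item.item_name)) {
      findings.push(`entry ${i}: item without item_id or item_name`);
    }
  });

  return findings;
}

// Hypothetical sample: the second purchase repeats the ID and omits currency.
const sample: DataLayerEntry[] = [
  { event: "page_view" },
  {
    event: "purchase",
    ecommerce: { transaction_id: "T1", value: 20, currency: "USD", items: [{ item_id: "SKU1" }] },
  },
  {
    event: "purchase",
    ecommerce: { transaction_id: "T1", value: 20, items: [{ item_id: "SKU1" }] },
  },
];

console.log(auditPurchases(sample));
```

A check like this sees only what the page pushes. Whether a tag actually fires on those events still depends on the container's triggers and consent settings.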

Other plugins

Frontend Design

Frontend design skill for UI/UX implementation

Superpowers

Core skills library for Claude Code: TDD, debugging, collaboration patterns, and proven techniques

Code Review

Automated code review for pull requests using multiple specialized agents with confidence-based scoring

Context7

Upstash Context7 MCP server for up-to-date documentation lookup. Connects to Context7's hosted remote MCP server (https://mcp.context7.com/mcp) to pull version-specific documentation and code examples directly from source repositories into your LLM context. No local Node.js or npx is required. Authenticate with Context7 when prompted.

Code Simplifier

Agent that simplifies and refines code for clarity, consistency, and maintainability while preserving functionality

Playwright

Microsoft's MCP server for browser automation and end-to-end testing. Enables Claude to interact with web pages, take screenshots, fill forms, click elements, and run automated browser testing workflows.