Google Tag Manager by Markifact

Audit, build and publish Google Tag Manager containers in Claude. Markifact's Google Tag Manager MCP reviews containers; creates and updates tags, triggers and variables; previews workspaces; and publishes versions for web and server containers. Every change waits for your approval.
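
The approval step can be pictured as a gate in front of each edit and each publish. This is a minimal sketch of that pattern, not Markifact's implementation: `Change`, `Workspace`, `propose`, `publish` and the `approve` callback are all hypothetical names, and it assumes publishing needs its own approval.

```python
from dataclasses import dataclass, field
from typing import Callable


@dataclass
class Change:
    """Hypothetical description of one proposed edit."""
    action: str  # e.g. "create", "update", "delete", "publish"
    target: str


@dataclass
class Workspace:
    """Hypothetical workspace that does nothing without approval."""
    approve: Callable[[Change], bool]  # stands in for asking the user
    staged: list[Change] = field(default_factory=list)
    versions: list[list[Change]] = field(default_factory=list)

    def propose(self, change: Change) -> bool:
        # A rejected change is never staged.
        if not self.approve(change):
            return False
        self.staged.append(change)
        return True

    def publish(self) -> bool:
        # Assumption: publishing is itself a change that needs approval.
        if not self.staged or not self.approve(Change("publish", "version")):
            return False
        self.versions.append(self.staged)
        self.staged = []
        return True


# Example policy: approve everything except deletions.
ws = Workspace(approve=lambda change: change.action != "delete")
ws.propose(Change("create", "tag: signup event"))
ws.propose(Change("delete", "trigger: old banner click"))
ws.publish()
print(len(ws.versions[0]))  # prints 1
```

Gating the publish step separately leaves room to preview the staged edits before they go live.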

  • Developer tier: Verified (verified plugins come from developers whose identity Anthropic has verified)
  • Made by: Markifact
  • Categories: Marketing, APIs

What’s included

  • Markifact: Connects to api.markifact.com

  • getting-started: Learn how to use the Markifact plugin to discover and run marketing operations, select connections and accounts, and work with files. Use for onboarding or guidance on the plugin's workflow.
  • google-tag-manager: Work with Google Tag Manager (GTM) through Markifact. Use for container audits, reviewing tags, triggers and variables, building tracking changes in a workspace, previewing, and creating and publishin…
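
To make "container audit" concrete, here is a minimal sketch of two checks such an audit might include: tags with no firing trigger, and triggers that no tag references. The choice of checks, the `audit` helper and the sample data are hypothetical, not the plugin's own logic. The field names (`tag`, `trigger`, `triggerId`, `firingTriggerId`, `blockingTriggerId`) are assumed to follow the GTM container version format.

```python
def audit(container: dict) -> dict[str, list[str]]:
    """Hypothetical audit helper; field names assume GTM's container format."""
    tags = container.get("tag", [])
    triggers = container.get("trigger", [])

    # Collect every trigger ID that a tag uses to fire or to block firing.
    used: set[str] = set()
    for tag in tags:
        used.update(tag.get("firingTriggerId", []))
        used.update(tag.get("blockingTriggerId", []))

    return {
        "tags_without_firing_trigger": [
            tag["name"] for tag in tags if not tag.get("firingTriggerId")
        ],
        "unreferenced_triggers": [
            trig["name"] for trig in triggers if trig["triggerId"] not in used
        ],
    }


# Hypothetical sample container.
sample = {
    "tag": [
        {"name": "Signup event", "firingTriggerId": ["7"]},
        {"name": "Legacy pixel"},
    ],
    "trigger": [
        {"triggerId": "7", "name": "Signup form submit"},
        {"triggerId": "9", "name": "Old banner click"},
    ],
}
report = audit(sample)
print(report["tags_without_firing_trigger"])  # prints ['Legacy pixel']
print(report["unreferenced_triggers"])        # prints ['Old banner click']
```

Treat the results as items to review rather than to delete: a tag can still fire through tag sequencing, and a trigger can be used inside a trigger group, and this sketch checks neither.
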

Other plugins

Metricool Social Media Management

Schedule posts, and analyze and manage social media with AI.

Windsor.ai

Report on Instagram, Meta Ads, Google Ads, Google Analytics, Google Search Console, Google Business Profile, YouTube, TikTok, LinkedIn and 350+ sources, and manage ads and posts.

Small Business

Pre-built small business workflows to help you run and grow your business. Supports most of the tools you already use. You approve every step that touches money or customers. Install it, then ask Claude to help you get onboarded.

Windsor.ai for Social Media

Analyze and post organic social content across Instagram, Facebook, TikTok, YouTube, LinkedIn, Threads and Google Business Profile. Reply to comments and reviews, update videos and listings.

Windsor.ai Ads and Marketing Data

Analyze Instagram, Meta Ads (Facebook Ads), Google Ads, Google Analytics 4, YouTube, Search Console, TikTok, Google Business Profile and Facebook Pages in Claude, Cowork and Claude Code through Windsor.ai. It also covers LinkedIn, Shopify, Google Merchant Center, Amazon, Threads, Microsoft Ads, GoHighLevel, HubSpot, Salesforce, Stripe and the rest of Windsor.ai's 350+ sources, and can make changes on many of them. Report on campaigns, keywords, search terms, quality score, impression share, ROAS and

Adspirer

Cross-platform ad management for Google Ads, Meta Ads, TikTok Ads, and LinkedIn Ads. 91 tools for keyword research, campaign creation, performance analysis, and budget optimization.
