Google Tag Manager Skills by PaidSync.ai

Google Tag Manager skills: container audit, conversion tags check, consent mode check, tag build, publish review with rollback, and cleanup of unused tags, triggers and variables. Work from your container export, or work live through the bundled PaidSync connector. The skills ask for your approval before making any change.
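
Working from a container export means reading a JSON file. Here is a minimal sketch of an audit over such a file, not PaidSync's implementation. The field names (`containerVersion`, `tag`, `type`, `paused`, `firingTriggerId`) and the type codes (`ua`, `gaawe`, `html`) are assumptions about the export format, so check them against your own file. The `audit` helper and the sample data are hypothetical.

```python
from collections import Counter


def audit(export):
    """Hypothetical helper: summarize the tags in a parsed container export."""
    # Assumption: tags live under containerVersion -> tag.
    tags = export["containerVersion"].get("tag", [])
    return {
        "by_type": dict(Counter(tag["type"] for tag in tags)),
        "paused": [tag["name"] for tag in tags if tag.get("paused")],
        "no_trigger": [tag["name"] for tag in tags if not tag.get("firingTriggerId")],
        # Assumption: "ua" is the type code for Universal Analytics tags.
        "universal_analytics": [tag["name"] for tag in tags if tag["type"] == "ua"],
    }


# Hypothetical sample; with a real export, pass in json.load(file) instead.
sample_export = {
    "containerVersion": {
        "tag": [
            {"name": "UA pageview", "type": "ua", "paused": True, "firingTriggerId": ["1"]},
            {"name": "GA4 purchase", "type": "gaawe", "firingTriggerId": ["2"]},
            {"name": "Old pixel", "type": "html"},
        ]
    }
}

report = audit(sample_export)
print(report)
```

A tag with no trigger can still run as part of a tag sequence, so treat that list as candidates for review.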

  • Developer tier: Verified (verified plugins come from developers whose identity Anthropic has verified)
  • Made by: PaidSync
  • Categories: Marketing, APIs

What’s included

  • Paidsync: Connects to mcp.paidsync.ai

  • gtm-cleanup: Finds what a Google Tag Manager container no longer needs and plans a safe cleanup: paused and Universal Analytics tags, triggers and variables nothing uses, unused built-in variables, duplicate tags,…
  • gtm-consent-mode-check: Checks Consent Mode v2 in a Google Tag Manager container: consent defaults set on Consent Initialization before any tag, all four consent types (ad_storage, analytics_storage, ad_user_data, ad_persona…
  • gtm-container-audit: Audits a Google Tag Manager container from its export or the live container: every tag by vendor and type, what each fires on, paused tags, tags with no trigger, duplicate base tags, Universal Analyti…
  • gtm-conversion-tags-check: Checks every conversion tag in a Google Tag Manager container: Google Ads conversion and Conversion Linker, GA4 events, Meta, LinkedIn, TikTok and Microsoft UET event tags, the trigger each fires on,…
  • gtm-publish-review: Reviews a Google Tag Manager change before it goes live and plans the way back: what a workspace or version adds, removes or changes against the live version, the risk of each item, the preview test t…
  • gtm-tag-build: Plans a new Google Tag Manager tag end to end: the event the site must push, the trigger, the data layer variables, the tag with its settings and consent requirement, a test in preview mode, and the v…
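
To illustrate the "triggers and variables nothing uses" part of gtm-cleanup, here is a rough sketch of a reference scan; the skill itself may work differently. It assumes tags point at triggers through `firingTriggerId` and `blockingTriggerId`, and that variables are referenced by name as `{{Name}}`. The `find_unused` helper and the sample data are hypothetical.

```python
import json
import re


def find_unused(version):
    """Hypothetical helper: return (unused trigger names, unused variable names)."""
    tags = version.get("tag", [])
    triggers = version.get("trigger", [])
    variables = version.get("variable", [])

    # Assumption: a trigger is used if any tag fires on it or is blocked by it.
    used_ids = {
        trigger_id
        for tag in tags
        for key in ("firingTriggerId", "blockingTriggerId")
        for trigger_id in tag.get(key, [])
    }
    unused_triggers = [t["name"] for t in triggers if t["triggerId"] not in used_ids]

    # Assumption: variables are referenced as {{Name}} inside string values.
    text = json.dumps([tags, triggers, variables], ensure_ascii=False)
    referenced = set(re.findall(r"\{\{([^{}]+)\}\}", text))
    unused_variables = [v["name"] for v in variables if v["name"] not in referenced]

    return unused_triggers, unused_variables


# Hypothetical sample container version.
sample_version = {
    "tag": [
        {
            "name": "GA4 purchase",
            "firingTriggerId": ["10"],
            "parameter": [{"key": "value", "value": "{{DL - value}}"}],
        }
    ],
    "trigger": [
        {"triggerId": "10", "name": "purchase"},
        {"triggerId": "11", "name": "old click"},
    ],
    "variable": [{"name": "DL - value"}, {"name": "DL - coupon"}],
}

print(find_unused(sample_version))  # (['old click'], ['DL - coupon'])
```

This single pass ignores trigger groups, and it keeps a variable that is referenced only by another unused item, so rerun it after each round of deletions.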
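
The idea behind gtm-consent-mode-check can be approximated with a text search: collect the active tags that fire on Consent Initialization and see which consent types they never mention. This is a sketch under assumptions, not the skill's logic. The built-in trigger ID `2147479572` and the full name `ad_personalization` for the fourth consent type are assumptions to verify, and the helper and sample tag are hypothetical.

```python
import json

# Assumption: ID of the built-in Consent Initialization trigger; verify in your export.
CONSENT_INIT_ID = "2147479572"
# Assumption: the fourth Consent Mode v2 type is ad_personalization.
REQUIRED = ("ad_storage", "analytics_storage", "ad_user_data", "ad_personalization")


def missing_consent_types(version):
    """Hypothetical helper: list consent types no Consent Initialization tag mentions."""
    init_tags = [
        tag
        for tag in version.get("tag", [])
        if CONSENT_INIT_ID in tag.get("firingTriggerId", []) and not tag.get("paused")
    ]
    text = json.dumps(init_tags)
    return [consent_type for consent_type in REQUIRED if consent_type not in text]


# Hypothetical consent tag that mentions only two of the four types.
consent_version = {
    "tag": [
        {
            "name": "Consent defaults",
            "firingTriggerId": [CONSENT_INIT_ID],
            "parameter": [
                {"key": "ad_storage", "value": "denied"},
                {"key": "analytics_storage", "value": "denied"},
            ],
        }
    ]
}

print(missing_consent_types(consent_version))  # ['ad_user_data', 'ad_personalization']
```

A consent template may set defaults without exposing these names in its parameters, so confirm the result in preview mode.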
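
The comparison gtm-publish-review describes (what a version adds, removes or changes against the live one) can be sketched as a diff keyed by ID. This is one plausible approach rather than the skill's own. The `tagId` key and the bookkeeping fields in `IGNORED` are assumptions about the export format; `diff_items` and the sample data are hypothetical.

```python
# Assumption: these fields are bookkeeping and do not affect tag behavior.
IGNORED = {"fingerprint", "path", "tagManagerUrl", "workspaceId"}


def diff_items(live, draft, kind="tag", id_key="tagId"):
    """Hypothetical helper: name the items added, removed or changed in draft."""

    def index(version):
        # Map each ID to its item with the bookkeeping fields dropped.
        return {
            item[id_key]: {k: v for k, v in item.items() if k not in IGNORED}
            for item in version.get(kind, [])
        }

    old, new = index(live), index(draft)
    return {
        "added": sorted(new[i]["name"] for i in new.keys() - old.keys()),
        "removed": sorted(old[i]["name"] for i in old.keys() - new.keys()),
        "changed": sorted(new[i]["name"] for i in new.keys() & old.keys() if new[i] != old[i]),
    }


# Hypothetical live version and draft.
live = {
    "tag": [
        {"tagId": "1", "name": "Ads conversion", "firingTriggerId": ["10"], "fingerprint": "a"},
        {"tagId": "2", "name": "UA pageview", "firingTriggerId": ["11"], "fingerprint": "b"},
    ]
}
draft = {
    "tag": [
        {"tagId": "1", "name": "Ads conversion", "firingTriggerId": ["12"], "fingerprint": "c"},
        {"tagId": "3", "name": "GA4 purchase", "firingTriggerId": ["10"], "fingerprint": "d"},
    ]
}

changes = diff_items(live, draft)
print(changes)
```

Keying by ID rather than by name means a renamed tag shows up as changed instead of as one removal plus one addition.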

Other plugins

Metricool Social Media Management

Schedule posts, analyze, and manage social media with AI.

Windsor.ai

Instagram, Meta Ads, Google Ads, Google Analytics, Google Search Console, Google Business Profile, YouTube, TikTok, LinkedIn & 350+ sources. Report on them and manage ads and posts.

Small Business

Pre-built small business workflows to help you run and grow your business. Supports a majority of the tools you already use. You approve every step that touches money or customers. Install and then ask Claude to help you get onboarded.

Windsor.ai for Social Media

Analyze and post organic social content across Instagram, Facebook, TikTok, YouTube, LinkedIn, Threads and Google Business Profile. Reply to comments and reviews, update videos and listings.

Windsor.ai Ads and Marketing Data

Analyze Instagram, Meta Ads (Facebook Ads), Google Ads, Google Analytics 4, YouTube, Search Console, TikTok, Google Business Profile and Facebook Pages in Claude, Cowork and Claude Code through Windsor.ai, along with LinkedIn, Shopify, Google Merchant Center, Amazon, Threads, Microsoft Ads, GoHighLevel, HubSpot, Salesforce, Stripe and the rest of Windsor.ai's 350+ sources, and make changes on many of them. Report on campaigns, keywords, search terms, quality score, impression share, ROAS and

Adspirer

Cross-platform ad management for Google Ads, Meta Ads, TikTok Ads, and LinkedIn Ads. 91 tools for keyword research, campaign creation, performance analysis, and budget optimization.
