Goony

Plans your whole week (classes, deadlines, gym, shifts, plans with friends) right from your chat with Claude.

Goony is a weekly planner. Tell Claude what your week looks like, the way you'd text a friend, and Goony builds the plan: it adds your tasks and fixed events, splits big assignments into study sessions, and fits them around classes, work shifts, the gym and plans with friends. Ask "what should I do now?" and it answers from your real calendar. Say "I skipped the gym" or "the pset took an extra hour" and it re-plans the rest of the week. Everything also shows up on goonyai.com, on your phone or laptop.
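
Here is a minimal sketch of what splitting assignments into sessions, fitting them around fixed events and re-planning could look like. It is not Goony's actual scheduler: the greedy earliest-deadline-first approach, the whole-hour times within a single day, the two-hour session cap, and the names Task, free_slots and plan are all assumptions made for illustration.

```python
from dataclasses import dataclass


@dataclass
class Task:  # hypothetical model, not Goony's schema
    name: str
    hours: int  # work remaining, in whole hours (assumption)
    due: int    # deadline, as an hour of the day (assumption)


def free_slots(fixed, start, end):
    """Return the gaps in [start, end) not covered by fixed (start, end) events."""
    slots, cursor = [], start
    for s, e in sorted(fixed):
        if cursor < min(s, end):
            slots.append((cursor, min(s, end)))
        cursor = max(cursor, e)
    if cursor < end:
        slots.append((cursor, end))
    return slots


def plan(tasks, fixed, now, end, max_session=2):  # 2-hour cap is an assumption
    """Greedy earliest-deadline-first: at most one session per task per gap."""
    slots = free_slots(fixed, now, end)
    blocks, unplaced = [], {}
    for task in sorted(tasks, key=lambda t: t.due):
        left = task.hours
        for i, (s, e) in enumerate(slots):
            length = min(left, max_session, min(e, task.due) - s)
            if length > 0:
                blocks.append((task.name, s, s + length))
                slots[i] = (s + length, e)  # shrink the gap that was just used
                left -= length
        if left:
            unplaced[task.name] = left  # hours that did not fit before the deadline
    return sorted(blocks, key=lambda b: b[1]), unplaced


fixed = [(10, 12), (14, 15), (18, 21)]  # example class, gym and work shift
reading = Task("reading", 1, 21)

first = plan([Task("pset", 3, 18), reading], fixed, now=9, end=21)
print(first)   # ([('pset', 9, 10), ('pset', 12, 14), ('reading', 15, 16)], {})

# At 14:00 the pset still needs one more hour, so plan again from the current time.
second = plan([Task("pset", 1, 18), reading], fixed, now=14, end=21)
print(second)  # ([('pset', 15, 16), ('reading', 16, 17)], {})
```

In this sketch, re-planning is just another call with the current time and the hours still left, which is why the reading moves an hour later once the pset runs over.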

Tools

  • add_fixed_events
  • add_tasks
  • complete
  • explain_block
  • find_items
  • get_changes
  • get_context
  • get_plan
  • list_tasks
  • manage_categories
  • move_block
  • pin_block
  • update_settings
  • update_task

Only use plugins from developers you trust. Anthropic does not control which tools developers make available and cannot verify that they will work as intended or that they won’t change.

Wispr Flow

Auto-connect

Your meetings, notes, and tasks from Wispr Flow, now available as native context for Claude.

By Wispr Flow

Notion

Auto-connect

Connect your Notion workspace to search it, update it, and power workflows across tools.

By Notion

Atlassian

Auto-connect

Search, read and update Jira, Confluence, Bitbucket, Loom and other Atlassian apps with your existing Atlassian permissions.

By Atlassian

HubSpot

Auto-connect

CRM context for every answer, insight, and action.

By HubSpot

Linear

Auto-connect

Manage issues, projects, and team workflows in Linear.

By Linear (Linear Orbit, Inc.)

Granola

Auto-connect

The AI notepad for meetings, now in Claude. Ask about your notes, transcripts and meeting context.

By Granola
