Go LSP (gopls)

Go language server for code intelligence and refactoring

  • Installs: 41,639

Integrates gopls, the official Go language server, into Claude Code. The plugin provides code navigation, real-time diagnostics, code completion, and automated refactoring for Go projects.
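gopls speaks the Language Server Protocol (LSP), in which each request is a JSON-RPC message preceded by a Content-Length header. As a rough picture of what a navigation request looks like on the wire, here is a minimal sketch that builds a textDocument/references request. It is not the plugin's own code: the frameReferences helper, the file URI, and the cursor position are hypothetical.

```go
package main

import (
	"encoding/json"
	"fmt"
)

// frameReferences is a hypothetical helper. It builds a framed LSP request
// asking for all references to the symbol at a zero-based line and character.
func frameReferences(id int, uri string, line, character int) (string, error) {
	body, err := json.Marshal(map[string]any{
		"jsonrpc": "2.0",
		"id":      id,
		"method":  "textDocument/references",
		"params": map[string]any{
			"textDocument": map[string]string{"uri": uri},
			"position":     map[string]int{"line": line, "character": character},
			"context":      map[string]bool{"includeDeclaration": true},
		},
	})
	if err != nil {
		return "", err
	}
	// The header carries the body length in bytes and ends with a blank line.
	return fmt.Sprintf("Content-Length: %d\r\n\r\n%s", len(body), body), nil
}

func main() {
	// Assumption: the path and position are made up for illustration.
	msg, err := frameReferences(1, "file:///home/user/app/main.go", 11, 5)
	if err != nil {
		panic(err)
	}
	fmt.Println(msg)
}
```

In a real session, the client first completes the LSP initialize handshake, and the server then answers this request with a list of source locations.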

Key features include jump-to-definition, find references, autocompletion, static analysis, vulnerability checking, and modernization suggestions. The plugin supports Go modules, multi-module workspaces, and GOPATH mode.
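A multi-module workspace is usually declared with a go.work file at the repository root, which lets gopls load several modules together. A minimal sketch, assuming two hypothetical module directories (./api and ./worker, each with its own go.mod) and an assumed Go version:

```
// go.work (assumption: the version and directory names are illustrative)
go 1.22

use (
	./api    // hypothetical module
	./worker // hypothetical module that imports packages from ./api
)
```

With both modules listed, a reference search on a function in ./api should also be able to report its callers in ./worker.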

How to use: Once the plugin is installed, the language server activates automatically for .go files. Claude uses gopls to understand your Go codebase, navigate between definitions and references, identify issues, and suggest refactorings. Ask Claude for help with Go tasks such as "find all references to this function" or "refactor this struct".
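One way to try these prompts is on a small file where a plain text search would be misleading. The sketch here is a made-up example (the Order and Invoice types and their values are hypothetical) with two unrelated methods that share the name Total.

```go
package main

import "fmt"

// Order is a hypothetical type holding item prices in cents.
type Order struct {
	Prices []int
}

// Total returns the sum of the item prices.
func (o Order) Total() int {
	sum := 0
	for _, p := range o.Prices {
		sum += p
	}
	return sum
}

// Invoice is a hypothetical type that adds tax to an order.
type Invoice struct {
	Order      Order
	TaxPercent int
}

// Total shares its name with Order.Total but is a different method.
func (inv Invoice) Total() int {
	subtotal := inv.Order.Total() // refers to Order.Total
	return subtotal + subtotal*inv.TaxPercent/100
}

func main() {
	o := Order{Prices: []int{1000, 250}}
	inv := Invoice{Order: o, TaxPercent: 8}
	fmt.Println(o.Total())   // refers to Order.Total, prints 1250
	fmt.Println(inv.Total()) // refers to Invoice.Total, prints 1350
}
```

Because gopls resolves symbols by type, asking for all references to Order.Total should report the two marked call sites and skip the call to Invoice.Total, which a search for the string "Total" would also match.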

Other plugins

Frontend Design

Frontend design skill for UI/UX implementation

Superpowers

Core skills library for Claude Code: TDD, debugging, collaboration patterns, and proven techniques

Code Review

Automated code review for pull requests using multiple specialized agents with confidence-based scoring

Context7

Upstash Context7 MCP server for up-to-date documentation lookup. Connects to Context7's hosted remote MCP server (https://mcp.context7.com/mcp) to pull version-specific documentation and code examples directly from source repositories into your LLM context. No local Node.js or npx is required. Authenticate with Context7 when prompted.

Code Simplifier

Agent that simplifies and refines code for clarity, consistency, and maintainability while preserving functionality

Playwright

Browser automation and end-to-end testing MCP server by Microsoft. Enables Claude to interact with web pages, take screenshots, fill forms, click elements, and perform automated browser testing workflows.