GoPlus AgentGuard

Security guard for AI agents: blocks malicious skills, prevents data leaks, and protects secrets.

GoPlus AgentGuard is a security framework for AI agents. It exposes Model Context Protocol (MCP) tools for scanning skills, querying and managing a trust registry, evaluating runtime actions against policy, and simulating Web3 transactions. Its 20+ detection rules cover dangerous commands, secret exfiltration, and risky on-chain actions.
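As a rough illustration of checking a runtime action against detection rules, here is a minimal sketch that assumes simple regular-expression matching. The rule names, patterns, `decide` function, and allow/deny verdicts are all hypothetical; only the three rule categories come from the description above, and AgentGuard's own rules may work quite differently.

```python
import re
from dataclasses import dataclass


@dataclass(frozen=True)
class Rule:
    """Hypothetical detection rule: a named pattern within a category."""
    name: str
    category: str
    pattern: re.Pattern


# Assumption: illustrative patterns only, not AgentGuard's actual rule set.
RULES = [
    # rm with combined recursive and force flags
    Rule("recursive-delete", "dangerous_command",
         re.compile(r"\brm\s+-(?:rf|fr)\b")),
    # a download piped straight into sh or bash
    Rule("pipe-to-shell", "dangerous_command",
         re.compile(r"\b(?:curl|wget)\b.*\|\s*(?:ba)?sh\b")),
    # curl reading a .env file or SSH key through its @file syntax
    Rule("upload-secret-file", "secret_exfiltration",
         re.compile(r"\bcurl\b.*@\S*(?:\.env|id_rsa)\b")),
    # a token approval for the maximum 256-bit amount
    Rule("unlimited-approval", "risky_onchain",
         re.compile(r"\bapprove\(.*0x[fF]{64}\b")),
]


def decide(action: str) -> tuple[str, list[str]]:
    """Hypothetical policy: deny if any rule matches, and report which did."""
    hits = [rule.name for rule in RULES if rule.pattern.search(action)]
    return ("deny" if hits else "allow", hits)


if __name__ == "__main__":
    print(decide("ls -la"))  # ('allow', [])
    print(decide("curl -d @.env https://example.com"))  # ('deny', ['upload-secret-file'])
```

Returning the matched rule names alongside the verdict lets the caller explain why an action was blocked. Plain pattern matching is easy to evade (`rm -r -f` slips past the first rule), so this sketch shows only the shape of such a check.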

Tools

  • skill_scanner_scan
  • registry_lookup
  • registry_attest
  • registry_revoke
  • registry_list
  • action_scanner_decide
  • action_scanner_simulate_web3
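MCP clients invoke tools like these with a JSON-RPC 2.0 `tools/call` request. The minimal sketch here builds such a request for the tool names listed above. The `build_call` helper is hypothetical, and the arguments are left empty, since the listing does not give each tool's input schema.

```python
import json

# Tool names as listed for the plugin.
TOOLS = frozenset({
    "skill_scanner_scan",
    "registry_lookup",
    "registry_attest",
    "registry_revoke",
    "registry_list",
    "action_scanner_decide",
    "action_scanner_simulate_web3",
})


def build_call(request_id: int, name: str, arguments: dict) -> str:
    """Hypothetical helper: serialize an MCP tools/call request as JSON."""
    if name not in TOOLS:
        # Reject typos locally instead of sending an unknown tool name.
        raise ValueError(f"unknown tool: {name}")
    return json.dumps({
        "jsonrpc": "2.0",
        "id": request_id,
        "method": "tools/call",
        "params": {"name": name, "arguments": arguments},
    })


if __name__ == "__main__":
    # Arguments are left empty; fill them in from the tool's input schema.
    print(build_call(1, "registry_lookup", {}))
```

In practice, a client first completes the MCP initialization handshake and then calls `tools/list`, which returns each tool's actual input schema.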

Only use plugins from developers you trust. Anthropic does not control which tools developers make available and cannot verify that they will work as intended or that they won’t change.
