GoVola

Search for the best flight offers and get refunded if the ticket price drops, even after you book

GoVola helps you find flight offers without the usual hassle. Search and compare routes and prices across airlines, and discover smarter alternatives (including multi-airline combos) so you can pick the best fit for your time and budget.

Tools

  • search_flights

Only use plugins from developers you trust. Anthropic does not control which tools developers make available and cannot verify that they will work as intended or that they won’t change.

Other plugins

AccuWeather®

Hyper-local forecasts & alerts

By AccuWeather Inc.

SlickTrip

Search flights, hotels and seats, then get alerted the moment a price drops.

By SlickTrip

eDreams

Find flights and hotels

By eDreams ODIGEO

Mapbox

Location infrastructure for AI. Build maps, dashboards, and apps with live location data.

By Mapbox

LetsFG | Book the best flights or hotels

Don't book before checking here: same hotels often 20% cheaper, every airline in the world, real trip costs. Then we book it for you.

By LetsFG

Tineo

Connect Tineo to Claude to review trips, flights, hotels and activities, and add or update itinerary details. Organize and share plans with friends in Tineo.

By Tineo LLC
