GovTribe

Search government procurement & spending data

Search government contracts, awards, and vendors directly from Claude. GovTribe brings U.S. procurement intelligence into your AI workflow: find relevant opportunities across federal, state, and local agencies; analyze vendor competition; explore potential teaming partners; and track agency spending patterns.

Tools

  • Documentation
  • Search_Federal_Contract_Opportunities
  • Search_Federal_Contract_Awards
  • Search_Federal_Contract_IDVs
  • Search_Federal_Contract_Sub_Awards
  • Search_Federal_Contract_Vehicles
  • Search_Federal_Grant_Opportunities
  • Search_Federal_Grant_Awards
  • Search_Federal_Grant_Sub_Awards
  • Search_Federal_Grant_Programs
  • Search_Federal_Forecasts
  • Search_Federal_Transactions
  • Search_Federal_Agencies
  • Search_State_And_Local_Contract_Opportunities
  • Search_State_And_Local_Contract_Awards
  • Search_State_And_Local_Contract_IDVs
  • Search_State_And_Local_Contract_Vehicles
  • Search_Major_Defense_Programs
  • Search_Vendors
  • Search_Contacts
  • Search_Government_Files
  • Search_Government_Related_News_Articles
  • Search_Naics_Categories
  • Search_Psc_Categories

Only use plugins from developers you trust. Anthropic does not control which tools developers make available and cannot verify that they will work as intended or that they won’t change.

HubSpot

Auto-connect

CRM context for every answer, insight, and action

By HubSpot

Apollo.io

Auto-connect

Find leads by hiring and funding signals, enrich contacts, and manage outreach sequences

By Apollo.io

Salesforce - Beta

Sell, serve, and operate at scale with Salesforce.

By Salesforce

Pipedrive

Find deals, update records, manage activities, and work with your live CRM data using natural language.

By Pipedrive

Jotform

Create forms, surveys, and quizzes, and analyze submissions

By Jotform

Tally

Create beautiful forms

By Tally Forms
