GovTribe

Government contracting research, capture, pricing, and proposal workflows using the GovTribe MCP server.

What’s included

  • govtribe-capture-workflows: Assess government contracting opportunities and pursuit decisions. Use for bid/no-bid recommendations, eligibility and vehicle-access gates, opportunity fit, pipelines, incumbents, competitors, and te…
  • govtribe-deep-dive: Use this skill when the user needs an evidence-backed deep dive on one GovCon record, agency, vendor, program, or jurisdiction. Do not use for broad market scans or proposal drafting.
  • govtribe-market-intelligence: Use this skill when the user needs GovCon market sizing, buyer or vendor analysis, forecasts, recompetes, or recurring intelligence. Do not use for pursuit-specific capture or proposal drafting.
  • govtribe-pricing-data: Use this skill when the user needs GovCon labor rates, line items, staffing, pricing models, or price-to-win evidence. Do not use for broad market research or proposal drafting.
  • govtribe-proposal-workflows: Turn government solicitations and amendments into compliance checklists, requirement matrices, annotated outlines, proposal workbooks, and draft responses. Use for proposal compliance even when the us…

HubSpot

Auto-connect

CRM context for every answer, insight, and action

Atlassian

Auto-connect

Search, read, and update Jira, Confluence, Bitbucket, Loom, and other Atlassian apps with your existing Atlassian permissions.

Vercel

Auto-connect

Analyze, debug, and manage projects and deployments

Linear

Auto-connect

Manage issues, projects, and team workflows in Linear

Asana

Auto-connect

Connect to Asana to coordinate tasks, projects, and goals

Context7

Up-to-date docs for LLMs and AI code editors
