Grafana Cloud

Query metrics, logs, and traces, and manage dashboards and alerts

Connect Claude directly to your Grafana Cloud stack to query metrics, logs, traces, and profiles; investigate incidents; and act on dashboards and alerts. Everything runs through a single hosted MCP endpoint, so no self-hosting is required.

Requires a Grafana Cloud account. An administrator must accept the Grafana Assistant terms and conditions, and you need the Assistant Cloud MCP User role (users with the Editor role or higher have it by default).
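
These prerequisites can be read as a single access rule. The following is a minimal sketch of that rule, not Grafana's actual permission check. The function and parameter names are hypothetical, and the Viewer < Editor < Admin ordering is an assumption used to interpret "Editor or higher".

```python
# Assumption: basic roles ordered from least to most privileged.
ROLE_ORDER = ["Viewer", "Editor", "Admin"]
MCP_ROLE = "Assistant Cloud MCP User"


def can_connect(has_cloud_account, terms_accepted, basic_role, extra_roles=()):
    """Hypothetical helper: True when every listed prerequisite is met."""
    # The account and the admin-accepted terms are both mandatory.
    if not (has_cloud_account and terms_accepted):
        return False
    # Editor or higher holds the MCP role by default.
    has_role_by_default = ROLE_ORDER.index(basic_role) >= ROLE_ORDER.index("Editor")
    # Anyone else needs the role granted explicitly.
    return has_role_by_default or MCP_ROLE in extra_roles


print(can_connect(True, True, "Editor"))              # True
print(can_connect(True, True, "Viewer"))              # False
print(can_connect(True, True, "Viewer", [MCP_ROLE]))  # True
```

Under this reading, no role is sufficient until an administrator has accepted the terms.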

Tools

  • add_activity_to_incident
  • alerting_manage_routing
  • alerting_manage_rules
  • ask_assistant
  • create_annotation
  • create_folder
  • create_incident
  • describe_clickhouse_table
  • describe_infrastructure
  • find_error_pattern_logs
  • find_slow_requests
  • generate_deeplink
  • get_alert_group
  • get_annotation_tags
  • get_annotations
  • get_assertions
  • get_current_oncall_users
  • get_dashboard_by_uid
  • get_dashboard_panel_queries
  • get_dashboard_property
  • get_dashboard_summary
  • get_datasource
  • get_incident
  • get_oncall_shift
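
MCP clients discover and invoke tools like these with JSON-RPC 2.0 messages, using the tools/list and tools/call methods. The sketch below only builds those messages; it does not send them, and it omits the initialization handshake, transport, and authentication that a real session needs. The build_request helper is for illustration, and the argument name and its value are placeholders.

```python
import json


def build_request(request_id, method, params=None):
    """Hypothetical helper: serialize a JSON-RPC 2.0 request."""
    message = {"jsonrpc": "2.0", "id": request_id, "method": method}
    if params is not None:
        message["params"] = params
    return json.dumps(message)


# Ask the server which tools it offers and what inputs they accept.
list_request = build_request(1, "tools/list")

# Invoke one tool by name.
# "<argument-name>" and "<value>" are placeholders.
call_request = build_request(
    2,
    "tools/call",
    {"name": "get_dashboard_by_uid", "arguments": {"<argument-name>": "<value>"}},
)

print(list_request)
print(call_request)
```

The input schema returned by tools/list, rather than this sketch, is the place to confirm each tool's argument names.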

Only use plugins from developers you trust. Anthropic does not control which tools developers make available and cannot verify that they will work as intended or that they won’t change.

Other plugins

Supabase

Auto-connect

Manage databases, authentication, and storage

By Supabase

Vercel

Auto-connect

Analyze, debug, and manage projects and deployments

By Vercel

Datadog

Auto-connect

Debug and resolve issues using Datadog telemetry

By Datadog

Netlify

Create, deploy, manage, and secure websites on Netlify

By Netlify

Cloudflare

Build websites and applications, and manage your Cloudflare account

By Cloudflare

Sentry

Search, query, and debug errors intelligently

By Sentry.io
