Grafana Cloud

Hosted MCP server for AI-assisted Grafana Cloud observability — no local installation required.

What’s included

  • grafana-cloud-mcp-tools: Connect to and use the Grafana Cloud MCP server effectively, including natural-language Grafana Assistant questions and observability investigations. Covers setup, OAuth authorization, the Read, Query…
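
Because the server is hosted, a client reaches it over the network instead of launching a local process. The sketch below shows roughly what a request over such a connection could look like: a generic MCP `resources/read` request. It uses the Streamable HTTP transport, protocol version 2026-07-28, and an access token that an OAuth flow has already produced. The URL, token, resource URI, client name, and helper function are hypothetical placeholders, not Grafana Cloud's actual values.

```python
import json
from urllib.request import Request

# Hypothetical placeholder, not the real Grafana Cloud endpoint.
MCP_URL = "https://mcp.example.com/mcp"


def build_read_request(url: str, access_token: str, uri: str) -> Request:
    """Hypothetical helper: build (but do not send) an MCP resources/read request."""
    payload = {
        "jsonrpc": "2.0",
        "id": 1,
        "method": "resources/read",
        "params": {
            "uri": uri,
            "_meta": {
                "io.modelcontextprotocol/protocolVersion": "2026-07-28",
                "io.modelcontextprotocol/clientInfo": {"name": "example-client", "version": "0.1.0"},  # hypothetical
                "io.modelcontextprotocol/clientCapabilities": {},  # this client advertises no optional features
            },
        },
    }
    headers = {
        "Content-Type": "application/json",
        # Streamable HTTP: the reply may be plain JSON or an event stream.
        "Accept": "application/json, text/event-stream",
        "MCP-Protocol-Version": "2026-07-28",
        "Mcp-Method": "resources/read",
        "Mcp-Name": uri,
        # The OAuth flow has already issued this token.
        "Authorization": f"Bearer {access_token}",
    }
    body = json.dumps(payload).encode("utf-8")
    return Request(url, data=body, headers=headers, method="POST")


request = build_read_request(
    MCP_URL, "example-access-token", "file:///projects/myapp/config.json"
)  # placeholder token and URI
```

The request is only constructed here, so the sketch runs without network access. In practice an MCP client would typically handle these requests and the OAuth exchange itself.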

Supabase

Auto-connect

Manage databases, authentication, and storage

Vercel

Auto-connect

Analyze, debug, and manage projects and deployments

Datadog

Auto-connect

Debug and resolve issues using Datadog telemetry

Cloudflare

Build websites and applications, and manage your Cloudflare account

Netlify

Create, deploy, manage, and secure websites on Netlify

Sentry

Search, query, and debug errors intelligently
