Grafana (self-hosted)

For self-hosted Grafana, or any Grafana instance with a service account token: dashboards, Prometheus, Loki, alerting, incidents, and OnCall via the Grafana MCP server, which runs locally in Docker.

Connects Claude Code to a live Grafana instance via the official Grafana MCP server, adding 40+ tools for AI-assisted observability workflows. Manage dashboards, datasources, alerting rules, incidents, and on-call schedules directly from your editor. Using natural language, you can query Prometheus metrics and Loki logs, create and patch dashboards, manage contact points, and deep-link to specific panels.

The plugin runs the official grafana/mcp-grafana Docker image and covers nine major tool categories:

  • Dashboards: search, summarize, patch
  • Datasources: list, retrieve
  • Prometheus: query execution, metric exploration
  • Loki: log and metric analysis
  • Alerting: rule and contact point management
  • Incidents: creation and activity tracking
  • OnCall: schedule and shift visibility
  • Navigation: deep linking
  • Annotations: CRUD and tag management
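
To illustrate what the Navigation category's deep linking produces, here is a minimal sketch of a link to a single dashboard panel over a time range. It is not the MCP server's implementation. The /d/<uid> path and the viewPanel, from, and to parameters are assumed from Grafana's usual dashboard URLs and may vary by version; the panel_link helper, host, dashboard UID, and panel ID are hypothetical.

```python
from urllib.parse import quote, urlencode


def panel_link(base_url: str, dashboard_uid: str, panel_id: int,
               start: str = "now-1h", end: str = "now") -> str:
    """Hypothetical helper: build a URL that opens one dashboard panel."""
    # Assumption: Grafana reads viewPanel, from, and to from the query string.
    query = urlencode({"viewPanel": panel_id, "from": start, "to": end})
    # Drop any trailing slash on the base URL and escape the UID for the path.
    return f"{base_url.rstrip('/')}/d/{quote(dashboard_uid, safe='')}?{query}"


# Hypothetical host, dashboard UID, and panel ID.
link = panel_link("https://grafana.example.com/", "api-latency", 4)
print(link)
```

A relative range such as now-1h is re-evaluated each time the link is opened, so a link meant to capture a past incident would need absolute timestamps instead.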

Requires Docker and a Grafana service account token. A token with the Viewer role provides read access; the Editor role enables write operations. Works with both self-hosted Grafana and Grafana Cloud instances.
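
As a rough sketch of how the URL and token might reach the container, the snippet below generates an MCP server entry that launches the grafana/mcp-grafana image. The variable names GRAFANA_URL and GRAFANA_SERVICE_ACCOUNT_TOKEN, the -t stdio flag, and the mcpServers layout are assumptions to check against the mcp-grafana documentation; the helper name, URL, and token are placeholders, and the plugin's own configuration may differ.

```python
import json


def mcp_server_entry(grafana_url: str, token: str) -> dict:
    """Hypothetical helper: describe how to launch mcp-grafana in Docker."""
    return {
        "command": "docker",
        "args": [
            "run", "--rm", "-i",  # remove on exit; keep stdin open for MCP messages
            # "-e NAME" with no value forwards the variable from docker's environment.
            "-e", "GRAFANA_URL",                    # assumed variable name
            "-e", "GRAFANA_SERVICE_ACCOUNT_TOKEN",  # assumed variable name
            "grafana/mcp-grafana",
            "-t", "stdio",                          # assumed transport flag
        ],
        "env": {
            "GRAFANA_URL": grafana_url,
            "GRAFANA_SERVICE_ACCOUNT_TOKEN": token,
        },
    }


# Placeholder URL and token; the mcpServers wrapper is an assumed layout.
entry = mcp_server_entry("https://grafana.example.com", "<service-account-token>")
config = {"mcpServers": {"grafana": entry}}
print(json.dumps(config, indent=2))
```

Passing the token through the environment keeps it out of the docker command line. If Grafana runs on the same machine, localhost inside the container refers to the container itself; on Docker Desktop, host.docker.internal reaches the host instead.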

How to use: After installing and configuring your Grafana URL and service account token, try prompts like:

  • "Show me all dashboards related to API latency"
  • "Query Prometheus for the p99 request duration over the last hour"
  • "Create an alert rule for when error rate exceeds 5%"
  • "Search Loki logs for errors in the auth service"
  • "List all active incidents and their current status"
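
The Prometheus, alerting, and Loki prompts map onto PromQL or LogQL expressions. This sketch shows one plausible form for each, which can help when reviewing the queries Claude generates. The helper functions, the metric names, the status and service labels, the 5m window, and treating 5xx responses as errors are all assumptions; the actual queries depend on what your datasources expose.

```python
def p99_duration(metric: str, window: str = "1h") -> str:
    """PromQL: 99th percentile estimated from classic histogram buckets."""
    # Keeping the "le" label lets histogram_quantile see the bucket boundaries.
    return f"histogram_quantile(0.99, sum by (le) (rate({metric}_bucket[{window}])))"


def error_rate_above(metric: str, threshold: float, window: str = "5m") -> str:
    """PromQL: returns a value only while the error ratio exceeds the threshold."""
    # Assumption: a "status" label holds the HTTP code and 5xx counts as an error.
    errors = f'sum(rate({metric}{{status=~"5.."}}[{window}]))'
    total = f"sum(rate({metric}[{window}]))"
    return f"{errors} / {total} > {threshold}"


def error_logs(service: str) -> str:
    """LogQL: lines containing "error" in any letter case."""
    # Assumption: log streams carry a "service" label.
    return f'{{service="{service}"}} |~ "(?i)error"'


# Hypothetical metric and service names.
p99 = p99_duration("http_request_duration_seconds")
alert = error_rate_above("http_requests_total", 0.05)  # 5% as a ratio
logs = error_logs("auth")
for query in (p99, alert, logs):
    print(query)
```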

What’s included

  • Grafana: Runs on your computer

  • grafana-mcp-tools: Install, configure, and use the Grafana MCP server (mcp-grafana) effectively. Covers setup via Docker or binary, environment variables, CLI flags, choosing tools, RBAC, and best practices for context…