Grafana MCP Server

A Model Context Protocol (MCP) server giving access to Grafana dashboards, datasources, alerting, and more

Tools

  • add_activity_to_incident
  • alerting_manage_routing
  • alerting_manage_rules
  • alerting_manage_silences
  • analyze_loki_labels
  • check_datasources_health
  • create_annotation
  • create_datasource
  • create_folder
  • create_incident
  • create_snapshot
  • delete_annotation
  • delete_snapshot
  • diff_tempo_traces
  • find_error_pattern_logs
  • find_slow_requests
  • generate_deeplink
  • get_alert_group
  • get_annotation_tags
  • get_annotations
  • get_assertions
  • get_current_oncall_users
  • get_dashboard_by_uid
  • get_dashboard_panel_queries
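
An MCP client invokes a tool by sending a JSON-RPC 2.0 request with the method tools/call. The minimal sketch below builds such a request for one of the tools listed above. The helper build_tool_call is hypothetical, and the argument name uid and its value are assumptions; the server's published input schema for each tool is the authority on its arguments.

```python
import json


def build_tool_call(request_id, tool_name, arguments):
    """Hypothetical helper: serialize an MCP tools/call request as JSON."""
    return json.dumps({
        "jsonrpc": "2.0",
        "id": request_id,  # the response carries the same id
        "method": "tools/call",
        "params": {"name": tool_name, "arguments": arguments},
    })


# Assumption: the tool takes a "uid" argument; "example-uid" is a placeholder.
message = build_tool_call(1, "get_dashboard_by_uid", {"uid": "example-uid"})
print(message)
```

The sketch only builds the message. A real client first completes the MCP initialization handshake and then sends the request over its transport.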

Only use plugins from developers you trust. Anthropic does not control which tools developers make available and cannot verify that they will work as intended or that they won’t change.
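
Because the available tools can change, one possible safeguard is to compare what the server currently advertises against a set you have already reviewed. The sketch below does this with an MCP tools/list response. The helper diff_tools, the reviewed set, and the sample response are hypothetical and were written by hand for illustration; they are not real server output.

```python
def diff_tools(reviewed, response):
    """Hypothetical helper: return (unreviewed, missing) tool names, sorted."""
    offered = {tool["name"] for tool in response["result"]["tools"]}
    return sorted(offered - reviewed), sorted(reviewed - offered)


# Assumption: these are the tools you previously reviewed and approved.
reviewed = {"get_dashboard_by_uid", "get_annotations", "check_datasources_health"}

# Hand-written, single-page sample; fields other than "name" are omitted.
sample_response = {
    "jsonrpc": "2.0",
    "id": 2,
    "result": {
        "tools": [
            {"name": "get_dashboard_by_uid"},
            {"name": "get_annotations"},
            {"name": "delete_snapshot"},
        ]
    },
}

unreviewed, missing = diff_tools(reviewed, sample_response)
print(unreviewed)  # ['delete_snapshot']
print(missing)     # ['check_datasources_health']
```

Comparing names flags tools that are offered but unreviewed, and reviewed tools that are no longer offered. It cannot detect a change in behavior behind an unchanged name.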
