Grain

Put your meetings to work

Grain captures and transcribes your meetings wherever you hold them: Meet, Zoom, Teams, Slack, and more. It builds an AI Meeting Data Layer of transcripts, notes, and enriched context that Claude uses to power your work.

Example prompts:

  • "Draft a proposal for AcmeCo using context from every call we've had with them."
  • "What pain points came up most across our user interviews this month?"
  • "Summarize the team meetings I missed this week and flag anything I should weigh in on."
  • "Find and clip recent moments where customers pushed back on pricing to share with sales."
  • "Create a project for AcmeCo with every meeting we've had with them so I can prep for our QBR."

Tools

  • myself
  • list_meetings
  • list_attended_meetings
  • fetch_meeting
  • fetch_meeting_notes
  • fetch_meeting_transcript
  • search_persons
  • search_companies
  • search_meetings
  • list_workspace_users
  • list_coaching_feedback
  • fetch_meeting_coaching_feedback
  • list_all_deals
  • list_open_deals
  • fetch_deal
  • search
  • fetch
  • search_recording_segments
  • citation_search
  • suggest_calendar_event
  • suggest_email_draft

Only use plugins from developers you trust. Anthropic does not control which tools developers make available and cannot verify that they will work as intended or that they won’t change.

View all plugins

Notion

Auto-connect

Connect your Notion workspace to search, update, and power workflows across tools.

By Notion

Granola

Auto-connect

The AI notepad for meetings, now in Claude. Ask about your notes, transcripts, and meeting context.

By Granola

Zoom for Claude

Auto-connect

Search, recap, and act on your Zoom meetings.

By Zoom

Wispr Flow

Auto-connect

Your meetings, notes, and tasks from Wispr Flow, now native context for Claude.

By Wispr Flow

Fathom – Your Meeting Intelligence Layer

Your meeting notes, transcripts, and context, now part of every Claude conversation.

By Fathom

Plaud

Search and extract insights from your Plaud recordings.

By Plaud