Granola

The AI notepad for meetings, now in Claude. Ask about your notes, transcripts and meeting context.

Give Claude your Granola meeting context: notes, AI summaries and full transcripts. With Snapshots turned on, Claude can also see the slides, charts and designs shared in your meetings.

Ask a question across your meetings and Claude finds the answer, citing the meetings it came from. Search by topic, person, company or date, browse your Granola folders, and pull exact quotes from transcripts.

Try asking:

• “What did we decide about pricing in last week’s meeting?”

• “Where do things stand with Acme across all our calls?”

• “Draft a follow-up email from today’s call with Acme.”

• “What was on the roadmap slide in Tuesday’s planning meeting?”

Claude only sees notes you can already access in Granola. Transcripts and full meeting history need a Business or Enterprise plan.

Tools

  • search_meetings
  • search_transcripts
  • get_meetings
  • get_meeting_transcript
  • get_agent_brief
  • get_meeting_attachment
  • list_meeting_folders
  • create_meeting_note_from_transcript
  • query_granola_meetings
  • generate_summary
  • create_folder
  • update_folder
  • add_note_to_folder
  • remove_note_from_folder
  • list_templates
  • update_private_notes
  • update_meeting_title
  • update_summary
  • get_account_info
  • give_feedback
  • sign_out
  • switch_workspace

Only use plugins from developers you trust. Anthropic does not control which tools developers make available and cannot verify that they will work as intended or that they won’t change.

Notion

Auto-connect

Connect your Notion workspace to search, update, and power workflows across tools.

By Notion

Zoom for Claude

Auto-connect

Search, recap, and act on your Zoom meetings.

By Zoom

Wispr Flow

Auto-connect

Your meetings, notes, and tasks from Wispr Flow, now native context for Claude.

By Wispr Flow

Fathom – Your Meeting Intelligence Layer

Your meeting notes, transcripts, and context, now part of every Claude conversation.

By Fathom

Plaud

Search and extract insights from your Plaud recordings.

By Plaud

Fireflies

Search, summarize and act on your Fireflies meetings, and send Fred, the Fireflies AI assistant, to work across every call.

By Fireflies AI Corp
