Granted

Discover every grant opportunity in existence.

Use natural language to search virtually every grant opportunity in existence, whether federal, state, or private foundation. Most databases cover the big programs. Granted also surfaces the long tail: niche state grants, small family foundations, and hyper-local opportunities that nonprofits never find because no single database indexes them all. Research 133,000 US foundations, including their IRS Form 990 financials and key officers. Analyze 7 million federal award records to see who's actually winning.

Tools

  • search_grants
  • get_grant
  • search_funders
  • get_funder
  • get_past_winners

Only use plugins from developers you trust. Anthropic does not control which tools developers make available and cannot verify that they will work as intended or that they won’t change.

Other plugins

Stripe

Payment processing and financial infrastructure tools

By Stripe

[Retiring] Intuit QuickBooks

Retiring January 2027. Send QuickBooks invoices, estimates, and payment links; get reports, bills, customers, leads, payroll, benchmarks, and loans. Move to Intuit QuickBooks to keep working in Claude.

By Intuit QuickBooks

Chariot

Manage your nonprofit's donor-advised fund (DAF) donations and deposits

By Chariot

Givebutter

Manage your fundraising

By Givebutter

Blackbaud

Search, explore, and query Blackbaud data

By Blackbaud

Xero

Access your Xero financials from any conversation

By Xero Limited
