Graph Maker

Turn your numbers into a graph: lines over time with a goal, a normal range, and notes; bars that compare amounts; or stacked bars that show what a total is made of. A missing reading stays a gap, and no number is changed.
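
As a rough illustration of a line graph with a goal, a normal range, and a gap, here is a minimal sketch of a Chart.js-style line configuration. It is not the plugin's own code: the function name lineChartConfig, its parameters, and the sample readings are hypothetical, and drawing the goal and range as extra datasets is an assumption about one way to do it.

```typescript
// A missing reading is represented as null.
type Reading = number | null;

// A small subset of Chart.js line-dataset options, declared locally.
interface LineDataset {
  label: string;
  data: Reading[];
  spanGaps?: boolean;
  borderDash?: number[];
  pointRadius?: number;
  fill?: string | boolean;
}

// Hypothetical helper: builds a config object and does no drawing itself.
function lineChartConfig(
  labels: string[],
  readings: Reading[],
  goal: number,
  normalRange: [number, number],
) {
  // Repeats one value for every label, which plots as a horizontal line.
  const flat = (value: number): number[] => labels.map(() => value);

  const datasets: LineDataset[] = [
    // Values are copied unchanged; spanGaps: false leaves nulls unconnected.
    { label: "Readings", data: [...readings], spanGaps: false },
    // Assumption: the goal is shown as a dashed line without points.
    { label: "Goal", data: flat(goal), borderDash: [6, 4], pointRadius: 0 },
    // Assumption: the normal range is the band between two flat lines.
    { label: "Normal low", data: flat(normalRange[0]), pointRadius: 0 },
    // fill: "-1" shades the area between this dataset and the previous one.
    { label: "Normal high", data: flat(normalRange[1]), pointRadius: 0, fill: "-1" },
  ];

  return { type: "line", data: { labels, datasets } };
}

// Hypothetical sample data with no reading on Wednesday.
const config = lineChartConfig(
  ["Mon", "Tue", "Wed", "Thu"],
  [36.8, 37.4, null, 37.0],
  37,
  [36.5, 37.5],
);
```

Storing the missing day as null, rather than as zero or an interpolated estimate, is what keeps the break in the line visible and the recorded numbers intact.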

  • Developer tier: Verified (verified plugins come from developers whose identity Anthropic has verified)
  • Made by Pagespool

What’s included

  • Pagespool for Chart.js: Connects to api.pagespool.com

  • graph-maker: Use when someone has numbers and wants to see them as a graph or a chart, such as a line graph of temperatures, running times, savings, sales, visitors, prices or the growth of a puppy, a bar chart th…

Canva

Auto-connect

Search, create, autofill, and export Canva designs

Figma

Auto-connect

Generate diagrams and better code from Figma context

Frontend Design

Frontend design skill for UI/UX implementation

vidIQ

Research and create for YouTube, Instagram & TikTok

Adobe

Design, combine, and edit with Adobe pro tools

Design

Accelerate design workflows: critique, design system management, UX writing, accessibility audits, research synthesis, and dev handoff. From exploration to pixel-perfect specs.
