Graphify

Use Graphify inside Claude to explore your codebase's structure, trace dependencies, assess change impact, and recall repository knowledge.

Connect Claude to your Graphify workspace to explore indexed repositories and their code relationships. Using source locations and graph evidence, you can find symbol definitions, inspect callers and callees, trace paths, locate related files and tests, and investigate the likely impact of a change.
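
Caller, callee, path, and impact questions can all be read as traversals of a directed graph. The following is a minimal sketch of that idea, assuming a plain adjacency list in which an edge means "calls". The symbols, the graph layout, the function names, and the choice of breadth-first search are hypothetical illustrations, not Graphify's data model, algorithms, or tool signatures.

```python
from collections import deque

# Hypothetical call graph (assumption): each symbol maps to the symbols it calls.
CALLS = {
    "test_checkout": ["checkout"],
    "api_handler": ["checkout"],
    "checkout": ["compute_total", "charge_card"],
    "compute_total": ["apply_tax"],
    "charge_card": [],
    "apply_tax": [],
}


def callees(graph, symbol):
    """Symbols that `symbol` calls directly (outgoing edges)."""
    return sorted(graph.get(symbol, []))


def callers(graph, symbol):
    """Symbols that call `symbol` directly (incoming edges)."""
    return sorted(src for src, targets in graph.items() if symbol in targets)


def trace_path(graph, start, goal):
    """Breadth-first search: a shortest call chain from start to goal, or None."""
    queue = deque([[start]])
    seen = {start}
    while queue:
        path = queue.popleft()
        if path[-1] == goal:
            return path
        for nxt in graph.get(path[-1], []):
            if nxt not in seen:
                seen.add(nxt)
                queue.append(path + [nxt])
    return None


def impacted_by(graph, symbol):
    """Assumed notion of impact: every direct or transitive caller of `symbol`."""
    found = set()
    stack = [symbol]
    while stack:
        for caller in callers(graph, stack.pop()):
            if caller not in found:
                found.add(caller)
                stack.append(caller)
    found.discard(symbol)  # a recursive symbol should not list itself
    return sorted(found)


print(callers(CALLS, "checkout"))
# ['api_handler', 'test_checkout']
print(trace_path(CALLS, "api_handler", "apply_tax"))
# ['api_handler', 'checkout', 'compute_total', 'apply_tax']
print(impacted_by(CALLS, "apply_tax"))
# ['api_handler', 'checkout', 'compute_total', 'test_checkout']
```

In this sketch, tracing follows edges forward while impact follows them backward. That is why a change to apply_tax surfaces test_checkout even though the test never calls it directly.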

Graphify also provides repository memory: recall saved decisions and constraints, or explicitly save a note for future work. Saved notes may require workspace review before normal recall returns them. Selecting a workspace can change your account's default workspace. When trail capture is enabled, some queries can also save their intent as repository memory.
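
A review step explains why a note you just saved may not show up in recall right away. Here is a minimal sketch of such a gate, assuming each note carries a single approved flag and recall is a keyword match. The class names, the flag, and the matching rule are hypothetical and do not describe how Graphify stores or searches memory.

```python
from dataclasses import dataclass, field


@dataclass
class Note:
    """Hypothetical saved note (assumption: one boolean review state)."""
    text: str
    approved: bool


@dataclass
class RepoMemory:
    """Hypothetical in-memory store, not Graphify's API."""
    requires_review: bool
    notes: list = field(default_factory=list)

    def save_note(self, text):
        # When review is required, the note starts out unapproved.
        note = Note(text, approved=not self.requires_review)
        self.notes.append(note)
        return note

    def find_notes(self, keyword):
        # Return approved notes only; match case-insensitively (assumption).
        needle = keyword.lower()
        return [n.text for n in self.notes if n.approved and needle in n.text.lower()]


memory = RepoMemory(requires_review=True)
note = memory.save_note("Decision: store prices as integer cents")
print(memory.find_notes("cents"))
# []
note.approved = True  # stands in for a reviewer approving the note
print(memory.find_notes("cents"))
# ['Decision: store prices as integer cents']
```

Under these assumptions, an empty result after a save means the note is pending review, not that it was lost.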

You need a Graphify account, access to an indexed workspace, and a repository that is ready to query. Memory features depend on your workspace plan. Connect through OAuth; no API key is needed. The tools do not edit source files.

Results reflect the indexed graph's coverage: semantic symbol matches are suggestions, and impact and test results are not guaranteed to be complete.
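
One common reason a code graph can be incomplete is that some calls are resolved only at run time. The sketch below assumes a deliberately naive indexer that records only calls made by literal name. The sample source and the static_callers helper are hypothetical, and this listing does not say which dynamic patterns Graphify's own index resolves.

```python
import ast

# Hypothetical module: one direct call and one call looked up by string.
SOURCE = """
def double(amount):
    return amount * 2

def direct(amount):
    return double(amount)

def dynamic(amount, name="double"):
    return globals()[name](amount)
"""


def static_callers(source, target):
    """Naive indexer (assumption): top-level functions that call `target` by name."""
    result = []
    for node in ast.parse(source).body:
        if not isinstance(node, ast.FunctionDef):
            continue
        # Collect the names used in plain `name(...)` calls inside this function.
        called = {
            call.func.id
            for call in ast.walk(node)
            if isinstance(call, ast.Call) and isinstance(call.func, ast.Name)
        }
        if target in called:
            result.append(node.name)
    return result


namespace = {}
exec(SOURCE, namespace)  # run the sample module to observe its real behavior

print(static_callers(SOURCE, "double"))
# ['direct']
print(namespace["dynamic"](10))
# 20
```

Here dynamic does depend on double at run time, yet the naive index never records that edge, so an impact or test lookup built on it would miss the dependency.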

Tools

  • graph_stats
  • graphify_callees
  • graphify_callers
  • graphify_expand
  • graphify_file_neighbors
  • graphify_find
  • graphify_find_seeds
  • graphify_impact
  • graphify_imports_exports
  • graphify_node
  • graphify_rank_files
  • graphify_references
  • graphify_render_subgraph
  • graphify_tests_for
  • graphify_trace
  • impact_and_risk
  • list_repositories
  • list_workspaces
  • memories_about
  • query_graph
  • recall
  • remember
  • set_workspace
  • shortest_path

Only use plugins from developers you trust. Anthropic does not control which tools developers make available and cannot verify that they will work as intended or that they won’t change.
