Graphing Calculator

Type a formula and get its graph, with zeros, high and low points, and crossings calculated and marked. Several formulas can share one graph, and a formula in x and y can be drawn as a surface in 3D.
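
The listing does not say how the plugin finds these points. As a rough illustration, here is a minimal sketch of one common numerical approach: scan a grid for sign changes and refine each one by bisection. It assumes that "crossings" means points where two formulas meet. The function names (roots, turning_points, crossings), the grid size and the step sizes are hypothetical and are not part of the plugin.

```python
# Illustrative sketch only: names, grid size and step sizes are assumptions.

def roots(h, lo, hi, n=1000):
    """Return x values in [lo, hi] where h is zero on the grid or changes sign."""
    xs = [lo + (hi - lo) * i / n for i in range(n + 1)]
    found = []
    for a, b in zip(xs, xs[1:]):
        ha, hb = h(a), h(b)
        if ha == 0:
            found.append(a)  # the grid point is itself a zero
        elif ha * hb < 0:
            # Bisection: keep the half interval that still holds the sign change.
            for _ in range(60):
                mid = (a + b) / 2
                hm = h(mid)
                if ha * hm <= 0:
                    b = mid
                else:
                    a, ha = mid, hm
            found.append((a + b) / 2)
    if h(xs[-1]) == 0:
        found.append(xs[-1])  # the loop above never tests the last point
    return found


def turning_points(f, lo, hi, step=1e-5, probe=1e-3):
    """Return (x, "high" or "low") pairs where the slope of f is zero."""
    def slope(x):
        # Central-difference estimate of the derivative.
        return (f(x + step) - f(x - step)) / (2 * step)

    points = []
    for x in roots(slope, lo, hi):
        left, here, right = f(x - probe), f(x), f(x + probe)
        if here > left and here > right:
            points.append((x, "high"))
        elif here < left and here < right:
            points.append((x, "low"))
    return points


def crossings(f, g, lo, hi):
    """Two curves meet where their difference is zero."""
    return roots(lambda x: f(x) - g(x), lo, hi)


def cubic(x):
    return x**3 - 3 * x


def line(x):
    return x


zeros = [round(x, 4) for x in roots(cubic, -3.0, 3.0)]
turns = [(round(x, 4), kind) for x, kind in turning_points(cubic, -3.0, 3.0)]
meets = [round(x, 4) for x in crossings(cubic, line, -3.0, 3.0)]

print(zeros)  # [-1.7321, 0.0, 1.7321]
print(turns)  # [(-1.0, 'high'), (1.0, 'low')]
print(meets)  # [-2.0, 0.0, 2.0]
```

All three kinds of point reduce to root finding: on the formula itself, on its slope, or on the difference of two formulas. A sign-change scan has known limits. It misses a zero where the curve only touches the axis between grid points, and it mistakes a pole, such as those of tan(x), for a zero.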

What’s included

  • Pagespool for gnuplot: Connects to api.pagespool.com

  • graphing-calculator: Use when someone wants the graph of a formula, such as a line, a parabola, a sine curve, a circle, an inequality, a polar or parametric curve or a surface in 3D, for a task from physics, engineering o…

Math Olympiad

Solve competition math problems (IMO, Putnam, USAMO) with adversarial verification that catches what self-verification misses. Fresh-context verifiers attack proofs by looking for specific failure patterns. Favors calibrated abstention over bluffing.

Eedi

Access Eedi's high-quality math questions.

Wolfram

Inject precise, real-time computation and knowledge.

Coteach

Create classroom-ready K-12 math diagrams in Claude.

What If Explorer

Discover possibilities you haven't considered: what-if questions and niche assumptions grounded in real-world events.

RPG Maker Helper by oasis-b

Claude explains your RPG Maker MV or MZ project and finds its bugs, covering events, switches, items, maps and plugins in the editor's own terms. Read-only.
