GraphOS MCP Tools

Search Apollo docs, specs, and best practices

Apollo GraphOS Tools is a hosted MCP server that gives AI coding agents direct access to Apollo's official documentation and the Apollo Connectors specification. It provides three tools:

  • Docs Search queries Apollo's documentation for relevant guides, examples, and best practices on GraphQL, GraphOS, schema design, and deployment.
  • Docs Read retrieves the full Markdown content of any documentation page, so agents can give complete, detailed guidance.
  • Connectors Spec returns the official Apollo Connectors specification for creating and modifying REST-to-GraphQL integrations.

No authentication or setup is required: point any MCP-compatible client at the endpoint and start building.
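
To show what pointing a client at the endpoint involves, here is a minimal sketch of the first message an MCP client would send over MCP's Streamable HTTP transport, following protocol version 2026-07-28. The endpoint URL and client name are placeholders not given on this page, and build_request is a hypothetical helper. The sketch only builds the request and does not send it.

```python
import json
import urllib.request

# Placeholder, replace with the real endpoint URL.
ENDPOINT = "https://example.invalid/mcp"
PROTOCOL_VERSION = "2026-07-28"


def build_request(message: dict) -> urllib.request.Request:
    """Hypothetical helper: wrap one JSON-RPC message in an HTTP POST."""
    return urllib.request.Request(
        ENDPOINT,
        data=json.dumps(message).encode("utf-8"),
        # No Authorization header, since the server requires no authentication.
        headers={
            "Content-Type": "application/json",
            "Accept": "application/json, text/event-stream",
            "MCP-Protocol-Version": PROTOCOL_VERSION,
            "Mcp-Method": message["method"],
        },
        method="POST",
    )


messages = [
    # Ask the server for its tools and their input schemas.
    {
        "jsonrpc": "2.0",
        "id": 1,
        "method": "tools/list",
        "params": {
            # Every request carries its protocol version and client capabilities.
            "_meta": {
                "io.modelcontextprotocol/protocolVersion": PROTOCOL_VERSION,
                "io.modelcontextprotocol/clientInfo": {
                    "name": "demo-client",  # Hypothetical.
                    "version": "0.1.0",
                },
                "io.modelcontextprotocol/clientCapabilities": {},
            }
        },
    },
]

http_requests = [build_request(message) for message in messages]
```

In practice an MCP-compatible client builds these requests for you, including version negotiation and streamed responses, so the endpoint URL is typically the only value you configure.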

Tools

  • ApolloDocsSearch
  • ApolloDocsRead
  • ApolloConnectorsSpec

Only use plugins from developers you trust. Anthropic does not control which tools developers make available and cannot verify that they will work as intended or that they won’t change.
