Grasp

Deal workflows powered by Grasp tools for company lookup, table creation, import, buyers, transactions, table enrichment, contacts, and market research.

What’s included

  • company-lookup: Use when the current task is to resolve, validate, or analyze one specific company in Grasp: understanding a named target, buyer, reference, or sample company before a list, buyer, transaction, contac…
  • competitive-mapping: Use when the user explicitly asks for a competitive map of a market, or chooses one for a broad market request as sizing-markets describes: how an industry in a geography splits into archetypes of pla…
  • creating-tables: Use when the user wants to find, build, generate, source, map, or import a long list/source universe of companies, targets, peers, competitors, buyers, acquirers, investors, or M&A/deal transactions,…
  • finding-contacts: Use when the user explicitly asks for person-level outreach contacts for a selected set of Grasp companies or buyers: work emails, phone numbers, person LinkedIn profiles, CEO/CFO/founder/owner contac…
  • monitoring: Use for Grasp company monitors and monitored values. Covers what is watched, what changed since a date or during a period, summaries of monitor updates, and starting or stopping a recurring monitor on…
  • screening-and-shortlisting: Screens and shortlists Grasp tables/universes into qualified, prioritized, ranked, or top-N outputs across companies, buyers, targets, peers, competitors, acquirers, investors, or deals. Use when the…

Small Business

Pre-built small business workflows to help you run and grow your business. Supports a majority of the tools you already use. You approve every step that touches money or customers. Install and then ask Claude to help you get onboarded.

Notion

Auto-connect

Connect your Notion workspace to search, update, and power workflows across tools

HubSpot

Auto-connect

CRM context for every answer, insight, and action

monday.com

Auto-connect

monday.com project management & CRM for projects, tasks, portfolios, boards, workflows, milestones, dependencies, forms, dashboards, cross-project portfolio status, and critical paths.

Google Drive

Search, read, and upload files instantly

Microsoft 365

Access SharePoint, OneDrive, Outlook, and Teams directly in Claude
