Grasp

Find, screen and analyse private-market opportunities

Grasp brings the most exhaustive private-market database into Claude: 100m+ companies, 500k+ buyers and 500k+ deals, with data straight from the source. Run deal research end to end: build target, buyer and transaction lists; refine them with structured research; analyse financials and ownership; query and export full data tables; and pull company profiles or decision-maker contacts. Move from a broad investment thesis to final insights, surfacing opportunities no one else can find.

Tools

  • grasp_create_table
  • grasp_import_table
  • grasp_compose_table
  • grasp_update_table
  • grasp_add_research_column
  • grasp_read_docs
  • grasp_check_job_status
  • grasp_cancel_job
  • grasp_get_table
  • grasp_list_tables
  • grasp_get_table_rows
  • grasp_query_table
  • grasp_describe_table
  • grasp_export_table
  • grasp_search_contacts
  • grasp_get_company

Only use plugins from developers you trust. Anthropic does not control which tools developers make available and cannot verify that they will work as intended or that they won’t change.

Small Business

Pre-built workflows to help you run and grow your small business. Supports most of the tools you already use. You approve every step that touches money or customers. Install it, then ask Claude to help you get onboarded.

Skills · anthropics/knowledge-work-plugins

[Retiring] Intuit QuickBooks

Retiring January 2027. Send QuickBooks invoices, estimates and payment links; get reports, bills, customers, leads, payroll, benchmarks and loans. Move to Intuit QuickBooks to keep working in Claude.

By Intuit QuickBooks

Shopify

Build, manage, and analyze your Shopify store

By Shopify

HubSpot

Auto-connect

CRM context for every answer, insight, and action

By HubSpot

monday.com

Auto-connect

monday.com project management & CRM for projects, tasks, portfolios, boards, workflows, milestones, dependencies, forms, dashboards, cross-project portfolio status, and critical paths.

By monday.com

Stripe

Payment processing and financial infrastructure tools

By Stripe
