Grasshopper Bank

Query and analyze your financial data

The Grasshopper Bank MCP server connects Claude to your banking data, including account information, transactions, and related insights. Query balances, analyze spending patterns, retrieve transaction history, and surface financial trends, all in natural language. Built for Grasshopper Bank customers, this connector brings your banking data into Claude workflows so you don't have to switch tools. Use it to speed up routine analysis, support financial decisions, and see your banking operations in more detail.
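
As a rough illustration of what analyzing spending patterns can involve, here is a minimal sketch that totals outgoing transactions by month and category. The record fields (date, amount, category), the convention that negative amounts are spending, the function name, and the sample values are all hypothetical; they are not Grasshopper Bank's actual data format.

```python
from collections import defaultdict
from decimal import Decimal

# Assumption: hypothetical record shape and made-up values, for illustration only.
SAMPLE_TRANSACTIONS = [
    {"date": "2025-01-03", "amount": "-42.50", "category": "software"},
    {"date": "2025-01-15", "amount": "-7.50", "category": "software"},
    {"date": "2025-01-20", "amount": "1200.00", "category": "income"},
    {"date": "2025-02-02", "amount": "-300.00", "category": "rent"},
]


def spending_by_month(transactions):
    """Hypothetical helper: total outgoing amounts per (YYYY-MM, category)."""
    totals = defaultdict(Decimal)
    for tx in transactions:
        amount = Decimal(tx["amount"])
        # Assumption: a negative amount is money leaving the account.
        if amount < 0:
            month = tx["date"][:7]  # ISO date prefix, e.g. "2025-01"
            totals[(month, tx["category"])] += -amount
    return dict(totals)


summary = spending_by_month(SAMPLE_TRANSACTIONS)
for (month, category), total in sorted(summary.items()):
    print(month, category, total)
# prints:
# 2025-01 software 50.00
# 2025-02 rent 300.00
```

Decimal is used instead of float so that currency totals do not pick up binary rounding error.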

Tools

  • accounts_list
  • documents_list
  • external_accounts_list
  • products_list
  • scheduled_transfers_list
  • transactions_list
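
An MCP client invokes a tool by sending a JSON-RPC 2.0 tools/call request that names it. The sketch here builds such a request for the tools listed above. The helper name and the name check are hypothetical, and the arguments are left empty because this page does not say which inputs each tool accepts.

```python
import json

# Tool names as listed for this connector.
TOOLS = {
    "accounts_list",
    "documents_list",
    "external_accounts_list",
    "products_list",
    "scheduled_transfers_list",
    "transactions_list",
}


def build_tool_call(request_id, name, arguments=None):
    """Hypothetical helper: serialize an MCP tools/call request as JSON."""
    if name not in TOOLS:
        raise ValueError(f"unknown tool: {name}")
    return json.dumps({
        "jsonrpc": "2.0",
        "id": request_id,
        "method": "tools/call",
        # Assumption: empty arguments; the real input schema is not given here.
        "params": {"name": name, "arguments": arguments or {}},
    })


message = build_tool_call(1, "accounts_list")
print(message)
```

In practice, Claude sends these requests for you. A client can learn each tool's input schema from the server's response to a tools/list request.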

Only use plugins from developers you trust. Anthropic does not control which tools developers make available and cannot verify that they will work as intended or that they won’t change.

Other plugins

Stripe

Payment processing and financial infrastructure tools

[Retiring] Intuit QuickBooks

Retiring January 2027. Send QuickBooks invoices, estimates, and payment links; get reports, bills, customers, leads, payroll, benchmarks, and loans. Move to Intuit QuickBooks to keep working in Claude.

Small Business

Pre-built workflows to help you run and grow your small business. Supports most of the tools you already use. You approve every step that touches money or customers. Install it, then ask Claude to help you get onboarded.

Xero

Access your Xero financials from any conversation

NetSuite

Connect Claude to NetSuite data for analysis & insights

freee

Draft data, register it automatically, and analyze registered data across freee products
