Greenhouse

Recruiter workflows on your Greenhouse data: a daily brief, the week's interviews, candidate status, debriefs with confirm-first notes and stage moves, pipeline and source reviews, draft scorecards from your own notes, and an access check. Most are shown as a page, and other visuals get Greenhouse's style. Reads respect your Greenhouse permissions. Skills preview each write or nudge, wait for your yes, and send nudges only through your own chat or email tool. Greenhouse MCP is in open beta.

What’s included

  • brand: Give anything shown beyond plain prose the Greenhouse look: markdown tables, SVG and Mermaid diagrams, charts, HTML pages and artifacts, documents, slide decks and spreadsheets built from Greenhouse d…
  • candidate-debrief: Compile an evidence brief for one candidate from Greenhouse scorecards, then record the decision you state as a note or stage move after you confirm. Use when someone says "prep the debrief for Priya"…
  • candidate-status: Locate a candidate across Greenhouse applications: req, status, stage k of n, days since activity, scorecards in, scorecards started but not submitted, what is next, whom to ask, plus next interview and offer…
  • configure: Set up the Greenhouse plugin: check the connection, match your Greenhouse user, list your open reqs, show which skills your MCP access unlocks and the scopes a Site Admin must add, then pick where to…
  • daily-brief: Build a recruiter's morning brief from Greenhouse applications and scorecards: decisions waiting, scorecards started but not submitted, quiet and new candidates, a status word per req, shown as a page…
  • interview-week: Show a recruiter's or coordinator's interview calendar from Greenhouse: the next 7 days of interviews by day and time with candidate, req, interview and status, who is on each panel, what still needs…

HubSpot

Auto-connect

CRM context for every answer, insight, and action.

monday.com

Auto-connect

monday.com project management and CRM, covering projects, tasks, portfolios, boards, workflows, milestones, dependencies, forms, dashboards, cross-project portfolio status, and critical paths.

Small Business

Pre-built workflows to help you run and grow your small business. Supports most of the tools you already use. You approve every step that touches money or customers. Install it, then ask Claude to help you get onboarded.

Wispr Flow

Auto-connect

Your meetings, notes, and tasks from Wispr Flow, now available as native context for Claude.

Notion

Auto-connect

Connect your Notion workspace to search, update, and power workflows across tools.

Atlassian

Auto-connect

Search, read and update Jira, Confluence, Bitbucket, Loom and other Atlassian apps with your existing Atlassian permissions.
