Greenhouse

Connect Claude to Greenhouse. Search, analyze and update candidates, applications, jobs, interviews, scorecards, offers and more in plain language.

The official Greenhouse MCP server connects Claude to your entire Greenhouse recruiting workspace, with more than 150 tools to search, analyze and update your hiring data in plain language.

Candidates and prospects

Search and update candidates, track education and employment history, manage tags and attachments, add notes, merge duplicates, and work with prospect pools.

Applications and pipeline

See every application by job and stage, move candidates forward, reject applications with the right reason or unreject them, convert prospects to candidates, and record hires.

Jobs and job posts

Create and update jobs, openings, hiring teams, and job posts (including post locations), and review each job's interview plan and job boards.

Interviews and scorecards

Schedule and update interviews, see interviewers and interview kits, and read or create scorecards and their answers.

Offers and approvals

Create and update offers, run approval flows, and manage approver groups.

Organization setup

Manage users, job permissions, departments, offices and custom fields, and look up roles, sources, referrers, email templates, close and rejection reasons, and pay inputs.

Reporting and compliance

Pull EEOC and demographic data, AI opt-out statuses and rejection details for reporting.

Put it to work:

  • "Which candidates for the backend engineer role have been in Onsite for more than two weeks?"
  • "Summarize the scorecards for Priya's final round."
  • "Create an opening for the new Design Lead role in our London office."
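
The Onsite question boils down to a filter on job, stage, and time in stage. Here is a minimal sketch of that logic, assuming application records with the fields shown. The Application class, its field names, the stalled_in_stage helper, and the sample rows are all hypothetical, not Greenhouse's data model or the server's implementation.

```python
from dataclasses import dataclass
from datetime import date, timedelta


# Hypothetical record shape, assumed for illustration only.
@dataclass(frozen=True)
class Application:
    candidate: str
    job: str
    stage: str
    entered_stage_on: date


# Hypothetical helper, not a Greenhouse tool.
def stalled_in_stage(apps, job, stage, today, threshold=timedelta(weeks=2)):
    """Return candidates in `stage` of `job` for strictly longer than `threshold`."""
    return [
        a.candidate
        for a in apps
        if a.job == job
        and a.stage == stage
        and today - a.entered_stage_on > threshold
    ]


# Made-up sample rows, not real hiring data.
sample = [
    Application("Candidate A", "Backend Engineer", "Onsite", date(2025, 3, 1)),
    Application("Candidate B", "Backend Engineer", "Onsite", date(2025, 3, 6)),
    Application("Candidate C", "Backend Engineer", "Phone Screen", date(2025, 2, 1)),
    Application("Candidate D", "Design Lead", "Onsite", date(2025, 2, 1)),
]

stalled = stalled_in_stage(sample, "Backend Engineer", "Onsite", date(2025, 3, 20))
print(stalled)  # ['Candidate A']
```

Candidate B has been in Onsite for exactly 14 days, so the strict comparison leaves them out, matching "more than two weeks."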

Tools (partial list)

  • activate_user
  • add_candidate_note
  • anonymize_candidate
  • bulk_activate_users
  • bulk_create_blocked_spam_sources
  • bulk_create_candidates
  • bulk_create_custom_field_options
  • bulk_create_jobs
  • bulk_create_openings
  • bulk_create_users
  • bulk_deactivate_users
  • bulk_revoke_permissions_users
  • bulk_update_blocked_spam_sources
  • bulk_update_custom_field_options
  • bulk_update_departments
  • bulk_update_offices
  • bulk_update_openings
  • bulk_update_users
  • convert_prospect_to_candidate
  • create_application
  • create_applied_candidate_tag
  • create_approval_flow
  • create_attachment
  • create_blocked_spam_source
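
In MCP, a client invokes a tool by name with a JSON-RPC 2.0 tools/call request. Here is a minimal sketch of such a request for add_candidate_note from the list above, with a placeholder in place of the tool's arguments.

```python
import json


# Helper that builds an MCP tools/call message as a dict.
def tools_call_request(request_id, tool, arguments):
    return {
        "jsonrpc": "2.0",
        "id": request_id,
        "method": "tools/call",
        "params": {"name": tool, "arguments": arguments},
    }


request = tools_call_request(
    1,
    "add_candidate_note",
    # Placeholder: fill in the arguments from the tool's input schema.
    {"<argument_name>": "<value>"},
)

# Serialize the message; this sketch only prints it and sends nothing.
payload = json.dumps(request, indent=2)
print(payload)
```

The real argument names come from the input schema that the server publishes for each tool in its tools/list response.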

Only use plugins from developers you trust. Anthropic does not control which tools developers make available and cannot verify that they will work as intended or that they won’t change.
