Greptile

AI code review agent for GitHub and GitLab. View and resolve Greptile's PR review comments, run reviews on your working branch, and search your organization's knowledge base and coding patterns, directly from Claude Code.

  • Installs: 56,611

Greptile is an AI-powered code review agent that integrates with GitHub and GitLab. This plugin lets you view and resolve Greptile's automated PR review comments directly from Claude Code, so you don't have to switch between your terminal and browser.

The plugin provides tools to list pull requests and filter them by repository, branch, author, or status; read detailed code reviews; and search all Greptile-generated feedback. You can also define and manage custom coding standards and patterns for your organization.
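
To make the filtering concrete, here is a minimal sketch of narrowing a pull request list by repository, branch, author, and status. It is not the plugin's code or Greptile's API: the PullRequest type, the filter_prs helper, and the sample data are hypothetical.

```python
from dataclasses import dataclass
from typing import Iterable, List, Optional


# Hypothetical record type; not Greptile's actual schema.
@dataclass(frozen=True)
class PullRequest:
    number: int
    repository: str
    branch: str
    author: str
    status: str


def filter_prs(
    prs: Iterable[PullRequest],
    *,
    repository: Optional[str] = None,
    branch: Optional[str] = None,
    author: Optional[str] = None,
    status: Optional[str] = None,
) -> List[PullRequest]:
    """Hypothetical helper: keep PRs that match every filter supplied."""
    criteria = {
        "repository": repository,
        "branch": branch,
        "author": author,
        "status": status,
    }
    # Filters left as None are ignored.
    active = {field: value for field, value in criteria.items() if value is not None}
    return [
        pr for pr in prs
        if all(getattr(pr, field) == value for field, value in active.items())
    ]


# Made-up sample data for illustration only.
prs = [
    PullRequest(41, "acme/api", "fix-login", "alice", "merged"),
    PullRequest(42, "acme/api", "add-retries", "alice", "open"),
    PullRequest(7, "acme/web", "new-navbar", "bob", "open"),
]

open_by_alice = filter_prs(prs, author="alice", status="open")
print([pr.number for pr in open_by_alice])  # [42]
```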

How to use: After setting up your Greptile API key, try prompts like "list my open pull requests", "show me the Greptile review for PR #42", "search for comments about error handling", or "trigger a new code review on my current branch".

Other plugins

Frontend Design

Frontend design skill for UI/UX implementation

Superpowers

Core skills library for Claude Code: TDD, debugging, collaboration patterns, and proven techniques

Code Review

Automated code review for pull requests using multiple specialized agents with confidence-based scoring

Context7

Upstash Context7 MCP server for up-to-date documentation lookup. Connects to Context7's hosted remote MCP server (https://mcp.context7.com/mcp) to pull version-specific documentation and code examples directly from source repositories into your LLM context. No local Node.js or npx is required. Authenticate with Context7 when prompted.

Code Simplifier

Agent that simplifies and refines code for clarity, consistency, and maintainability while preserving functionality

Playwright

Browser automation and end-to-end testing MCP server by Microsoft. Enables Claude to interact with web pages, take screenshots, fill forms, click elements, and perform automated browser testing workflows.