Griffin31

Work a Griffin31 account: pick where to start, plan what to fix, remediate it in the Microsoft portals, and track the work in Griffin31 cases.

What’s included

  • Griffin31: Connects to api.griffin31.ai

  • get-started: Start here whenever the engineer greets Griffin or Griffin31 (hi, hello, hey Griffin) or starts work on a tenant, before replying. Opens the Griffin31 account and gets to fixing fast, by continuing th…
  • remediate: Remediate Griffin31 recommendations in the customer's Microsoft admin portals, one approved change at a time. Use when the engineer asks to fix, apply or remediate one or more recommendation keys.

Atlassian

Auto-connect

Search, read and update Jira, Confluence, Bitbucket, Loom and other Atlassian apps with your existing Atlassian permissions.

Supabase

Auto-connect

Manage databases, authentication, and storage

Vercel

Auto-connect

Analyze, debug, and manage projects and deployments

HubSpot

Auto-connect

CRM context for every answer, insight, and action

Linear

Auto-connect

Manage issues, projects & team workflows in Linear

Asana

Auto-connect

Connect to Asana to coordinate tasks, projects, and goals
