groundcover

Investigate production issues with authorized groundcover observability data and compose advanced gcQL queries.

What’s included

  • groundcoverConnects to mcp.groundcover.com

  • discoveryDiscover groundcover fields, values, entities, metrics, and signal shape before writing a precise read-only query. Use for unfamiliar data, custom attributes, infrastructure-specific telemetry, entity…
  • gcql-advancedCompose non-simple gcQL for groundcover's read-only public query tools. Use for multi-pipe queries, grouped aggregations, multiple aggregations, math, joins or subqueries, post-aggregation filters, co…

Supabase

Auto-connect

Manage databases, authentication, and storage

Vercel

Auto-connect

Analyze, debug, and manage projects and deployments

Datadog

Auto-connect

Debug and resolve issues using Datadog telemetry

Cloudflare

Build websites and applications, and manage your Cloudflare account

Netlify

Create, deploy, manage, and secure websites on Netlify

Sentry

Search, query, and debug errors intelligently
