GrowSurf
Build and manage GrowSurf referral and affiliate programs with Claude.
Create and manage referral and affiliate programs with GrowSurf. Use Claude to set up a draft program, configure rewards, manage participants, track referrals and affiliate sales, read analytics, and troubleshoot referral tracking. Get installation guidance for web, iOS, and Android.
Connect securely with your GrowSurf account and choose which program to work with.
Tools
- growsurf_add_participant
- growsurf_agent_program_creation_eval
- growsurf_api_library_snippets
- growsurf_bulk_delete_participants
- growsurf_cancel_delayed_referral
- growsurf_capture_referral_flow_screenshots
- growsurf_client_snippets
- growsurf_clone_campaign
- growsurf_create_account
- growsurf_create_campaign
- growsurf_create_campaign_reward
- growsurf_create_campaign_webhook
- growsurf_create_mobile_participant_token
- growsurf_create_program_resource
- growsurf_delete_campaign_reward
- growsurf_delete_campaign_webhook
- growsurf_delete_program_resource
- growsurf_email_participant
- growsurf_embeddable_element_snippet
- growsurf_get_campaign
- growsurf_get_campaign_activation_analytics
- growsurf_get_campaign_analytics
- growsurf_get_campaign_design
- growsurf_get_campaign_emails
Only use plugins from developers you trust. Anthropic does not control which tools developers make available and cannot verify that they will work as intended or that they won’t change.