GrowthBook Skills

Domain skills for the full GrowthBook feature flag, experimentation, and product analytics lifecycle.

  • Installs: 32

Manage the full GrowthBook feature flag and experimentation lifecycle without leaving your editor. The plugin's skills connect directly to the GrowthBook REST API and cover flag creation, targeting, rollouts, experiment design, dependency auditing, and stale flag cleanup, all through natural-language commands.

The flag management skills cover each stage of a flag's life:

  • Create flags with collision-safe key validation.
  • Toggle environments on or off.
  • Configure targeting rules and progressive rollouts with metric guardrails.
  • Manage draft revisions and approvals.
  • Safely archive or delete stale flags with automated code-reference inlining.

A dependency graph skill traces prerequisites, reverse dependencies, and linked experiments so you can assess the blast radius of a change before making it.
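
One way to picture the blast-radius check is as a graph traversal: invert the prerequisite edges, walk outward from the flag being changed, and collect the experiments linked to everything reached. This minimal sketch uses breadth-first search as a stand-in technique. The flag keys, experiment names, data layout, and function name are hypothetical, and the skill's actual logic may differ.

```python
from collections import defaultdict, deque


def blast_radius(flag, prerequisites, experiments):
    """Hypothetical helper: return (dependent flags, linked experiments) for a flag.

    Assumed layout:
      prerequisites maps each flag to the flags it requires.
      experiments maps each flag to the experiments linked to it.
    """
    # Invert the edges so each flag points to the flags that depend on it.
    dependents = defaultdict(set)
    for child, parents in prerequisites.items():
        for parent in parents:
            dependents[parent].add(child)

    # Breadth-first walk; skipping seen flags also guards against cycles.
    affected = set()
    queue = deque([flag])
    while queue:
        for child in dependents[queue.popleft()]:
            if child != flag and child not in affected:
                affected.add(child)
                queue.append(child)

    # Experiments tied to the changed flag or to any downstream flag.
    linked = {exp for key in affected | {flag} for exp in experiments.get(key, [])}
    return sorted(affected), sorted(linked)


# Hypothetical flag and experiment names.
prerequisites = {
    "new-checkout": ["payments-v2"],
    "one-click-buy": ["new-checkout"],
    "dark-mode": [],
}
experiments = {"one-click-buy": ["exp-buy-button"], "dark-mode": ["exp-theme"]}

print(blast_radius("payments-v2", prerequisites, experiments))
# (['new-checkout', 'one-click-buy'], ['exp-buy-button'])
```

In this example, one-click-buy is affected even though it does not list payments-v2 directly, which is why the traversal follows indirect dependencies too.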

For experimentation, dedicated skills walk you through designing a statistically rigorous A/B test, from hypothesis framing and metric selection to sample-size estimation, and then hand off a launch-ready spec. Discovery skills let you search, filter, and audit your flag inventory, and they surface cleanup candidates based on staleness criteria.
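
As an illustration of the sample-size step, this minimal sketch uses the textbook normal approximation for comparing two conversion rates with a two-sided test and an even traffic split. That formula is a stand-in: the skill may use a different method. The baseline rate, lift, significance level, power, and function name are all assumed for the example.

```python
from math import ceil
from statistics import NormalDist


def sample_size_per_variation(baseline, relative_lift, alpha=0.05, power=0.80):
    """Hypothetical helper: users needed per variation (normal approximation).

    Assumptions: binary conversion metric, two-sided test, 50/50 split.
    """
    p1 = baseline
    p2 = baseline * (1 + relative_lift)  # smallest treatment rate worth detecting
    z_alpha = NormalDist().inv_cdf(1 - alpha / 2)  # critical value for significance
    z_power = NormalDist().inv_cdf(power)          # quantile for the desired power
    variance = p1 * (1 - p1) + p2 * (1 - p2)       # sum of the per-user variances
    return ceil((z_alpha + z_power) ** 2 * variance / (p2 - p1) ** 2)


# Assumed inputs: 10% baseline conversion, 10% relative lift (10% to 11%).
print(sample_size_per_variation(0.10, 0.10))
# 14749
```

Because the difference between the two rates is squared in the denominator, halving the lift you want to detect roughly quadruples the required sample.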

How to use: Start with /growthbook:gb-setup to configure your GrowthBook API credentials. Then try commands like these:

  • /growthbook:flag-create to create a new feature flag
  • /growthbook:flag-search to find and audit existing flags
  • /growthbook:experiment-design to plan an A/B test
  • /growthbook:flag-graph to visualize flag dependencies
  • /growthbook:flag-cleanup to safely remove stale flags
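
The search, graph, and cleanup commands suggest a natural sequence: find old flags, rule out any that are still in use, and only then remove them. This minimal sketch shows that kind of filter. The 90-day threshold, the staleness rules, the Flag fields, and the sample flags are hypothetical, and the plugin's actual criteria may differ.

```python
from dataclasses import dataclass
from datetime import date, timedelta


@dataclass(frozen=True)
class Flag:
    """Hypothetical summary of a flag; not the GrowthBook schema."""
    key: str
    last_updated: date
    dependent_flags: int
    running_experiments: int


def cleanup_candidates(flags, today, max_age_days=90):
    """Hypothetical helper: keys of flags that are old and not relied on by anything."""
    cutoff = today - timedelta(days=max_age_days)  # assumed 90-day default
    return [
        flag.key
        for flag in flags
        if flag.last_updated < cutoff        # unchanged since before the cutoff
        and flag.dependent_flags == 0        # no other flag lists it as a prerequisite
        and flag.running_experiments == 0    # not tied to a live experiment
    ]


# Hypothetical inventory.
flags = [
    Flag("old-banner", date(2025, 1, 10), 0, 0),   # old and unused
    Flag("payments-v2", date(2025, 1, 10), 2, 0),  # old, but other flags depend on it
    Flag("dark-mode", date(2025, 5, 20), 0, 0),    # recently updated
]

print(cleanup_candidates(flags, today=date(2025, 6, 1)))
# ['old-banner']
```

Age alone is a weak signal, so the sketch also requires that nothing depends on the flag before proposing it for removal.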

Other plugins

Frontend Design

Frontend design skill for UI/UX implementation.

Superpowers

Core skills library for Claude Code: TDD, debugging, collaboration patterns, and proven techniques.

Code Review

Automated code review for pull requests, using multiple specialized agents with confidence-based scoring.

Context7

Upstash Context7 MCP server for up-to-date documentation lookup. Connects to Context7's hosted remote MCP server (https://mcp.context7.com/mcp) to pull version-specific documentation and code examples directly from source repositories into your LLM context. No local Node.js or npx is required. Authenticate with Context7 when prompted.

Code Simplifier

Agent that simplifies and refines code for clarity, consistency, and maintainability while preserving functionality.

Playwright

Browser automation and end-to-end testing MCP server by Microsoft. Enables Claude to interact with web pages, take screenshots, fill forms, click elements, and run automated browser testing workflows.