GrowthBook

MCP server for interacting with GrowthBook, an open source feature flagging and experimentation platform

  • Developer tier: Verified (verified plugins come from developers whose identity Anthropic has verified)
  • Made by Ryan Feigenbaum

The GrowthBook MCP Server lets AI assistants interact with GrowthBook, an open source feature flagging and experimentation platform. Use it to create feature flags, set up A/B tests, analyze experiment results, and manage your experimentation workflow directly from your AI coding assistant.

## Usage Examples

Ask Claude to:

1. Create a feature flag called `new-checkout` that defaults to `false`

2. Summarize my last 20 experiments

3. Create an A/B test comparing two checkout button colors: `#007bff` as the control and `#28a745` as the variation

4. Search the GrowthBook docs for how to set up a fact metric
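
To make examples 1 and 3 concrete, here is a minimal sketch of what a default-off flag and a two-color test mean for your application code. It does not use the GrowthBook SDK and is not GrowthBook's own assignment algorithm. The in-memory flag table, the `is_enabled` and `assign_color` helpers, the experiment key `checkout-button-color`, the 50/50 split, and the SHA-256 bucketing are all assumptions made for illustration.

```python
import hashlib

# Hypothetical in-memory stand-in for flag definitions (example 1).
FLAG_DEFAULTS = {"new-checkout": False}

# Button colors from example 3.
CONTROL = "#007bff"
VARIATION = "#28a745"


def is_enabled(flag_key: str) -> bool:
    """Hypothetical helper: return the flag's default, treating unknown flags as off."""
    return FLAG_DEFAULTS.get(flag_key, False)


def assign_color(experiment_key: str, user_id: str) -> str:
    """Hypothetical helper: deterministically assign a user to one color."""
    # Assumption: SHA-256 is a stand-in hash, not GrowthBook's method.
    digest = hashlib.sha256(f"{experiment_key}:{user_id}".encode()).digest()
    # Read the first 8 bytes as an unsigned 64-bit integer.
    bucket = int.from_bytes(digest[:8], "big")
    # Assumption: an even split, so the lower half of the range is the control.
    return CONTROL if bucket < 2**63 else VARIATION


# "checkout-button-color" and "user-123" are hypothetical identifiers.
print(is_enabled("new-checkout"))
print(assign_color("checkout-button-color", "user-123"))
```

Hashing the user ID together with the experiment key means a returning user always sees the same color, without any stored assignment.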

## Tools

  • get_environments
  • get_projects
  • get_sdk_connections
  • create_sdk_connection
  • create_feature_flag
  • create_force_rule
  • get_feature_flags
  • list_feature_keys
  • get_stale_feature_flags
  • generate_flag_types
  • get_experiments
  • get_attributes
  • create_experiment
  • get_metrics
  • get_defaults
  • set_user_defaults
  • clear_user_defaults
  • search_growthbook_docs
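
Claude calls these tools for you, but it can help to see roughly what a call looks like. MCP messages use JSON-RPC 2.0, with `tools/list` to discover tools and `tools/call` to invoke one. The minimal sketch below only builds the request messages; it skips the transport and the initialization handshake. The `mcp_request` and `call_tool` helpers are hypothetical, and `<argument_name>` is a placeholder, since this page does not list each tool's parameters.

```python
import itertools
import json

# Each JSON-RPC request needs its own id so responses can be matched to it.
_request_ids = itertools.count(1)


def mcp_request(method: str, params: dict = None) -> str:
    """Hypothetical helper: serialize one JSON-RPC 2.0 request."""
    message = {"jsonrpc": "2.0", "id": next(_request_ids), "method": method}
    if params is not None:
        message["params"] = params
    return json.dumps(message)


def call_tool(name: str, arguments: dict) -> str:
    """Hypothetical helper: build a tools/call request for the named tool."""
    return mcp_request("tools/call", {"name": name, "arguments": arguments})


# Ask the server which tools it offers and what inputs they accept.
print(mcp_request("tools/list"))

# Replace <argument_name> with the name that tools/list gives for this tool.
print(call_tool("search_growthbook_docs", {"<argument_name>": "how to set up a fact metric"}))
```

The `tools/list` response includes an input schema for each tool, which is the place to check the real argument names.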

Only use plugins from developers you trust. Anthropic does not control which tools developers make available and cannot verify that they will work as intended or that they won’t change.
