GrowthX

GrowthX for Claude works through the GrowthX connector: write and edit briefs and articles, check drafts against the workspace's Learned Rules, keep the Context current, plan the strategy, analyze the site, and read reports.

Other plugins

Frontend Design

Frontend design skill for UI/UX implementation.

Superpowers

Core skills library for Claude Code: test-driven development (TDD), debugging, collaboration patterns, and proven techniques.

Code Review

Automated code review for pull requests, using multiple specialized agents with confidence-based scoring.
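
One way confidence-based scoring across several agents could work is sketched here: merge duplicate findings, then keep only those at or above a threshold. This is an illustration, not the plugin's implementation. The `Finding` type, the `select_findings` helper, and the agent names are all hypothetical. The 0 to 100 scale and the default threshold of 80 are the ones the plugin uses.

```python
from dataclasses import dataclass


@dataclass(frozen=True)
class Finding:
    """Hypothetical record for one issue reported by one review agent."""
    agent: str
    location: str
    message: str
    confidence: int  # Scale: 0 to 100


def select_findings(findings, threshold=80):
    """Hypothetical helper; 80 is the plugin's default threshold."""
    best = {}
    for finding in findings:
        # Treat the same message at the same location as one issue
        # and keep its highest-confidence report.
        key = (finding.location, finding.message)
        if key not in best or finding.confidence > best[key].confidence:
            best[key] = finding
    # Drop low-confidence issues and list the most confident ones first.
    kept = [f for f in best.values() if f.confidence >= threshold]
    return sorted(kept, key=lambda f: f.confidence, reverse=True)


# Made-up sample findings from hypothetical agents.
sample = [
    Finding("bugs", "app.py:10", "possible None dereference", 90),
    Finding("style", "app.py:10", "possible None dereference", 70),
    Finding("style", "app.py:22", "unclear variable name", 40),
]
selected = select_findings(sample)
for finding in selected:
    print(finding.location, finding.message, finding.confidence)
```

Raising the threshold trades coverage for fewer false positives in the final review.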

Context7

Upstash Context7 MCP server for up-to-date documentation lookup. Connects to Context7's hosted remote MCP server (https://mcp.context7.com/mcp) to pull version-specific documentation and code examples directly from source repositories into your LLM context. No local Node.js or npx is required. Authenticate with Context7 when prompted.
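
Because the server is hosted, a client needs only its URL rather than a local command to launch. A minimal sketch of such a client entry follows. Only the URL comes from the description; the `mcpServers`, `type`, and `url` keys, the server name `context7`, and the `remote_server_config` helper are assumptions, so check your MCP client's documentation for its exact schema.

```python
import json

# Hosted endpoint from the plugin description.
CONTEXT7_URL = "https://mcp.context7.com/mcp"


def remote_server_config(name, url):
    """Hypothetical helper that builds a client entry for a remote MCP server."""
    # Assumed schema: servers keyed by name, reached over HTTP at a URL.
    # There is no local command here, so nothing is launched on the machine.
    return {"mcpServers": {name: {"type": "http", "url": url}}}


# The name "context7" is an arbitrary label chosen for this sketch.
config = remote_server_config("context7", CONTEXT7_URL)
print(json.dumps(config, indent=2))
```

The sketch stores no credentials, since authentication happens when Context7 prompts for it.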

Code Simplifier

Agent that simplifies and refines code for clarity, consistency, and maintainability while preserving its functionality.

Playwright

Browser automation and end-to-end testing MCP server by Microsoft. Enables Claude to interact with web pages, take screenshots, fill forms, click elements, and run automated browser testing workflows.