grtwo-docs

Publish -docs. from Claude and get a shareable link.

grtwo-docs lets you publish and manage shareable documents directly from Claude. Publish Markdown or HTML as public or restricted grtwo-docs links without leaving the conversation; each publish returns a URL you can share. List your documents, retrieve content by slug, update titles and body text, or delete documents you no longer need. Connect with OAuth using your grtwo-docs account. Requires a Pro or Pro Plus subscription.

Tools

  • publish_document
  • get_document
  • list_documents
  • update_document
  • delete_document

Only use plugins from developers you trust. Anthropic does not control which tools developers make available and cannot verify that they will work as intended or that they won’t change.

Other plugins

Google Drive

Search, read, and upload files instantly

By Google

Microsoft 365

Access SharePoint, OneDrive, Outlook, and Teams directly in Claude

By Anthropic

Slack

Auto-connect

Send messages, create canvases, and fetch Slack data

By Slack

Notion

Auto-connect

Connect your Notion workspace to search, update, and power workflows across tools

By Notion

Atlassian

Auto-connect

Search, read, and update Jira, Confluence, Bitbucket, Loom, and other Atlassian apps with your existing Atlassian permissions

By Atlassian

Linear

Auto-connect

Manage issues, projects, and team workflows in Linear

By Linear (Linear Orbit, Inc.)
