GSC (Search Console) Optimizer - Automations.app

12 technical Google Search Console optimizer skills for property mapping, authorized read queries, pagination, data freshness, filters, GA4 alignment, bulk export and report QA.

What’s included

  • gsc-api-access-and-revocation: Review Search Console OAuth scopes, property permissions, grant isolation, revocation and authorized read-operation allowlists. Use when designing or troubleshooting a GSC API or MCP connector, not wh…
  • gsc-api-bounded-pagination: Plan a reproducible daily Search Analytics extraction with rowLimit/startRow pagination, request budget, retry and deduplication boundaries. Use for paginated query results or diagnosing incomplete ex…
  • gsc-api-bulk-export-contract: Audit an already authorized Search Console bulk-export dataset, its daily partitions, table grain, missing exports and cost-safe query planning. Use for large exports or reconciliation with Search Ana…
  • gsc-api-completeness-reconciliation: Reconcile Search Console chart totals, aggregate API requests, dimensional rows and CSV exports without confusing privacy omissions, row caps, aggregation or sampling. Use when counts disagree.
  • gsc-api-filter-compatibility: Validate Search Analytics filter operators, dimension grouping, search appearance, branded classification and advanced search scope compatibility. Use to repair invalid API requests without altering t…
  • gsc-api-freshness-windows: Design date windows and freshness metadata for Search Console final, recent and hourly API results. Use when comparing reports, detecting incomplete days or scheduling authorized incremental retrieval…
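
To make the gsc-api-bounded-pagination entry concrete, here is a minimal sketch of a one-day extraction with rowLimit/startRow paging, a request budget, bounded retries and deduplication. It is an illustration, not the skill's own code. The names `fetch_day`, `TransientError` and `fake_query`, the budget values, and the injected `query` callable (standing in for an authorized Search Analytics call) are all hypothetical; the sketch also assumes each row carries a `keys` list that identifies it.

```python
from typing import Callable


class TransientError(Exception):
    """Hypothetical marker for a retryable failure such as a timeout."""


def fetch_day(query: Callable[[dict], dict], day: str, dimensions: list,
              row_limit: int, max_requests: int = 10, max_retries: int = 2):
    """Return (rows, exhausted) for one day; exhausted is False if the budget ran out."""
    rows_by_key = {}
    start_row = 0
    failures = 0
    # Every attempt, including a retry, counts against the request budget.
    for _ in range(max_requests):
        body = {"startDate": day, "endDate": day, "dimensions": dimensions,
                "rowLimit": row_limit, "startRow": start_row}
        try:
            page = query(body).get("rows", [])
        except TransientError:
            failures += 1
            if failures > max_retries:
                raise
            continue  # Retry the same startRow.
        failures = 0
        if not page:
            # An empty page marks the end of the retrievable rows.
            return list(rows_by_key.values()), True
        for row in page:
            # Assumption: the dimension keys identify a row; the first copy wins.
            rows_by_key.setdefault(tuple(row["keys"]), row)
        start_row += len(page)
    return list(rows_by_key.values()), False


def fake_query(body: dict) -> dict:
    """Hypothetical stand-in for the API that serves five made-up rows."""
    data = [{"keys": [f"q{i}"], "clicks": i} for i in range(5)]
    start = body["startRow"]
    return {"rows": data[start:start + body["rowLimit"]]}


rows, exhausted = fetch_day(fake_query, "2024-01-15", ["query"], row_limit=2)
print(len(rows), exhausted)  # 5 True
```

Returning the `exhausted` flag alongside the rows lets a caller tell a finished pull from one cut short by the budget, which is one place to start when diagnosing an incomplete extraction.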
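
The gsc-api-completeness-reconciliation entry is about keeping different causes of a mismatch apart. One rough triage sketch compares an aggregate total with the sum of dimensional rows and suggests what to check first. The function `explain_gap`, its labels, its ordering of checks and the sample numbers are hypothetical assumptions, not the skill's method, and sampling is left out.

```python
def explain_gap(total_clicks: int, row_clicks: list, hit_row_cap: bool):
    """Hypothetical triage: return (gap, first thing to check), not a diagnosis."""
    gap = total_clicks - sum(row_clicks)
    if gap == 0:
        return gap, "reconciled"
    if gap < 0:
        # Missing rows cannot push the row sum above the total, so compare
        # how the two requests were aggregated.
        return gap, "check aggregation"
    if hit_row_cap:
        # Rule out truncation before attributing the gap to anything else.
        return gap, "check row cap"
    # Assumption: with no truncation, omitted rows are the next candidate.
    return gap, "check privacy omissions"


# Made-up numbers for illustration only.
print(explain_gap(120, [60, 40], hit_row_cap=False))  # (20, 'check privacy omissions')
```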
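
For the gsc-api-freshness-windows entry, a small sketch shows one way to attach freshness metadata to a date window so that incomplete days can be fetched again later. It assumes the caller already knows the first incomplete day; `label_window`, `first_incomplete`, the labels and the dates are hypothetical and not taken from the skill.

```python
from datetime import date, timedelta
from typing import Optional


def label_window(start: date, end: date, first_incomplete: Optional[date]) -> dict:
    """Hypothetical helper: label each day in [start, end] as final or incomplete."""
    labels = {}
    day = start
    while day <= end:
        # Assumption: every day from first_incomplete onward may still change.
        incomplete = first_incomplete is not None and day >= first_incomplete
        labels[day.isoformat()] = "incomplete" if incomplete else "final"
        day += timedelta(days=1)
    return labels


window = label_window(date(2024, 1, 10), date(2024, 1, 14), date(2024, 1, 13))
# Only the incomplete days go into the next incremental retrieval.
refetch = [day for day, state in window.items() if state == "incomplete"]
print(refetch)  # ['2024-01-13', '2024-01-14']
```

Comparing two reports only over days labeled final in both keeps still-changing data from showing up as a discrepancy.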
