Guardz

Prioritize client security risks, investigate incidents and prepare client updates with live Guardz data

Bring your clients’ Guardz security data into Claude. Review security posture, search and investigate incidents and issues, and explore enrolled devices and affected users across your client portfolio. Identify which clients need attention, spot recurring security risks, and draft client updates, incident recaps and quarterly business reviews using live Guardz findings.
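
As a rough illustration of what "which clients need attention" and "recurring security risks" could mean in practice, here is a minimal sketch that scores clients by the severity of their open issues and flags issue types seen at more than one client. The record fields, severity levels, weights, client names, issue types and both helper functions are hypothetical placeholders. They are not Guardz data, the Guardz schema or the way Guardz or Claude actually ranks risk.

```python
from collections import Counter, defaultdict

# Assumption: hypothetical severity levels and weights, not Guardz's scoring.
SEVERITY_WEIGHT = {"low": 1, "medium": 3, "high": 7}

# Assumption: placeholder records with a made-up shape, not real findings.
ISSUES = [
    {"client": "client-a", "type": "mfa_disabled", "severity": "high"},
    {"client": "client-b", "type": "mfa_disabled", "severity": "high"},
    {"client": "client-b", "type": "outdated_os", "severity": "medium"},
    {"client": "client-c", "type": "outdated_os", "severity": "medium"},
    {"client": "client-c", "type": "weak_password", "severity": "low"},
]


def rank_clients(issues):
    """Hypothetical helper: return (client, score) pairs, highest score first."""
    scores = Counter()
    for issue in issues:
        scores[issue["client"]] += SEVERITY_WEIGHT[issue["severity"]]
    return scores.most_common()


def recurring_risks(issues, min_clients=2):
    """Hypothetical helper: issue types seen at min_clients or more distinct clients."""
    clients_by_type = defaultdict(set)
    for issue in issues:
        # A set counts each client once, even if it reports the same type repeatedly.
        clients_by_type[issue["type"]].add(issue["client"])
    return sorted(t for t, clients in clients_by_type.items() if len(clients) >= min_clients)


print(rank_clients(ISSUES))     # [('client-b', 10), ('client-a', 7), ('client-c', 4)]
print(recurring_risks(ISSUES))  # ['mfa_disabled', 'outdated_os']
```

Counting distinct clients rather than raw issues keeps one noisy client from making a risk look portfolio-wide.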

Tools

  • guardz_explain_incident
  • guardz_explain_issue
  • guardz_find_identities
  • guardz_find_tenant
  • guardz_list_devices
  • guardz_report_missing_capability
  • guardz_search_incidents
  • guardz_search_issues
  • guardz_search_tenants
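
The tool names above appear to follow a guardz_action_target pattern. A minimal sketch, assuming that reading of the names holds, groups them by action to show what the plugin covers at a glance. The names come from the list; the pattern is inferred, the group_by_action helper is hypothetical, and nothing here calls the tools or assumes their parameters.

```python
from collections import defaultdict

# Tool names copied from the list above.
TOOLS = [
    "guardz_explain_incident",
    "guardz_explain_issue",
    "guardz_find_identities",
    "guardz_find_tenant",
    "guardz_list_devices",
    "guardz_report_missing_capability",
    "guardz_search_incidents",
    "guardz_search_issues",
    "guardz_search_tenants",
]


def group_by_action(names):
    """Hypothetical helper: map each action word to the targets it applies to."""
    groups = defaultdict(list)
    for name in names:
        # Assumption: names look like prefix_action_target. Splitting at most
        # twice keeps multi-word targets such as missing_capability intact.
        _prefix, action, target = name.split("_", 2)
        groups[action].append(target)
    return dict(groups)


for action, targets in group_by_action(TOOLS).items():
    print(f"{action}: {', '.join(targets)}")
# explain: incident, issue
# find: identities, tenant
# list: devices
# report: missing_capability
# search: incidents, issues, tenants
```

Read this way, incidents and issues each have a search tool and an explain tool.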

Only use plugins from developers you trust. Anthropic does not control which tools developers make available and cannot verify that they will work as intended or that they won’t change.

Notion

Auto-connect

Connect your Notion workspace to search, update, and power workflows across tools

By Notion

Wispr Flow

Auto-connect

Your meetings, notes, and tasks from Wispr Flow, now available as native context for Claude.

By Wispr Flow

Google Cloud BigQuery

BigQuery: Advanced analytical insights for agents

By Google

Atlassian

Auto-connect

Search, read and update Jira, Confluence, Bitbucket, Loom and other Atlassian apps with your existing Atlassian permissions.

By Atlassian

Supabase

Auto-connect

Manage databases, authentication, and storage

By Supabase

HubSpot

Auto-connect

CRM context for every answer, insight, and action

By HubSpot
