Sales Navigator Guide by Khalid Saidi

Independent guide to LinkedIn Sales Navigator covering prospecting, lists, messaging, CRM integrations, admin and billing, based on paraphrased notes on its help articles. Not affiliated with LinkedIn.

What’s included

  • Guide for Sales Navigator: Connects to skills.khalidsaidi.com

  • linkedin-sales-navigator: Explain LinkedIn Sales Navigator from the author's paraphrased notes on its public help articles, dated 2026-11-05, and help the user plan prospecting, interpret results they share and draft outreach.…

HubSpot

Auto-connect

CRM context for every answer, insight, and action

Shopify

Build, manage, and analyze your Shopify store

Vercel

Auto-connect

Analyze, debug, and manage projects and deployments

Context7

Up-to-date docs for LLMs and AI code editors

monday.com

Auto-connect

monday.com project management & CRM for projects, tasks, portfolios, boards, workflows, milestones, dependencies, forms, dashboards, cross-project portfolio status, and critical paths.

Small Business

Pre-built small business workflows to help you run and grow your business. Supports a majority of the tools you already use. You approve every step that touches money or customers. Install and then ask Claude to help you get onboarded.
