Guidepoint

Real-time access to trusted expert knowledge

Embed trusted expert insights directly into your research and decision-making workflows in real time. Powered by Guidepoint's in-house team of former investment analysts, our transcript library combines institutional-grade quality with the volume needed for decision-critical work. Claude pulls verbatim excerpts from 100,000+ compliance-reviewed expert interview transcripts and links every source transcript inline, so you can verify each excerpt against its source.

Tools

  • search_library

Only use plugins from developers you trust. Anthropic does not control which tools developers make available and cannot verify that they will work as intended or that they won’t change.

Other plugins

Google Drive

Search, read, and upload files instantly

By Google

Microsoft 365

Access SharePoint, OneDrive, Outlook, and Teams directly in Claude

By Anthropic

Slack

Auto-connect

Send messages, create canvases, and fetch Slack data

By Slack

Notion

Auto-connect

Connect your Notion workspace to search, update, and power workflows across tools

By Notion

Atlassian

Auto-connect

Search, read, and update Jira, Confluence, Bitbucket, Loom, and other Atlassian apps with your existing Atlassian permissions

By Atlassian

Linear

Auto-connect

Manage issues, projects, and team workflows in Linear

By Linear (Linear Orbit, Inc.)
