Guru

Search and interact with your company knowledge

Guru's MCP (Model Context Protocol) Server connects Anthropic's Claude to your company's trusted knowledge layer, so answers are grounded in verified, permission-aware information rather than outdated docs or hallucinations. It gives Claude the same governed context your teams use, which keeps responses consistent, cited, and explainable. Built-in verification and lineage help Claude deliver answers you can trust across every workflow.
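
To make "verified, permission-aware, and cited" concrete, here is a minimal sketch of one way such filtering could work. It is not Guru's implementation: the Card fields, the group-based permission model, the grounded_context helper, and the sample cards are all hypothetical.

```python
from dataclasses import dataclass


# Hypothetical data model for illustration; not Guru's actual schema.
@dataclass(frozen=True)
class Card:
    card_id: str
    text: str
    verified: bool
    allowed_groups: frozenset[str]


def grounded_context(cards: list[Card], user_groups: set[str]) -> list[str]:
    """Hypothetical helper: keep verified cards the user may read, tagged for citation."""
    return [
        f"[{card.card_id}] {card.text}"  # the ID prefix lets an answer cite its source
        for card in cards
        # Require verification and at least one group shared with the user.
        if card.verified and card.allowed_groups & user_groups
    ]


# Invented sample cards.
cards = [
    Card("c1", "Current refund policy", True, frozenset({"support"})),
    Card("c2", "Old refund policy", False, frozenset({"support"})),
    Card("c3", "Salary bands", True, frozenset({"hr"})),
]

context = grounded_context(cards, {"support"})
print(context)  # ['[c1] Current refund policy']
```

In this sketch the filter runs before any text reaches the model, so unverified or restricted cards never enter the context that an answer is built from.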

Tools

  • answer_generation
  • create_draft
  • search_documents
  • update_card
  • list_knowledge_agents
  • get_card_by_id
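
An MCP client invokes these tools by name with a JSON-RPC 2.0 tools/call request. The sketch below only builds that message and does not send it. The tool names come from the list above; the build_tool_call helper is the sketch's own, and the arguments are left as a placeholder, since this page does not document the tools' parameters.

```python
import itertools
import json

# Tool names as listed for the Guru MCP Server.
GURU_TOOLS = {
    "answer_generation",
    "create_draft",
    "search_documents",
    "update_card",
    "list_knowledge_agents",
    "get_card_by_id",
}

# Each JSON-RPC request gets its own ID so its response can be matched to it.
_request_ids = itertools.count(1)


def build_tool_call(name: str, arguments: dict) -> dict:
    """Hypothetical helper: build an MCP tools/call request for a listed tool."""
    if name not in GURU_TOOLS:
        raise ValueError(f"unknown tool: {name}")
    return {
        "jsonrpc": "2.0",
        "id": next(_request_ids),
        "method": "tools/call",
        "params": {"name": name, "arguments": arguments},
    }


# Replace the placeholder with the arguments from the tool's input schema.
request = build_tool_call("search_documents", {"<argument_name>": "<value>"})
print(json.dumps(request, indent=2))
```

In practice, a client would first send a tools/list request and read each tool's input schema from the response instead of hard-coding names and arguments.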

Only use plugins from developers you trust. Anthropic does not control which tools developers make available and cannot verify that they will work as intended or that they won’t change.

Other plugins

Vercel

Auto-connect

Analyze, debug, and manage projects and deployments

By Vercel

Context7

Up-to-date docs for LLMs and AI code editors

By Context7

Stripe

Payment processing and financial infrastructure tools

By Stripe

Microsoft Learn

Search trusted Microsoft docs to power your development

By Microsoft

Exa

Auto-connect

Web search and code documentation search

By Exa

Clinical Trials

Access ClinicalTrials.gov data

By Anthropic
