Gusto

Query and analyze your Gusto data

Connect Claude to your Gusto account to query and analyze your payroll and people data. Ask questions in natural language, build custom reports, and create charts that reveal trends, all without exporting data or switching tools. Eligible customers can also run payroll in Claude.

Tools

  • get_company_onboarding_status
  • list_employees
  • record_time
  • list_payrolls
  • run_payroll
  • create_company
  • list_time_records
  • list_contractors
  • get_contractor
  • calculate_rd_tax_credit
  • check_rd_credit_qualification
  • get_company
  • get_company_onboarding_package
  • get_compensation
  • list_contractor_payment_groups
  • get_contractor_payment_group
  • list_contractor_payments
  • get_contractor_payment
  • get_departments
  • get_employee
  • get_employee_earnings_summary
  • list_employee_home_addresses
  • get_employee_home_address
  • get_employee_rehire

Only use plugins from developers you trust. Anthropic does not control which tools developers make available and cannot verify that they will work as intended or that they won’t change.

Other plugins

Stripe

Payment processing and financial infrastructure tools

By Stripe

[Retiring] Intuit QuickBooks

Retiring January 2027. Send QuickBooks invoices, estimates, and payment links; get reports, bills, customers, leads, payroll, benchmarks, and loans. Move to Intuit QuickBooks to keep working in Claude.

By Intuit QuickBooks

Deel

Manage your global workforce, right in Claude.

By Deel

Remote

Connect any AI to your Remote employment infrastructure

By Remote Technology Services, Inc.

Xero

Access your Xero financials from any conversation

By Xero Limited

Hostinger Connector

Manage your Hostinger services via Claude: deploy websites, launch eCommerce stores, configure domains and DNS, control VPS instances, run email marketing campaigns, and manage your subscriptions.

By Hostinger
