Haloo Trademark Clearance

Full trademark clearance search, directly in Claude.

Connect to Haloo for trademark clearance workflows directly in Claude.

Haloo performs a deep, full clearance search, not a knockout search (a quick preliminary screen for obvious conflicts). Built on examiner methodology and trained on real-world trademark outcomes, it scans hundreds of millions of records across live global trademark registries, using 62 retrieval algorithms to identify identical, phonetic, visual, conceptual, and related conflicts.

Results are ranked by likelihood of confusion, each with its legal rationale. Every search generates two outputs: a ranked retrieval set with conflict scores, and an editable clearance memorandum with a stoplight risk assessment, key citations, and jurisdiction-specific legal analysis.

Ask Claude to run a clearance search for a new brand name, suggest alternative name options if conflicts are found, or draft a trademark application with the best filing strategy given the results.

Each search covers one mark in one jurisdiction. Global clearance runs as separate jurisdiction-by-jurisdiction searches.
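Because each search pairs one mark with one jurisdiction, the number of searches is the number of marks times the number of jurisdictions. A minimal sketch of that planning step follows. The plan_searches helper, the dictionary keys, the candidate names, and the jurisdiction codes are hypothetical; they are not the parameters of Haloo's tools or a list of supported jurisdictions.

```python
from itertools import product


def plan_searches(marks: list[str], jurisdictions: list[str]) -> list[dict[str, str]]:
    """Hypothetical helper: build one search entry per (mark, jurisdiction) pair."""
    return [
        # Assumed key names, not the tool's actual input schema.
        {"mark": mark, "jurisdiction": jurisdiction}
        for mark, jurisdiction in product(marks, jurisdictions)
    ]


# Made-up candidate names and example jurisdiction codes.
plan = plan_searches(["NAME-ONE", "NAME-TWO"], ["US", "EU", "UK"])

print(len(plan))  # 6
print(plan[0])    # {'mark': 'NAME-ONE', 'jurisdiction': 'US'}
```

Two candidate names across three jurisdictions means six separate searches, so narrowing the shortlist first reduces the total.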

Tools

  • get_clearance_report
  • search_trademark

Only use plugins from developers you trust. Anthropic does not control which tools developers make available and cannot verify that they will work as intended or that they won’t change.
