Handsontable Skills

Claude skills for Handsontable DataGrid (a JavaScript data grid component) and HyperFormula (a headless spreadsheet calculation engine)

  • Developer tier: Verified. Verified plugins come from developers whose identity Anthropic has verified.
  • Categories: Code, Databases

What’s included

  • handsontable: Use this skill whenever the user asks about Handsontable DataGrid, a JavaScript data grid with spreadsheet-like UX. Triggers include: mentions of "handsontable", "HotTable", "data grid", "@handsontab…
  • hyperformula: Use this skill when the user works with HyperFormula (HF), a headless, open-source TypeScript spreadsheet calculation engine. Use it when the user: mentions HyperFormula or HF; wants to integrate Exc…

Other plugins

Supabase

Auto-connect

Manage databases, authentication, and storage

Cloudflare

Build websites and applications, and manage your Cloudflare account

Lovable

Auto-connect

Build, iterate, inspect, and deploy Lovable apps

Notion

Auto-connect

Connect your Notion workspace to search, update, and power workflows across tools

Figma

Auto-connect

Generate diagrams and better code from Figma context

Superpowers

Core skills library for Claude Code: TDD, debugging, collaboration patterns, and proven techniques
