Hanover Park

Run your investment firm in real time with access to portfolio, accounting, performance and limited partner (LP) data.

Connect Claude to your data in Hanover Park. View and work with your investment data across funds, individual companies and LPs. With that data available in Claude, you can run analyses and generate investor reports, quarterly letters, slide decks and more in minutes. Surface insights for your partners that once took days to produce by hand.

Tools

  • get_capital_activity
  • get_fund_performance
  • get_investor
  • get_kpi_collection_status
  • get_kpi_values
  • get_portfolio_company
  • get_user_context
  • list_investors
  • list_portfolio_companies
  • get_management_fees
  • get_chart_of_accounts
  • get_profit_and_loss

Only use plugins from developers you trust. Anthropic does not control which tools developers make available and cannot verify that they will work as intended or that they won’t change.

Small Business

Pre-built workflows to help you run and grow your small business. Supports most of the tools you already use. You approve every step that touches money or customers. Install it, then ask Claude to help you get onboarded.

Stripe

Payment processing and financial infrastructure tools.

[Retiring] Intuit QuickBooks

Retiring January 2027. Send QuickBooks invoices, estimates and payment links; get reports, bills, customers, leads, payroll, benchmarks and loans. Move to Intuit QuickBooks to keep working in Claude.

Bigdata.com

Financial news, SEC filings, earnings call transcripts, fundamentals, sentiment, market data and stock research for AI, with every answer cited. The sources that move markets.

Intuit QuickBooks

Do your QuickBooks Online bookkeeping in Claude. New to QuickBooks? Create your company right in Claude and connect your bank to get started. Categorize and match transactions, reconcile accounts, and run reports such as P&L, balance sheet, cash flow, and A/R and A/P aging. Create and send invoices, estimates and payment links, and record bills, expenses and payments, always with a preview and your confirmation first. Switch between companies in one conversation.

PitchBook Premium

PitchBook data, embedded in the way you work.
