Harmonic

Discover, research, and enrich companies and people

Search, enrich, and research startups and other companies using Harmonic's proprietary data on millions of companies and the people behind them. Get detailed company profiles covering funding, location, founders, and network connections. Describe your criteria in natural language to find companies that match them. Create and manage lists of companies and people, and access your team's network mapping and saved searches. Discover startups earlier, research them faster, and act with confidence, using an AI-powered research agent built into your workflow.

Tools

  • enrich_company
  • enrich_person
  • get_saved_search_companies_results
  • get_saved_search_companies_net_new
  • get_saved_search_people_results
  • get_saved_search_people_net_new
  • get_saved_search_investors_results
  • get_saved_search_investors_net_new
  • search_companies_natural_language
  • typeahead_company_name
  • get_company_user_connections
  • list_people_in_team_network
  • list_companies_in_team_network
  • get_company_list_entries
  • create_company_list
  • add_companies_to_list
  • get_people_list_entries
  • create_people_list
  • add_people_to_list
  • get_investor_by_canonical
  • get_companies_by_id
  • get_persons_by_id
  • list_saved_searches

Only use plugins from developers you trust. Anthropic does not control which tools developers make available and cannot verify that they will work as intended or that they won’t change.
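
Because the available tools can change, it may help to compare the tool names you reviewed against the names currently offered. Here is a minimal sketch, assuming you can obtain both sets of names as lists of strings. The helper tool_drift and the name example_new_tool are hypothetical.

```python
def tool_drift(reviewed, offered):
    """Report tool names added or removed since the last review (hypothetical helper)."""
    reviewed, offered = set(reviewed), set(offered)
    return {
        "added": sorted(offered - reviewed),    # offered now, never reviewed
        "removed": sorted(reviewed - offered),  # reviewed, no longer offered
    }


reviewed = ["enrich_company", "enrich_person", "list_saved_searches"]
# "example_new_tool" is a made-up name used only for illustration.
offered = ["enrich_company", "list_saved_searches", "example_new_tool"]

print(tool_drift(reviewed, offered))
# {'added': ['example_new_tool'], 'removed': ['enrich_person']}
```

This check compares names only, so it will not notice a tool that keeps its name but changes its behavior.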

Shopify

Build, manage, and analyze your Shopify store

By Shopify

HubSpot

Auto-connect

CRM context for every answer, insight, and action

By HubSpot

monday.com

Auto-connect

monday.com project management and CRM covering projects, tasks, portfolios, boards, workflows, milestones, dependencies, forms, dashboards, cross-project portfolio status, and critical paths.

By monday.com

[Retiring] Intuit QuickBooks

Retiring January 2027. Send QuickBooks invoices, estimates, and payment links; get reports, bills, customers, leads, payroll, benchmarks, and loans. Move to Intuit QuickBooks to keep working in Claude.

By Intuit QuickBooks

Apollo.io

Auto-connect

Find leads by hiring and funding signals, enrich contacts, and manage outreach sequences

By Apollo.io

Affinity

Search, update, and prep deals without switching tabs.

By Affinity
