Harness

Build, ship, and secure your apps on the Harness platform

Ask Claude to ship a build, trace a failed deployment, toggle a feature flag, or check cloud costs. Claude acts directly on Harness, so no tab switching is required. The plugin covers numerous resource types across CI/CD, GitOps, security, and FinOps, all through conversation.

Tools

  • harness_list
  • harness_get
  • harness_create
  • harness_update
  • harness_delete
  • harness_execute
  • harness_search
  • harness_diagnose
  • harness_describe
  • harness_status
  • harness_schema

Only use plugins from developers you trust. Anthropic does not control which tools developers make available and cannot verify that they will work as intended or that they won’t change.

Supabase

Auto-connect

Manage databases, authentication, and storage

By Supabase

Vercel

Auto-connect

Analyze, debug, and manage projects and deployments

By Vercel

Netlify

Create, deploy, manage, and secure websites on Netlify

By Netlify

Cloudflare

Build websites and applications, and manage your Cloudflare account

By Cloudflare

Datadog

Auto-connect

Debug and resolve issues using Datadog telemetry

By Datadog

Atlassian

Auto-connect

Search, read, and update Jira, Confluence, Bitbucket, Loom, and other Atlassian apps with your existing Atlassian permissions

By Atlassian
