Harness Loop by Thinh Le

A portable five-stage process for AI coding agents: UI design, technical design, write, review, verify. It ships five stage skills and five role agents. Run `npx @thinhledev/harness init` in a project to record its facts and guardrails; the same command also sets the project up for Codex.

  • Developer tier: Verified (verified plugins come from developers whose identity Anthropic has verified)
  • Made by Thinh Le

What’s included

  • harness-review: Stage 4 of the Harness loop. Use after implementation and before verification to read the change set for correctness, contract fidelity, duplication and convention drift. Reports findings and triages…
  • harness-tech-design: Stage 2 of the Harness loop. Use before implementing any change that adds or alters an interface, a data shape, stored state, a dependency, or behaviour across more than one area. Produces architectu…
  • harness-ui-design: Stage 1 of the Harness loop (conditional). Use before building or changing a user-facing interface (new screens, visual changes, or a project's first design system) to fix tokens, type scale, layout…
  • harness-verify: Stage 5 of the Harness loop. Use after review, and per slice as slices land, to cross-read every seam from both sides and run the project's own checks, ending in a single verdict. Skipped and blocked…
  • harness-write: Stage 3 of the Harness loop. Use when implementing slices from a settled technical design. Builds against the recorded contracts, one builder per area in parallel, and records the as-built contract f…
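
The skills are listed alphabetically, so the order in which they run is easy to miss. A minimal sketch of that order for a change that calls for stage 2 (one that adds or alters an interface, a data shape, stored state, a dependency, or behaviour across more than one area), with stage 1 included when the change builds or changes a user-facing interface: the skill names come from the list, while `plan`, its parameters, the `"all"` scope and the slice names are hypothetical and not part of the plugin.

```python
def plan(slices: list[str], touches_ui: bool) -> list[tuple[str, str]]:
    """Hypothetical helper: return (skill, scope) steps in stage order."""
    steps: list[tuple[str, str]] = []

    # Stage 1 is conditional: used before building or changing a user-facing interface.
    if touches_ui:
        steps.append(("harness-ui-design", "all"))

    # Stage 2 settles the technical design before anything is written.
    steps.append(("harness-tech-design", "all"))

    # Stage 3 per slice, each followed by a per-slice stage 5 pass.
    for name in slices:
        steps.append(("harness-write", name))
        steps.append(("harness-verify", name))

    # Stage 4 on the whole change set, then stage 5 again after review.
    steps.append(("harness-review", "all"))
    steps.append(("harness-verify", "all"))
    return steps


# Hypothetical change with two slices and no UI work.
for skill, scope in plan(["api", "storage"], touches_ui=False):
    print(f"{skill}: {scope}")
```

The sketch lists slices one after another for readability; the loop itself runs one builder per area in parallel.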

  • architect: Harness stage 2 owner. Use before implementation to settle architecture, exact contracts, failure modes and acceptance criteria written as checks, and to resolve project facts that are still unknown.
  • builder: Harness stage 3 owner. Use to implement one slice of a settled technical design within one area of the codebase; several builders run in parallel, one per area, against the same contracts. Records the…
  • designer: Harness stage 1 owner. Use for UI design before any interface component is built: the visual system, tokens, and named screens with their states. Renders and checks its own designs instead of asking…
  • reviewer: Harness stage 4 owner. Use after implementation to review the change set for correctness, contract fidelity, duplication, convention drift and guardrail breaches. Reports findings with concrete failur…
  • verifier: Harness stage 5 owner. Use after review, and per slice as slices land, to cross-read every seam from producer and consumer in the same pass and run the project's recorded checks. Read-only; returns on…
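
Builders working in parallel can each satisfy their own side of a contract and still disagree where the areas meet, which is the kind of gap a producer and consumer cross-read can catch. A minimal sketch of that idea, assuming each side of a seam can be reduced to a map of field names to type names: `cross_read`, that representation and the sample fields are hypothetical, not the verifier's actual method or output format.

```python
def cross_read(producer: dict[str, str], consumer: dict[str, str]) -> list[str]:
    """Hypothetical helper: compare both sides of one seam without modifying either.

    Assumption: each side is a map of field name -> type name.
    """
    findings: list[str] = []
    for field, expected in sorted(consumer.items()):
        actual = producer.get(field)
        if actual is None:
            # The consumer depends on a field the producer does not provide.
            findings.append(f"{field}: consumer reads it, producer never emits it")
        elif actual != expected:
            # Both sides use the field but disagree on its type.
            findings.append(
                f"{field}: producer emits {actual}, consumer expects {expected}"
            )
    return findings


# Hypothetical seam between two areas built by different builders.
emitted = {"id": "str", "total": "int"}
consumed = {"id": "str", "total": "float", "currency": "str"}
for finding in cross_read(emitted, consumed):
    print(finding)
# currency: consumer reads it, producer never emits it
# total: producer emits int, consumer expects float
```

Neither mismatch shows up when one side is read alone. Fields the producer emits but the consumer ignores are treated as harmless in this sketch.
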