Harness MCP Server

Connect AI agents to Harness for CI/CD, code repositories, pull requests, services, environments, and feature flags.

The Harness MCP Server gives clients that support the Model Context Protocol (MCP) access to Harness platform workflows through a consolidated set of tools, resources, and prompts. It can run locally over the stdio transport, and it can be packaged as a Node-based MCP Bundle (MCPB) extension.
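To make local stdio usage concrete, here is a minimal sketch of the messages a generic MCP client might exchange with a server to discover its tools, resources, and prompts. It assumes the standard MCP stdio framing (one JSON-RPC 2.0 message per line) and is not Harness's own client code. The helper names (`encodeMessage`, `discoveryMessages`, `decodeMessages`), the client name `example-client`, and the protocol version string are assumptions for illustration.

```typescript
// An outgoing JSON-RPC 2.0 message. Notifications omit `id`.
interface JsonRpcMessage {
  jsonrpc: "2.0";
  id?: number;
  method: string;
  params?: Record<string, unknown>;
}

// Hypothetical helper: serialize one message as a single line.
// JSON.stringify escapes newlines inside strings, so the only raw
// newline in the result is the trailing delimiter.
function encodeMessage(message: JsonRpcMessage): string {
  return JSON.stringify(message) + "\n";
}

// Hypothetical helper: the handshake followed by three discovery requests.
// A real client waits for the `initialize` response before sending the rest.
function discoveryMessages(): JsonRpcMessage[] {
  return [
    {
      jsonrpc: "2.0",
      id: 1,
      method: "initialize",
      params: {
        protocolVersion: "2025-06-18", // assumption: a revision the server accepts
        capabilities: {},
        clientInfo: { name: "example-client", version: "0.1.0" }, // hypothetical client
      },
    },
    { jsonrpc: "2.0", method: "notifications/initialized" },
    { jsonrpc: "2.0", id: 2, method: "tools/list" },
    { jsonrpc: "2.0", id: 3, method: "resources/list" },
    { jsonrpc: "2.0", id: 4, method: "prompts/list" },
  ];
}

// Hypothetical helper: parse every complete line in `buffer` and return
// the unfinished tail so it can be prepended to the next chunk of output.
function decodeMessages(buffer: string): { messages: unknown[]; rest: string } {
  const lines = buffer.split("\n");
  const rest = lines.pop() ?? "";
  const messages = lines
    .filter((line) => line.trim() !== "")
    .map((line) => JSON.parse(line) as unknown);
  return { messages, rest };
}

// Print the encoded messages in the order they would be sent.
const outgoing = discoveryMessages().map(encodeMessage);
console.log(outgoing.join(""));
```

In practice, the client launches the server as a child process, writes the encoded lines to its stdin, and feeds its stdout through something like `decodeMessages`. Keeping the unfinished tail matters because a single read from a pipe can end in the middle of a message.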

Other plugins

Google Drive

Search, read, and upload files instantly

By Google

Gmail

Draft replies, summarize threads, and search your inbox

By Google

Google Calendar

Manage your schedule and coordinate meetings effortlessly

By Google

Microsoft 365

Access SharePoint, OneDrive, Outlook, and Teams directly in Claude

By Anthropic

Canva

Auto-connect

Search, create, autofill, and export Canva designs

By Canva

Slack

Auto-connect

Send messages, create canvases, and fetch Slack data

By Slack
