Harvest

Track time and review projects, budgets and invoices in Harvest without leaving Claude.

Review the time entries, projects, tasks and invoices your Harvest account already has access to, and track time from the same conversation. You can start and stop a timer, log or correct time, check a project budget or a time report, list invoices, and draft new invoices from tracked work.

The plugin acts as the signed-in person and can see or change only what that person's Harvest role and permissions allow. A member therefore cannot read another member's time, or any monetary figure that their own role hides. Financial summaries are based on the invoice line items Harvest returns; they are not an authoritative statement of project profitability.
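
Both limits can be sketched in a few lines: results are narrowed to what the signed-in person may see, and a summary is based on invoice line items. The Viewer flags, the record fields, the helper names and the figures are hypothetical; they model the behaviour described, not Harvest's actual permission system.

```python
from dataclasses import dataclass, replace
from decimal import Decimal
from typing import Optional


# Hypothetical permission flags; real Harvest roles may be finer-grained.
@dataclass(frozen=True)
class Viewer:
    user_id: int
    sees_others_time: bool
    sees_money: bool


# Hypothetical record shape; amount is None when hidden from the viewer.
@dataclass(frozen=True)
class Entry:
    user_id: int
    hours: Decimal
    amount: Optional[Decimal]


def visible_entries(viewer, entries):
    """Drop other people's time and blank out money the role cannot see."""
    result = []
    for entry in entries:
        if entry.user_id != viewer.user_id and not viewer.sees_others_time:
            continue
        result.append(entry if viewer.sees_money else replace(entry, amount=None))
    return result


def invoiced_total(line_items):
    """Sum quantity * unit price; no costs are subtracted, so this is not profit."""
    return sum((quantity * price for quantity, price in line_items), Decimal("0"))


# Made-up sample data.
entries = [
    Entry(1, Decimal("2"), Decimal("200")),
    Entry(2, Decimal("3"), Decimal("300")),
]
member = Viewer(user_id=1, sees_others_time=False, sees_money=False)
seen = visible_entries(member, entries)
total = invoiced_total([(Decimal("2"), Decimal("100")), (Decimal("1"), Decimal("50"))])
print(len(seen), seen[0].amount)  # 1 None
print(total)                      # 250
```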

Example requests: "what did I work on this week", "start a timer for the Acme redesign", "invoice the tracked time on the rebrand project".

Tools

  • add_task_to_project
  • assign_user_to_project
  • create_client
  • create_expense
  • create_invoice
  • create_invoice_from_tracked_time
  • create_project
  • create_task
  • delete_time_entry
  • get_account_settings
  • get_expense
  • get_invoice
  • get_project_budget
  • get_running_timer
  • get_time_report
  • list_clients
  • list_expense_categories
  • list_expenses
  • list_invoices
  • list_project_assignments
  • list_projects
  • list_tasks
  • list_time_entries
  • list_users
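
One way to review this list is to separate the tools that appear to read data from those that appear to change it. The sketch below assumes the verb prefix reflects each tool's effect (get and list read, everything else writes); that is an inference from the names alone, and split_tools is a hypothetical helper.

```python
# A sample of the tool names listed above.
TOOLS = [
    "add_task_to_project",
    "create_invoice_from_tracked_time",
    "delete_time_entry",
    "get_project_budget",
    "list_time_entries",
]

# Assumption: these prefixes mark tools without side effects.
READ_PREFIXES = ("get_", "list_")


def split_tools(names):
    """Hypothetical helper: return (likely read-only, likely writing) names."""
    reads = [name for name in names if name.startswith(READ_PREFIXES)]
    writes = [name for name in names if not name.startswith(READ_PREFIXES)]
    return reads, writes


reads, writes = split_tools(TOOLS)
print(reads)  # ['get_project_budget', 'list_time_entries']
```

Treating any unrecognised prefix as a write is the cautious default.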

Only use plugins from developers you trust. Anthropic does not control which tools developers make available and cannot verify that they will work as intended or that they won’t change.
