Harvey

Answer legal queries, search Vault projects, and research knowledge sources

Bring Harvey's legal intelligence into Claude. The Harvey MCP (Model Context Protocol) server supports general legal inquiries, analysis of Vault projects, and research questions against select knowledge sources. The server also exposes discovery tools that list the available Vault projects and knowledge sources, so you always know what you can access.

Tools

  • Ask Harvey
  • Ask Harvey About Vault Project
  • Ask Harvey With Knowledge Source
  • List Vault Projects
  • List Knowledge Sources

Only use plugins from developers you trust. Anthropic does not control which tools developers make available and cannot verify that they will work as intended or that they won’t change.

Other plugins

Google Drive

Search, read, and upload files instantly

By Google

Microsoft 365

Access SharePoint, OneDrive, Outlook, and Teams directly in Claude

By Anthropic

Slack

Auto-connect

Send messages, create canvases, and fetch Slack data

By Slack

Notion

Auto-connect

Connect your Notion workspace to search, update, and power workflows across tools

By Notion

Atlassian

Auto-connect

Search, read, and update Jira, Confluence, Bitbucket, Loom, and other Atlassian apps with your existing Atlassian permissions

By Atlassian

Linear

Auto-connect

Manage issues, projects, and team workflows in Linear

By Linear (Linear Orbit, Inc.)
