HD Video Upscaler

Upscales a video from your MegaScenes library by 2x or 4x, or to a target resolution of 1080p, 1440p or 2160p. It uses Topaz or SeedVR2 upscalers, which sharpen the existing footage without redrawing it and keep its length, sound and frame rate. The result is saved back to your library.
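A fixed factor (2x, 4x) and a target resolution (1080p, 1440p, 2160p) can give different frame sizes for the same source. The snippet below is a minimal sketch of that arithmetic, not the plugin's code. Labels such as "1080p" name a frame height in pixels, and the sketch scales the width by the same ratio as the height. The names `output_size`, `SCALE_FACTORS` and `TARGET_HEIGHTS` are hypothetical.

```python
# Hypothetical sketch: these names are not the plugin's API.
SCALE_FACTORS = {"2x": 2, "4x": 4}
# Each label names a frame height in pixels.
TARGET_HEIGHTS = {"1080p": 1080, "1440p": 1440, "2160p": 2160}


def output_size(width: int, height: int, mode: str) -> tuple:
    """Return the (width, height) for the given scale factor or target height."""
    if mode in SCALE_FACTORS:
        # Fixed factor: multiply both dimensions by the same integer.
        factor = SCALE_FACTORS[mode]
        return width * factor, height * factor
    if mode in TARGET_HEIGHTS:
        target_height = TARGET_HEIGHTS[mode]
        # Scale the width by the same ratio as the height.
        target_width = round(width * target_height / height)
        return target_width, target_height
    raise ValueError(f"unknown mode: {mode}")


print(output_size(1280, 720, "2x"))     # (2560, 1440)
print(output_size(1280, 720, "2160p"))  # (3840, 2160)
```

By this arithmetic, a 1280x720 clip reaches the same size with 2x as with 1440p, while 2160p corresponds to a 3x enlargement that neither fixed factor provides.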

Other plugins

Frontend Design

Frontend design skill for UI/UX implementation

Superpowers

Core skills library for Claude Code: TDD, debugging, collaboration patterns, and proven techniques

Code Review

Automated code review for pull requests using multiple specialized agents with confidence-based scoring

Context7

Upstash Context7 MCP server for up-to-date documentation lookup. Connects to Context7's hosted remote MCP server (https://mcp.context7.com/mcp) to pull version-specific documentation and code examples directly from source repositories into your LLM context. No local Node.js or npx is required. Authenticate with Context7 when prompted.

Code Simplifier

Agent that simplifies and refines code for clarity, consistency, and maintainability while preserving functionality

Playwright

Browser automation and end-to-end testing MCP server by Microsoft. Enables Claude to interact with web pages, take screenshots, fill forms, click elements, and perform automated browser testing workflows.