Health Data Avatar (HDA)

Your complete health history, structured for Claude

Connect Claude to your complete longitudinal health history so that every important detail is visible. Health Data Avatar helps you securely collect, structure, and search your medical data across lab results, handwritten letters, prescriptions, PDFs, scans, clinical notes, and health journals, with support for wearables and apps coming soon.

HDA parses files in multiple languages, summarises them in your preferred language, builds timelines, and turns fragmented records into AI-readable context. You can review and edit transcriptions at any time, compare them with the originals, and keep enriching your health history so nothing gets lost.

Tools

  • get_files_manifest
  • get_file_transcript

Only use plugins from developers you trust. Anthropic does not control which tools developers make available and cannot verify that they will work as intended or that they won’t change.

Other plugins

Strava

Analyze, summarize, and explore your Strava data

Function Health

Lab test insights, health answers, nutrition plans

HealthEx

Connect your health records for personalized insights

Alma

Your nutrition data, inside every Claude conversation.

Elfcare

Explore your Elfcare test results

Bloodwork

Your blood test results in Claude: every value against your lab's own range, how each one moved over time, and the reference for any marker.
