HealthEx

Connect your health records for personalized insights

HealthEx gives Claude secure access to your health records, enabling personalized insights and proactive health management.

Tools

  • get_health_records
  • get_medications
  • get_lab_results
  • get_vitals
  • get_allergies
  • get_immunizations
  • get_conditions
  • get_care_plan
  • search_health_data

Only use plugins from developers you trust. Anthropic does not control which tools developers make available and cannot verify that they will work as intended or that they won’t change.

Strava

Analyze, summarize, and explore your Strava data

By Strava, Inc.

Function Health

Lab test insights, health answers, and nutrition plans

By Function

Health Data Avatar (HDA)

Your complete health history, structured for Claude

By Health Data Avatar

Alma

Your nutrition data, inside every Claude conversation.

By Alma

Elfcare

Explore your Elfcare test results

By Elfcare AB

athletedata

Connect Garmin, WHOOP, Oura, Apple Health, and 40+ apps so Claude can analyze your training, sleep, and heart rate variability (HRV), and send workouts straight to your watch.

By HealthspanOS AG
