Hebbia

AI for financial rigor

Bring Hebbia's institutional intelligence into Claude. The Hebbia MCP (Model Context Protocol) server lets you tap into your firm's knowledge to make better decisions on deals and investments. It also lets you run financial workflows, from conducting research to building reports, slides, and financial models.

Tools

  • list_organizations
  • list_projects
  • list_sources
  • ask_project
  • ask_sources
  • ping
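
To show how an MCP client would address these tools, here is a minimal sketch that builds the JSON-RPC 2.0 messages MCP uses for tool discovery (tools/list) and invocation (tools/call). Only the six tool names come from this listing. The helper functions are hypothetical, and the arguments are left as placeholders, since the listing does not give each tool's input schema. Transport, session initialization, and authentication are left out.

```python
import itertools
import json

# Tool names as given in the Hebbia listing.
HEBBIA_TOOLS = {
    "list_organizations",
    "list_projects",
    "list_sources",
    "ask_project",
    "ask_sources",
    "ping",
}

# Each JSON-RPC request gets a fresh id so its response can be matched to it.
_request_ids = itertools.count(1)


def build_request(method, params=None):
    """Hypothetical helper: build a JSON-RPC 2.0 request as a dict."""
    message = {"jsonrpc": "2.0", "id": next(_request_ids), "method": method}
    if params is not None:
        message["params"] = params
    return message


def build_tool_call(name, arguments=None):
    """Hypothetical helper: build a tools/call request for a listed tool."""
    if name not in HEBBIA_TOOLS:
        raise ValueError(f"unknown tool: {name}")
    return build_request("tools/call", {"name": name, "arguments": arguments or {}})


# Ask the server which tools it offers, along with their input schemas.
discover = build_request("tools/list")

# Replace the placeholders with the arguments from ask_project's input schema.
ask = build_tool_call(
    "ask_project",
    {"<argument_name>": "<value>"},
)

print(json.dumps(discover))
print(json.dumps(ask))
```

A real client would read each tool's input schema from the tools/list response and use those argument names instead of the placeholders. Relying on that response rather than a fixed set of names also handles tools that change over time.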

Only use plugins from developers you trust. Anthropic does not control which tools developers make available and cannot verify that they will work as intended or that they won’t change.

View all plugins

Google Drive

Search, read, and upload files instantly

By Google

Microsoft 365

Access SharePoint, OneDrive, Outlook, and Teams directly in Claude

By Anthropic

Slack

Auto-connect

Send messages, create canvases, and fetch Slack data

By Slack

Notion

Auto-connect

Connect your Notion workspace to search, update, and power workflows across tools

By Notion

Atlassian

Auto-connect

Search, read, and update Jira, Confluence, Bitbucket, Loom, and other Atlassian apps with your existing Atlassian permissions

By Atlassian

Linear

Auto-connect

Manage issues, projects, and team workflows in Linear

By Linear (Linear Orbit, Inc.)
