Helena by Enrich Labs

Your AI marketer for paid ads, SEO, email, social, and analytics

Helena by Enrich Labs connects Claude to an autonomous AI marketing agent that plans and executes growth marketing across connected channels from a single chat.

What Helena does:

- Paid ads: analyzes performance and, when requested, launches, manages, and optimizes campaigns on Google Ads, Meta, and TikTok Ads.

- SEO: researches keywords and drafts or publishes blog posts and landing pages.

- Social media: drafts, schedules, and publishes posts for Instagram, TikTok, LinkedIn, X, and Facebook.

- Analytics: tracks cross-channel performance and reports on traffic, leads, conversions, CPA, and ROAS.
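
CPA (cost per acquisition) and ROAS (return on ad spend) are both ratios against ad spend. Here is a minimal sketch using the common definitions. The listing does not say how Helena attributes conversions or revenue, so the function names and figures are hypothetical.

```python
def cpa(spend: float, conversions: int) -> float:
    """Cost per acquisition: ad spend divided by conversions (common definition, assumed)."""
    if conversions <= 0:
        raise ValueError("CPA is undefined without conversions")
    return spend / conversions


def roas(revenue: float, spend: float) -> float:
    """Return on ad spend: attributed revenue divided by ad spend (common definition, assumed)."""
    if spend <= 0:
        raise ValueError("ROAS is undefined without spend")
    return revenue / spend


# Hypothetical figures, for illustration only.
print(cpa(spend=500.0, conversions=20))   # 25.0
print(roas(revenue=2000.0, spend=500.0))  # 4.0
```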

Helena works with the brand and integrations already connected to your Enrich Labs account. Each reply returns the final answer, relevant links, the actions taken and tools used, and a sessionId for continuing the conversation.

The connector does not provide AI image, video, or audio generation.

Helena is the default agent. Enterprise plans can also route requests to Angela for email, Kai for social listening, Sam for SEO and content, or Paul for paid advertising.

The connector can also execute arbitrary shell commands in an isolated sandbox with outbound network access.

Tools

- send_turn

Only use plugins from developers you trust. Anthropic does not control which tools developers make available and cannot verify that they will work as intended or that they won’t change.

Other plugins

Shopify

Build, manage, and analyze your Shopify store

HubSpot

CRM context for every answer, insight, and action

Firecrawl

Search and extract web data

Metricool Social Media Management

Schedule posts and analyze and manage social media with AI

Windsor.ai

Report on Instagram, Meta Ads, Google Ads, Google Analytics, Google Search Console, Google Business Profile, YouTube, TikTok, LinkedIn, and 350+ sources, and manage ads and posts.

Playwright

Browser automation and end-to-end testing MCP server by Microsoft. Enables Claude to interact with web pages, take screenshots, fill forms, click elements, and perform automated browser testing workflows.
