Helium 10

Access your Helium 10 data directly in Claude

Access your Helium 10 data directly in Claude. Query keyword and ASIN data, analyze campaign performance and profitability, and extract insights from your listings and rank tracking.

Make Helium 10 a native part of your Claude workflows, with no dashboard switching and no file exports. The plugin is built for active brands with real account data across Research, Ads, and Commerce.

Requires an active Helium 10 Diamond plan. Lower-tier accounts are not supported.

Tools

  • analyze_keywords
  • compare_listings
  • execute_ads_query
  • get_account_profit_and_loss_breakdown
  • get_account_profit_and_loss_breakdown_series
  • get_account_profit_and_loss_summary
  • get_account_profit_and_loss_summary_series
  • get_ads_query_list
  • get_ads_query_materials
  • get_ads_query_platforms
  • get_ads_query_schema
  • get_brand_seller_profiles
  • get_competitor_overview
  • get_fba_inventory_health_status
  • get_inventory_values
  • get_keywords_by_asin
  • get_keywords_by_keyword
  • get_keywords_new_suggestion
  • get_keywords_rank_history
  • get_listing_details
  • get_listing_score
  • get_product_profit_and_loss_breakdown
  • get_product_profit_and_loss_breakdown_series
  • get_product_profit_and_loss_summary
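
The profit-and-loss tool names above follow a regular pattern: a scope (account or product), a view (summary or breakdown), and an optional _series suffix. Here is a minimal sketch of selecting one by that pattern. The helper pnl_tool_name is hypothetical.

```python
# Profit-and-loss tool names, copied from the list above.
PNL_TOOLS = {
    "get_account_profit_and_loss_breakdown",
    "get_account_profit_and_loss_breakdown_series",
    "get_account_profit_and_loss_summary",
    "get_account_profit_and_loss_summary_series",
    "get_product_profit_and_loss_breakdown",
    "get_product_profit_and_loss_breakdown_series",
    "get_product_profit_and_loss_summary",
}


def pnl_tool_name(scope: str, view: str, series: bool = False) -> str:
    """Hypothetical helper: build a tool name and reject unlisted ones."""
    suffix = "_series" if series else ""
    name = f"get_{scope}_profit_and_loss_{view}{suffix}"
    if name not in PNL_TOOLS:
        raise ValueError(f"not in the listed tools: {name}")
    return name


print(pnl_tool_name("account", "summary", series=True))
```

Checking against the listed names matters because the pattern is not complete: no series variant of the product summary appears above.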

Only use plugins from developers you trust. Anthropic does not control which tools developers make available and cannot verify that they will work as intended or that they won’t change.

Other plugins

Shopify

Build, manage, and analyze your Shopify store

By Shopify

Shopping by Supraise

Shop Amazon, Walmart, Target, Best Buy, and more in one place: compare prices, find gifts, and pay on Supraise.

By Supraise

Stripe

Payment processing and financial infrastructure tools

By Stripe

[Retiring] Intuit QuickBooks

Retiring January 2027. Send QuickBooks invoices, estimates, and payment links; get reports, bills, customers, leads, payroll, benchmarks, and loans. Move to Intuit QuickBooks to keep working in Claude.

By Intuit QuickBooks

Xero

Access your Xero financials from any conversation

By Xero Limited

Hostinger Connector

Manage your Hostinger services via Claude: deploy websites, launch eCommerce stores, configure domains and DNS, control VPS servers, run email marketing campaigns, and manage your subscriptions.

By Hostinger
