Helius

Build on Solana with Helius: live blockchain tools, expert coding patterns, and autonomous account signup

  • Installs: 674

Other plugins

Frontend Design

Frontend design skill for UI/UX implementation

Superpowers

Core skills library for Claude Code: test-driven development (TDD), debugging, collaboration patterns, and proven techniques

Code Review

Automated code review for pull requests using multiple specialized agents with confidence-based scoring
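
A minimal sketch of what confidence-based scoring across several agents can look like, not the plugin's own logic. The 0 to 100 scale and the threshold of 80 match the plugin's README. The Finding type, the one-finding-per-location rule, and the sample findings are all assumptions made for illustration.

```python
from dataclasses import dataclass


@dataclass(frozen=True)
class Finding:
    """Hypothetical record for one issue reported by one review agent."""
    agent: str
    location: str    # file and line, such as "app.py:10"
    message: str
    confidence: int  # 0 to 100 scale


THRESHOLD = 80  # the threshold given in the plugin's README


def filter_findings(findings, threshold=THRESHOLD):
    """Keep the most confident finding per location, then drop weak ones."""
    best = {}
    for finding in findings:
        current = best.get(finding.location)
        if current is None or finding.confidence > current.confidence:
            best[finding.location] = finding
    kept = [f for f in best.values() if f.confidence >= threshold]
    # Highest confidence first.
    return sorted(kept, key=lambda f: f.confidence, reverse=True)


# Hypothetical findings from three specialized agents.
sample = [
    Finding("security", "app.py:10", "Unescaped user input", 92),
    Finding("bugs", "app.py:10", "Input not validated", 85),
    Finding("style", "util.py:3", "Unclear variable name", 40),
    Finding("bugs", "db.py:7", "Connection never closed", 81),
]

report = filter_findings(sample)
for item in report:
    print(item.location, item.confidence, item.message)
```

Raising the threshold trades coverage for fewer false positives.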

Context7

Upstash Context7 MCP server for up-to-date documentation lookup. Connects to Context7's hosted remote MCP server (https://mcp.context7.com/mcp) to pull version-specific documentation and code examples directly from source repositories into your LLM context. No local Node.js or npx is required. Authenticate with Context7 when prompted.
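
A minimal sketch of why a hosted server needs no local runtime: the client entry holds only a URL, with no command to launch. Only the URL comes from the listing; the mcpServers layout, the "type" and "url" keys, the server name, and the helper function are assumptions, so check them against your MCP client's documentation.

```python
import json

CONTEXT7_URL = "https://mcp.context7.com/mcp"  # URL from the listing


def remote_server_config(name, url):
    """Hypothetical helper: build a client entry for a remote MCP server."""
    # Assumption: the client reads an "mcpServers" map whose remote entries
    # use "type" and "url" keys. No "command" key is set, so nothing is
    # launched locally.
    return {"mcpServers": {name: {"type": "http", "url": url}}}


# "context7" is an assumed server name.
config = remote_server_config("context7", CONTEXT7_URL)
print(json.dumps(config, indent=2))
```

The sketch stores no credentials, since authentication happens when Context7 prompts for it.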

Code Simplifier

Agent that simplifies and refines code for clarity, consistency, and maintainability while preserving functionality

Playwright

Browser automation and end-to-end testing MCP server by Microsoft. Enables Claude to interact with web pages, take screenshots, fill forms, click elements, and run automated browser tests.