Helix GenoSphere

Query human genomics & longitudinal clinical data

Bring Helix GenoSphere™, a growing clinico-genomic research dataset of more than 500,000 exome-sequenced participants with linked longitudinal electronic health record (EHR) data, directly into Claude. Query gene-level carrier counts and pathogenic variants, check whether target genes appear on curated panels, search standardized medical vocabularies (conditions, drugs, labs), and obtain privacy-protected patient counts for any concept. All responses are aggregated and statistically de-identified, with small groups suppressed to protect participant privacy. The result is a read-only window into population-scale genomics, with no SQL required.
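
To illustrate what suppressing small groups can mean in practice, here is a minimal sketch of threshold-based small-cell suppression. It is not Helix's method: the threshold of 11, the function name, the record layout, and the sample data are all hypothetical.

```python
from collections import Counter

# Assumption: the listing states no threshold; 11 is purely illustrative.
MIN_GROUP_SIZE = 11


def suppressed_counts(records, min_size=MIN_GROUP_SIZE):
    """Hypothetical helper: count distinct participants per concept.

    records is an iterable of (participant_id, concept) pairs.
    Groups smaller than min_size are reported as None instead of a number.
    """
    # Deduplicate so repeated records for one participant count only once.
    unique_pairs = set(records)
    counts = Counter(concept for _, concept in unique_pairs)
    return {c: (n if n >= min_size else None) for c, n in counts.items()}


# Synthetic data: 25 participants in concept_a, 3 in concept_b.
records = [(i, "concept_a") for i in range(25)]
records += [(i, "concept_b") for i in range(3)]
records.append((0, "concept_a"))  # repeated record for participant 0

result = suppressed_counts(records)
print(result["concept_a"])  # 25
print(result["concept_b"])  # None (group too small, suppressed)
```

Returning None rather than 0 keeps "too few to report" distinct from "no participants". A threshold alone is only one layer of protection, since subtracting overlapping counts can still reveal a small group.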

Tools

  • get_variant_frequency
  • check_gene_availability
  • get_dataset_overview
  • search_concepts
  • get_patient_count

Only use plugins from developers you trust. Anthropic does not control which tools developers make available and cannot verify that they will work as intended or that they won’t change.

Other plugins

PubMed

Search biomedical literature from PubMed

By Anthropic

athletedata

Connect Garmin, WHOOP, Oura, Apple Health and 40+ apps so Claude can analyse your training, sleep and HRV and send workouts straight to your watch.

By HealthspanOS AG

OpenAlex

Search 250M+ research papers, citations and authors

By OurResearch

Hevy

Hevy is a mobile app for tracking gym workouts. Analyse your workouts, build programs and save them to Hevy.

By Hevy Studios S.L.

Arca FDA, Trials & PubMed

Free biomedical research and regulatory intelligence: FDA guidance, warning letters, drug labels, device approvals & scientific literature, with original-source citations. No account needed.

By Arca

LatchBio

Analyze data and launch bioinformatics workflows

By LatchBio
