Hermoso

Work from inside Claude to research the ads already working in any market; report on your own ad accounts and website analytics; build and manage your own Meta, Google Ads, and TikTok campaigns; publish and schedule your own posts; run creator campaigns; put your own website live with your domain, email forwarding, and payments; and get that site found in search engines and AI answers. One plugin bundles seven Hermoso connections: Ad Research, Ads Reporting, Ads Manager, Social Scheduler, Creator Campaigns, Launch Your

Other plugins

Frontend Design

Frontend design skill for UI/UX implementation

Superpowers

Core skills library for Claude Code: TDD, debugging, collaboration patterns, and proven techniques

Code Review

Automated code review for pull requests using multiple specialized agents with confidence-based scoring
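
As a rough illustration of confidence-based scoring, here is a minimal sketch that merges findings from several agents and keeps only the high-confidence ones. The 0-100 scale and the default threshold of 80 match the plugin. The Finding type, the filter_findings helper, and the agent names are hypothetical, not the plugin's actual implementation.

```python
from dataclasses import dataclass


# Hypothetical record: one issue reported by one review agent.
@dataclass(frozen=True)
class Finding:
    agent: str
    location: str
    message: str
    confidence: int  # 0-100 confidence scale


def filter_findings(findings, threshold=80):
    """Hypothetical helper: deduplicate, drop low scores, sort by score."""
    best = {}
    for finding in findings:
        key = (finding.location, finding.message)
        # When agents report the same issue, keep the highest-scoring copy.
        if key not in best or finding.confidence > best[key].confidence:
            best[key] = finding
    kept = [f for f in best.values() if f.confidence >= threshold]
    return sorted(kept, key=lambda f: f.confidence, reverse=True)


# Made-up findings from hypothetical specialized agents.
sample = [
    Finding("bugs", "app.py:10", "possible None dereference", 85),
    Finding("history", "app.py:10", "possible None dereference", 92),
    Finding("style", "app.py:22", "variable name is unclear", 40),
    Finding("security", "db.py:5", "query built by string concatenation", 95),
]

for item in filter_findings(sample):
    print(item.confidence, item.location, item.message)
```

In a scheme like this, raising the threshold trades coverage for fewer false positives in the pull request comments.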

Context7

Upstash Context7 MCP server for up-to-date documentation lookup. Connects to Context7's hosted remote MCP server (https://mcp.context7.com/mcp) to pull version-specific documentation and code examples directly from source repositories into your LLM context. No local Node.js or npx is required. Authenticate with Context7 when prompted.
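
To show why no local runtime is needed, here is a minimal sketch of a client configuration entry for a remote MCP server: it holds only a URL, with no command to launch. The URL comes from the description above. The mcpServers / type / url layout, the server name "context7", and the remote_server_config helper are assumptions, so check your MCP client's documentation for its exact schema.

```python
import json


def remote_server_config(name, url):
    """Hypothetical helper: describe a hosted MCP server reached over HTTP."""
    # Assumed schema: a remote entry needs a transport type and a URL,
    # but no "command" field, since nothing is started on your machine.
    return {"mcpServers": {name: {"type": "http", "url": url}}}


config = remote_server_config("context7", "https://mcp.context7.com/mcp")
print(json.dumps(config, indent=2))
```

The sketch stores no credentials, on the assumption that authentication happens interactively when the client prompts for it.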

Code Simplifier

Agent that simplifies and refines code for clarity, consistency, and maintainability while preserving functionality

Playwright

Microsoft's MCP server for browser automation and end-to-end testing. Lets Claude interact with web pages (take screenshots, fill forms, click elements) and run automated browser testing workflows.
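
MCP clients invoke server tools with JSON-RPC 2.0 "tools/call" requests, so a browser workflow can be pictured as a sequence of such calls. The minimal sketch below only builds the messages and does not send them. The tool names, their arguments, the example URL, and the build_tool_calls helper are assumptions; a server's real tool names come from its "tools/list" response.

```python
import json


def build_tool_calls(steps):
    """Hypothetical helper: turn (tool, arguments) pairs into MCP requests."""
    return [
        {
            "jsonrpc": "2.0",
            "id": request_id,  # unique id used to match each response
            "method": "tools/call",
            "params": {"name": tool, "arguments": arguments},
        }
        for request_id, (tool, arguments) in enumerate(steps, start=1)
    ]


# Assumed tool names and arguments: open a page, then capture it.
workflow = [
    ("browser_navigate", {"url": "https://example.com"}),
    ("browser_take_screenshot", {}),
]

for request in build_tool_calls(workflow):
    print(json.dumps(request))
```

In practice each step would wait for the previous response, because later actions such as clicking or filling a form depend on what the page returned.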