Hermoso Ad Research

Research the ads and posts already working in any market: find a brand's competitors; read their running ads in the Meta, Google and LinkedIn ad libraries; search organic posts on TikTok, Instagram, YouTube, Reddit and Threads; break down a video ad; and check ad copy against Meta's advertising standards. The plugin is read-only. Competitor lists, teardowns, research summaries, video breakdowns and policy verdicts are written by an AI model run by Hermoso AI. Requires a Hermoso account (free to start).

Other plugins

Frontend Design

Frontend design skill for UI/UX implementation

Superpowers

Core skills library for Claude Code: TDD, debugging, collaboration patterns, and proven techniques

Code Review

Automated code review for pull requests using multiple specialized agents with confidence-based scoring

Context7

Upstash Context7 MCP server for up-to-date documentation lookup. Connects to Context7's hosted remote MCP server (https://mcp.context7.com/mcp) to pull version-specific documentation and code examples directly from source repositories into your LLM context. No local Node.js or npx is required. Authenticate with Context7 when prompted.

Code Simplifier

Agent that simplifies and refines code for clarity, consistency, and maintainability while preserving functionality

Playwright

Browser automation and end-to-end testing MCP server by Microsoft. Enables Claude to interact with web pages, take screenshots, fill forms, click elements, and perform automated browser testing workflows.
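Context7 and Playwright are both MCP servers, but the Context7 listing notes that its server is hosted and needs no local Node.js or npx. A minimal sketch of that difference follows. Only the Context7 URL comes from the listing. The `mcpServers` layout (in the style of a Claude Code `.mcp.json` file), the npx launch command for Playwright, and the `needs_node` helper are assumptions for illustration, not the configuration these plugins necessarily ship.

```python
import json

# Assumption: a .mcp.json-style layout keyed by server name.
config = {
    "mcpServers": {
        # Hosted server: the client only needs the URL from the listing.
        "context7": {"type": "http", "url": "https://mcp.context7.com/mcp"},
        # Assumption: Playwright is started as a local process through npx.
        "playwright": {"command": "npx", "args": ["@playwright/mcp@latest"]},
    }
}


def needs_node(server: dict) -> bool:
    """Hypothetical helper: True if the entry launches node or npx locally."""
    return server.get("command") in {"node", "npx"}


# Names of the entries that would require a local Node.js install.
local_node_servers = [
    name for name, server in config["mcpServers"].items() if needs_node(server)
]

print(json.dumps(config, indent=2))
print(local_node_servers)  # ['playwright']
```

Under these assumptions, the hosted entry has no command to run, so the remaining setup step is authenticating with Context7 when prompted.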