Hermoso Ads Reporting

Ad reports and website analytics in one answer: read campaign and ad performance from your own connected ad accounts (Meta, Google Ads, LinkedIn, TikTok, Microsoft Advertising, Reddit, Pinterest, X and ChatGPT Ads) and your website traffic (Google Analytics 4 and Search Console), and see what to scale, pause or fix. Read-only. Requires a Hermoso account (free to start).

  • Developer tier: Verified (verified plugins come from developers whose identity Anthropic has verified)
  • Made by: Hermoso AI
  • Categories: Marketing, APIs, Websites

What’s included

  • Hermoso Ads Reporting: Connects to app.hermoso.ai

  • ads-report: Pull one honest performance report across the user's own connected ad accounts with Hermoso: Meta, Google Ads, LinkedIn, TikTok, Microsoft Advertising, Reddit, Pinterest, X and ChatGPT Ads, side by si…
  • campaign-analyst: Read a paid-ads account like an analyst with Hermoso: turn the last 14 days of campaign results from the user's connected ad accounts into what to scale, what to pause, what to fix and what to test ne…
  • site-analytics: Read the user's website analytics with Hermoso: Google Analytics 4 traffic and conversions by source, campaign and landing page, Google Search Console queries and pages, and Keyword Planner search vol…

Other plugins

Shopify

Build, manage, and analyze your Shopify store

HubSpot

Auto-connect

CRM context for every answer, insight, and action

Firecrawl

Search and extract web data

Metricool Social Media Management

Schedule posts, analyze, and manage social media with AI

Windsor.ai

Instagram, Meta Ads, Google Ads, Google Analytics, Google Search Console, Google Business Profile, YouTube, TikTok, LinkedIn & 350+ sources. Report on them and manage ads and posts.

Small Business

Pre-built workflows to help you run and grow your small business. Supports most of the tools you already use. You approve every step that touches money or customers. Install it, then ask Claude to help you get onboarded.
