Hermoso Creators & Affiliates

Influencer marketing, UGC campaigns and affiliate programs. Creator campaigns pay creators for posts: per 1,000 verified views, per approved post or from a pool. Affiliate programs pay commission on sales: anyone can apply on a public page, each approved affiliate gets a code and a tracked link, and commission can continue on a customer's later payments for up to 60 months. Find creators who post about your niche, listed alphabetically with their public counts and no rating, and keep a shortlist.

What’s included

  • Hermoso Creator Campaigns: Connects to app.hermoso.ai

  • find-creators: Find creators for a brand with Hermoso: search organic TikTok, Instagram Reels and YouTube for a niche, list the creators who post about it alphabetically with their public counts (posts found, median…
  • review-campaign-posts: Review what creators submitted to a Hermoso creator campaign: the creators waiting to join, the posts waiting for a decision with the views, likes and comments each platform reports, how many captions…
  • run-creator-campaign: Set up and run a creator campaign with Hermoso, where the brand pays creators for posts about it: write the brief, pick the payout model (per 1,000 verified views, per approved post, or a pool), creat…

monday.com

Auto-connect

monday.com project management & CRM for projects, tasks, portfolios, boards, workflows, milestones, dependencies, forms, dashboards, cross-project portfolio status, and critical paths.

Small Business

Pre-built workflows to help you run and grow your small business. Supports most of the tools you already use. You approve every step that touches money or customers. Install it, then ask Claude to help you get onboarded.

Google Drive

Search, read, and upload files instantly

Microsoft 365

Access SharePoint, OneDrive, Outlook, and Teams directly in Claude

Slack

Auto-connect

Send messages, create canvases, and fetch Slack data

Notion

Auto-connect

Connect your Notion workspace to search, update, and power workflows across tools
