Hermoso SEO & AI Search

Get your website found in search engines and named in AI answers, all from Claude. See whether AI assistants name, cite or recommend your brand for the questions your buyers ask. Audit any page for search and AI answers, write llms.txt and structured data, and research keywords. Write briefs and blog posts, publish them, and submit pages to Google, Bing and IndexNow. Every publish and change is previewed first and runs only after you approve it. Briefs, post drafts and the llms.txt
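
To make the preview-then-approve flow concrete, here is a minimal sketch of how an IndexNow submission could be gated on approval. It is an illustration, not the plugin's own code. The function names, the approve callback, the example.com URL and the key are hypothetical. The endpoint and the host, key and urlList fields are assumed from the public IndexNow protocol.

```python
import json
from urllib.parse import urlparse
from urllib.request import Request, urlopen

# Assumption: the shared endpoint of the public IndexNow protocol.
INDEXNOW_ENDPOINT = "https://api.indexnow.org/indexnow"


def build_payload(urls, key):
    """Hypothetical helper: build the JSON body for a batch of URLs on one host."""
    hosts = {urlparse(url).netloc for url in urls}
    if len(hosts) != 1:
        raise ValueError("all URLs in a batch must share one host")
    return {"host": hosts.pop(), "key": key, "urlList": list(urls)}


def post_to_indexnow(payload):
    """Hypothetical helper: POST the payload and return the HTTP status code."""
    request = Request(
        INDEXNOW_ENDPOINT,
        data=json.dumps(payload).encode("utf-8"),
        headers={"Content-Type": "application/json; charset=utf-8"},
        method="POST",
    )
    with urlopen(request, timeout=10) as response:
        return response.status


def preview_then_submit(urls, key, approve, send=post_to_indexnow):
    """Show the exact payload to approve(); send it only if approve() says yes."""
    payload = build_payload(urls, key)
    preview = json.dumps(payload, indent=2)
    if not approve(preview):
        return None  # declined: nothing is sent
    return send(payload)


# Hypothetical URL and key. The preview is declined, so no request is made.
result = preview_then_submit(
    ["https://example.com/blog/new-post"],
    key="example-key-1234",
    approve=lambda preview: False,
)
print(result)  # prints None
```

The preview is serialized from the same payload object that is later sent, so the data you approve is the data that goes out.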

Other plugins

Frontend Design

Frontend design skill for UI/UX implementation

Superpowers

Core skills library for Claude Code: TDD, debugging, collaboration patterns, and proven techniques

Code Review

Automated code review for pull requests using multiple specialized agents with confidence-based scoring

Context7

Upstash Context7 MCP server for up-to-date documentation lookup. Connects to Context7's hosted remote MCP server (https://mcp.context7.com/mcp), so no local Node.js or npx is required, and pulls version-specific documentation and code examples directly from source repositories into your LLM context. Authenticate with Context7 when prompted.

Code Simplifier

Agent that simplifies and refines code for clarity, consistency, and maintainability while preserving functionality

Playwright

Browser automation and end-to-end testing MCP server by Microsoft. Enables Claude to interact with web pages, take screenshots, fill forms, click elements, and perform automated browser testing workflows.
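
The Context7 entry describes a hosted remote MCP server, which a client reaches by URL instead of launching a local process. Here is a minimal sketch of what such a client entry might look like. Only the URL comes from the listing. The mcpServers, type and url keys are an assumed config layout that may differ by client, and the helper and server names are hypothetical.

```python
import json


def add_remote_server(config, name, url):
    """Hypothetical helper: return a copy of config with a remote MCP server added."""
    servers = dict(config.get("mcpServers", {}))  # copy so the input is unchanged
    # Assumption: the client describes a remote server with "type" and "url" keys.
    servers[name] = {"type": "http", "url": url}
    return {**config, "mcpServers": servers}


# The URL comes from the Context7 listing; the name "context7" is illustrative.
config = add_remote_server({}, "context7", "https://mcp.context7.com/mcp")
print(json.dumps(config, indent=2))
```

The entry holds a URL and no command to run, which matches the listing's point that no local Node.js or npx is required.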