Hermoso Social Scheduler

Publish and schedule your own posts to your own connected accounts, see what is queued, and see which posts performed well. Supported channels are Facebook, Instagram, Threads, X, LinkedIn, Pinterest, Bluesky, Telegram, YouTube and TikTok, plus Google Business Profile, WordPress, Webflow, Wix, a Shopify blog, Slack, Discord and Whop where connected. Each post or change is shown as a preview and runs only after you approve it. When you ask Hermoso to adapt one caption to each channel, the adapted versions are written by an AI model.
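
The preview-then-approve flow can be pictured with a minimal sketch. It is not Hermoso's code or API: Draft, Scheduler and the approve callback are all hypothetical names used only to show how an approval step can gate what reaches the queue.

```python
from dataclasses import dataclass, field
from typing import Callable, List


@dataclass
class Draft:
    """Hypothetical post aimed at one connected channel."""
    channel: str
    caption: str


@dataclass
class Scheduler:
    """Hypothetical scheduler that queues a draft only after approval."""
    queue: List[Draft] = field(default_factory=list)

    def preview(self, draft: Draft) -> str:
        return f"{draft.channel}: {draft.caption}"

    def submit(self, draft: Draft, approve: Callable[[str], bool]) -> bool:
        # The draft is queued only if the approver accepts its preview.
        if not approve(self.preview(draft)):
            return False
        self.queue.append(draft)
        return True


scheduler = Scheduler()
drafts = [
    Draft("LinkedIn", "Our spring release is out."),
    Draft("Bluesky", "Spring release: out now!"),
]
for draft in drafts:
    # Stand-in for the user: accept only the LinkedIn preview.
    scheduler.submit(draft, lambda text: text.startswith("LinkedIn"))
```

Because submit is the only method here that adds to the queue, a rejected preview leaves nothing scheduled.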

Other plugins

Frontend Design

Frontend design skill for UI/UX implementation.

Superpowers

Core skills library for Claude Code: TDD, debugging, collaboration patterns, and proven techniques.

Code Review

Automated code review for pull requests, using multiple specialized agents and confidence-based scoring.
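
Confidence-based scoring is sketched here: take findings from several agents and keep only those at or above a cutoff. The 0 to 100 scale and the default threshold of 80 match the plugin's description; the Finding fields and the sample findings are for illustration, not the plugin's actual code.

```python
from dataclasses import dataclass
from typing import List


@dataclass(frozen=True)
class Finding:
    """Hypothetical review comment produced by one agent."""
    agent: str
    path: str
    line: int
    message: str
    confidence: int  # scale: 0 to 100


def filter_findings(findings: List[Finding], threshold: int = 80) -> List[Finding]:
    """Drop low-confidence findings, sort highest first."""
    # The plugin's default threshold is 80.
    kept = [f for f in findings if f.confidence >= threshold]
    return sorted(kept, key=lambda f: f.confidence, reverse=True)


# Made-up sample findings.
reports = [
    Finding("bugs", "app.py", 10, "possible None access", 70),
    Finding("history", "app.py", 10, "possible None access", 90),
    Finding("style", "util.py", 3, "unclear name", 40),
]
posted = filter_findings(reports)
```

Raising the threshold in this sketch yields fewer comments at the risk of hiding real issues; lowering it does the reverse.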

Context7

Upstash Context7 MCP server for up-to-date documentation lookup. Connects to Context7's hosted remote MCP server (https://mcp.context7.com/mcp) to pull version-specific documentation and code examples directly from source repositories into your LLM context. No local Node.js or npx is required. Authenticate with Context7 when prompted.
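
To show why no local runtime is needed, this sketch builds a client configuration entry that holds only a URL rather than a command to launch. The URL comes from the listing; the mcpServers, type and url keys, the server name context7 and the remote_server_config helper are assumptions, so check your MCP client's documentation for the exact schema.

```python
import json


def remote_server_config(name: str, url: str) -> dict:
    """Hypothetical helper: describe a remote MCP server reached over HTTP."""
    # Assumed schema: a remote entry carries a URL and no local command.
    return {"mcpServers": {name: {"type": "http", "url": url}}}


config = remote_server_config("context7", "https://mcp.context7.com/mcp")
print(json.dumps(config, indent=2))
```

The entry stores no credentials, in keeping with authenticating when prompted.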

Code Simplifier

Agent that simplifies and refines code for clarity, consistency, and maintainability while preserving functionality.

Playwright

Microsoft's MCP server for browser automation and end-to-end testing. Lets Claude interact with web pages, take screenshots, fill forms, click elements, and run automated browser-testing workflows.
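
MCP clients invoke server tools with JSON-RPC 2.0 tools/call requests, so a browser workflow amounts to a sequence of such messages. This minimal sketch only builds the messages and sends nothing. The tool names browser_navigate and browser_take_screenshot, their arguments, the example URL and the tool_call helper are assumptions; the server's tools/list response gives the real names and schemas.

```python
import itertools
import json

_request_ids = itertools.count(1)  # each request gets a distinct id


def tool_call(name: str, arguments: dict) -> dict:
    """Hypothetical helper: build one MCP tools/call request."""
    return {
        "jsonrpc": "2.0",
        "id": next(_request_ids),
        "method": "tools/call",
        "params": {"name": name, "arguments": arguments},
    }


# Assumed tool names and arguments: open a page, then capture it.
steps = [
    tool_call("browser_navigate", {"url": "https://example.com"}),
    tool_call("browser_take_screenshot", {}),
]
for step in steps:
    print(json.dumps(step))
```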