Hevy

Hevy is a mobile app for tracking gym workouts. Analyse your workouts, build programs and save them to Hevy.

The Hevy app lets you log exercises, sets, reps, and weights; build workout routines; and track your progress over time.

With Hevy in Claude, you can ask Claude to build routines and training programs and save them directly to your Hevy account (e.g. "Build me a 4-day split to get jacked this summer in Hevy"). You can also ask Claude to analyse your workout history and give you personalised feedback (e.g. "Based on my past 20 workouts on Hevy, what tips can you give me to improve?").

Tools

  • get_user_preferences
  • get_user_workouts
  • get_user_routines
  • get_hevy_routine_folders
  • create_hevy_plan
  • create_hevy_routine
  • create_hevy_routine_folder
  • create_custom_exercise
  • update_hevy_routine
  • search_hevy_exercises
  • render_hevy_plan
  • render_hevy_routine
  • render_hevy_workouts

Only use plugins from developers you trust. Anthropic does not control which tools developers make available and cannot verify that they will work as intended or that they won’t change.

Other plugins

Notion

Auto-connect

Connect your Notion workspace to search and update it and to power workflows across tools.

By Notion

Wispr Flow

Auto-connect

Your meetings, notes, and tasks from Wispr Flow, now available as native context for Claude.

By Wispr Flow

Google Cloud BigQuery

BigQuery: advanced analytical insights for agents.

By Google

Atlassian

Auto-connect

Search, read and update Jira, Confluence, Bitbucket, Loom and other Atlassian apps with your existing Atlassian permissions.

By Atlassian

Supabase

Auto-connect

Manage databases, authentication, and storage.

By Supabase

HubSpot

Auto-connect

CRM context for every answer, insight, and action.

By HubSpot
