Hex

Answer questions with the Hex agent

Connect to your Hex workspace to get data insights directly in Claude. Find Hex projects and answer questions with the Hex agent.

Tools

  • search_projects
  • create_thread
  • get_thread
  • continue_thread

Only use plugins from developers you trust. Anthropic does not control which tools developers make available and cannot verify that they will work as intended or that they won’t change.

Other plugins

Google Cloud BigQuery

BigQuery: Advanced analytical insights for agents

By Google

athletedata

Connect Garmin, WHOOP, Oura, Apple Health and 40+ apps so Claude can analyse your training, sleep and heart rate variability (HRV), and send workouts straight to your watch.

By HealthspanOS AG

Snowflake

Retrieve both structured and unstructured data

By Snowflake

Jotform

Create forms, surveys and quizzes, and analyze submissions

By Jotform

Tally

Create beautiful forms

By Tally Forms

OpenAlex

Search 250M+ research papers, citations and authors

By OurResearch
