Highspot by Seismic

Search, share content, and take action to win deals

Search for content, get answers, see analytics, and take action with personalized guidance from Highspot by Seismic.

Embed Highspot by Seismic tools, insights, and agents directly in your sellers' AI workflows to accelerate sales velocity, increase productivity, and win more deals. Highspot is part of Seismic, the Go-To-Market Performance company.

Tools

  • search_content
  • get_content_answer
  • get_deal_answer
  • lookup_deal
  • get_content_recommendations
  • get_item_content
  • generate_pitch
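
As a rough illustration of how a client might invoke one of these tools, here is a minimal sketch that builds a request by tool name. It assumes the plugin exposes its tools over the Model Context Protocol (MCP), where a call is a JSON-RPC 2.0 message with the method tools/call. Only the tool names come from this listing; the build_tool_call helper is hypothetical, and the arguments are left empty, since the listing does not give each tool's input schema.

```python
import json

# Tool names as they appear in the listing.
LISTED_TOOLS = {
    "search_content",
    "get_content_answer",
    "get_deal_answer",
    "lookup_deal",
    "get_content_recommendations",
    "get_item_content",
    "generate_pitch",
}


def build_tool_call(request_id, name, arguments):
    """Hypothetical helper: serialize a request for one listed tool.

    Assumption: the plugin speaks MCP, so the request is a JSON-RPC 2.0
    message whose method is "tools/call".
    """
    # Reject names that are not in the listing before anything is sent.
    if name not in LISTED_TOOLS:
        raise ValueError(f"unknown tool: {name}")
    return json.dumps({
        "jsonrpc": "2.0",
        "id": request_id,
        "method": "tools/call",
        "params": {"name": name, "arguments": arguments},
    })


# Arguments are left empty; fill them in from the tool's input schema.
request = build_tool_call(1, "search_content", {})
print(request)
```

Under the same MCP assumption, a client would read each tool's actual input schema from the server's tools/list response rather than hard-coding argument names.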

Only use plugins from developers you trust. Anthropic does not control which tools developers make available and cannot verify that they will work as intended or that they won’t change.

Google Drive

Search, read, and upload files instantly

By Google

Microsoft 365

Access SharePoint, OneDrive, Outlook, and Teams directly in Claude

By Anthropic

Slack

Auto-connect

Send messages, create canvases, and fetch Slack data

By Slack

Notion

Auto-connect

Connect your Notion workspace to search, update, and power workflows across tools

By Notion

Atlassian

Auto-connect

Search, read, and update Jira, Confluence, Bitbucket, Loom, and other Atlassian apps with your existing Atlassian permissions

By Atlassian

HubSpot

Auto-connect

CRM context for every answer, insight, and action

By HubSpot
