HireOtto Marketing Skills

Marketing workflows for Google Ads, LinkedIn Ads, GA4, Search Console and Google Tag Manager. Review campaign performance, budget pacing, account health, organic rankings and conversion tracking with live authorized data through HireOtto's hosted MCP connectors. Includes nine marketing skills.

  • Developer tier: Verified (verified plugins come from developers whose identity Anthropic has verified)
  • Made by: HireOtto
  • Categories: Marketing, APIs

What’s included

  • HireOtto GA4: Connects to ga4.hireotto.com
  • HireOtto Google Ads: Connects to googleads.hireotto.com
  • HireOtto LinkedIn Ads: Connects to linkedinads.hireotto.com
  • HireOtto Tag Manager: Connects to tagmanager.hireotto.com

  • conversion-tracking-validator: Validate conversion measurement health, compare activity and investigate regressions across relevant available GA4, Google Ads and GTM connections. Works with any one or combination of those servers;…
  • ga4-performance-review: Review GA4 website and marketing performance across comparable periods, identify acquisition and conversion changes, and investigate meaningful drivers using native batch reporting. Use for weekly or…
  • google-ads-account-health: Audit Google Ads account structure, campaign settings, Quality Score, match types, negative keywords, geography, device performance and Search visibility.
  • google-ads-daily-ops: Check Google Ads delivery interruptions, spend changes, serving diagnostics and shared-budget pacing for daily or short-period operational reviews.
  • google-ads-weekly-optimization: Review mature Google Ads performance, search terms, keyword and ad opportunities, Search visibility and prioritized optimization candidates.
  • gtm-tracking-implementation: Plan and implement requested tracking changes in an explicit unpublished GTM workspace using native entity tools, existing configuration, dependency-aware validation and read-back. Use for creating or…
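
Two checks named above, shared-budget pacing (google-ads-daily-ops) and comparison across comparable periods (ga4-performance-review), come down to simple arithmetic. This is a minimal sketch of that arithmetic, not HireOtto's implementation. It assumes straight-line pacing against a daily budget and a 20% change threshold; the function names, campaign names and all figures are hypothetical.

```python
def pacing_ratio(campaign_spend, daily_budget, days_elapsed):
    """Hypothetical helper: spend on a shared budget versus expected spend."""
    # Assumption: spend is expected to accrue evenly, one daily budget per day.
    expected = daily_budget * days_elapsed
    # Campaigns on a shared budget are paced together, so their spend is summed.
    return sum(campaign_spend.values()) / expected


def flag_changes(current, previous, threshold=0.2):
    """Hypothetical helper: metrics whose relative change meets the threshold."""
    # Assumption: the 20% default threshold is illustrative only.
    flagged = {}
    for metric, before in previous.items():
        # Skip metrics with a zero baseline or no value in the current period.
        if before == 0 or metric not in current:
            continue
        change = (current[metric] - before) / before
        if abs(change) >= threshold:
            flagged[metric] = change
    return flagged


# Made-up figures for illustration.
spend = {"brand": 900.0, "generic": 750.0}
ratio = pacing_ratio(spend, daily_budget=100.0, days_elapsed=15)
print(f"{ratio:.2f}")  # prints 1.10

changes = flag_changes(
    current={"sessions": 1050, "conversions": 35},
    previous={"sessions": 1000, "conversions": 50},
)
print(changes)  # prints {'conversions': -0.3}
```

A ratio above 1 means the shared budget is spending ahead of the straight-line plan. In the second check, conversions fall 30% while sessions barely move, the kind of gap that could prompt a look at conversion tracking. The comparison is only meaningful when both periods have the same length and weekday mix.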

Other plugins

Metricool Social Media Management

Schedule posts, and analyze and manage social media, with AI.

Windsor.ai

Report on Instagram, Meta Ads, Google Ads, Google Analytics, Google Search Console, Google Business Profile, YouTube, TikTok, LinkedIn and 350+ sources, and manage ads and posts.

Small Business

Pre-built small business workflows to help you run and grow your business. Supports a majority of the tools you already use. You approve every step that touches money or customers. Install and then ask Claude to help you get onboarded.

Windsor.ai for Social Media

Analyze and post organic social content across Instagram, Facebook, TikTok, YouTube, LinkedIn, Threads and Google Business Profile. Reply to comments and reviews, update videos and listings.

Windsor.ai Ads and Marketing Data

Analyze Instagram, Meta Ads (Facebook Ads), Google Ads, Google Analytics 4, YouTube, Search Console, TikTok, Google Business Profile and Facebook Pages in Claude, Cowork and Claude Code through Windsor.ai, along with LinkedIn, Shopify, Google Merchant Center, Amazon, Threads, Microsoft Ads, GoHighLevel, HubSpot, Salesforce, Stripe and the rest of Windsor.ai's 350+ sources, and make changes on many of them. Report on campaigns, keywords, search terms, quality score, impression share, ROAS and

Adspirer

Cross-platform ad management for Google Ads, Meta Ads, TikTok Ads, and LinkedIn Ads. 91 tools for keyword research, campaign creation, performance analysis, and budget optimization.
