Hive

Manage projects, tasks, approvals, resources, and customer work in Hive.

Connect Claude to your Hive workspace to find and update projects, actions, comments, approvals, goals, resources, timesheets, CRM records, and more. Hive respects your existing workspace permissions and authenticates through your Hive account. Use it to answer questions about current work, create or update records, and move workflows forward without switching tools.

Tools

  • accountActivityFeed
  • accountManagementStatus
  • activateFinanceRetainerAgreement
  • activateFinanceSourceConnection
  • activateSequenceVersion
  • addActionActualTime
  • addCampaignCrmColumn
  • addCampaignDeckColumn
  • addCampaignResearchColumn
  • addCreatorComment
  • addDashboardTab
  • addExpenseLine
  • addFilesToFileLibrary
  • addFinanceRecordNote
  • addJournalLine
  • addPostCommentReaction
  • addPostReaction
  • addProjectBudget
  • addProjectOwner
  • addPurchaseOrderLine
  • addStatusToProjectView
  • addWorksheetLine
  • adjustWorksheetLine
  • aggregateRecords

Only use plugins from developers you trust. Anthropic does not control which tools developers make available and cannot verify that they will work as intended or that they won’t change.

Other plugins

Notion

Auto-connect

Connect your Notion workspace to search, update, and power workflows across tools

By Notion

HubSpot

Auto-connect

CRM context for every answer, insight, and action

By HubSpot

ClickUp

Auto-connect

Project management & collaboration for teams & agents

By ClickUp

Wispr Flow

Auto-connect

Your meetings, notes, and tasks from Wispr Flow, now available as native context for Claude.

By Wispr Flow

Google Cloud BigQuery

BigQuery: Advanced analytical insights for agents

By Google

Gmail

Draft replies, summarize threads, and search your inbox

By Google
