Honeybadger

Investigate production errors, query logs, and manage dashboards and alarms from your AI assistant

Honeybadger's official MCP server gives your AI assistant the production context it needs to debug issues. Search errors, inspect stack traces, identify affected users, query logs and events with BadgerQL, and manage dashboards, alarms, and check-ins. Grant read-only or read/write access to your account.
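
To give a rough idea of what happens when an assistant looks up an error, here is a minimal sketch of the JSON-RPC 2.0 `tools/call` message that an MCP client sends to invoke a tool. The tool name `get_fault` comes from this listing. The helper `build_tool_call` is hypothetical, and the tool's arguments are left blank here.

```python
import json


def build_tool_call(request_id: int, tool: str, arguments: dict) -> str:
    """Hypothetical helper: serialize an MCP tools/call request as JSON."""
    return json.dumps({
        "jsonrpc": "2.0",
        "id": request_id,  # lets the client match the response to this request
        "method": "tools/call",
        "params": {"name": tool, "arguments": arguments},
    })


# Fill in the arguments from the tool's input schema.
message = build_tool_call(1, "get_fault", {})
print(message)
```

In practice the assistant's MCP client builds and sends this message for you, using the input schema the server reports for each tool through `tools/list`.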

Tools

  • create_alarm
  • create_check_in
  • create_dashboard
  • create_fault_comment
  • create_ingestion_key
  • create_integration
  • create_project
  • create_site
  • delete_alarm
  • delete_check_in
  • delete_dashboard
  • delete_fault_comment
  • delete_ingestion_key
  • delete_integration
  • delete_project
  • delete_site
  • get_alarm
  • get_alarm_history
  • get_check_in
  • get_dashboard
  • get_deploy
  • get_fault
  • get_fault_comment
  • get_fault_counts

Only use plugins from developers you trust. Anthropic does not control which tools developers make available and cannot verify that they will work as intended or that they won’t change.

Other plugins

Supabase

Auto-connect

Manage databases, authentication, and storage

By Supabase

Cloudflare

Build websites and applications, and manage your Cloudflare account

By Cloudflare

Google Cloud BigQuery

BigQuery: Advanced analytical insights for agents

By Google

Notion

Auto-connect

Connect your Notion workspace to search, update, and power workflows across tools

By Notion

Atlassian

Auto-connect

Search, read, and update Jira, Confluence, Bitbucket, Loom, and other Atlassian apps with your existing Atlassian permissions

By Atlassian

Vercel

Auto-connect

Analyze, debug, and manage projects and deployments

By Vercel
