Honeycomb

Skills, agents, and workflows for Honeycomb observability: query patterns, production investigations, SLOs, OpenTelemetry instrumentation, and Beeline migration. Designed to complement the Honeycomb MCP server.

What’s included

Skills

  • beeline-migration: Migrating from Honeycomb Beelines (End of Life) to OpenTelemetry. Trigger phrases: "migrate from Beelines", "upgrade from Beeline to OpenTelemetry", "migrate to OTel", "replace Beelines", "Beeline end…
  • create-honeycomb-board: Design and create a Honeycomb board (dashboard) with queries and SLOs. Trigger phrases: "make a board", "build a dashboard", "create a Honeycomb board", "make a dashboard in Honeycomb", "set up a boar…
  • metrics-queries: Querying OpenTelemetry metrics datasets in Honeycomb, whose rules differ from trace/event datasets: bare COUNT, RATE_SUM, RATE_AVG, RATE_MAX and CONCURRENCY are forbidden, temporal aggregation is auto…
  • observability-fundamentals: First principles of observability: wide events, high cardinality, the core analysis loop, events vs metrics vs logs, and how instrumentation connects to debugging. Trigger phrases: "what is observabil…
  • otel-genai-instrumentation: Instrumenting GenAI/LLM applications with OpenTelemetry for Honeycomb, including content capture and agent failure detection. Trigger phrases: "instrument my GenAI app", "add tracing to LLM calls", "t…
  • otel-instrumentation: OpenTelemetry SDK setup, custom instrumentation, and sending data to Honeycomb. Trigger phrases: "instrument my app", "add tracing", "set up OpenTelemetry", "configure OTel", "add custom spans", "add…
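
The metrics-queries rule about forbidden operations can be sketched as a small pre-flight check. This is a minimal illustration, not the skill's own logic: the Calculation type, the forbidden_calculations helper, and the column names are hypothetical, and it assumes "bare" applies only to COUNT and means a COUNT with no column.

```python
from typing import Iterable, List, NamedTuple, Optional


class Calculation(NamedTuple):
    """Hypothetical stand-in for one calculation in a query."""
    op: str
    column: Optional[str] = None


# Operations the listing names as forbidden on metrics datasets.
FORBIDDEN_OPS = frozenset({"RATE_SUM", "RATE_AVG", "RATE_MAX", "CONCURRENCY"})


def forbidden_calculations(calcs: Iterable[Calculation]) -> List[Calculation]:
    """Hypothetical helper: return the calculations that break the listed rule."""
    rejected = []
    for calc in calcs:
        op = calc.op.upper()
        # Assumption: "bare COUNT" means COUNT with no column attached.
        is_bare_count = op == "COUNT" and calc.column is None
        if is_bare_count or op in FORBIDDEN_OPS:
            rejected.append(calc)
    return rejected


# Hypothetical column names, for illustration only.
query = [
    Calculation("COUNT"),
    Calculation("AVG", "cpu.utilization"),
    Calculation("RATE_SUM", "http.requests"),
]
print([c.op for c in forbidden_calculations(query)])  # ['COUNT', 'RATE_SUM']
```

An empty result means only that this one rule passed; metrics datasets may impose other constraints that the check does not cover.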

Commands

  • /honeycomb-setup: Set up the Honeycomb MCP server connection for Claude Code

Agents

  • honeycomb-investigator: Use this agent when the user needs an autonomous, multi-step investigation of a production issue using Honeycomb. Example context: the user received a PagerDuty alert about high latency…
  • instrumentation-advisor: Use this agent when the user wants to improve their application's observability by analyzing their codebase against what Honeycomb actually receives. This agent autonomously scans code, queries Honeyc…

Hooks

  • PostToolUse: Runs after a tool call
  • PreToolUse: Runs before a tool call
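
The ordering of these two hooks around a tool call can be sketched as follows. This shows sequencing only: run_tool, its callback signatures, and the echo tool are hypothetical, and the listing does not say what this plugin's hooks do when they fire.

```python
from typing import Any, Callable, Dict, List, Sequence


def run_tool(
    name: str,
    args: Dict[str, Any],
    tool: Callable[..., Any],
    pre_hooks: Sequence[Callable[..., None]] = (),
    post_hooks: Sequence[Callable[..., None]] = (),
) -> Any:
    """Hypothetical runner; the hook signatures below are assumptions."""
    for hook in pre_hooks:  # PreToolUse stage: the tool has not run yet
        hook(name, args)
    result = tool(**args)
    for hook in post_hooks:  # PostToolUse stage: the result is available
        hook(name, args, result)
    return result


log: List[str] = []


def echo(text: str) -> str:
    """Hypothetical tool that records its call and returns its input."""
    log.append(f"tool:{text}")
    return text


result = run_tool(
    "echo",
    {"text": "hi"},
    echo,
    pre_hooks=[lambda name, args: log.append(f"pre:{name}")],
    post_hooks=[lambda name, args, res: log.append(f"post:{name}")],
)
print(log)  # ['pre:echo', 'tool:hi', 'post:echo']
```

In this sketch, a pre hook sees only the inputs, while a post hook also sees the result.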

Other plugins

Superpowers

Core skills library for Claude Code: TDD, debugging, collaboration patterns, and proven techniques

Supabase

Auto-connect

Manage databases, authentication, and storage

Vercel

Auto-connect

Analyze, debug, and manage projects and deployments

Playwright

Browser automation and end-to-end testing MCP server by Microsoft. Enables Claude to interact with web pages, take screenshots, fill forms, click elements, and perform automated browser testing workflows.

Cloudflare

Build websites and applications, and manage your Cloudflare account

Datadog

Auto-connect

Debug and resolve issues using Datadog telemetry
