Honeycomb

Query and explore observability data and SLOs

Query and explore the observability data in your honeycomb.io account, whether it comes from OpenTelemetry or dozens of other sources.

Tools

  • feedback
  • get_dataset
  • get_dataset_columns
  • get_environment
  • get_query_history
  • get_slos
  • get_team_info
  • get_trace
  • get_triggers
  • list_datasets
  • list_environments
  • run_unsaved_query
  • search_columns
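
To give a sense of how a client might address these tools, here is a minimal sketch, assuming the plugin exposes them over the Model Context Protocol (MCP), which invokes a tool with a JSON-RPC 2.0 "tools/call" request. The tool names come from the list above. The MCP transport is an assumption, build_tool_call is a hypothetical helper, and this listing does not give the arguments each tool accepts.

```python
import json

# Tool names copied from the listing.
HONEYCOMB_TOOLS = frozenset({
    "feedback", "get_dataset", "get_dataset_columns", "get_environment",
    "get_query_history", "get_slos", "get_team_info", "get_trace",
    "get_triggers", "list_datasets", "list_environments",
    "run_unsaved_query", "search_columns",
})


def build_tool_call(request_id, tool, arguments=None):
    """Hypothetical helper: serialize a request for one listed tool.

    Assumption: the plugin speaks MCP, so the request uses the
    JSON-RPC 2.0 "tools/call" method.
    """
    # Reject names that are not in the listing before anything is sent.
    if tool not in HONEYCOMB_TOOLS:
        raise ValueError(f"unknown tool: {tool}")
    return json.dumps({
        "jsonrpc": "2.0",
        "id": request_id,
        "method": "tools/call",
        "params": {"name": tool, "arguments": arguments or {}},
    })


# The empty arguments are a placeholder; the listing does not give them.
print(build_tool_call(1, "list_environments"))
```

The sketch only builds the message. A real client would read each tool's input schema from the server rather than guess at argument names.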

Only use plugins from developers you trust. Anthropic does not control which tools developers make available and cannot verify that they will work as intended or that they won’t change.

Other plugins

Supabase

Auto-connect

Manage databases, authentication, and storage

By Supabase

Vercel

Auto-connect

Analyze, debug, and manage projects and deployments

By Vercel

Datadog

Auto-connect

Debug and resolve issues using Datadog telemetry

By Datadog

Sentry

Search, query, and debug errors intelligently

By Sentry.io

Atlassian

Auto-connect

Search, read, and update Jira, Confluence, Bitbucket, Loom, and other Atlassian apps with your existing Atlassian permissions

By Atlassian

Superpowers

Core skills library for Claude Code: TDD, debugging, collaboration patterns, and proven techniques

Skills and hooks · obra/superpowers
