Hookify

Easily create hooks to prevent unwanted behaviors by analyzing conversation patterns

  • Developer tier: Verified (verified plugins come from developers whose identity Anthropic has verified)
  • Categories: Claude settings
  • Installs: 60,376

Hookify lets you create custom behavioral guardrails for Claude using simple markdown files. Without writing any code, you can define rules that warn about or block unwanted behaviors such as dangerous bash commands, debug code in production files, or hardcoded credentials.

Each rule is configured through the YAML frontmatter of a markdown file and can match regex patterns against one of several event types: bash commands, file edits, user prompts, and session stops. Changes take effect immediately, without restarting Claude.
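
To make the rule model concrete, here is a minimal sketch of what a rule file looks like and how it could be matched against an event. The field names (name, enabled, event, pattern, action), the event value "bash", and the hookify.*.local.md file name follow Hookify's rule format; Hookify reads these files from the .claude directory. The matching code is not Hookify's implementation: the helpers parse_rule and evaluate are made up for illustration, and the parser handles only flat "key: value" frontmatter rather than full YAML.

```python
import re
import tempfile
from pathlib import Path

# Example rule file in Hookify's frontmatter format.
RULE = r"""---
name: warn-rm-rf
enabled: true
event: bash
pattern: rm\s+-rf
action: warn
---
This command deletes files recursively. Double-check the path.
"""


def parse_rule(text):
    """Hypothetical helper: split flat 'key: value' frontmatter from the message body."""
    _, header, body = text.split("---\n", 2)
    rule = {}
    for line in header.splitlines():
        key, value = line.split(":", 1)
        rule[key.strip()] = value.strip()
    rule["message"] = body.strip()
    return rule


def evaluate(rule_dir, event, text):
    """Hypothetical helper: return (action, message) for every enabled rule that matches."""
    hits = []
    # Files are re-read on every call, so an edited rule applies to the next event.
    for path in sorted(Path(rule_dir).glob("hookify.*.local.md")):
        rule = parse_rule(path.read_text(encoding="utf-8"))
        if rule["enabled"] != "true" or rule["event"] != event:
            continue
        if re.search(rule["pattern"], text):
            hits.append((rule["action"], rule["message"]))
    return hits


with tempfile.TemporaryDirectory() as rule_dir:
    Path(rule_dir, "hookify.warn-rm-rf.local.md").write_text(RULE, encoding="utf-8")
    print(evaluate(rule_dir, "bash", "rm -rf build/"))  # one "warn" hit
    print(evaluate(rule_dir, "bash", "ls -la"))  # []
```

Reading the rule files on every event, instead of caching them at startup, is one simple way to get the no-restart behavior.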

How to use:

  • Create rules from natural language: /hookify Warn me when I use rm -rf commands, or /hookify Don't use console.log in TypeScript files
  • Run /hookify without arguments to analyze the recent conversation and auto-generate rules from behaviors you've corrected
  • Use /hookify:list to see active rules
  • Use /hookify:configure for interactive management
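
A request like "Don't use console.log in TypeScript files" implies two checks: one on the file being edited and one on the text being written. The sketch below shows one plausible way to express that as a pair of regexes that must both match. The field names (file_path, new_text) and the patterns follow Hookify's rule conditions for file events; the violates helper is hypothetical, and the rule Hookify actually generates may differ.

```python
import re

# Conditions: field names and patterns as in Hookify's file-event rules.
CONDITIONS = {
    "file_path": r"\.tsx?$",        # .ts or .tsx files only
    "new_text": r"console\.log\(",  # a console.log call in the edited text
}


def violates(edit):
    """Hypothetical helper: True only when every condition matches its field."""
    return all(
        re.search(pattern, edit.get(field, ""))
        for field, pattern in CONDITIONS.items()
    )


print(violates({"file_path": "src/app.ts", "new_text": "console.log(x)"}))  # True
print(violates({"file_path": "src/app.js", "new_text": "console.log(x)"}))  # False
```

Requiring both conditions keeps the rule narrow: the same call in a JavaScript file does not trigger it.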

What’s included

Skills

  • writing-hookify-rules: This skill should be used when the user asks to "create a hookify rule", "write a hook rule", "configure hookify", "add a hookify rule", or needs guidance on hookify rule syntax and patterns.

Commands

  • /configure: Enable or disable hookify rules interactively
  • /help: Get help with the hookify plugin
  • /hookify: Create hooks to prevent unwanted behaviors from conversation analysis or explicit instructions
  • /list: List all configured hookify rules

Agents

  • conversation-analyzer: Use this agent when analyzing conversation transcripts to find behaviors worth preventing with hooks. Typical triggers include the /hookify command being invoked without arguments, or the user explici…

Hooks

  • PostToolUse: Runs after a tool call
  • PreToolUse: Runs before a tool call
  • Stop: Runs when Claude finishes responding
  • UserPromptSubmit: Runs when a prompt is submitted
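
The four hooks listed above have to line up with the four rule event types (bash commands, file edits, user prompts, session stops). A minimal sketch of one plausible mapping follows. The event labels ("bash", "file", "prompt", "stop") and the tool names follow Hookify's rule format; the rule_event helper is for illustration, not Hookify's confirmed dispatch logic.

```python
from typing import Optional

# Tool names that count as a file edit.
FILE_TOOLS = {"Edit", "Write", "MultiEdit"}

# Event labels for the hooks that do not involve a tool call.
NON_TOOL_EVENTS = {"UserPromptSubmit": "prompt", "Stop": "stop"}


def rule_event(hook: str, tool: Optional[str] = None) -> Optional[str]:
    """Hypothetical helper: pick the rule event type to check, or None if none applies."""
    if hook in ("PreToolUse", "PostToolUse"):
        # Tool hooks fire around tool calls, so the tool name selects the event type.
        if tool == "Bash":
            return "bash"
        if tool in FILE_TOOLS:
            return "file"
        return None
    return NON_TOOL_EVENTS.get(hook)


print(rule_event("PreToolUse", "Bash"))  # bash
print(rule_event("UserPromptSubmit"))  # prompt
```

Timing matters when choosing between warning and blocking: PreToolUse runs before the tool call, so it is the point where a command can still be prevented, while PostToolUse runs only after the call has already happened.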