Horizon3 NodeZero

Run NodeZero pentests, analyze exploits & verify fixes

Launch NodeZero autonomous pentests, search and analyze previous pentest results, and verify remediations. Access exploitability data and proof-of-exploit context to prioritize what actually matters, then validate fixes by running verification tests.
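
A minimal sketch of this prioritize-then-verify idea, assuming results have already been fetched into simple records. The Finding type, its fields (finding_id, severity, has_proof), both helper functions, the ranking rule, and the sample data are all hypothetical illustrations, not NodeZero's schema or scoring method.

```python
from dataclasses import dataclass


@dataclass(frozen=True)
class Finding:
    """Hypothetical record; these fields are not NodeZero's schema."""
    finding_id: str
    severity: float   # assumed: higher means more severe
    has_proof: bool   # assumed: True if proof of exploit is attached


def prioritize(findings: list[Finding]) -> list[Finding]:
    """Assumed rule: proven exploits first, then by descending severity."""
    return sorted(findings, key=lambda f: (not f.has_proof, -f.severity))


def verify(original: list[Finding], retest: list[Finding]) -> dict[str, bool]:
    """Map each original finding ID to True if it is absent from the retest."""
    still_present = {f.finding_id for f in retest}
    return {f.finding_id: f.finding_id not in still_present for f in original}


# Made-up sample data, for illustration only.
first_run = [
    Finding("A", 9.8, has_proof=False),
    Finding("B", 7.5, has_proof=True),
    Finding("C", 8.1, has_proof=True),
]
retest_run = [first_run[0], first_run[1]]  # "C" no longer appears

order = [f.finding_id for f in prioritize(first_run)]
status = verify(first_run, retest_run)
print(order)   # ['C', 'B', 'A']
print(status)  # {'A': False, 'B': False, 'C': True}
```

Under this rule, a finding with proof of exploit outranks a higher-severity finding without one. Treating an absent finding as fixed only holds if the verification test covered the same scope as the original pentest.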

Rapidly launch assessments and ingest the results to drive agentic verification workflows. Make NodeZero a native part of your AI workflows: launch tests, analyze findings, and confirm remediation without switching tools.

Tools

  • fetch_h3_graphql_docs
  • get_h3_terminology
  • get_pentest_details
  • get_vulnerability_details
  • run_h3_graphql_query
  • run_h3_graphql_request
  • setup_pentest_scope
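
A minimal sketch of how a client might address one of these tools, assuming the plugin exposes them over the Model Context Protocol (MCP), where a tool is invoked with a JSON-RPC 2.0 tools/call request. Only the tool names come from this listing; the build_tool_call helper is hypothetical.

```python
import json

# Tool names as listed for the plugin.
TOOLS = {
    "fetch_h3_graphql_docs",
    "get_h3_terminology",
    "get_pentest_details",
    "get_vulnerability_details",
    "run_h3_graphql_query",
    "run_h3_graphql_request",
    "setup_pentest_scope",
}


def build_tool_call(request_id: int, name: str, arguments: dict) -> str:
    """Hypothetical helper: serialize an MCP-style tools/call request."""
    if name not in TOOLS:
        raise ValueError(f"unknown tool: {name}")
    return json.dumps({
        "jsonrpc": "2.0",
        "id": request_id,
        "method": "tools/call",
        "params": {"name": name, "arguments": arguments},
    })


# Fill in the arguments from the tool's schema.
message = build_tool_call(1, "get_pentest_details", {})
print(message)
```

In MCP, a client discovers each tool's actual argument schema through a tools/list request, so the real argument names should come from there.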

Only use plugins from developers you trust. Anthropic does not control which tools developers make available and cannot verify that they will work as intended or that they won’t change.

Notion

Auto-connect

Connect your Notion workspace to search, update, and power workflows across tools

By Notion

Wispr Flow

Auto-connect

Your meetings, notes, and tasks from Wispr Flow, now available as native context for Claude.

By Wispr Flow

Google Cloud BigQuery

BigQuery: Advanced analytical insights for agents

By Google

Atlassian

Auto-connect

Search, read and update Jira, Confluence, Bitbucket, Loom and other Atlassian apps with your existing Atlassian permissions.

By Atlassian

Supabase

Auto-connect

Manage databases, authentication, and storage

By Supabase

HubSpot

Auto-connect

CRM context for every answer, insight, and action

By HubSpot
