Hostinger Connector

Deploy, manage and monitor Hostinger services: Websites, Domains & DNS, Ecommerce, Email, Email Marketing, WordPress, Subscriptions & Payments, and VPS. Runs as a remote MCP server with browser (OAuth) sign-in, so there is nothing to install locally.

  • Installs: 345

Deploy, manage and monitor your Hostinger services directly from Claude Code. The plugin connects Claude to Hostinger’s remote MCP server, so you can ship sites and apps, manage domains and DNS, run WordPress and operate VPS instances without leaving your coding environment. There’s nothing to install on your machine: no Node.js, no npm, no local server.

Key features include one-prompt deployments for static sites, Node.js apps (built on Hostinger), full WordPress site imports, and WordPress plugins and themes, plus static and PHP sites on the Agency Plan. Beyond deployments, Claude can search for and register domains, edit DNS records and snapshots, check build logs, and manage mailboxes, online stores, email marketing contacts, subscriptions and orders. It can also control VPS firewalls, snapshots and monitoring. To authenticate, sign in through your browser (OAuth) on first use, or set HOSTINGER_API_TOKEN to an API token from hPanel.

How to use: there are no commands to memorize. Describe what you want and Claude picks the right tool or deployment skill. Try “deploy my static site to Hostinger”, “deploy this Next.js app to example.com”, “create an A record pointing example.com to 1.2.3.4”, or “show VPS metrics for the last 24 hours”.
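
An A record maps a hostname to an IPv4 address, so you can check the result of the DNS prompt independently of the plugin. This is a minimal sketch using only the Python standard library, assuming your system resolver is a good enough view of the record. The ipv4_addresses and points_to helpers are hypothetical, and the stub resolver stands in for a real lookup.

```python
import ipaddress
import socket
from collections.abc import Callable


def ipv4_addresses(hostname: str) -> set[str]:
    """Hypothetical helper: IPv4 addresses the system resolver returns."""
    infos = socket.getaddrinfo(
        hostname, None, family=socket.AF_INET, type=socket.SOCK_STREAM
    )
    # Each entry ends with a sockaddr tuple, (address, port) for IPv4.
    return {info[4][0] for info in infos}


def points_to(
    hostname: str,
    expected_ip: str,
    resolve: Callable[[str], set[str]] = ipv4_addresses,
) -> bool:
    """Hypothetical helper: True if hostname resolves to expected_ip."""
    # Raises ValueError if expected_ip is not a valid IPv4 address.
    expected = str(ipaddress.IPv4Address(expected_ip))
    try:
        return expected in resolve(hostname)
    except socket.gaierror:
        # The name did not resolve, e.g. the record is not visible yet.
        return False


if __name__ == "__main__":
    # Stub resolver (assumption for the demo) so no network is needed.
    print(points_to("example.com", "1.2.3.4", lambda _: {"1.2.3.4"}))  # True
```

Drop the third argument and pass your own domain to run a real lookup. A False result right after a change may only mean that a resolver is still serving a cached answer until its TTL expires.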

Other plugins

Frontend Design

Frontend design skill for UI/UX implementation

Superpowers

Core skills library for Claude Code: TDD, debugging, collaboration patterns, and proven techniques

Code Review

Automated code review for pull requests using multiple specialized agents with confidence-based scoring

Context7

Upstash Context7 MCP server for up-to-date documentation lookup. Connects to Context7's hosted remote MCP server (https://mcp.context7.com/mcp) to pull version-specific documentation and code examples directly from source repositories into your LLM context. No local Node.js or npx is required. Authenticate with Context7 when prompted.

Code Simplifier

Agent that simplifies and refines code for clarity, consistency, and maintainability while preserving functionality

Playwright

Browser automation and end-to-end testing MCP server by Microsoft. Enables Claude to interact with web pages, take screenshots, fill forms, click elements, and perform automated browser testing workflows.