Hostinger Connector

Deploy, manage and monitor Hostinger services: Websites, Domains & DNS, Ecommerce, Email, Email Marketing, WordPress, Subscriptions & Payments, and VPS. Runs as a remote MCP server with browser (OAuth) sign-in, so there is nothing to install locally.

  • Developer tier: Verified (verified plugins come from developers whose identity Anthropic has verified)
  • Installs: 345

Deploy, manage and monitor your Hostinger services directly from Claude Code. The plugin connects Claude to Hostinger’s remote MCP server, so you can ship sites and apps, manage domains and DNS, run WordPress and operate VPS servers without leaving your coding environment. There’s nothing to install on your machine: no Node.js, no npm, no local server.
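
For a rough idea of what travels between Claude and a remote MCP server, here is a minimal sketch of two JSON-RPC 2.0 messages defined by the Model Context Protocol: one lists the server's tools, the other calls a tool. The helper function, the tool name and its arguments are hypothetical, not Hostinger's actual API, and the handshake, transport and authentication are left out.

```python
import json
from typing import Optional


def mcp_request(request_id: int, method: str, params: Optional[dict] = None) -> str:
    """Hypothetical helper: serialize one JSON-RPC 2.0 request."""
    message = {"jsonrpc": "2.0", "id": request_id, "method": method}
    if params is not None:
        message["params"] = params
    return json.dumps(message)


# Ask the server which tools it exposes.
list_tools = mcp_request(1, "tools/list")

# Call one tool. ASSUMPTION: the tool name and arguments are made up.
call_tool = mcp_request(2, "tools/call", {
    "name": "example_list_dns_records",
    "arguments": {"domain": "example.com"},
})

print(list_tools)
print(call_tool)
```

You never write these messages yourself.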

Key features include one-prompt deployments for static sites, Node.js apps (built on Hostinger) and WordPress plugins and themes, full WordPress site imports, and static and PHP sites on the Agency Plan. Beyond deployments, Claude can search for and register domains, edit DNS records and snapshots, check build logs, and manage mailboxes, online stores, email marketing contacts, subscriptions and orders. It can also control VPS firewalls, snapshots and monitoring. Sign in through your browser (OAuth) on first use, or set HOSTINGER_API_TOKEN to an API token from hPanel.

How to use: there are no commands to memorize. Describe what you want and Claude picks the right tool or deployment skill. Try “deploy my static site to Hostinger”, “deploy this Next.js app to example.com”, “create an A record pointing example.com to 1.2.3.4”, or “show VPS metrics for the last 24 hours”.
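
After an A record prompt like the one above, you may want to confirm the result independently. This is a minimal sketch using your system's resolver; it is not part of the plugin, and both function names are hypothetical.

```python
import socket
from typing import Callable, Set


def resolve_ipv4(host: str) -> Set[str]:
    """Hypothetical helper: IPv4 addresses the system resolver returns for host."""
    infos = socket.getaddrinfo(host, None, family=socket.AF_INET)
    # Each entry ends with a sockaddr tuple of (address, port).
    return {info[4][0] for info in infos}


def points_to(host: str, expected_ip: str,
              resolver: Callable[[str], Set[str]] = resolve_ipv4) -> bool:
    """Hypothetical helper: True if host currently resolves to expected_ip."""
    try:
        return expected_ip in resolver(host)
    except socket.gaierror:
        # The lookup failed, e.g. the name does not resolve yet.
        return False
```

Call points_to("example.com", "1.2.3.4") with your own domain and address. A False result right after the change may only mean a resolver is still serving a cached answer until its TTL expires.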
