House Blueprints for Minecraft

Tell Claude what you want to build in Minecraft, such as a cottage, a castle or a lighthouse, and get a plan to build from: a picture, a list of blocks and every layer from the ground up, plus a schematic file for Litematica or WorldEdit. NOT AN OFFICIAL MINECRAFT PRODUCT. NOT APPROVED BY OR ASSOCIATED WITH MOJANG OR MICROSOFT.

What’s included

  • Pagespool for Litemapy: Connects to api.pagespool.com

  • house-blueprints: Use when someone wants to build something in Minecraft and needs an idea, a design, a blueprint, a layer-by-layer plan, a block or material list or a schematic for it, such as a starter house, a cotta…

Other plugins

Adobe

Design, combine, and edit with Adobe pro tools

Small Business

Pre-built small business workflows to help you run and grow your business. Supports most of the tools you already use. You approve every step that touches money or customers. Install it, then ask Claude to help you get onboarded.

Miro

Access and create new content on Miro boards

Google Drive

Search, read, and upload files instantly

Microsoft 365

Access SharePoint, OneDrive, Outlook, and Teams directly in Claude

Canva (Auto-connect)

Search, create, autofill, and export Canva designs
