HubSpot

CRM context for every answer, insight, and action

Bring HubSpot customer context into Claude. Search and update contacts, companies, deals, tickets, campaigns, and more without leaving Claude. Analyze campaign performance across emails, landing pages, and blog posts. Forecast pipeline, qualify leads, and update deal stages in seconds. Use it for pre-call prep, pipeline reviews, campaign attribution, and full account visibility. Access is permission-aware, real-time, and secure.
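
One common way to forecast pipeline is to weight each open deal's amount by the win probability of its stage. The sketch below shows that arithmetic on made-up data. The stage names, probabilities, field names, and the weighted_forecast helper are all hypothetical, and the plugin may compute forecasts differently.

```python
from collections import defaultdict

# Assumption: hypothetical stages and win probabilities, not HubSpot defaults.
STAGE_PROBABILITY = {"qualified": 0.25, "proposal": 0.5, "negotiation": 0.75}

# Assumption: made-up deals with illustrative field names.
deals = [
    {"stage": "qualified", "amount": 10_000},
    {"stage": "qualified", "amount": 6_000},
    {"stage": "proposal", "amount": 20_000},
    {"stage": "negotiation", "amount": 8_000},
]


def weighted_forecast(open_deals, probabilities):
    """Hypothetical helper: sum amount * win probability for each stage."""
    totals = defaultdict(float)
    for deal in open_deals:
        totals[deal["stage"]] += deal["amount"] * probabilities[deal["stage"]]
    return dict(totals)


forecast = weighted_forecast(deals, STAGE_PROBABILITY)
print(sum(forecast.values()))  # 20000.0
```

Keeping per-stage totals, rather than a single sum, shows a pipeline review where the expected revenue sits.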

Tools

  • get_crm_objects
  • manage_crm_objects
  • search_crm_objects
  • query_crm_data
  • search_owners
  • discover_hubspot_schema
  • get_properties
  • search_properties
  • manage_custom_properties
  • manage_custom_pipelines
  • manage_custom_object_types
  • manage_segment
  • query_segments
  • search_communications
  • search_conversations
  • get_conversation_channel_metadata
  • get_social_channels
  • read_social_posts
  • manage_social_posts
  • get_social_post_analytics
  • manage_marketing_email
  • get_marketing_email_analytics
  • manage_website_page
  • manage_landing_page

Only use plugins from developers you trust. Anthropic does not control which tools developers make available and cannot verify that they will work as intended or that they won’t change.

Shopify

Build, manage, and analyze your Shopify store

By Shopify

monday.com

Auto-connect

Project management and CRM in monday.com, covering projects, tasks, portfolios, boards, workflows, milestones, dependencies, forms, dashboards, cross-project portfolio status, and critical paths.

By monday.com

Apollo.io

Auto-connect

Find leads by hiring and funding signals, enrich contacts, and manage outreach sequences

By Apollo.io

Atlassian

Auto-connect

Search, read, and update Jira, Confluence, Bitbucket, Loom, and other Atlassian apps with your existing Atlassian permissions.

By Atlassian

Linear

Auto-connect

Manage issues, projects, and team workflows in Linear

By Linear (Linear Orbit, Inc.)

Firecrawl

Search and extract web data

By Firecrawl
