HubSpot Sales

HubSpot sales workflows: contact import, call prep, daily brief, follow-up drafting, call logging, contact lookup, and pipeline overview

Run your HubSpot sales workflow directly from Claude. The plugin adds skills that cover the full sales day: import contacts and deals into HubSpot, get a prioritised morning brief, prep for any call with full CRM context, draft personalised follow-ups grounded in deal history, log calls and update records by describing what happened, and review your pipeline to surface stalling deals. Everything is written back to HubSpot.
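
To make "surface stalling deals" concrete, here is a minimal sketch of one possible rule: flag open deals with no recent activity and list the longest-idle ones first. The Deal record, its fields, the 14-day threshold, and the sample deals are all hypothetical; they are not HubSpot's schema or the plugin's actual logic.

```python
from dataclasses import dataclass
from datetime import date


# Hypothetical record for illustration; not HubSpot's deal schema.
@dataclass(frozen=True)
class Deal:
    name: str
    amount: float
    last_activity: date
    is_closed: bool = False


# Assumption: an open deal counts as stalling after 14 idle days.
STALL_DAYS = 14


def stalling_deals(deals, today, stall_days=STALL_DAYS):
    """Return open deals idle for at least stall_days, longest-idle first."""
    stale = [
        deal
        for deal in deals
        if not deal.is_closed and (today - deal.last_activity).days >= stall_days
    ]
    # Oldest activity first; ties go to the larger deal.
    return sorted(stale, key=lambda deal: (deal.last_activity, -deal.amount))


# Made-up sample data.
today = date(2024, 6, 30)
pipeline = [
    Deal("Deal A", 5_000, date(2024, 6, 28)),                  # recently active
    Deal("Deal B", 20_000, date(2024, 6, 1)),                  # idle 29 days
    Deal("Deal C", 8_000, date(2024, 6, 10)),                  # idle 20 days
    Deal("Deal D", 12_000, date(2024, 5, 1), is_closed=True),  # closed, ignored
]

for deal in stalling_deals(pipeline, today):
    print(f"{deal.name}: idle {(today - deal.last_activity).days} days")
# Deal B: idle 29 days
# Deal C: idle 20 days
```

A single threshold keeps the rule easy to explain; a per-stage threshold may fit better when some pipeline stages normally take longer than others.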

Other plugins

Frontend Design

Frontend design skill for UI/UX implementation

Superpowers

Core skills library for Claude Code: TDD, debugging, collaboration patterns, and proven techniques

Code Review

Automated code review for pull requests using multiple specialized agents with confidence-based scoring

Context7

Upstash Context7 MCP server for up-to-date documentation lookup. Connects to Context7's hosted remote MCP server (https://mcp.context7.com/mcp), so no local Node.js or npx is required, and pulls version-specific documentation and code examples directly from source repositories into your LLM context. Authenticate with Context7 when prompted.

Code Simplifier

Agent that simplifies and refines code for clarity, consistency, and maintainability while preserving functionality

Playwright

Browser automation and end-to-end testing MCP server by Microsoft. Lets Claude interact with web pages, take screenshots, fill forms, click elements, and run automated browser tests.
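
The Context7 and Playwright entries are both MCP servers, and the sketch below shows why a hosted server needs no local Node.js: the client only has to know a URL rather than launch a process. Only the Context7 URL comes from this listing. The mcpServers layout, the server keys, running Playwright locally via npx @playwright/mcp@latest, and the needs_local_node helper are assumptions for illustration, not the configuration these plugins ship with.

```python
import json

# Assumption: a client config using the common "mcpServers" layout.
config = {
    "mcpServers": {
        # Remote server: the client connects to a URL over HTTP.
        "context7": {"type": "http", "url": "https://mcp.context7.com/mcp"},
        # Assumption: a local server that the client launches through npx.
        "playwright": {"command": "npx", "args": ["@playwright/mcp@latest"]},
    }
}


def needs_local_node(server):
    """Hypothetical helper: True if the entry is launched via node or npx."""
    return server.get("command") in ("node", "npx")


print(json.dumps(config, indent=2))
for name, server in config["mcpServers"].items():
    print(name, "needs local Node.js:", needs_local_node(server))
```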