HubSpot Skills - Automations.app

Agent Skills for HubSpot CRM, lifecycle stages, audience segmentation, marketing email, campaigns, workflows, sales pipelines, Service Hub tickets, and revenue reporting.

What’s included

  • hubspot-campaign-attribution: Audit HubSpot campaign attribution, sourced and influenced reporting, and credited pipeline or revenue.
  • hubspot-crm-api-readiness: Plan read-only HubSpot CRM API data pulls, object associations, property selection, pagination, and limits.
  • hubspot-crm-data-quality: Audit HubSpot contacts, companies, deal associations, duplicate records, owners, and missing CRM fields.
  • hubspot-deals-and-forecast: Analyze HubSpot deal pipelines, stage aging, win rates, forecast categories, and amount quality.
  • hubspot-email-performance: Diagnose HubSpot marketing email delivery, clicks, unsubscribes, and downstream conversion.
  • hubspot-forms-and-lead-capture: Audit HubSpot forms, lead capture conversion, consent fields, and campaign source mapping.
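
To give a feel for the kind of work the API readiness and deals skills cover, here is a minimal sketch of a read-only paginated pull followed by a win-rate calculation. It is an illustration, not the skills' own code. It assumes a cursor-style response with results and paging.next.after fields, a dealstage property, and the stage IDs closedwon and closedlost (custom pipelines may use other IDs). The functions iter_records and win_rate, the fetch_page parameter, and the sample pages are hypothetical.

```python
from typing import Callable, Iterable, Iterator, Optional


def iter_records(fetch_page: Callable[[Optional[str]], dict]) -> Iterator[dict]:
    """Yield every record by following the cursor until none is returned.

    fetch_page is a hypothetical stand-in for a read-only HTTP GET that
    takes the current cursor (None for the first page).
    """
    after = None
    while True:
        page = fetch_page(after)
        yield from page.get("results", [])
        # Assumed response shape: the next cursor is at paging.next.after
        # and is absent on the last page.
        after = page.get("paging", {}).get("next", {}).get("after")
        if after is None:
            return


def win_rate(deals: Iterable[dict]) -> Optional[float]:
    """Return won / (won + lost), ignoring open deals; None if none are closed."""
    won = lost = 0
    for deal in deals:
        stage = deal["properties"].get("dealstage")
        if stage == "closedwon":  # assumed stage ID
            won += 1
        elif stage == "closedlost":  # assumed stage ID
            lost += 1
    closed = won + lost
    return won / closed if closed else None


# Made-up sample pages keyed by cursor, used in place of live API calls.
PAGES = {
    None: {
        "results": [
            {"id": "1", "properties": {"dealstage": "closedwon"}},
            {"id": "2", "properties": {"dealstage": "closedlost"}},
        ],
        "paging": {"next": {"after": "2"}},
    },
    "2": {
        "results": [
            {"id": "3", "properties": {"dealstage": "closedwon"}},
            {"id": "4", "properties": {"dealstage": "open_example"}},
        ],
    },
}

deals = list(iter_records(lambda after: PAGES[after]))
print(len(deals), f"{win_rate(deals):.0%}")  # 4 67%
```

Open deals are left out of the denominator so that pipeline still in progress does not count as lost. A real pull would also need authentication and handling for rate limits.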

Small Business

Pre-built workflows to help you run and grow your small business. Supports most of the tools you already use. You approve every step that touches money or customers. Install it, then ask Claude to help you get onboarded.

HubSpot

Auto-connect

CRM context for every answer, insight, and action

ClickUp

Auto-connect

Project management & collaboration for teams & agents

monday.com

Auto-connect

monday.com project management & CRM for projects, tasks, portfolios, boards, workflows, milestones, dependencies, forms, dashboards, cross-project portfolio status, and critical paths.

[Retiring] Intuit QuickBooks

Retiring January 2027. Send QuickBooks invoices, estimates, and payment links; get reports, bills, customers, leads, payroll, benchmarks, and loans. Move to Intuit QuickBooks to keep working in Claude.

Gmail

Draft replies, summarize threads, & search your inbox
