Hubstaff

AI-ready workforce insights

The Hubstaff MCP server lets AI tools understand and work with workforce data in real time. Use it to analyze productivity trends, identify workload imbalances, surface operational insights, and interact with Hubstaff data through natural language and agent workflows.

Tools

  • call_endpoint
  • describe_endpoint
  • list_endpoints
  • list_organizations
  • record_feedback

Only use plugins from developers you trust. Anthropic does not control which tools developers make available and cannot verify that they will work as intended or that they won’t change.

Wispr Flow

Auto-connect

Your meetings, notes, and tasks from Wispr Flow, now available as native context for Claude.

By Wispr Flow

Notion

Auto-connect

Connect your Notion workspace to search, update, and power workflows across tools.

By Notion

Atlassian

Auto-connect

Search, read, and update Jira, Confluence, Bitbucket, Loom, and other Atlassian apps with your existing Atlassian permissions.

By Atlassian

HubSpot

Auto-connect

CRM context for every answer, insight, and action.

By HubSpot

Linear

Auto-connect

Manage issues, projects, and team workflows in Linear.

By Linear (Linear Orbit, Inc.)

Granola

Auto-connect

The AI notepad for meetings, now in Claude. Ask about your notes, transcripts, and meeting context.

By Granola
