Hugging Face

Access the Hugging Face Hub and thousands of Gradio apps

Provides access to Hugging Face Hub information (models, datasets, Spaces, papers, and documentation) and to Gradio AI applications.

Tools

  • hf_whoami
  • space_search
  • model_search
  • model_details
  • paper_search
  • dataset_search
  • dataset_details
  • hf_doc_search
  • gr1_flux1_schnell_infer
  • gr2_0_abidlabs_easyghiblis_ndition_generate_image

Only use plugins from developers you trust. Anthropic does not control which tools developers make available and cannot verify that they will work as intended or that they won’t change.

Other plugins

ElevenLabs

Manage your ElevenAgents voice agents from chat

By ElevenLabs

PubMed

Search biomedical literature from PubMed

By Anthropic

Firecrawl

Search and extract web data

By Firecrawl

monday.com

Auto-connect

monday.com project management and CRM, covering projects, tasks, portfolios, boards, workflows, milestones, dependencies, forms, dashboards, cross-project portfolio status, and critical paths.

By monday.com

Consensus

Explore scientific research

By Consensus

Speko

Make phone calls, transcribe audio, and narrate text.

By Speko
