Hugging Face Skills

Core Hugging Face Hub operations through the hf CLI, including skill installation, repo management, jobs, datasets, models, Spaces, and discovery.

  • Installs: 34,575

Hugging Face Skills brings AI/ML workflows from the Hugging Face ecosystem into Claude Code. Train and fine-tune language models with TRL on cloud GPUs, create and manage datasets and query them with SQL, run model evaluations, track experiments, and publish research papers, all without leaving Claude Code.

The plugin includes eight specialized skills: model training with supervised fine-tuning (SFT), direct preference optimization (DPO), group relative policy optimization (GRPO), or reward modeling; dataset creation and management; model evaluation; compute job execution; experiment tracking with Trackio; research paper publishing; reusable tool building; and Hub operations via the hf CLI.
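
The training methods listed above expect differently shaped data, so it helps to know which shape a dataset has before asking for a run. Here is a minimal sketch, assuming the column names commonly used with TRL (messages, prompt, completion, chosen, rejected). The helper record_format, its labels, and the sample records are hypothetical and are not part of the plugin.

```python
def record_format(record: dict) -> str:
    """Hypothetical helper: classify one dataset row by its column names.

    Assumption: columns follow the naming commonly used with TRL.
    """
    keys = set(record)
    # A preferred/rejected pair suits preference methods (DPO, reward modeling).
    if {"chosen", "rejected"} <= keys:
        return "preference"
    # A full conversation or a prompt with its target answer suits SFT.
    if "messages" in keys or {"prompt", "completion"} <= keys:
        return "supervised"
    # A prompt with no target suits GRPO, where completions are sampled and scored.
    if "prompt" in keys:
        return "prompt-only"
    raise ValueError(f"unrecognized columns: {sorted(keys)}")


# Made-up sample rows, for illustration only.
samples = [
    {"prompt": "2 + 2 =", "completion": "4"},
    {"prompt": "2 + 2 =", "chosen": "4", "rejected": "5"},
    {"prompt": "2 + 2 ="},
]
print([record_format(row) for row in samples])
# ['supervised', 'preference', 'prompt-only']
```

The preference check runs first because preference rows often carry a prompt column too and would otherwise be labeled prompt-only.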

How to use: Invoke skills with natural-language prompts such as:

  • "Train a model on my dataset using SFT"
  • "Create a new dataset for instruction tuning"
  • "Run evaluations on my model and update the model card"
  • "Query this Hugging Face dataset with SQL"

Use /hugging-face-model-trainer to fine-tune LLMs on cloud GPUs, /hugging-face-datasets to manage datasets, and /hugging-face-evaluation to run benchmarks.
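
To give a sense of what a SQL prompt asks for, this sketch counts the rows of a small instruction-tuning dataset by category. It swaps in Python's built-in SQLite as a stand-in, since the listing does not name the plugin's query engine. The table name, columns, rows, and the count_by_category helper are all hypothetical.

```python
import sqlite3

# Made-up instruction-tuning rows; a real run would use a Hub dataset.
rows = [
    {"instruction": "Add 2 and 3", "response": "5", "category": "math"},
    {"instruction": "Square 4", "response": "16", "category": "math"},
    {"instruction": "Print hi in Python", "response": "print('hi')", "category": "code"},
]


def count_by_category(records: list) -> list:
    """Hypothetical helper: load records into SQLite and count rows per category."""
    # Assumption: SQLite stands in for whichever engine the plugin uses.
    conn = sqlite3.connect(":memory:")
    try:
        conn.execute("CREATE TABLE data (instruction TEXT, response TEXT, category TEXT)")
        # Named placeholders map each dict key to its column value.
        conn.executemany(
            "INSERT INTO data VALUES (:instruction, :response, :category)", records
        )
        query = "SELECT category, COUNT(*) FROM data GROUP BY category ORDER BY category"
        return conn.execute(query).fetchall()
    finally:
        conn.close()


print(count_by_category(rows))
# [('code', 1), ('math', 2)]
```

A count like this is a quick way to spot an unbalanced dataset before paying for GPU time.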

Key features include automatic model saving to the Hugging Face Hub, real-time training monitoring, GGUF conversion for local deployment, cost estimation tools, and multi-GPU support. The plugin requires a Hugging Face account and an access token, supplied as HF_TOKEN, for authentication.
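
One way to catch a missing token early is to check for it before starting a job. This is a minimal sketch, assuming HF_TOKEN is set as an environment variable and that the Hub's whoami-v2 endpoint accepts it as a bearer token. The helper build_whoami_request and the placeholder token are hypothetical, and the plugin may authenticate differently.

```python
import os
import urllib.request

# Assumption: this Hub endpoint reports the account behind a bearer token.
WHOAMI_URL = "https://huggingface.co/api/whoami-v2"


def build_whoami_request(env=os.environ) -> urllib.request.Request:
    """Hypothetical helper: build (but do not send) an authenticated request."""
    # Assumption: the token is read from an environment variable named HF_TOKEN.
    token = env.get("HF_TOKEN", "").strip()
    if not token:
        raise RuntimeError("HF_TOKEN is not set")
    return urllib.request.Request(
        WHOAMI_URL, headers={"Authorization": f"Bearer {token}"}
    )


# Placeholder value, not a real token; nothing is sent over the network here.
request = build_whoami_request({"HF_TOKEN": "hf_placeholder"})
print(request.full_url)
# https://huggingface.co/api/whoami-v2
```

Passing the request to urllib.request.urlopen would perform the actual check. Reading the token from the environment keeps it out of source files and prompts.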

Other plugins

Frontend Design

Frontend design skill for UI/UX implementation

Superpowers

Core skills library for Claude Code: TDD, debugging, collaboration patterns, and proven techniques

Code Review

Automated code review for pull requests using multiple specialized agents with confidence-based scoring

Context7

Upstash Context7 MCP server for up-to-date documentation lookup. Connects to Context7's hosted remote MCP server (https://mcp.context7.com/mcp) to pull version-specific documentation and code examples directly from source repositories into your LLM context, with no local Node.js or npx required. Authenticate with Context7 when prompted.

Code Simplifier

Agent that simplifies and refines code for clarity, consistency, and maintainability while preserving functionality

Playwright

Browser automation and end-to-end testing MCP server by Microsoft. Enables Claude to interact with web pages, take screenshots, fill forms, click elements, and run automated browser tests.
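
The Context7 entry above needs no local Node.js because the client only has to know a URL. This sketch shows roughly what such a remote server entry could look like. The URL comes from the listing; the mcpServers, type, and url keys, the server name context7, and the remote_server_config helper are assumptions rather than the plugin's actual configuration.

```python
import json


def remote_server_config(name: str, url: str) -> str:
    """Hypothetical helper: render a remote MCP server entry as JSON."""
    # Assumption: the client accepts an "mcpServers" map with "type" and "url" keys.
    # There is no local command to launch, so no Node.js or npx is involved.
    config = {"mcpServers": {name: {"type": "http", "url": url}}}
    return json.dumps(config, indent=2)


# The server name "context7" is illustrative; the URL is the one in the listing.
rendered = remote_server_config("context7", "https://mcp.context7.com/mcp")
print(rendered)
```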