Human Design

Interfaces that look made by a person for the product, not generated: a design identity per project, colour that fits the business domain, every interaction state, real photographs, scroll motion that costs nothing in speed or SEO, and Chrome renders that measure the result. Covers sites, web apps, desktop, iOS, Android and online stores.

What’s included

human-design (Skill)

Design and build interfaces that look made by a person for the product, not generated: marketing sites, web apps, desktop and mobile apps, online stores. It derives a design identity from the subject…

Other plugins

Figma (Auto-connect)

Generate diagrams and better code from Figma context

Design

Accelerate design workflows: critique, design system management, UX writing, accessibility audits, research synthesis, and dev handoff. From exploration to pixel-perfect specs.

Canva (Auto-connect)

Search, create, autofill, and export Canva designs

Frontend Design

Frontend design skill for UI/UX implementation

Adobe

Design, combine, and edit with Adobe pro tools

Playwright

Browser automation and end-to-end testing MCP server by Microsoft. Enables Claude to interact with web pages, take screenshots, fill forms, click elements, and perform automated browser testing workflows.
