Human Resources

Streamline people operations: recruiting, onboarding, performance reviews, compensation analysis, and policy guidance. Maintain compliance and keep your team running smoothly.

You can use Human Resources for tasks such as these, each shown with an example prompt:

Performance Review:
"Draft a performance review summary based on this quarter's goals and feedback"

Compensation Analysis:
"Benchmark our senior engineer compensation against market data"

Onboarding:
"Create a 30-60-90 day onboarding plan for a new product manager"

Policy Guidance:
"Summarize our PTO policy and how it applies to part-time employees"

Other plugins

Slack

Slack AI tools for users and developers: interact with your workspace via the Slack MCP server and use skills to develop Slack apps.

Data

Write SQL, explore datasets, and generate insights faster. Build visualizations and dashboards, and turn raw data into clear stories for stakeholders.

Adobe

Bring together Adobe Creative Cloud tools for images, vectors, design, and video. Edit multiple assets at once, adapt them for different platforms, and complete multi-step creative workflows for polished results.

ZoomInfo

Search companies and contacts, enrich leads, find lookalikes, and get AI-ranked contact recommendations. Pre-built skills chain multiple ZoomInfo tools into complete B2B sales workflows.

Apollo

Prospect, enrich leads, load outreach sequences, and query sales analytics with Apollo.io through a one-click MCP server integration for Claude Code and Cowork.

BigQuery

Connect to BigQuery, query your datasets, and generate insights from the data.