Humantic AI

Buyer intelligence for sellers. Connects Claude to Humantic AI for account research, people research, buyer signals and personalized email, and adds seven sales skills that use this connection: buyer read, meeting prep, pursuit plan, prospecting, sales email, buying committee and expansion play.

  • Developer tier: Verified. Verified plugins come from developers whose identity Anthropic has verified.
  • Made by Humantic AI, Inc.

What’s included

  • Humantic AI: Connects to mcp.humantic.ai

  • buyer-read: Works out how one specific person communicates, what drives them and how to approach them before you reach out, call or pitch. Use when a seller says "who is this person", "how should I approach them"…
  • buying-committee: Maps and manages the group of people who decide on a deal, covering how each person thinks, where they will agree and clash, who to approach in what order, how to equip a champion, and who is missing. …
  • expansion-play: Finds what else an existing customer should be buying, who to raise it with, and when, after checking the current deployment is demonstrably working. Use when a seller or account manager says "upsell…
  • meeting-prep: Prepares a seller for a specific sales meeting around the one outcome it has to produce, covering who is in the room, how each person takes information, what changed at the account, and the ask plus a…
  • prospecting: Builds a short, ranked list of accounts and people to work this week, with a specific reason to reach out attached to every name. Use when a seller says "who should I prospect this week", "build me a…
  • pursuit-plan: Designs a pursuit of one named target account before the first touch, covering why now, who has to move, the way in, the first three touches, and when to walk away. Use when a seller says "help me bre…
  • sales-email: Writes or rewrites a sales email matched to the person receiving it, covering first-pitch emails, rewrites of a draft, replies, follow-ups after silence, one message to several stakeholders, and post-…

HubSpot

Auto-connect

CRM context for every answer, insight, and action

Shopify

Build, manage, and analyze your Shopify store

monday.com

Auto-connect

monday.com project management & CRM for projects, tasks, portfolios, boards, workflows, milestones, dependencies, forms, dashboards, cross-project portfolio status, and critical paths.

Small Business

Pre-built small business workflows to help you run and grow your business. Supports most of the tools you already use. You approve every step that touches money or customers. Install it, then ask Claude to help you get onboarded.

[Retiring] Intuit QuickBooks

Retiring January 2027. Send QuickBooks invoices, estimates and payment links; get reports, bills, customers, leads, payroll, benchmarks and loans. Move to Intuit QuickBooks to keep working in Claude.

Apollo.io

Auto-connect

Find leads by hiring and funding signals, enrich contacts, and manage outreach sequences
