Hunter

Find and verify professional email addresses, search contacts by domain, enrich company and person data, organize leads and lists, run outreach sequences, and push to your CRM, all directly in Claude.

  • Installs: 758

Other plugins

Frontend Design

Frontend design skill for UI/UX implementation

Superpowers

Core skills library for Claude Code: test-driven development (TDD), debugging, collaboration patterns, and proven techniques

Code Review

Automated code review for pull requests using multiple specialized agents with confidence-based scoring
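
A minimal sketch of one way confidence-based scoring could work. In the plugin, each finding is independently scored on a 0 to 100 scale and only high-scoring findings (default threshold of 80) are posted as comments. The Finding type, the filter_findings helper, the agent names, and the sample findings are all hypothetical and are not taken from the plugin.

```python
from dataclasses import dataclass


@dataclass(frozen=True)
class Finding:
    """Hypothetical record for one issue raised by a review agent."""
    agent: str
    message: str
    confidence: int  # 0 to 100 scale


def filter_findings(findings, threshold=80):
    """Hypothetical helper: keep findings at or above the threshold, highest first."""
    # 80 is the plugin's default threshold.
    kept = [f for f in findings if f.confidence >= threshold]
    return sorted(kept, key=lambda f: f.confidence, reverse=True)


# Hypothetical sample findings from three specialized agents.
findings = [
    Finding("style", "Inconsistent naming", 85),
    Finding("history", "Possible regression", 40),
    Finding("bugs", "Off-by-one in loop bound", 95),
]

report = filter_findings(findings)
print([f.agent for f in report])  # prints ['bugs', 'style']
```

Raising the threshold yields fewer reported findings, at the risk of hiding real issues that scored lower.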

Context7

Upstash Context7 MCP server for up-to-date documentation lookup. Connects to Context7's hosted remote MCP server (https://mcp.context7.com/mcp) to pull version-specific documentation and code examples directly from source repositories into your LLM context. No local Node.js or npx is required. Authenticate with Context7 when prompted.
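
A minimal sketch of what a client entry for this remote server might look like, built and printed as JSON. Only the URL comes from the listing; the "mcpServers", "type", and "url" keys, the "http" transport value, and the "context7" entry name are assumptions to check against your MCP client's documentation.

```python
import json

# From the listing: Context7's hosted remote MCP endpoint.
CONTEXT7_URL = "https://mcp.context7.com/mcp"

# Assumption: key names, transport value, and entry name are illustrative.
config = {
    "mcpServers": {
        "context7": {
            "type": "http",
            "url": CONTEXT7_URL,
        }
    }
}

# Serialize the entry; this only prints text and makes no network call.
config_text = json.dumps(config, indent=2)
print(config_text)
```

The entry holds a URL rather than a command to launch, which is consistent with needing no local Node.js or npx.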

Code Simplifier

Agent that simplifies and refines code for clarity, consistency, and maintainability while preserving functionality

Playwright

Microsoft's MCP server for browser automation and end-to-end testing. Lets Claude interact with web pages, take screenshots, fill forms, click elements, and run automated browser testing workflows.