HyperFrames

  • Made by: HeyGen
  • Installs: 2,119

HyperFrames by HeyGen: write HTML, render video. The plugin covers compositions, GSAP and runtime adapter animations, captions, voiceovers, audio-reactive visuals, and website-to-video capture.

Other plugins

Frontend Design

Frontend design skill for UI/UX implementation.

Superpowers

Core skills library for Claude Code: test-driven development (TDD), debugging, collaboration patterns, and proven techniques.

Code Review

Automated code review for pull requests, using multiple specialized agents with confidence-based scoring.

Context7

Upstash Context7 MCP server for up-to-date documentation lookup. Connects to Context7's hosted remote MCP server (https://mcp.context7.com/mcp) to pull version-specific documentation and code examples directly from source repositories into your LLM context. No local Node.js or npx is required. Authenticate with Context7 when prompted.
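
A minimal sketch of what a remote-server entry might look like in an MCP client config, showing why no local runtime is needed. Only the URL comes from the listing; the server name "context7" and the mcpServers/type/url layout are assumptions, and the plugin's own config may differ.

```python
import json

# Assumption: the client reads an "mcpServers" map whose entries have
# "type" and "url" fields. The name "context7" is hypothetical.
config = {
    "mcpServers": {
        "context7": {
            "type": "http",  # remote server, so no local command to launch
            "url": "https://mcp.context7.com/mcp",  # URL from the listing
        }
    }
}

# Serialize the entry as JSON text and print it.
config_json = json.dumps(config, indent=2)
print(config_json)
```

The entry holds a URL rather than a launch command, and it omits credentials because authentication happens when prompted.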

Code Simplifier

Agent that simplifies and refines code for clarity, consistency, and maintainability while preserving functionality.

Playwright

Browser automation and end-to-end testing MCP server by Microsoft. Enables Claude to interact with web pages, take screenshots, fill forms, click elements, and perform automated browser testing workflows.