HyperFrames by HeyGen

Edit videos and build motion effects, hooks, and captions with Claude.

Claude can now edit your videos with HyperFrames. Bring your footage and let agents cut and trim it and add motion effects, animated titles, hooks, and transitions. Then view the result and keep iterating on the edits through Claude, or open the HyperFrames studio to fine-tune elements and the timeline manually.

Tools

  • video_edits_open_panel
  • video_edits_wait
  • video_edits_apply
  • video_edits_list
  • video_comments_read
  • video_share_page
  • compose
  • get_project_status
  • video_edits_auto

Only use plugins from developers you trust. Anthropic does not control which tools developers make available and cannot verify that they will work as intended or that they won’t change.

Other plugins

Canva

Auto-connect

Search, create, autofill, and export Canva designs

By Canva

Figma

Auto-connect

Generate diagrams and better code from Figma context

By Figma

vidIQ

Research and create for YouTube, Instagram & TikTok

By vidIQ

Adobe

Design, combine, and edit with Adobe pro tools

By Adobe Inc.

Miro

Access and create new content on Miro boards

By Miro

Gamma

Create presentations, docs, socials, and sites with AI

By Gamma
