IBISWorld

Financials, risk data and analysis on 50,000 industries

Turn Claude into your personal industry analyst, powered by IBISWorld's coverage of thousands of industries and 10 million data points. Access revenue and employment statistics, financial ratios, risk scores, cost structures, trade data, analyst-written insights, and other industry metrics. Size markets, forecast trends, and assess risk in banking, consulting, accounting, sales, and other strategic workflows without leaving Claude.

Tools

  • fetch_metadata
  • fetch_chapters
  • search_company
  • search_industry
  • search_industry_region
  • search_procurement
  • search_business_environment
  • search_segment_benchmark

Only use plugins from developers you trust. Anthropic does not control which tools developers make available and cannot verify that they will work as intended or that they won’t change.

Intuit QuickBooks

Categorize bank transactions, reconcile accounts, send invoices, and run reports with QuickBooks in Claude.

By Intuit QuickBooks

Intuit Accountant Suite

Beta

Categorize, reconcile, close, and report on QuickBooks client books. Built for accounting and bookkeeping firms.

By Intuit QuickBooks

Pennylane

Ask Claude about your Pennylane data, with read-only access: invoices, bank transactions, ledger, financial statements, and VAT.

By Pennylane

AnythingMCP

Connect Claude to SAP, weclapp, DATEV, Odoo, Etsy, Shopware, Billbee, Sendcloud, Deutsche Bahn, Telegram, Bundesbank, and 180+ business APIs, or turn any REST, SOAP, GraphQL, or SQL API into MCP tools.

By helpcode.ai

Gemini

Connect AI assistants to live crypto markets, prediction markets, and your trading accounts, all through our secure, read-only plugin.

By Gemini Space Station, LLC

etoro

etoro. Where Our Collective Intelligence Meets Your Claude

By etoro
