ICD-10 Codes

Access ICD-10-CM and ICD-10-PCS code sets

The ICD-10 Codes Connector gives Claude access to the complete ICD-10-CM (diagnosis) and ICD-10-PCS (procedure) code sets for medical classification and billing.
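
The two code sets have different shapes, which hints at whether a code is a diagnosis or a procedure. Here is a minimal sketch, assuming simplified patterns and a hypothetical helper named candidate_code_sets (not part of the connector). It checks shape only, so a match does not mean the code exists.

```python
import re

# Assumption: simplified ICD-10-CM shape. A letter, two alphanumerics,
# then up to four more characters, with an optional dot after the third.
CM_SHAPE = re.compile(r"[A-Z][0-9A-Z]{2}(?:\.?[0-9A-Z]{1,4})?")

# ICD-10-PCS shape: exactly seven characters, no dot, no letters I or O.
PCS_SHAPE = re.compile(r"[0-9A-HJ-NP-Z]{7}")


def candidate_code_sets(code: str) -> list:
    """Hypothetical helper: list the code sets whose shape matches `code`."""
    normalized = code.strip().upper()
    matches = []
    if CM_SHAPE.fullmatch(normalized):
        matches.append("ICD-10-CM")
    if PCS_SHAPE.fullmatch(normalized):
        matches.append("ICD-10-PCS")
    return matches


print(candidate_code_sets("E11.9"))    # ['ICD-10-CM']
print(candidate_code_sets("0DTJ4ZZ"))  # ['ICD-10-PCS']
print(candidate_code_sets("BW03ZZZ"))  # ['ICD-10-CM', 'ICD-10-PCS']
```

The helper returns a list because an undotted seven-character code that starts with a letter can fit both patterns; only a lookup against the actual code sets settles such cases.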

Tools

  • get_hierarchy
  • get_by_category
  • get_by_body_system
  • lookup_code
  • search_diagnosis_by_code
  • search_diagnosis_by_description
  • search_procedure_by_code
  • search_procedure_by_description
  • validate_code
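
To show how one of these tools might be invoked, the sketch below builds a request message for the Model Context Protocol (MCP), where clients send JSON-RPC "tools/call" requests. The build_tool_call helper is hypothetical; the real argument names come from each tool's input schema.

```python
import json

# Tool names as listed for the connector.
TOOLS = frozenset({
    "get_hierarchy",
    "get_by_category",
    "get_by_body_system",
    "lookup_code",
    "search_diagnosis_by_code",
    "search_diagnosis_by_description",
    "search_procedure_by_code",
    "search_procedure_by_description",
    "validate_code",
})


def build_tool_call(request_id: int, name: str, arguments: dict) -> str:
    """Hypothetical helper: serialize an MCP-style tools/call request."""
    if name not in TOOLS:
        raise ValueError(f"unknown tool: {name}")
    # MCP's JSON-RPC 2.0 envelope.
    return json.dumps({
        "jsonrpc": "2.0",
        "id": request_id,
        "method": "tools/call",
        "params": {"name": name, "arguments": arguments},
    })


# Replace <argument-name> with the name from the tool's input schema.
message = build_tool_call(1, "validate_code", {"<argument-name>": "E11.9"})
print(message)
```

The sketch only constructs the message and does not send it; checking the name first catches a mistyped tool before any request is made.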

Other plugins

Vercel

Auto-connect

Analyze, debug, and manage projects and deployments

By Vercel

PubMed

Search biomedical literature from PubMed

By Anthropic

Context7

Up-to-date docs for LLMs and AI code editors

By Context7

Stripe

Payment processing and financial infrastructure tools

By Stripe

Microsoft Learn

Search trusted Microsoft docs to power your development

By Microsoft

Clinical Trials

Access ClinicalTrials.gov data

By Anthropic
