ICE Data Services

Analyze U.S. fixed income trade and reference data

Query real-time and historical trades in corporate bonds, agency bonds, and securitized products reported to FINRA's Trade Reporting and Compliance Engine (TRACE), as well as municipal bond trades reported to the MSRB's Real-Time Transaction Reporting System (RTRS). Look up bond reference data, including coupon details and maturity dates.

Tools

  • ids_query_trades
  • ids_get_reference_data
  • ids_describe_concept
  • ids_get_schema
  • ids_classify_trade_size
  • ids_compute

Only use plugins from developers you trust. Anthropic does not control which tools developers make available and cannot verify that they will work as intended or that they won’t change.

Other plugins

Vercel

Auto-connect

Analyze, debug, and manage projects and deployments

By Vercel

Context7

Up-to-date docs for LLMs and AI code editors

By Context7

Stripe

Payment processing and financial infrastructure tools

By Stripe

Microsoft Learn

Search trusted Microsoft docs to power your development

By Microsoft

Exa

Auto-connect

Web search and code documentation search

By Exa

Intuit QuickBooks

Categorize bank transactions, reconcile accounts, send invoices, and run reports with QuickBooks in Claude.

By Intuit QuickBooks
