Internet Computer

Ask questions and perform actions across Internet Computer (ICP) apps using your Internet Identity.

ICP MCP connects Claude to Internet Computer (ICP) applications and Cloud Engines. Directly from your conversation, you can discover apps and their services, query app data, make authorized updates, and create and deploy new ICP apps. Internet Identity lets Claude act on your behalf using your app-specific identity. Existing apps must explicitly enable agent access before Claude can use them. Financial transactions are not supported.
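
The two restrictions (opt-in agent access and no financial transactions) can be pictured as a check that runs before any action. This is a minimal sketch, not ICP MCP's own logic: the App record, its fields, the is_financial flag, and check_request are all hypothetical names used only for illustration.

```python
from dataclasses import dataclass


@dataclass(frozen=True)
class App:
    # Hypothetical record: these fields are assumptions, not ICP MCP's schema.
    name: str
    agent_access_enabled: bool


def check_request(app: App, is_financial: bool) -> tuple[bool, str]:
    """Hypothetical helper: return (allowed, reason) for an action on an app."""
    # Existing apps must opt in before an agent can use them.
    if not app.agent_access_enabled:
        return False, f"{app.name} has not enabled agent access"
    # Financial transactions are refused even when the app has opted in.
    if is_financial:
        return False, "financial transactions are not supported"
    return True, "allowed"


notes = App(name="example-notes", agent_access_enabled=True)  # hypothetical app
print(check_request(notes, is_financial=False))  # (True, 'allowed')
```

The two conditions are independent, so enabling agent access does not lift the restriction on financial transactions.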

Tools

  • candid_syntax_guide
  • canister_query
  • canister_update_call
  • get_app_principal
  • get_canister_api_doc
  • get_canister_candid
  • get_canister_oql_schema
  • icp_deploy
  • icp_deploy_upload
  • icp_oql_guide
  • list_app_accounts
  • open_app

Only use plugins from developers you trust. Anthropic does not control which tools developers make available and cannot verify that they will work as intended or that they won’t change.

Wispr Flow

Auto-connect

Your meetings, notes, and tasks from Wispr Flow, now available as native context for Claude.

By Wispr Flow

Notion

Auto-connect

Connect your Notion workspace to search and update content and power workflows across tools.

By Notion

Atlassian

Auto-connect

Search, read, and update Jira, Confluence, Bitbucket, Loom, and other Atlassian apps with your existing Atlassian permissions.

By Atlassian

HubSpot

Auto-connect

CRM context for every answer, insight, and action.

By HubSpot

Linear

Auto-connect

Manage issues, projects, and team workflows in Linear.

By Linear (Linear Orbit, Inc.)

Granola

Auto-connect

The AI notepad for meetings, now in Claude. Ask about your notes, transcripts, and meeting context.

By Granola
