IDC Quanta

IDC market intelligence and technology sourcing in Claude, grounded in live IDC data with cited sources. Ask about market size and forecasts, vendor share and rankings, IT spending, MarketScape positioning and competitive strategy, or get help choosing a technology: requirements, a scored vendor shortlist, an RFP, and negotiation preparation. Requires an IDC subscription.

What’s included

  • idc-quanta: IDC market intelligence and technology sourcing, grounded in live IDC data. Market intelligence: market size, growth and forecasts, vendor revenue, share and rankings, IT and vertical spending, Market…

Vercel

Auto-connect

Analyze, debug, and manage projects and deployments

Context7

Up-to-date docs for LLMs and AI code editors

Small Business

Pre-built workflows to help you run and grow your small business. Supports most of the tools you already use. You approve every step that touches money or customers. Install it, then ask Claude to help you get onboarded.

Stripe

Payment processing and financial infrastructure tools

Product Management

Write feature specs, plan roadmaps, and synthesize user research faster. Keep stakeholders updated and stay ahead of the competitive landscape.

Microsoft Docs

Access official Microsoft documentation, API references, and code samples for Azure, .NET, Windows, and more.
