IDC Quanta

IDC Quanta connects Claude to 60+ years of trusted, proprietary IDC research and data, embedded in your answers, outputs, and artifacts, with every figure cited to its source.

IDC Quanta, the technology intelligence fabric for AI-enabled enterprises, connects Claude to IDC's research library, which is built from 60+ years of market intelligence and more than 15 billion data points. Ask a plain-language question about market sizing, vendor evaluation, competitive positioning, or forecasts, and get back a sourced answer, a vendor scorecard, or a competitive brief. Every figure links to the original IDC document, so a number can always be traced back to the analyst behind it. IDC Quanta retrieves only the IDC content a user is entitled to; it does not create, edit, or delete anything in a user's account.

Tools

  • document-download_search_download_document
  • qda_qda_execute_query
  • qda_qda_export
  • qda_qda_gather_context_for_dataset
  • qda_qda_list_attributes_values
  • qda_qda_list_datasets
  • qda_qda_list_libraries
  • qda_qda_list_profiles
  • search_get_full_document
  • search_lookup_entities
  • search_search_data_products
  • search_search_documents
  • techleader_get_market
  • techleader_get_market_requirements
  • techleader_get_market_vendor_details
  • techleader_get_market_vendor_ratings
  • techleader_get_product
  • techleader_get_vendor
  • techleader_get_vendor_info
  • techleader_get_vst_data
  • techleader_list_market_categories
  • techleader_list_markets
  • techleader_list_products
  • techleader_list_vendors
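
The tool names above appear to share a small set of prefixes. The minimal sketch below groups them by prefix (the text before the first underscore) and checks whether any name contains the verbs create, edit, or delete. The names `TOOLS`, `WRITE_VERBS`, `group_by_prefix`, and `names_with_write_verbs` are hypothetical and are not part of IDC Quanta.

```python
from collections import defaultdict

# Tool names copied from the list above.
TOOLS = [
    "document-download_search_download_document",
    "qda_qda_execute_query",
    "qda_qda_export",
    "qda_qda_gather_context_for_dataset",
    "qda_qda_list_attributes_values",
    "qda_qda_list_datasets",
    "qda_qda_list_libraries",
    "qda_qda_list_profiles",
    "search_get_full_document",
    "search_lookup_entities",
    "search_search_data_products",
    "search_search_documents",
    "techleader_get_market",
    "techleader_get_market_requirements",
    "techleader_get_market_vendor_details",
    "techleader_get_market_vendor_ratings",
    "techleader_get_product",
    "techleader_get_vendor",
    "techleader_get_vendor_info",
    "techleader_get_vst_data",
    "techleader_list_market_categories",
    "techleader_list_markets",
    "techleader_list_products",
    "techleader_list_vendors",
]

# Hypothetical set: the three actions the listing says the plugin does not perform.
WRITE_VERBS = {"create", "edit", "delete"}


def group_by_prefix(names):
    """Hypothetical helper: map each prefix to the rest of its tool names."""
    groups = defaultdict(list)
    for name in names:
        # Split each name at its first underscore.
        prefix, _, rest = name.partition("_")
        groups[prefix].append(rest)
    return dict(groups)


def names_with_write_verbs(names):
    """Hypothetical helper: return names with a write verb as a whole word."""
    return [name for name in names if WRITE_VERBS & set(name.split("_"))]


prefixes = group_by_prefix(TOOLS)
for prefix, rests in prefixes.items():
    print(f"{prefix}: {len(rests)}")
# document-download: 1
# qda: 7
# search: 4
# techleader: 12

print(names_with_write_verbs(TOOLS))
# []
```

The empty result is consistent with the retrieval-only description, but it reflects only how the tools are named, not what they do when called.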

Only use plugins from developers you trust. Anthropic does not control which tools developers make available and cannot verify that they will work as intended or that they won’t change.
