idealista

Find properties to buy or rent

The easiest way to buy or rent properties is now on Claude 😊

Connect idealista to Claude and you’ll get access to the largest selection of property listings in Spain, Italy, Portugal, and France (beta), including photos, property descriptions, and idealista maps, all combined with Claude’s conversational capabilities.

Try asking Claude, by voice or text, things like:

• show me flats with a lift in the Malasaña area of Madrid for under €1,000 a month

• find a motorcycle garage in Lisbon

• any rooms with a private bathroom and terrace in Florence?

You can also refine your search by telling Claude your specific requirements.

Try it now: connect idealista to Claude.

Tools

  • get_howto
  • guide_idealista_assistant
  • property_detail
  • search_properties

Only use plugins from developers you trust. Anthropic does not control which tools developers make available and cannot verify that they will work as intended or that they won’t change.

More plugins

Thumbtack

Find and hire local pros in Claude

By Thumbtack

Taskrabbit Booking Assistance

Find & book local Taskrabbit services near you

By Taskrabbit

Checkatrade

Find trusted local tradespeople and book fixed-price jobs without leaving Claude

By Checkatrade

Google Drive

Search, read, and upload files instantly

By Google

Gmail

Draft replies, summarize threads, and search your inbox

By Google

Google Calendar

Manage your schedule and coordinate meetings effortlessly

By Google
