Idiolect

Make Claude write in your real writing voice.

Idiolect makes Claude write in your real writing voice instead of a generic AI one. Capture your voice once from a few things you've actually written, and Idiolect builds a portable profile of how you write. After that, every draft or rewrite the connector returns sounds like you, and each one is scored on a validated voice-fidelity metric (LUAR), so the match is measured, not guessed. Your writing samples stay private. Capturing your voice, getting your voice card, and scoring text are free; Pro unlocks full ghostwriting.
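
To give a feel for what "measured, not guessed" could mean, here is a minimal sketch of one common way to compare writing styles. It assumes each text has already been turned into a style embedding by an authorship model such as LUAR, averages the sample embeddings into a profile, and compares a draft to that profile with cosine similarity. The averaging step, the cosine score, the function names, and the toy vectors are all assumptions for illustration, not Idiolect's actual scoring method.

```python
import math


def build_profile(sample_embeddings):
    """Hypothetical helper: average the sample embeddings dimension by dimension."""
    count = len(sample_embeddings)
    return [sum(dim) / count for dim in zip(*sample_embeddings)]


def voice_score(profile, draft_embedding):
    """Hypothetical helper: cosine similarity in [-1, 1]; higher means closer."""
    dot = sum(p * d for p, d in zip(profile, draft_embedding))
    profile_norm = math.sqrt(sum(p * p for p in profile))
    draft_norm = math.sqrt(sum(d * d for d in draft_embedding))
    if profile_norm == 0 or draft_norm == 0:
        raise ValueError("cannot score a zero-length embedding")
    return dot / (profile_norm * draft_norm)


# Assumption: made-up 3-dimensional vectors stand in for real model embeddings.
samples = [[1.0, 0.0, 1.0], [1.0, 2.0, 1.0]]
profile = build_profile(samples)

close_score = voice_score(profile, [1.0, 1.0, 0.5])  # points roughly along the profile
far_score = voice_score(profile, [1.0, -1.0, 0.5])   # points mostly away from it

print(round(close_score, 2), round(far_score, 2))  # prints: 0.96 0.19
```

Cosine similarity compares the direction of two vectors and ignores their length, so under these assumptions the draft that points the same way as the profile scores higher.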

Tools

  • get_my_voice
  • score_voice
  • rewrite_in_voice
  • draft_in_voice

Only use plugins from developers you trust. Anthropic does not control which tools developers make available and cannot verify that they will work as intended or that they won’t change.

Google Drive

Search, read, and upload files instantly

By Google

Gmail

Draft replies, summarize threads, and search your inbox

By Google

Google Calendar

Manage your schedule and coordinate meetings effortlessly

By Google

Microsoft 365

Access SharePoint, OneDrive, Outlook, and Teams directly in Claude

By Anthropic

Canva

Auto-connect

Search, create, autofill, and export Canva designs

By Canva

Slack

Auto-connect

Send messages, create canvases, and fetch Slack data

By Slack
