IDMP Plugin

TDengine IDMP plugin with packaged skills for discovery, schema inspection, and safe operational workflows.

What’s included

  • idmp-ai: IDMP AI skill. Use it to confirm AI availability and usable data, inspect chat sessions, generate recommended questions or panels, create analyses or panels from prompts, and distinguish chat recordin…
  • idmp-analysis: IDMP analysis skill for listing, searching, reading, resuming, and preparing analysis create flows with path, trigger type, sub-template, and output-attribute checks.
  • idmp-annotation: IDMP annotation skill. Use it to read and write element annotations while keeping element annotations separate from event annotations.
  • idmp-attribute: IDMP attribute skill for reading definitions and values, checking history, evaluating expressions, reserving names, and safely writing test data.
  • idmp-dashboard: IDMP dashboard skill for listing dashboards, reading details, updating layout and order, templating stable dashboards, and keeping dashboard lifecycle separate from panel lifecycle.
  • idmp-data: IDMP data import/export skill. Use it to inspect exportable root elements, review import/export records, download artifacts, and distinguish package export, artifact download, and import flows.