IFTTT

Connect, control, and automate 1,000+ apps with IFTTT

Connect IFTTT to Claude to run actions, query data, and manage your automations across 1,000+ services. Claude can search your apps for information, run tasks on demand, and create or update Applets for you. Describe what you want in plain language, and Claude can save you time by handling repetitive tasks, syncing data between productivity apps, and controlling smart home devices directly from the chat.

Tools

  • get_user_info
  • get_services
  • search_services
  • get_triggers
  • get_actions
  • get_queries
  • run_action
  • run_query
  • search_applets
  • get_applet
  • create_applet
  • enable_applet
  • connect_service
  • geocode

Only use plugins from developers you trust. Anthropic does not control which tools developers make available and cannot verify that they will work as intended or that they won’t change.
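
Because the set of tools can change, one possible precaution is to compare what a plugin currently offers against the tools you have already reviewed. The sketch below is a simple name-based allowlist, not a feature of Claude or IFTTT. The decide and drift helpers are hypothetical, and the choice of which tools change state is a guess based on their names.

```python
# Tool names copied from this listing, treated as the reviewed set.
REVIEWED = {
    "get_user_info", "get_services", "search_services", "get_triggers",
    "get_actions", "get_queries", "run_action", "run_query",
    "search_applets", "get_applet", "create_applet", "enable_applet",
    "connect_service", "geocode",
}

# Assumption: inferred from the names alone, these tools change state.
STATE_CHANGING = {"run_action", "create_applet", "enable_applet", "connect_service"}


def decide(tool):
    """Hypothetical policy: block unknown tools, confirm state-changing ones."""
    if tool not in REVIEWED:
        return "block"
    if tool in STATE_CHANGING:
        return "confirm"
    return "allow"


def drift(advertised):
    """Hypothetical check: return (added, removed) names versus the reviewed set."""
    current = set(advertised)
    return sorted(current - REVIEWED), sorted(REVIEWED - current)


# Made-up scenario: one tool disappears and a hypothetical new one appears.
advertised = (REVIEWED - {"geocode"}) | {"example_new_tool"}
added, removed = drift(advertised)
print(added, removed)  # ['example_new_tool'] ['geocode']
```

A check like this catches added or removed names only. It cannot detect a tool that keeps its name but changes its behavior.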

Other plugins

Wispr Flow

Auto-connect

Your meetings, notes, and tasks from Wispr Flow, now available as native context for Claude.

Notion

Auto-connect

Connect your Notion workspace to search and update content and to power workflows across tools.

Atlassian

Auto-connect

Search, read, and update Jira, Confluence, Bitbucket, Loom, and other Atlassian apps with your existing Atlassian permissions.

HubSpot

Auto-connect

CRM context for every answer, insight, and action.

Linear

Auto-connect

Manage issues, projects, and team workflows in Linear.

Granola

Auto-connect

The AI notepad for meetings, now in Claude. Ask about your notes, transcripts, and meeting context.
