iHatePosting

Social media automation skill for the iHatePosting CLI. Schedules posts, manages integrations, uploads media, and tracks analytics across 15 platforms: X, LinkedIn (profiles and pages), Instagram, Facebook, Threads, YouTube, TikTok, Pinterest, Bluesky, Mastodon, Google Business, Discord, Slack, Telegram, and Tumblr.

  • Made by Parag Hasmukhbhai Gajera

Other plugins

Frontend Design

Frontend design skill for UI/UX implementation.

Superpowers

Core skills library for Claude Code: TDD, debugging, collaboration patterns, and proven techniques.

Code Review

Automated code review for pull requests, using multiple specialized agents with confidence-based scoring.
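
A minimal sketch of one way confidence-based scoring could work. In the plugin, each finding is scored on a 0 to 100 confidence scale and only high-confidence findings (default threshold: 80) are posted. This is not the plugin's own code: the Finding type, the keep_confident helper, the agent names, and the sample findings are all hypothetical.

```python
from dataclasses import dataclass

# Scores run from 0 to 100 and 80 is the plugin's default threshold.
MIN_CONFIDENCE = 80


@dataclass(frozen=True)
class Finding:
    """Hypothetical record for one issue reported by one review agent."""
    agent: str
    message: str
    confidence: int


def keep_confident(findings, threshold=MIN_CONFIDENCE):
    """Hypothetical helper: drop findings below the threshold, highest score first."""
    kept = [f for f in findings if f.confidence >= threshold]
    return sorted(kept, key=lambda f: f.confidence, reverse=True)


# Made-up findings from three hypothetical agents.
findings = [
    Finding("style", "variable name is unclear", 40),
    Finding("bugs", "loop bound is off by one", 85),
    Finding("security", "query is built from raw user input", 95),
]

for finding in keep_confident(findings):
    print(f"[{finding.confidence}] {finding.agent}: {finding.message}")
```

A higher cutoff reports fewer false positives but risks hiding real issues.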

Context7

Upstash Context7 MCP server for up-to-date documentation lookup. Connects to Context7's hosted remote MCP server (https://mcp.context7.com/mcp) to pull version-specific documentation and code examples directly from source repositories into your LLM context. No local Node.js or npx is required. Authenticate with Context7 when prompted.
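
As a rough illustration of a remote connection, the sketch below builds a client config entry that points at the hosted URL instead of launching a local process. Only the URL comes from this listing. The mcpServers layout, the "type" and "url" keys, and the server name "context7" are assumptions about the client's config format, so check them against your client's documentation.

```python
import json

# Hosted endpoint given in the listing.
CONTEXT7_URL = "https://mcp.context7.com/mcp"

# Assumption: the client reads remote servers from an "mcpServers" map
# with "type" and "url" keys. The name "context7" is an arbitrary label.
config = {
    "mcpServers": {
        "context7": {
            "type": "http",
            "url": CONTEXT7_URL,
        }
    }
}

# Serialize the entry as JSON and print it.
config_json = json.dumps(config, indent=2)
print(config_json)
```

The entry holds a URL and no command to run, which is why no local Node.js or npx is involved.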

Code Simplifier

Agent that simplifies and refines code for clarity, consistency, and maintainability while preserving functionality.

Playwright

Microsoft's MCP server for browser automation and end-to-end testing. Enables Claude to interact with web pages, take screenshots, fill forms, click elements, and run automated browser testing workflows.