IHME GBD

Explore IHME Global Burden of Disease data: causes of death, disease burden, and risk factors worldwide.

Ask Claude about any country, region, cause, or risk factor in the Institute for Health Metrics and Evaluation's Global Burden of Disease (GBD) study, the largest and most comprehensive effort to quantify health loss across places and over time. The connector retrieves results directly from the GBD database; it does not model or generate new values.

Query deaths, disability-adjusted life years (DALYs), years of life lost (YLLs), and years lived with disability (YLDs); risk factor exposures and attributable burden; life expectancy, healthy life expectancy (HALE), child mortality, population, and fertility; and detailed injury, impairment, and pathogen data. Socio-demographic Index (SDI) values add context for comparing places at different levels of development.
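
These burden measures fit together: DALYs are the sum of YLLs and YLDs. Here is a minimal sketch of how you might use that to cross-check numbers from a query, assuming all three are point estimates for the same location, year, age group, sex, cause, and metric. The function names, the 1% tolerance, and the counts are hypothetical; they are not connector tools or GBD estimates.

```python
import math


def dalys_consistent(dalys, ylls, ylds, rel_tol=0.01):
    """Hypothetical helper: True if DALYs match YLLs + YLDs within rel_tol."""
    # Assumption: a 1% tolerance absorbs rounding in displayed values.
    return math.isclose(dalys, ylls + ylds, rel_tol=rel_tol)


def fatal_share(ylls, ylds):
    """Hypothetical helper: fraction of burden due to premature death."""
    return ylls / (ylls + ylds)


# Placeholder counts for illustration only, not GBD estimates.
ylls, ylds, dalys = 750_000, 250_000, 1_000_000

print(dalys_consistent(dalys, ylls, ylds))  # True
print(f"{fatal_share(ylls, ylds):.0%}")     # 75%
```

The check suits point estimates only; the lower and upper bounds of uncertainty intervals generally do not add up this way.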

Beyond direct queries, five ready-made profiles generate narrative overviews with tables, charts, and maps: Location, Location Comparison, Disease, Sub-cause Comparison, and Risk-Outcome. Ask in plain language, then narrow, broaden, or challenge the results with follow-up questions. No special commands are required.

Example questions:

• What are the top causes of death in Nigeria?

• How has life expectancy in China changed over time?

• Which risk factors drive the most cardiovascular disease in Latin America?

• Compare child mortality across India's states.

Think of it as a fast, conversational front-end for exploring GBD data, one that complements IHME's GBD Compare and Results Tool rather than replacing them.

Tools

  • build_choropleth_map
  • build_disease_children_profile
  • build_disease_profile
  • build_location_children_profile
  • build_location_profile
  • build_risk_outcome_profile
  • check_profile_cache
  • define_term
  • get_actual_vs_expected
  • get_cause_burden
  • get_cause_trend
  • get_child_mortality_trend
  • get_etiology
  • get_fertility
  • get_hale
  • get_impairment
  • get_injury_burden
  • get_le_decomposition
  • get_life_expectancy
  • get_mmr
  • get_mortality_probability
  • get_multi_location_trend
  • get_percent_change
  • get_population

Only use plugins from developers you trust. Anthropic does not control which tools developers make available and cannot verify that they will work as intended or that they won’t change.
