Image Enhancer

Sharpen and restore a blurry, noisy or old photo from your MegaScenes library, with cleaner detail, less grain, restored faces and higher resolution.

What’s included

  • Megascenes Image Enhancer: Connects to megascenes.com

  • image-enhancer: Use whenever the person asks for a blurry, noisy or old photo to be enhanced, unblurred, restored or sharpened. Delivers it as a finished file with Image Enhancer by MegaScenes; checking the price is…

Canva

Auto-connect

Search, create, autofill, and export Canva designs

Figma

Auto-connect

Generate diagrams and better code from Figma context

Frontend Design

Frontend design skill for UI/UX implementation

vidIQ

Research and create for YouTube, Instagram & TikTok

Adobe

Design, combine, and edit with Adobe pro tools

Design

Accelerate design workflows: critique, design system management, UX writing, accessibility audits, research synthesis, and dev handoff. From exploration to pixel-perfect specs.
