Image Generator

Shape illustration: assemble a modular pattern tile from explicit shapes, repetitions, layout and palette, and save it in your MegaScenes library. Pattern tiles are composed without a generative media model.

  • Developer tier: Verified. Verified plugins come from developers whose identity Anthropic has verified.
  • Made by MegaScenes

What’s included

  • Image Generator Megascenes: Connects to megascenes.com

  • shape-composition-megascenes: Use when the person wants a modular geometric pattern tile. Assemble explicit shapes, repetitions, layout and palette with MegaScenes, then give the person a link to the file.
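
To illustrate what composing a tile from explicit shapes, repetitions, layout and palette can look like, here is a minimal sketch. It does not use the MegaScenes service. The SVG output format, the three shape types, the diagonal grid layout, and every name in it (TileSpec, draw_shape, compose_tile) are hypothetical assumptions, not the plugin's actual interface.

```python
from dataclasses import dataclass
from xml.sax.saxutils import quoteattr


@dataclass(frozen=True)
class TileSpec:
    """Hypothetical tile description (assumption, not a MegaScenes schema)."""
    shapes: tuple   # shape names, cycled diagonally across the grid
    palette: tuple  # fill colors, cycled row by row
    rows: int       # vertical repetitions
    cols: int       # horizontal repetitions
    cell: int       # side length of one grid cell, in SVG user units


def draw_shape(kind, x, y, size, color):
    """Return one SVG element drawn in the cell whose top-left corner is (x, y)."""
    fill = quoteattr(color)  # quote and escape the attribute value
    half = size // 2
    if kind == "circle":
        return f'<circle cx="{x + half}" cy="{y + half}" r="{half}" fill={fill}/>'
    if kind == "square":
        return f'<rect x="{x}" y="{y}" width="{size}" height="{size}" fill={fill}/>'
    if kind == "triangle":
        points = f"{x},{y + size} {x + half},{y} {x + size},{y + size}"
        return f'<polygon points="{points}" fill={fill}/>'
    raise ValueError(f"unknown shape: {kind}")


def compose_tile(spec):
    """Build the tile as an SVG string (assumed format); no model or randomness."""
    width, height = spec.cols * spec.cell, spec.rows * spec.cell
    parts = [
        f'<svg xmlns="http://www.w3.org/2000/svg" width="{width}" height="{height}">'
    ]
    for r in range(spec.rows):
        color = spec.palette[r % len(spec.palette)]
        for c in range(spec.cols):
            # Assumed layout: the shape index shifts by one per row and per column.
            kind = spec.shapes[(r + c) % len(spec.shapes)]
            parts.append(draw_shape(kind, c * spec.cell, r * spec.cell, spec.cell, color))
    parts.append("</svg>")
    return "\n".join(parts)


if __name__ == "__main__":
    example = TileSpec(("circle", "triangle"), ("#1b4965", "#f4a259"), 4, 4, 40)
    print(compose_tile(example))
```

Because every element follows from the specification, the same input always yields the same tile. Under this layout, the tile repeats seamlessly when the row and column counts are multiples of the number of shapes and the row count is also a multiple of the number of colors.
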

Other plugins

Canva

Auto-connect

Search, create, autofill, and export Canva designs

Figma

Auto-connect

Generate diagrams and better code from Figma context

Frontend Design

Frontend design skill for UI/UX implementation

vidIQ

Research and create for YouTube, Instagram & TikTok

Adobe

Design, combine, and edit with Adobe pro tools

Design

Accelerate design workflows: critique, design system management, UX writing, accessibility audits, research synthesis, and dev handoff. From exploration to pixel-perfect specs.
