Image Upscaler

Enlarge, enhance and sharpen an image from your MegaScenes library to 2x or 4x its size for print, wallpapers and 4K screens. The larger file is generated in seconds.

What’s included

  • Megascenes Upscale: Connects to megascenes.com

  • image-upscalerUse whenever the person asks for an image to be upscaled, enlarged, enhanced, sharpened or made higher resolution, for print or a large screen. Makes it as a finished file with Image Upscaler by MegaS…
View all plugins

Canva

Auto-connect

Search, create, autofill, and export Canva designs

Figma

Auto-connect

Generate diagrams and better code from Figma context

Frontend Design

Frontend design skill for UI/UX implementation

vidIQ

Research and create for YouTube, Instagram & TikTok

Adobe

Design, combine, and edit with Adobe pro tools

Design

Accelerate design workflows from exploration to pixel-perfect specs: critique, design system management, UX writing, accessibility audits, research synthesis, and dev handoff.
