iManage Work

Governed knowledge. AI ready.

The iManage Work Connector for MCP (Model Context Protocol) securely connects governed iManage content to Claude. Replace custom integrations with one open protocol, keep documents in iManage without bulk exports or replication, and keep Claude's access permission-bound and auditable as your AI strategy evolves.

Tools

  • download_document
  • fetch
  • get_container_children
  • get_document_profile
  • get_document_versions
  • get_libraries
  • get_recent_documents
  • get_recent_workspaces
  • get_rows_from_csv_document
  • get_user_information
  • get_workspace_profile
  • get_workspace_templates
  • search
  • search_workspaces
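
An MCP client such as Claude invokes these tools by name over JSON-RPC 2.0, using the protocol's `tools/list` method to discover them and `tools/call` to run one. The following is a minimal sketch of how those two request messages are shaped. It only builds the messages and leaves out the transport, session initialization, and authentication. The tool names come from the list above; the helper functions are hypothetical and the argument name is a placeholder, since this page does not publish the tools' input schemas.

```python
import itertools
import json

# Tool names copied from the connector's tool list.
IMANAGE_TOOLS = frozenset({
    "download_document", "fetch", "get_container_children",
    "get_document_profile", "get_document_versions", "get_libraries",
    "get_recent_documents", "get_recent_workspaces",
    "get_rows_from_csv_document", "get_user_information",
    "get_workspace_profile", "get_workspace_templates",
    "search", "search_workspaces",
})

# Each JSON-RPC request gets a unique id so its response can be matched to it.
_request_ids = itertools.count(1)


def build_request(method, params=None):
    """Hypothetical helper: wrap a method and optional params in a JSON-RPC 2.0 envelope."""
    message = {"jsonrpc": "2.0", "id": next(_request_ids), "method": method}
    if params is not None:
        message["params"] = params
    return message


def build_tool_call(name, arguments):
    """Hypothetical helper: build a tools/call request, rejecting unlisted tool names."""
    if name not in IMANAGE_TOOLS:
        raise ValueError(f"unknown tool: {name}")
    return build_request("tools/call", {"name": name, "arguments": arguments})


# Ask the server which tools it exposes and what inputs each one accepts.
list_request = build_request("tools/list")

# Replace the placeholder with an argument name from the tool's inputSchema.
search_request = build_tool_call("search", {"<argument_name>": "engagement letter"})

print(json.dumps(list_request))
print(json.dumps(search_request))
```

In practice, a client would take the tool names and argument names from the `tools/list` response, where each tool carries an `inputSchema`, rather than hard-coding them, because the available tools can change.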

Only use plugins from developers you trust. Anthropic does not control which tools developers make available and cannot verify that they will work as intended or that they won’t change.

Other plugins

Google Drive

Search, read, and upload files instantly

By Google

Microsoft 365

Access SharePoint, OneDrive, Outlook, and Teams directly in Claude

By Anthropic

Slack

Auto-connect

Send messages, create canvases, and fetch Slack data

By Slack

Notion

Auto-connect

Connect your Notion workspace to search, update, and power workflows across tools

By Notion

Atlassian

Auto-connect

Search, read, and update Jira, Confluence, Bitbucket, Loom, and other Atlassian apps with your existing Atlassian permissions

By Atlassian

Linear

Auto-connect

Manage issues, projects, and team workflows in Linear

By Linear (Linear Orbit, Inc.)
