iMessage

iMessage channel for Claude Code that reads chat.db directly and sends via AppleScript. Access control is built in; manage pairing, allowlists, and policy via /imessage:access.

  • Installs: 15,728

Bridge Claude Code to iMessage on macOS. This plugin reads your local chat.db directly and sends replies through AppleScript, so the bridge runs entirely on your Mac, with no external servers and no tokens. Built-in access control lets you decide exactly who can reach your assistant: allowlist specific contacts by phone number or Apple ID, approve new contacts with code-based pairing, or restrict access to self-chat only. Group chats are supported, and configurable mention patterns make Claude respond only when addressed.
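
The read-and-reply loop is easier to picture in code. This is a minimal sketch of the general approach, not the plugin's source: the database path, the table and column names (message, handle, chat, chat_message_join), the AppleScript wording, and all function names are assumptions that may differ across macOS versions.

```python
import sqlite3
import subprocess
from pathlib import Path

# Assumption: usual location of the Messages database.
DB_PATH = Path.home() / "Library" / "Messages" / "chat.db"

# Assumption: table and column names. Rows with NULL text are skipped.
QUERY = """
SELECT m.ROWID, c.guid, h.id, m.text
FROM message AS m
JOIN chat_message_join AS cmj ON cmj.message_id = m.ROWID
JOIN chat AS c ON c.ROWID = cmj.chat_id
LEFT JOIN handle AS h ON h.ROWID = m.handle_id
WHERE m.ROWID > ? AND m.is_from_me = 0 AND m.text IS NOT NULL
ORDER BY m.ROWID
"""

# Assumption: AppleScript wording for addressing a chat by its identifier.
SEND_SCRIPT = """on run argv
    tell application "Messages" to send (item 2 of argv) to chat id (item 1 of argv)
end run"""


def open_readonly(path=DB_PATH):
    """Open the database read-only so the bridge cannot modify it."""
    return sqlite3.connect(f"{Path(path).resolve().as_uri()}?mode=ro", uri=True)


def fetch_new_messages(conn, last_rowid):
    """Hypothetical helper: incoming (rowid, chat, sender, text) rows after last_rowid."""
    return conn.execute(QUERY, (last_rowid,)).fetchall()


def build_send_command(chat_guid, text):
    """Pass values as arguments so the text is never parsed as AppleScript."""
    return ["osascript", "-e", SEND_SCRIPT, chat_guid, text]


def send_reply(chat_guid, text):
    """Run the command; this only works on macOS with Messages.app signed in."""
    subprocess.run(build_send_command(chat_guid, text), check=True)
```

A caller would remember the highest rowid it has handled and pass it on the next poll, so each message is seen once. Handing the reply to osascript as an argument, rather than splicing it into the script string, means quotes in a message cannot change what the script does. Self-chat would likely need extra bookkeeping so the assistant's own replies are not read back as new input.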

Security is a core design principle. Access control settings can be changed only by direct invocation from the terminal, never by an incoming message, so a prompt-injection attack delivered over iMessage cannot alter who has access. File sending refuses paths inside the config directory, pairing codes expire after one hour, and a static mode locks the access settings at boot for unattended operation.
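
Two of these safeguards, expiring pairing codes and the config-directory block, could look roughly like the sketch below. Only the one-hour lifetime and the idea of blocking config paths come from the description; the code format, the single-use rule, and the names PairingStore and is_sendable are hypothetical.

```python
import secrets
import time
from pathlib import Path

PAIRING_TTL_SECONDS = 60 * 60  # codes expire after one hour


class PairingStore:
    """Hypothetical in-memory store of pending pairing codes."""

    def __init__(self, clock=time.time):
        self._clock = clock  # injectable so expiry can be tested
        self._pending = {}   # code -> (sender, issued_at)

    def issue(self, sender):
        # Assumption: a six-character hex code from a secure random source.
        code = secrets.token_hex(3)
        self._pending[code] = (sender, self._clock())
        return code

    def approve(self, code):
        """Return the sender for a valid code, else None.

        Meant to be called only from the terminal side. Assumption: codes
        are single-use, so the entry is removed even when it has expired.
        """
        entry = self._pending.pop(code, None)
        if entry is None:
            return None
        sender, issued_at = entry
        if self._clock() - issued_at >= PAIRING_TTL_SECONDS:
            return None
        return sender


def is_sendable(path, config_dir):
    """Hypothetical check: reject config_dir and anything inside it."""
    try:
        # Resolving follows symlinks and collapses ".." segments.
        target = Path(path).expanduser().resolve(strict=True)
        config = Path(config_dir).expanduser()
        # samefile compares filesystem identity rather than path spelling.
        return not any(p.samefile(config) for p in (target, *target.parents))
    except OSError:
        return False  # missing or unreadable paths are refused
```

Resolving the path first matters because a plain string-prefix check can be bypassed with a symlink or a ".." segment. Comparing with samefile also covers differently cased spellings on a case-insensitive volume.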

How to use: After installing, grant your terminal Full Disk Access in macOS System Settings, then run /imessage:configure for guided setup. Use /imessage:access to manage who can message your assistant. For example, /imessage:access allow +15551234567 allowlists a contact, and /imessage:access policy allowlist sets the access mode. Once setup is complete, send yourself an iMessage to start chatting with Claude through Messages.app.
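
To show how the policy, the allowlist, and the mention patterns combine, here is a rough model of the decision made for each incoming message. The policy name "allowlist" appears in the command above and is the default; "pairing" is another policy. Self-chat bypasses the gate under any policy, and each group chat has its own `requireMention` and `allowFrom` settings. The outcome names and Python identifiers are the example's own.

```python
import re
from dataclasses import dataclass, field


@dataclass(frozen=True)  # frozen: handling a message cannot reassign settings
class AccessConfig:
    """Hypothetical snapshot of the access settings."""
    own_handle: str
    policy: str = "allowlist"  # or "pairing"
    allowed: frozenset = frozenset()
    groups: dict = field(default_factory=dict)  # chat GUID -> group settings
    mention_patterns: tuple = ()


def decide(cfg, sender, text, group=None):
    """Return "deliver", "pair", or "drop" for one incoming message."""
    if group is None:
        # Self-chat bypasses the gate regardless of policy.
        if sender == cfg.own_handle or sender in cfg.allowed:
            return "deliver"
        # The policy handles senders who are not on the allowlist.
        return "pair" if cfg.policy == "pairing" else "drop"
    settings = cfg.groups.get(group)
    if settings is None:
        # Only listed group chats are handled.
        return "drop"
    if settings["allowFrom"] and sender not in settings["allowFrom"]:
        # An empty allowFrom means any member can trigger.
        return "drop"
    if settings["requireMention"]:
        # Respond only when a mention pattern matches.
        mentioned = any(re.search(p, text, re.IGNORECASE)
                        for p in cfg.mention_patterns)
        return "deliver" if mentioned else "drop"
    return "deliver"


# Hypothetical settings after allowlisting the example contact.
chat = "iMessage;+;chat123456789012345678"
config = AccessConfig(
    own_handle="me@example.com",
    allowed=frozenset({"+15551234567"}),
    groups={chat: {"requireMention": True, "allowFrom": []}},
    mention_patterns=(r"@claude\b",),
)
print(decide(config, "+15551234567", "hi"))              # deliver
print(decide(config, "+15551234567", "hi", group=chat))  # drop
```

In this model the message text can only affect whether a group message counts as a mention; it never changes the settings themselves.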

Other plugins

Frontend Design

Frontend design skill for UI/UX implementation

Superpowers

Core skills library for Claude Code: TDD, debugging, collaboration patterns, and proven techniques

Code Review

Automated code review for pull requests using multiple specialized agents with confidence-based scoring

Context7

Upstash Context7 MCP server for up-to-date documentation lookup. Connects to Context7's hosted remote MCP server (https://mcp.context7.com/mcp), so no local Node.js or npx is required, and pulls version-specific documentation and code examples directly from source repositories into your LLM context. Authenticate with Context7 when prompted.

Code Simplifier

Agent that simplifies and refines code for clarity, consistency, and maintainability while preserving functionality

Playwright

Browser automation and end-to-end testing MCP server by Microsoft. Enables Claude to interact with web pages, take screenshots, fill forms, click elements, and perform automated browser testing workflows.