incident.io

Makes your agent fluent in incident.io: responding to and investigating incidents, working with on-call schedules and escalations, and authoring the operational content (runbooks, skills, and plugins) that incident.io investigations draw on. Bundles the official incident.io MCP server.

Work with incident.io from Claude: respond to and investigate incidents, check on-call schedules and escalations, and author the runbooks, skills, and architecture docs that incident.io investigations draw on. Bundles the official incident.io MCP server, which you authorize through OAuth on first use.

You can use incident.io to:

Respond to an incident:
"We're seeing elevated 500s on checkout. Open an incident, page the on-call, and start a timeline."

Investigate what happened:
"Summarize incident INC-142: what was the impact window, what did we change, and what's still open?"

Check on-call and escalations:
"Who's on call for payments this week, and what's the escalation path if they don't respond?"

Author response documentation:
"Draft a runbook for database failover based on how we handled the last two incidents."
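
The on-call prompt above combines two lookups: who currently holds each schedule, and in what order those schedules are paged when nobody responds. Here is a minimal sketch of that logic, assuming a simple linear path where each level waits a fixed number of minutes before the next one is paged. The Level class, the paged_so_far helper, and all schedule names, people, and timings are hypothetical; they are not incident.io's API or data model.

```python
from dataclasses import dataclass


# Hypothetical model for illustration only, not incident.io's schema.
@dataclass(frozen=True)
class Level:
    schedule: str      # on-call schedule paged at this level
    wait_minutes: int  # time to wait for a response before moving on


def paged_so_far(path, on_call, minutes_unanswered):
    """Return everyone paged after the given number of unanswered minutes."""
    paged = []
    starts_at = 0  # minute at which the current level is paged
    for level in path:
        if minutes_unanswered < starts_at:
            break  # this level has not been reached yet
        paged.append(on_call[level.schedule])
        starts_at += level.wait_minutes
    return paged


# Hypothetical schedules, people, and timings.
on_call = {
    "payments-primary": "alice",
    "payments-secondary": "bob",
    "eng-manager": "carol",
}
path = [
    Level("payments-primary", 5),
    Level("payments-secondary", 10),
    Level("eng-manager", 15),
]

print(paged_so_far(path, on_call, 7))  # ['alice', 'bob']
```

Keeping the schedule lookup separate from the path means a rotation change only updates on_call, while the escalation order stays the same.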

What’s included

  • architecture
    Answer questions about how the organisation's own systems are built and run: what a system is, who owns it, where it runs, what it depends on and what depends on it, and the real names of things (clu…
  • architecture-author
    Write and maintain architecture docs: the documents that say what each system is, where it runs, what it depends on, and the real names of things (cloud projects, clusters, namespaces, hostnames, buc…
  • catalog
    The organisation's catalog in incident.io: its types and entries (services, teams, components, customers, users and whatever else it models), their attributes, and the references between them. Use whe…
  • doctor
    Review the health of your incident.io agent estate (plugins, skills, connections) and say what to fix, without fixing anything itself. Use whenever anyone asks whether their incident.io setup is hea…
  • extensions
    Set up, explain and troubleshoot incident.io extensions: the plugins of skills and the connectors (MCP servers, HTTP APIs) that give incident.io's agents an organisation's own knowledge and tools. Use…
  • incidents
    Reading and changing incidents in incident.io: status, severity, roles, fields, updates, channel messages and the AI investigation. Use whenever you're working with an incident in any way, even a sing…

  • SessionStart
    Runs when a session starts
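
The catalog item above describes typed entries with attributes and references between them. Here is a minimal sketch of how such references could answer "who owns it" and "what depends on it", assuming dependencies are stored as forward references and walked in reverse with a depth-first search. The Entry class, the owner and depends_on reference names, the dependents helper, and all entries are hypothetical; they are not incident.io's catalog schema or API.

```python
from dataclasses import dataclass, field


# Hypothetical model for illustration only, not incident.io's schema.
@dataclass
class Entry:
    type: str  # e.g. "service" or "team"
    name: str
    attributes: dict = field(default_factory=dict)
    refs: dict = field(default_factory=dict)  # reference name -> entry names


def dependents(catalog, target):
    """Return names of entries that depend on target, directly or indirectly."""
    found = set()
    stack = [target]
    while stack:
        current = stack.pop()
        for entry in catalog.values():
            # "depends_on" is an assumed reference name.
            if current in entry.refs.get("depends_on", []) and entry.name not in found:
                found.add(entry.name)  # tracking visited names also handles cycles
                stack.append(entry.name)
    found.discard(target)  # a cycle can lead back to the target itself
    return found


# Hypothetical entries.
entries = [
    Entry("team", "payments-team"),
    Entry("service", "orders-db", {"tier": "1"}),
    Entry("service", "payments", refs={"owner": ["payments-team"], "depends_on": ["orders-db"]}),
    Entry("service", "checkout", refs={"depends_on": ["payments"]}),
]
catalog = {entry.name: entry for entry in entries}

print(catalog["payments"].refs["owner"])         # ['payments-team']
print(sorted(dependents(catalog, "orders-db")))  # ['checkout', 'payments']
```

Storing each dependency once and deriving the reverse direction avoids keeping two lists in sync, at the cost of scanning the catalog on each lookup.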