incident.io

See and manage everything in incident.io

Manage your full incident.io workspace from one place. Declare and triage incidents, acknowledge pages, check who's on call, and track follow-ups without switching tools. Analyze incident trends, escalation response rates, and alert noise across your organization. Browse your catalog, query telemetry from connected observability tools, and run structured operational reviews. It's everything your team needs to stay on top of incidents, without the tab juggling.

Tools

  • alert_list
  • alert_show
  • alert_source_list
  • alert_stats
  • analysis_start
  • ask
  • ask_incident
  • ask_telemetry
  • catalog_entry_list
  • catalog_entry_show
  • catalog_type_list
  • escalation_list
  • escalation_path_list
  • escalation_path_show
  • escalation_respond
  • escalation_show
  • escalation_stats
  • feedback
  • follow_up_create
  • follow_up_list
  • follow_up_stats
  • follow_up_update
  • incident_create
  • incident_list
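
As a rough illustration of how a client might invoke one of these tools, the sketch below builds a request message. It assumes the plugin exposes its tools over the Model Context Protocol (MCP), where a call is a JSON-RPC 2.0 "tools/call" request; this listing does not confirm that. The helper build_tool_call is hypothetical, and the arguments are left empty because the listing does not document each tool's parameters.

```python
import json

# A subset of the tool names listed above.
KNOWN_TOOLS = {"alert_list", "escalation_list", "follow_up_list", "incident_list"}


def build_tool_call(name, request_id, arguments=None):
    """Hypothetical helper: build an MCP-style tools/call request (assumed protocol)."""
    if name not in KNOWN_TOOLS:
        # Reject typos before anything is sent to the server.
        raise ValueError(f"unknown tool: {name}")
    return {
        "jsonrpc": "2.0",
        "id": request_id,
        "method": "tools/call",
        # Real argument names would come from the tool's published input schema.
        "params": {"name": name, "arguments": arguments or {}},
    }


request = build_tool_call("incident_list", request_id=1)
print(json.dumps(request, indent=2))
```

Under the same assumption, a client would normally discover tool names and input schemas with a "tools/list" request rather than hard-coding them.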

Only use plugins from developers you trust. Anthropic does not control which tools developers make available and cannot verify that they will work as intended or that they won’t change.

Other plugins

Atlassian

Auto-connect

Search, read, and update Jira, Confluence, Bitbucket, Loom, and other Atlassian apps with your existing Atlassian permissions

Supabase

Auto-connect

Manage databases, authentication, and storage

Vercel

Auto-connect

Analyze, debug, and manage projects and deployments

Linear

Auto-connect

Manage issues, projects, and team workflows in Linear

Datadog

Auto-connect

Debug and resolve issues using Datadog telemetry

Sentry

Search, query, and debug errors intelligently
