Indeed

Search for jobs on Indeed

Search and retrieve job listings, access detailed job descriptions and requirements, and get direct links to job postings. This integration brings Indeed's job database and company information directly into Claude conversations, so users can explore careers, search for jobs, and research employment options in one place.

Tools

  • search_jobs
  • get_job_details

Only use plugins from developers you trust. Anthropic does not control which tools developers make available and cannot verify that they will work as intended or that they won’t change.

Upwork

Post jobs, hire talent, or find work

By Upwork

ZipRecruiter

Search ZipRecruiter jobs and apply without leaving Claude. Find remote, part-time, and full-time jobs near you.

By ZipRecruiter Inc.

Dice

Find active tech jobs on Dice

By Dice.com

Snagajob

Find your next job.

By JobGet

BoardWise

Calm board-defense guidance for licensed pros.

By BoardWise

Google Drive

Search, read, and upload files instantly

By Google
