Inductive Bio

State-of-the-art ADMET prediction models for drug discovery

Inductive Bio’s absorption, distribution, metabolism, excretion, and toxicity (ADMET) models predict the chemical and pharmacokinetic properties that determine whether a molecule can become a viable drug. With these predictions available directly in conversation, scientists can evaluate compounds, triage ideas, and prioritize which molecules to synthesize without leaving their existing workflow.
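
As a rough illustration of that kind of triage, the sketch below ranks compounds by how many predicted properties fall inside a target window. It is a minimal example rather than Inductive Bio’s method: the compound names, the values, the windows, and the helper functions are all hypothetical.

```python
# Hypothetical acceptable (low, high) ranges; real projects set their own.
WINDOWS = {"logd": (1.0, 3.0), "pka": (6.0, 9.0)}

# Made-up predictions for illustration only, not model output.
predictions = {
    "cmpd_c": {"logd": 0.2, "pka": 10.5},
    "cmpd_a": {"logd": 2.1, "pka": 7.8},
    "cmpd_b": {"logd": 4.6, "pka": 8.2},
}


def windows_met(props, windows):
    """Count the properties that lie inside their inclusive window."""
    return sum(low <= props[name] <= high for name, (low, high) in windows.items())


def rank(compounds, windows):
    """Order compound names by windows met (most first), then by name."""
    return sorted(compounds, key=lambda c: (-windows_met(compounds[c], windows), c))


print(rank(predictions, WINDOWS))  # ['cmpd_a', 'cmpd_b', 'cmpd_c']
```

Counting windows treats every property as equally important; a weighted score would be one way to reflect project priorities.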

Through this Model Context Protocol (MCP) server, users can access Inductive Bio’s models for two physicochemical properties: LogD (lipophilicity at a given pH) and pKa (acid/base ionization). Both are key drivers of solubility and permeability.
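
To show how the two properties relate, here is a minimal sketch using the textbook Henderson-Hasselbalch equation. It is not how Inductive Bio’s models compute LogD. It assumes a single ionizable group and that only the neutral form partitions into octanol; the function names and the example LogP and pKa values are hypothetical.

```python
import math


def ionized_to_neutral_ratio(pka, ph, kind):
    """Henderson-Hasselbalch ratio [ionized]/[neutral] for one ionizable group."""
    if kind == "acid":
        return 10 ** (ph - pka)  # acids ionize as pH rises above pKa
    if kind == "base":
        return 10 ** (pka - ph)  # bases ionize as pH falls below pKa
    raise ValueError("kind must be 'acid' or 'base'")


def fraction_ionized(pka, ph, kind):
    """Share of molecules in the charged form at the given pH."""
    ratio = ionized_to_neutral_ratio(pka, ph, kind)
    return ratio / (1 + ratio)


def estimate_logd(logp, pka, ph, kind):
    """LogD = LogP - log10(1 + ratio); assumes only the neutral form partitions."""
    return logp - math.log10(1 + ionized_to_neutral_ratio(pka, ph, kind))


# Hypothetical base with LogP 3.0 and pKa 9.4, evaluated at pH 7.4.
print(f"{fraction_ionized(9.4, 7.4, 'base'):.3f}")    # 0.990
print(f"{estimate_logd(3.0, 9.4, 7.4, 'base'):.2f}")  # 1.00
```

Under these assumptions, a base two units above the working pH is about 99% ionized, and its LogD sits roughly two log units below its LogP.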

Inductive Bio’s full suite of models spans all tiers of ADMET assays, including microsomal stability, efflux, CYP inhibition, brain penetration, and hERG inhibition. Models are fine-tuned to each customer’s chemical space to improve predictive performance. To access the full suite, contact Inductive Bio at https://www.inductive.bio/book-a-demo.

Tools

  • list_available_models
  • predict_properties

Only use plugins from developers you trust. Anthropic does not control which tools developers make available and cannot verify that they will work as intended or that they won’t change.

Other plugins

PubMed

Search biomedical literature from PubMed

By Anthropic

athletedata

Connect Garmin, WHOOP, Oura, Apple Health and 40+ apps so Claude can analyse your training, sleep and HRV and send workouts straight to your watch.

By HealthspanOS AG

Clinical Trials

Access ClinicalTrials.gov data

By Anthropic

OpenAlex

Search 250M+ research papers, citations and authors

By OurResearch

Hevy

Hevy is a mobile app for tracking gym workouts. Analyse your workouts, build programs and save them to Hevy.

By Hevy Studios S.L.

bioRxiv

Access bioRxiv and medRxiv preprint data

By Anthropic
