InfiniteWatch MCP

Analyze customer interactions, identify trends, and uncover operational risks with InfiniteWatch in Claude

InfiniteWatch MCP brings customer interaction data and operational context from voice calls, text conversations, and web sessions directly into Claude. Authorized sales, customer support, QA, CX, and operations teams can query that data in natural language without leaving Claude. They can uncover top issues, find supporting examples, analyze trends, compare channels, identify operational risks, evaluate agent performance, access relevant how-to guidance, and summarize customer interactions.

The connector uses InfiniteWatch authentication and organization selection. Each connection and tool call is scoped to the organization the user selected, so users can access only the data available to them within that organization.
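
A minimal sketch of this kind of scoping, assuming a connection is bound to one user and one organization once the user signs in. The Interaction and Connection types, the per-record allowed_users permission model, and the sample records are all hypothetical and do not describe InfiniteWatch's actual implementation.

```python
from dataclasses import dataclass


# Assumption: every name and record below is hypothetical, for illustration only.
@dataclass(frozen=True)
class Interaction:
    org_id: str
    channel: str  # e.g. "voice", "text", or "web"
    allowed_users: frozenset


@dataclass(frozen=True)
class Connection:
    """Fixed after the user authenticates and selects an organization."""
    user_id: str
    org_id: str


def visible_interactions(conn, records):
    """Keep records in the selected organization that this user may see."""
    return [
        r for r in records
        if r.org_id == conn.org_id and conn.user_id in r.allowed_users
    ]


records = [
    Interaction("org-a", "voice", frozenset({"alice", "bob"})),
    Interaction("org-a", "text", frozenset({"bob"})),   # same org, no access
    Interaction("org-b", "web", frozenset({"alice"})),  # access, wrong org
]

conn = Connection(user_id="alice", org_id="org-a")
print([r.channel for r in visible_interactions(conn, records)])  # ['voice']
```

In this sketch the organization comes from the connection rather than from a tool argument, so a tool call has no parameter through which it could request another organization's data.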

The connector is read-only. It retrieves and analyzes existing InfiniteWatch data but cannot create, modify, delete, bulk-export, or send customer interaction data.
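
One way such a constraint could look in code is sketched here, assuming a data layer that exposes only a search operation, returns immutable views, and caps the results of each call. The ReadOnlyStore class, the MAX_RESULTS limit, the summary field, and the sample records are hypothetical; how InfiniteWatch enforces read-only access is not described on this page.

```python
from types import MappingProxyType

# Assumption: hypothetical per-call cap, not a documented InfiniteWatch limit.
MAX_RESULTS = 2


class ReadOnlyStore:
    """Hypothetical data layer with no create, update, or delete methods."""

    def __init__(self, records):
        # Copy each record, then wrap it in a view that rejects assignment.
        self._records = tuple(MappingProxyType(dict(r)) for r in records)

    def search(self, text):
        """Return at most MAX_RESULTS records whose summary contains text."""
        needle = text.lower()
        matches = [r for r in self._records if needle in r["summary"].lower()]
        return matches[:MAX_RESULTS]


store = ReadOnlyStore([
    {"id": 1, "summary": "Billing question"},
    {"id": 2, "summary": "Duplicate billing charge"},
    {"id": 3, "summary": "Billing address update"},
])

hits = store.search("billing")
print(len(hits))  # 2

try:
    hits[0]["summary"] = "edited"
except TypeError:
    print("write rejected")
```

A per-call cap alone would not stop repeated queries from adding up to an export, so a real service would likely need further limits on the server side.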

Tools

  • analyze_trend
  • ask_how_to
  • ask_infinitewatch
  • compare_channels
  • diagnose_issue
  • get_examples
  • get_insights
  • summarize_interaction
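
MCP clients invoke tools with a JSON-RPC 2.0 tools/call request. The sketch that follows builds such a request for one of the tools listed above. The tool names come from this list, but the build_tool_call helper is hypothetical and the argument name and value are placeholders, since the input schemas are not given here.

```python
import json

# Tool names as listed for the connector.
TOOLS = frozenset({
    "analyze_trend", "ask_how_to", "ask_infinitewatch", "compare_channels",
    "diagnose_issue", "get_examples", "get_insights", "summarize_interaction",
})


def build_tool_call(request_id, name, arguments):
    """Hypothetical helper: serialize an MCP tools/call request."""
    if name not in TOOLS:
        raise ValueError(f"unknown tool: {name}")
    return json.dumps({
        "jsonrpc": "2.0",
        "id": request_id,
        "method": "tools/call",
        "params": {"name": name, "arguments": arguments},
    })


# Replace the placeholders with arguments from the tool's input schema.
request = build_tool_call(
    1, "compare_channels", {"<argument_name>": "<value>"}
)
print(request)
```

In practice a client reads each tool's actual argument schema from the inputSchema field of the server's tools/list response, and within Claude these requests are constructed from the user's natural-language question.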

Only use plugins from developers you trust. Anthropic does not control which tools developers make available and cannot verify that they will work as intended or that they won’t change.
