Infobip Documentation

Search and browse Infobip docs from Claude

Build flexible workflows with industry-leading communication APIs.

Find, browse, and reference Infobip product documentation, API guides, setup instructions, and release notes directly from Claude. Use it to answer product, technical, and implementation questions quickly.

Tools

  • explore

Only use plugins from developers you trust. Anthropic does not control which tools developers make available and cannot verify that they will work as intended or that they won’t change.

Vercel

Auto-connect

Analyze, debug, and manage projects and deployments

By Vercel

Context7

Up-to-date docs for LLMs and AI code editors

By Context7

Microsoft Learn

Search trusted Microsoft docs to power your development

By Microsoft

Atlassian

Auto-connect

Search, read, and update Jira, Confluence, Bitbucket, Loom, and other Atlassian apps with your existing Atlassian permissions

By Atlassian

Supabase

Auto-connect

Manage databases, authentication, and storage

By Supabase

Linear

Auto-connect

Manage issues, projects, and team workflows in Linear

By Linear (Linear Orbit, Inc.)
