Infobip Message

Send SMS, RCS, MMS, and Viber messages through Infobip in Claude

Infobip Message lets your AI agent send messages across SMS, RCS, MMS, and Viber through a single tool call. It can also return delivery reports, so your agent knows whether a message landed.

It is built for straightforward notification and alerting use cases, such as order confirmations, delivery updates, appointment reminders, and one-off customer notices, where you want simple, reliable delivery without managing channel-specific logic.

Tools

  • check_status
  • send

Only use plugins from developers you trust. Anthropic does not control which tools developers make available and cannot verify that they will work as intended or that they won’t change.

Gmail

Draft replies, summarize threads, & search your inbox

By Google

Microsoft 365

Access SharePoint, OneDrive, Outlook, and Teams directly in Claude

By Anthropic

Slack

Auto-connect

Send messages, create canvases, and fetch Slack data

By Slack

ClickUp

Auto-connect

Project management & collaboration for teams & agents

By ClickUp

Hostinger Connector

Manage your Hostinger services via Claude: deploy websites, launch eCommerce stores, configure domains and DNS, control VPS servers, run email marketing campaigns, and manage your subscriptions.

By Hostinger

Klaviyo

Report, strategize & create with real-time Klaviyo data

By Klaviyo
