Infor

Unlock Claude for your Infor apps with Velocity Suite. Get live answers and take action on orders, inventory, production, and finance, all within your own Infor permissions.

Connect Claude to Infor CloudSuites, starting with M3. Trace how a purchasing or production issue affects customer orders and other dependent orders, then take corrective action in the system: create orders, release purchase orders, confirm shipments, and adjust inventory.
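One way to picture this kind of tracing is as a walk over links between orders. The sketch below uses a plain breadth-first search and assumes the links are already available as a dictionary; the function name, the order IDs, and the data shape are all hypothetical and do not describe how the plugin or M3 works internally.

```python
from collections import deque


def affected_orders(dependents, start):
    """Return every order downstream of `start`, nearest first (hypothetical helper)."""
    seen = {start}          # avoids revisiting orders and looping on cycles
    queue = deque([start])
    affected = []
    while queue:
        current = queue.popleft()
        for order in dependents.get(current, []):
            if order not in seen:
                seen.add(order)
                affected.append(order)
                queue.append(order)
    return affected


# Assumption: made-up links mapping each order to the orders that depend on it.
links = {
    "PO-1": ["MO-1", "CO-2"],  # purchase order feeds production and a customer order
    "MO-1": ["CO-1", "CO-2"],  # production order feeds two customer orders
}

print(affected_orders(links, "PO-1"))  # ['MO-1', 'CO-2', 'CO-1']
```

Breadth-first order lists the directly dependent orders first, and CO-2 appears only once even though two paths lead to it.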

Tools

  • M3_APS370MI_LstRecByPO
  • M3_APS370MI_Search
  • M3_APS450MI_CheckLineTol
  • M3_ARS200MI_SearchInvoices
  • M3_ARS200MI_ServerTimeZone
  • M3_ARS251MI_LstExtraInfo
  • M3_CMS004MI_LstPrtfVariants
  • M3_CMS005MI_SearchPrtf
  • M3_CMS006MI_LstPrtfStructs
  • M3_CMS007MI_LstPrtfSections
  • M3_CMS009MI_LstElemBySect
  • M3_CMS009MI_LstElemByStruct
  • M3_CMS055MI_LstByCustomer
  • M3_CMS975MI_Get
  • M3_CMS975MI_GetKBURL
  • M3_CMS975MI_Lst
  • M3_CMS975MI_LstToggles
  • M3_CMS975MI_Search
  • M3_CODEXPMI_LstConfigItems_GetKeyFieldNames
  • M3_CODEXPMI_LstConfigItems_GetMenu
  • M3_CODEXPMI_LstConfigItems_GetRecords
  • M3_CODEXPMI_LstConfigItmTyp
  • M3_CODEXPMI_LstConfigItmTyp_GetConfigItemFromMenu
  • M3_CPS100MI_SelTotalLoad
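The tool names appear to follow a pattern of product, program, and operation separated by underscores. A minimal sketch that groups them by program, assuming that pattern holds (it is inferred from the names listed here, not from a documented rule, and the helper name is hypothetical):

```python
from collections import defaultdict


def group_by_program(tool_names):
    """Map each program segment to its operations (hypothetical helper)."""
    groups = defaultdict(list)
    for name in tool_names:
        # Assumption: names look like <product>_<program>_<operation>.
        # Split at most twice so underscores inside the operation are kept.
        _product, program, operation = name.split("_", 2)
        groups[program].append(operation)
    return dict(groups)


tools = [
    "M3_APS370MI_LstRecByPO",
    "M3_APS370MI_Search",
    "M3_CODEXPMI_LstConfigItems_GetMenu",
]

print(group_by_program(tools))
# {'APS370MI': ['LstRecByPO', 'Search'], 'CODEXPMI': ['LstConfigItems_GetMenu']}
```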

Only use plugins from developers you trust. Anthropic does not control which tools developers make available and cannot verify that they will work as intended or that they won’t change.

Wispr Flow

Auto-connect

Your meetings, notes, and tasks from Wispr Flow, now available as native context for Claude.

By Wispr Flow

Notion

Auto-connect

Connect your Notion workspace to search, update, and power workflows across tools.

By Notion

Atlassian

Auto-connect

Search, read, and update Jira, Confluence, Bitbucket, Loom, and other Atlassian apps with your existing Atlassian permissions.

By Atlassian

HubSpot

Auto-connect

CRM context for every answer, insight, and action.

By HubSpot

Linear

Auto-connect

Manage issues, projects, and team workflows in Linear.

By Linear (Linear Orbit, Inc.)

Granola

Auto-connect

The AI notepad for meetings, now in Claude. Ask about your notes, transcripts, and meeting context.

By Granola
