Infor Industry AI for Claude

For buyers, production planners and customer service reps in Infor M3. It covers the buyer's morning view and delayed-PO impact analysis, the planner's at-risk manufacturing orders with fixes, and the rep's rush orders. Everything runs on live M3 data, and every change waits for an explicit yes. Requires the M3 connector (M3 BE MCP).

What’s included

  • m3-buyer: Runs the operational buyer's work in Infor M3: the morning view of what needs attention today, ranked by the orders that depend on it; late, unconfirmed, blocked or not-yet-sent purchase orders and wh…
  • m3-customer-service-rep: Runs the customer service rep's rush or expedited orders in Infor M3 (UC2): capture and create the order; check credit, stock and supply; meet the requested date or say honestly that it cannot be met;…
  • m3-foundation: Answers single Infor M3 questions and actions for any role, and gets new users started with Infor Industry AI: what statuses, action messages, warning codes and credit-stop codes mean; how requested,…
  • m3-production-planner: Runs the production planner's work in Infor M3: which manufacturing orders (MOs) are at risk and why (material, semi-finished goods, competing MOs, capacity), with options to fix each (UC1); the two-w…

Small Business

Pre-built small business workflows to help you run and grow your business. Supports most of the tools you already use. You approve every step that touches money or customers. Install it, then ask Claude to help you get onboarded.

Supabase

Auto-connect

Manage databases, authentication, and storage

Lovable

Auto-connect

Build, iterate, inspect, and deploy Lovable apps

Notion

Auto-connect

Connect your Notion workspace to search, update, and power workflows across tools

Atlassian

Auto-connect

Search, read and update Jira, Confluence, Bitbucket, Loom and other Atlassian apps with your existing Atlassian permissions.

Vercel

Auto-connect

Analyze, debug, and manage projects and deployments
