Informatica Catalog Discovery
The Catalog Discovery MCP server lets your AI agents discover and explore enterprise data assets in Cloud Data Governance and Catalog.
This MCP server is an AI agent's gateway to the enterprise data assets in Cloud Data Governance and Catalog (CDGC). Agents can search the catalog with natural language or structured keyword queries, retrieve comprehensive asset metadata, and understand the relationships between data assets. With this information, LLMs can ground their responses in governed, accurate enterprise data context.
Tools
- get_asset_details
- search_assets
Only use plugins from developers you trust. Anthropic does not control which tools developers make available and cannot verify that they will work as intended or that they won’t change.

