Informatica Data Exploration

Domain-agent MCP server for data exploration and master data management (MDM) entity discovery in Informatica Intelligent Data Management Cloud (IDMC). Exposes the CLAIRE discovery agent's skills for exploring dataset content and mastered entities.

This MCP server wraps Informatica's CLAIRE data-exploration agent, giving AI agents direct access to dataset contents, column-level insights, and MDM golden-record queries across IDMC. It sits one layer below the planner MCP, so callers who already know they want to explore data (rather than run a whole plan) can invoke discovery directly.

Tools

  • data_explore
  • get_skill_execution_updates
  • master_data_explore
  • request_upload_url
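
A minimal sketch of how a client might invoke one of these tools directly, assuming the server follows the standard MCP JSON-RPC methods tools/list and tools/call. Only the four tool names come from this listing. The helpers rpc_request and call_tool are hypothetical; the real argument names should be read from the input schema each tool reports through tools/list. The sketch only builds the messages and leaves out transport, authentication, and session initialization.

```python
import itertools
import json

# Tool names as they appear in the listing.
TOOLS = frozenset({
    "data_explore",
    "get_skill_execution_updates",
    "master_data_explore",
    "request_upload_url",
})

# Each JSON-RPC request gets a unique id so its response can be matched.
_request_ids = itertools.count(1)


def rpc_request(method, params=None):
    """Hypothetical helper: serialize one JSON-RPC 2.0 request."""
    message = {"jsonrpc": "2.0", "id": next(_request_ids), "method": method}
    if params is not None:
        message["params"] = params
    return json.dumps(message)


def call_tool(name, arguments):
    """Hypothetical helper: build a tools/call request for a listed tool."""
    if name not in TOOLS:
        raise ValueError(f"unknown tool: {name}")
    return rpc_request("tools/call", {"name": name, "arguments": arguments})


# First ask the server for its tools and their input schemas.
list_request = rpc_request("tools/list")

# Fill in the arguments from the input schema that tools/list reports.
explore_request = call_tool("data_explore", {})

print(list_request)
print(explore_request)
```

Checking the name locally catches a mistyped tool before a round trip; a real client would more likely build that set from the tools/list response than hard-code it.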

Only use plugins from developers you trust. Anthropic does not control which tools developers make available and cannot verify that they will work as intended or that they won’t change.
