Informatica

Governed catalog discovery for Informatica Intelligent Data Management Cloud.

Search the Cloud Data Governance and Catalog (CDGC) service of Informatica Intelligent Data Management Cloud (IDMC) to find tables, columns, files, glossary terms, and policies across the enterprise catalog. Check ownership, certification, sensitivity, and applicable policies, and get safe-usage guidance grounded in catalog metadata before querying any data. Requires an Informatica IDMC tenant and the Informatica Catalog Discovery connector.

You can use Informatica to:

Find governed data:
"Find certified tables with customer revenue data and tell me who owns them"

Check sensitivity before querying:
"Is the customer_email column in the billing schema classified as sensitive, and what policies apply to it?"

Look up glossary terms:
"What does 'active subscriber' mean in our business glossary, and which datasets implement it?"

Get safe-usage guidance:
"I want to build a churn report. Which certified datasets should I use and what usage restrictions apply?"
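
The prompts above share one idea: consult catalog metadata before touching the data. The minimal sketch below shows what such a pre-query check could look like, assuming the metadata has already been retrieved. CatalogAsset, its fields, check_before_query, the blocking rule, and all sample values are hypothetical; they are not Informatica's schema or the connector's API.

```python
from dataclasses import dataclass, field
from typing import List, Optional, Set, Tuple


# Hypothetical record: the field names are assumptions, not Informatica's schema.
@dataclass
class CatalogAsset:
    name: str
    owner: Optional[str]
    certified: bool
    sensitive_columns: Set[str] = field(default_factory=set)
    policies: List[str] = field(default_factory=list)


# Hypothetical helper: returns (ok_to_use, notes) for the requested columns.
def check_before_query(asset: CatalogAsset, columns: Set[str]) -> Tuple[bool, List[str]]:
    notes: List[str] = []

    # Assumed rule: an uncertified or unowned asset should not be used.
    if not asset.certified:
        notes.append("not certified")
    if asset.owner is None:
        notes.append("no owner assigned")
    ok_to_use = not notes

    # Sensitive columns and policies are reported as restrictions, not blockers.
    for column in sorted(columns & asset.sensitive_columns):
        notes.append(f"sensitive column: {column}")
    notes.extend(f"policy applies: {policy}" for policy in asset.policies)
    return ok_to_use, notes


# Illustrative sample values only.
invoices = CatalogAsset(
    name="billing.invoices",
    owner="finance-data",
    certified=True,
    sensitive_columns={"customer_email"},
    policies=["mask-email"],
)
print(check_before_query(invoices, {"customer_email", "amount"}))
# (True, ['sensitive column: customer_email', 'policy applies: mask-email'])
```

Keeping blockers separate from restrictions lets a certified dataset remain usable while still surfacing the policies a report has to respect.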
