InfoTrack

Australian legal, property and compliance searches

Access Australia's leading legal, property, and compliance search platform through Claude. Run real-time searches across official government and regulated registries, including company records, property titles, bankruptcy checks, and security interests. InfoTrack delivers authoritative, source-of-truth data that powers due diligence, conveyancing, and compliance workflows directly within Claude.

Tools

  • asic_mcp__fetch_individual_extract_order
  • asic_mcp__fetch_organisation_extract_order
  • asic_mcp__lookup_organisation_name
  • asic_mcp__lookup_organisation_number
  • asic_mcp__order_individual_extract
  • asic_mcp__order_individual_lookup
  • asic_mcp__order_organisation_extract
  • asic_mcp__order_organisation_relational_extract
  • bankruptcy_extract_record
  • bankruptcy_mcp__get_bankruptcy_context
  • bankruptcy_name_search
  • cancel_task
  • clear_client_reference
  • contract_prep__create_nsw_contract_orders
  • contract_prep__get_applicable_certificates
  • contract_prep__order_certificates
  • contract_prep__update_front_pages
  • contract_review__create-contract-review
  • contract_review__get-contract-review-report-link
  • contract_review__get-contract-review-result
  • contract_review__get-contract-review-status
  • contract_review__get-contract-summary
  • get_task
  • list_tasks

Only use plugins from developers you trust. Anthropic does not control which tools developers make available and cannot verify that they will work as intended or that they won’t change.

Other plugins

Wispr Flow

Auto-connect

Your meetings, notes, and tasks from Wispr Flow, now available as native context for Claude.

By Wispr Flow

Notion

Auto-connect

Connect your Notion workspace to search, update, and power workflows across tools.

By Notion

Atlassian

Auto-connect

Search, read and update Jira, Confluence, Bitbucket, Loom and other Atlassian apps with your existing Atlassian permissions.

By Atlassian

HubSpot

Auto-connect

CRM context for every answer, insight, and action.

By HubSpot

Linear

Auto-connect

Manage issues, projects, and team workflows in Linear.

By Linear (Linear Orbit, Inc.)

Granola

Auto-connect

The AI notepad for meetings, now in Claude. Ask about your notes, transcripts and meeting context.

By Granola
