Infrahub

A Claude Code plugin that supports development on top of Infrahub. Includes skills for schemas, objects, checks, generators, transforms, menus, data analysis, repository auditing, concept teaching, and ecosystem issue reporting.

Other plugins

Frontend Design

Frontend design skill for UI/UX implementation.

Superpowers

Core skills library for Claude Code: TDD, debugging, collaboration patterns, and proven techniques.

Code Review

Automated code review for pull requests, using multiple specialized agents with confidence-based scoring.
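
To illustrate what confidence-based scoring across several agents can look like, here is a minimal sketch that merges duplicate findings and drops low-confidence ones. The 0-100 scale and the default threshold of 80 match the plugin, but it is not the plugin's actual logic: the Finding fields, the filter_findings helper, the merge rule, and the sample findings are all hypothetical.

```python
from dataclasses import dataclass


@dataclass(frozen=True)
class Finding:
    """Hypothetical record of one issue reported by one review agent."""
    agent: str
    location: str
    message: str
    confidence: int  # scale: 0-100


def filter_findings(findings, threshold=80):  # 80 is the plugin's default threshold
    """Hypothetical helper: merge duplicates, drop weak findings, sort by score."""
    best = {}
    for finding in findings:
        # Assumed merge rule: same location and message means the same issue,
        # and the highest-scoring copy is kept.
        key = (finding.location, finding.message)
        if key not in best or finding.confidence > best[key].confidence:
            best[key] = finding
    # Keep only findings at or above the threshold, most confident first.
    kept = [f for f in best.values() if f.confidence >= threshold]
    return sorted(kept, key=lambda f: f.confidence, reverse=True)


# Made-up sample input from three hypothetical agents.
sample = [
    Finding("bugs", "app.py:10", "possible None dereference", 90),
    Finding("style", "app.py:22", "unclear variable name", 40),
    Finding("security", "app.py:10", "possible None dereference", 85),
    Finding("security", "db.py:5", "unescaped SQL input", 95),
]

report = filter_findings(sample)
for item in report:
    print(item.confidence, item.location, item.message)
# 95 db.py:5 unescaped SQL input
# 90 app.py:10 possible None dereference
```

In this sketch, raising the threshold yields fewer review comments at the risk of hiding real issues that scored lower.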

Context7

Upstash Context7 MCP server for up-to-date documentation lookup. Connects to Context7's hosted remote MCP server (https://mcp.context7.com/mcp) to pull version-specific documentation and code examples directly from source repositories into your LLM context, with no local Node.js or npx required. Authenticate with Context7 when prompted.
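
To show why nothing has to run locally, here is a minimal sketch of a client config entry for a remote MCP server. Only the URL comes from this listing. The mcpServers layout, the "http" transport type, the server name "context7", and the remote_mcp_config helper are assumptions for illustration, not necessarily the configuration the plugin ships.

```python
import json


def remote_mcp_config(name, url):
    """Hypothetical helper: build a config entry for a remote MCP server."""
    # Assumed layout: a top-level "mcpServers" map keyed by server name.
    # The entry holds a URL rather than a local command to launch.
    return {"mcpServers": {name: {"type": "http", "url": url}}}


# The name "context7" is an assumption; the URL is the hosted endpoint.
config = remote_mcp_config("context7", "https://mcp.context7.com/mcp")
config_text = json.dumps(config, indent=2)
print(config_text)
```

The sketch stores no credentials, since authentication happens when Context7 prompts for it.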

Code Simplifier

Agent that simplifies and refines code for clarity, consistency, and maintainability while preserving functionality.

Playwright

Microsoft's MCP server for browser automation and end-to-end testing. Enables Claude to interact with web pages, take screenshots, fill forms, click elements, and run automated browser testing workflows.