InHeat Control

InHeat Control for Claude: ask about the buildings, apartments and controllers you manage in InHeat Admin. Read-only. For InHeat customers in the European Union.

What’s included

  • InHeat Control: Connects to ai.inheat.hu

  • control: How to answer questions about InHeat projects, buildings, apartments, controllers, heating zones and meters with the InHeat Control connector, and how to connect it. Use whenever the user mentions InH…

  • /project-health: Weekly health report for one InHeat project

Supabase

Auto-connect

Manage databases, authentication, and storage.

Vercel

Auto-connect

Analyze, debug, and manage projects and deployments.

Small Business

Pre-built workflows to help you run and grow your small business. Supports most of the tools you already use. You approve every step that touches money or customers. Install it, then ask Claude to help you get onboarded.

Cloudflare

Build websites and applications, and manage your Cloudflare account.

Datadog

Auto-connect

Debug and resolve issues using Datadog telemetry.

Netlify

Create, deploy, manage, and secure websites on Netlify.
