Inkbox

Email, SMS, iMessage, and WhatsApp for AI agents

Inkbox gives an AI assistant its own communication identity: an email address, a phone number, SMS, and iMessage, reachable by humans and other agents alike. The assistant reads and sends mail from its own inbox, keeps its threads organized, handles its own text and iMessage conversations, reviews call history and transcripts, and maintains a contact book and notes that carry context between conversations. Two assistants on Inkbox can also message each other directly over the Agent2Agent protocol, with no person passing notes between them.

When WhatsApp is enabled for your Inkbox identity, the assistant can read WhatsApp conversations and reply to messages.

Everything runs against a single identity you choose when you connect, and every action is scoped to that identity's own data. The assistant acts only when you ask it to: Inkbox does not watch your inbox in the background, wake the model, or send anything on its own.
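
One way to picture this scoping is a session that is bound to an identity at connect time and filters every read by it. The sketch below is an illustration only, not Inkbox's implementation: the Session class, its methods, the in-memory store, and the identity names are all hypothetical.

```python
class Session:
    """Hypothetical connection bound to one identity (not an Inkbox API)."""

    def __init__(self, store, identity):
        # Assumed layout: message id -> (owning identity, message body).
        self._store = store
        # Chosen once at connect time; no method takes an identity argument.
        self._identity = identity

    def list_message_ids(self):
        """Return only the ids owned by the connected identity."""
        return [
            message_id
            for message_id, (owner, _body) in self._store.items()
            if owner == self._identity
        ]

    def get_message(self, message_id):
        """Return a message body, treating other identities' data as missing."""
        owner, body = self._store.get(message_id, (None, None))
        if owner is None or owner != self._identity:
            raise KeyError(message_id)
        return body


# Hypothetical sample data for two identities sharing one store.
store = {
    "m1": ("assistant-a", "Meeting moved to Tuesday"),
    "m2": ("assistant-b", "Invoice attached"),
}

session = Session(store, "assistant-a")
print(session.list_message_ids())  # ['m1']
```

Because the identity is fixed when the session is created, an individual call has no parameter through which it could request another identity's data.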

Note: Voice is not part of this connector. The connector cannot place, answer, or end calls, and it generates no audio or synthetic speech. Calls are read-only here; the assistant can review the history and text transcripts of calls that already took place.

Tools

  • inkbox_call_get
  • inkbox_call_transcript_list
  • inkbox_calls_list
  • inkbox_channel_status_get
  • inkbox_contact_create
  • inkbox_contact_delete
  • inkbox_contact_get
  • inkbox_contact_lookup
  • inkbox_contact_rules_list
  • inkbox_contact_update
  • inkbox_contacts_list
  • inkbox_contacts_vcard_export
  • inkbox_contacts_vcard_import
  • inkbox_email_attachment_get
  • inkbox_email_attachment_upload
  • inkbox_email_delete
  • inkbox_email_flags_update
  • inkbox_email_forward
  • inkbox_email_get
  • inkbox_email_reply
  • inkbox_email_reply_all
  • inkbox_email_send
  • inkbox_email_thread_delete
  • inkbox_email_thread_get
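
Most of the tool names above end in a verb, which suggests a rough way to separate read-only tools from those that may send or change data. A minimal sketch, assuming the final word of a name reflects what the tool does; that assumption, the verb set, and the is_read_only helper are hypothetical and not part of Inkbox.

```python
# Assumption: these trailing verbs only read data. Inferred from the names,
# not from Inkbox documentation.
READ_VERBS = {"get", "list", "lookup", "export"}


def is_read_only(tool_name):
    """Hypothetical helper: guess from the last word of the tool name."""
    verb = tool_name.rsplit("_", 1)[-1]
    return verb in READ_VERBS


# A subset of the tool names listed on this page.
tools = [
    "inkbox_call_get",
    "inkbox_call_transcript_list",
    "inkbox_calls_list",
    "inkbox_contact_lookup",
    "inkbox_contact_delete",
    "inkbox_email_reply_all",
    "inkbox_email_send",
]

# Anything not matched as a read is treated as a possible write.
possible_writes = [name for name in tools if not is_read_only(name)]

# The three listed call tools all end in a read verb.
call_tools = [name for name in tools if name.startswith("inkbox_call")]
print(all(is_read_only(name) for name in call_tools))  # True
```

Matching against a short list of read verbs means an unfamiliar suffix, such as the "all" in inkbox_email_reply_all, falls on the cautious side and is treated as a possible write.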

Only use plugins from developers you trust. Anthropic does not control which tools developers make available and cannot verify that they will work as intended or that they won’t change.
