Insider One

Query Insider One CDP and APIs using natural language

Insider MCP lets AI-powered clients securely query the Insider One customer data platform (CDP) and APIs in natural language. Access is controlled and read-only, and it fully respects existing authentication, permission, and governance models.

Designed for enterprise use, Insider MCP lets teams explore data, retrieve insights, and query platform objects without navigating dashboards or writing custom queries. Every request is permission-based, transparent, and executed through predefined APIs, which preserves security, control, and scalability as capabilities expand.

Tools

  • list_email_campaigns
  • get_email_campaign_analytics
  • get_email_overall_analytics
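
An MCP client invokes tools like these by sending a JSON-RPC 2.0 "tools/call" request with the tool name and its arguments. The minimal sketch here only builds that message and does not send it. The build_tool_call helper is hypothetical, and the arguments are left empty, since this listing does not give the tools' parameters.

```python
import json
from typing import Any, Optional

# Tool names taken from the listing.
TOOLS = {
    "list_email_campaigns",
    "get_email_campaign_analytics",
    "get_email_overall_analytics",
}


def build_tool_call(
    request_id: int, name: str, arguments: Optional[dict[str, Any]] = None
) -> str:
    """Hypothetical helper: serialize an MCP tools/call request as JSON."""
    if name not in TOOLS:
        raise ValueError(f"unknown tool: {name}")
    return json.dumps({
        "jsonrpc": "2.0",
        "id": request_id,
        "method": "tools/call",
        "params": {"name": name, "arguments": arguments or {}},
    })


list_request = build_tool_call(1, "list_email_campaigns")
print(list_request)
```

A real client would read each tool's input schema from the server's "tools/list" response instead of hard-coding argument names.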

Only use plugins from developers you trust. Anthropic does not control which tools developers make available and cannot verify that they will work as intended or that they won’t change.

Metricool Social Media Management

Schedule posts, analyze, and manage social media with AI

By Metricool

Windsor.ai

Report on Instagram, Meta Ads, Google Ads, Google Analytics, Google Search Console, Google Business Profile, YouTube, TikTok, LinkedIn & 350+ sources, and manage ads and posts.

By Windsor.ai

Windsor.ai for Social Media

Analyze and post organic social content across Instagram, Facebook, TikTok, YouTube, LinkedIn, Threads and Google Business Profile. Reply to comments and reviews, update videos and listings.

By Windsor.ai

Supermetrics Marketing Analytics

Analyze & manage ad campaigns & social. PPC, SEO, ecommerce & social media analytics. Google Ads, Meta Ads, Facebook Ads, TikTok Ads, LinkedIn Ads, Instagram, Google Analytics, Search Console & more.

By Supermetrics

Buffer

Plan, schedule and analyze your social media posts

By Buffer

Klaviyo

Report, strategize & create with real-time Klaviyo data

By Klaviyo
