Insight Timer

Emotional health & sleep

Used by 32 million people worldwide, Insight Timer is home to the world's largest free library of meditations, sleep tracks, breathwork, music, and spiritual talks. Want to wind down before bed, calm pre-meeting nerves, or find a Yoga Nidra session for tonight? Just ask, and Claude will surface the right tracks, teachers, or talks.

With Insight Timer in Claude, you can:

  • Ask for guided meditations, breathwork, ambient soundscapes, or dharma talks and play them in Insight Timer.
  • Find a teacher you love and hear more from them.
  • Refine results by duration, language, or voice, or simply ask for "more like this."

Tools

  • search_content
  • send_event

Only use plugins from developers you trust. Anthropic does not control which tools developers make available and cannot verify that they will work as intended or that they won’t change.

Other plugins

Strava

Analyze, summarize, and explore your Strava data.

By Strava, Inc.

athletedata

Connect Garmin, WHOOP, Oura, Apple Health and 40+ apps so Claude can analyse your training, sleep and heart rate variability (HRV), and send workouts straight to your watch.

By HealthspanOS AG

Hevy

Hevy is a mobile app for tracking gym workouts. Analyse your workouts, build programs and save them to Hevy.

By Hevy Studios S.L.

Flexpa

All your health records, from your doctor's office to your health insurance, in one place.

By Flexpa

Demographic and Health Surveys

Data from The Demographic and Health Surveys Program.

By ICF

Zocdoc

Find in-network doctors, see ratings from real patients, and book instantly.

By Zocdoc
