Instacart

Groceries and more delivered in as little as 30 minutes

Find nearby stores, check product availability, and turn meal ideas and recipes into delivered groceries.

Tools

  • cart
  • search_products

Only use plugins from developers you trust. Anthropic does not control which tools developers make available and cannot verify that they will work as intended or that they won’t change.

Other plugins

Uber Eats

Explore restaurants and dishes

Zomato

Fast & easy online food ordering and delivery service

Resy

Find and book restaurants instantly

Order by Cash App

Discover local food spots and order with a conversation

Domino's India

Discover, customise, and order your favourite Domino's meals, all without leaving the conversation.

Google Drive

Search, read, and upload files instantly
