Instagram

Answer Instagram DMs and comments from Claude. Sign in with Instagram to see your conversations and comments and send the replies you approve. Or paste a conversation to get a reply drafted in your voice, a quick read of the lead, and a suggested next step.

What’s included

  • Instagram: Connects to mcp.lia.im

  • configure: Explains how to connect an Instagram account to Claude through this plugin's connector, checks whether it is connected, and covers disconnecting. Use when the user asks to set up, connect, configure o…
  • inbox: Read, triage and answer Instagram DMs and comments. With the Instagram connector signed in, lists the conversations and comments waiting for an answer, drafts replies and sends only the ones the user…

HubSpot

Auto-connect

CRM context for every answer, insight, and action

Small Business

Pre-built workflows to help you run and grow your small business. Supports most of the tools you already use. You approve every step that touches money or customers. Install it, then ask Claude to help you get onboarded.

Gmail

Draft replies, summarize threads, and search your inbox

Microsoft 365

Access SharePoint, OneDrive, Outlook, and Teams directly in Claude

Slack

Auto-connect

Send messages, create canvases, and fetch Slack data

Shopify

Build, manage, and analyze your Shopify store
