Instagram Insights – Automations.app

Analyze Instagram Insights for professional accounts: Reels, Stories, carousels, reach, engagement, retention, and follower growth. The plugin provides nine read-only skills for reporting and experiments, working from authorized exports or from data already available in your host.

What’s included

  • instagram-audience-growth: Report follower growth, audience activity, and actionable cohort trends from authorized Instagram Insights.
  • instagram-carousel-performance: Evaluate Instagram carousel reach, saves, shares, and creative structure.
  • instagram-content-experiments: Plan Instagram Reels, Stories, and carousel experiments grounded in Insights.
  • instagram-insights-audit: Audit Instagram professional account analytics for reach, engagement, content performance, and follower growth.
  • instagram-insights-data-quality: Validate Instagram Insights exports, authorized API fields, permissions, freshness, and metric definitions.
  • instagram-organic-vs-paid: Separate organic Instagram performance from boosted posts and paid Meta Ads reporting.

Other plugins

  • Canva (auto-connect): Search, create, autofill, and export Canva designs.
  • Figma (auto-connect): Generate diagrams and better code from Figma context.
  • Frontend Design: Frontend design skill for UI/UX implementation.
  • vidIQ: Research and create for YouTube, Instagram & TikTok.
  • Metricool Social Media Management: Schedule posts, analyze, and manage social media with AI.
  • Adobe: Design, combine, and edit with Adobe pro tools.