Instagram Posts Skills - Automations.app

12 practical Agent Skills for Instagram posts, covering static feed post briefs, single-image design, carousel storyboards, captions, educational and product posts, offers, social proof, brand voice, accessibility, and approval-ready publishing handoffs.

What’s included

  • instagram-brand-voice-localization: Adapt static Instagram post text and graphics to a documented brand voice, audience language, regional context, reading direction, and cultural nuances.
  • instagram-caption-cta: Draft or improve Instagram static-feed captions with an effective first line, a readable body, a truthful call to action (CTA), appropriate hashtag suggestions, and a destination that matches the CTA.
  • instagram-carousel-storyboard: Plan or revise an Instagram static-image carousel with a sequence, slide-by-slide copy, a visual system, continuity, a payoff, and a clear next step.
  • instagram-educational-post: Design a practical Instagram tutorial, explainer, checklist, or tip carousel using credible source material and clear examples.
  • instagram-feed-accessibility: Review static Instagram images and carousels for visual accessibility, faithful alt text, readable typography, contrast, caption support, and mobile cropping.
  • instagram-feed-approval-handoff: Validate an Instagram static-image or carousel posting package, including exact assets, captions, rights, accessibility, claim substantiation, account/format assumptions, and human approval before any…
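
As a rough illustration of the checks listed for instagram-feed-approval-handoff, here is a minimal sketch that collects blockers for a posting package. It is not the skill's implementation: the Slide and PostPackage types, their fields, the find_blockers function, and the slide-count rules are all hypothetical assumptions.

```python
from dataclasses import dataclass, field


# Hypothetical data model; the skill's real package format is not documented here.
@dataclass
class Slide:
    asset_path: str
    alt_text: str = ""
    rights_cleared: bool = False


@dataclass
class PostPackage:
    account: str
    post_format: str  # assumed values: "single" or "carousel"
    caption: str
    slides: list
    claims: dict = field(default_factory=dict)  # claim text -> supporting evidence
    approved_by: str = ""  # name of the human approver, empty if not yet approved


def find_blockers(pkg):
    """Return every reason the package is not ready for handoff."""
    blockers = []
    if not pkg.account.strip():
        blockers.append("no target account")

    # Assumed format rules: one image for a single post, two or more for a carousel.
    count = len(pkg.slides)
    if pkg.post_format == "single":
        if count != 1:
            blockers.append("single post needs exactly one image")
    elif pkg.post_format == "carousel":
        if count < 2:
            blockers.append("carousel needs at least two images")
    else:
        blockers.append("unknown post format")

    if not pkg.caption.strip():
        blockers.append("missing caption")

    # Per-slide accessibility and rights checks, numbered from 1.
    for number, slide in enumerate(pkg.slides, start=1):
        if not slide.alt_text.strip():
            blockers.append(f"slide {number}: missing alt text")
        if not slide.rights_cleared:
            blockers.append(f"slide {number}: rights not cleared")

    # Every claim must have some evidence attached.
    for claim, evidence in pkg.claims.items():
        if not evidence.strip():
            blockers.append(f"unsubstantiated claim: {claim}")

    if not pkg.approved_by.strip():
        blockers.append("no human approval recorded")
    return blockers


# Hypothetical draft: the second slide lacks alt text and nobody has approved it.
draft = PostPackage(
    account="example_brand",
    post_format="carousel",
    caption="Three ways to plan a week of posts.",
    slides=[
        Slide("slide1.png", "Calendar with three days circled", True),
        Slide("slide2.png", "", True),
    ],
)
print(find_blockers(draft))
# prints ['slide 2: missing alt text', 'no human approval recorded']
```

Returning all blockers at once, rather than stopping at the first, gives the reviewer a complete fix list. A script like this can only confirm that fields are filled in; whether alt text is faithful or evidence actually supports a claim still calls for human judgment.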