Instagram Reels Skills - Automations.app

Twelve instruction-only Instagram Reels skills covering concepts, hooks, scripts, storyboards, pacing, captions, covers, accessible editing, production briefs, series, Insights analysis and creative tests.

What’s included

  • reels-accessible-audio-text: Review captions, overlays, narration, sound mix and rights so the Reel remains understandable on small screens and with sound muted.
  • reels-caption-cta: Draft authentic Reel captions, relevant discovery context and a single feasible next action consistent with the actual video.
  • reels-concept-angles: Turn a product, audience insight or editorial brief into distinct Instagram Reels concepts, each with a visible payoff, proof and production constraints.
  • reels-cover-frame: Plan a truthful, readable Reel cover and text hierarchy that survive current feed and profile preview cropping.
  • reels-creative-experiment: Plan a bounded comparison of hooks, pacing, format or call to action (CTA) using matched evidence and pre-agreed decision rules.
  • reels-editor-handoff: Compile the approved Reel script, shot list, assets, captions, sound, exports and acceptance tests into a practical editing handoff.

Canva

Auto-connect

Search, create, autofill, and export Canva designs

Figma

Auto-connect

Generate diagrams and better code from Figma context

Frontend Design

Frontend design skill for UI/UX implementation

vidIQ

Research and create for YouTube, Instagram & TikTok

Metricool Social Media Management

Schedule posts, analyze, and manage social media with AI

Adobe

Design, combine, and edit with Adobe pro tools
