Instrumentl

Find, evaluate, and manage your grants

An Instrumentl integration for nonprofits. Make Instrumentl a native part of your AI workflow: an intelligent partner that helps you find, win, and manage grants faster, directly in Claude.

Tools

  • get_current_account
  • get_grant
  • get_match
  • list_grants
  • list_project_matches
  • list_projects

Only use plugins from developers you trust. Anthropic does not control which tools developers make available and cannot verify that they will work as intended or that they won’t change.

Other plugins

Jotform

Create forms, surveys, and quizzes, and analyze submissions

Planning Center

Interact with your church data

Chariot

Manage your nonprofit's donor-advised fund (DAF) donations and deposits

Granted

Discover every grant opportunity in existence

Kindora Funder Discovery

Find funders who support causes like yours

Givebutter

Manage your fundraising
