Intapp Celeste

Access Intapp Celeste products securely and compliantly

Search, create, and update records across the Intapp Celeste portfolio with secure, compliant retrieval through the Intapp Celeste connector for Claude. Bring the Intapp Celeste workflows you rely on into your Claude projects, with the governance your clients demand.

Tools

  • dc_list_objects
  • dc_list_fields
  • dc_find_records
  • dc_entry
  • dc_lookup
  • dc_aggregate
  • dc_check_duplicates
  • dc_create_record
  • dc_update_record
  • dc_query
  • search_companies
  • get_company_by_intapp_id
  • search
  • get_contents
  • find_similar
  • answer
  • research

Only use plugins from developers you trust. Anthropic does not control which tools developers make available and cannot verify that they will work as intended or that they won’t change.

Other plugins

HubSpot

Auto-connect

CRM context for every answer, insight, and action

By HubSpot

Metricool Social Media Management

Use AI to schedule posts and to analyze and manage social media

By Metricool

Windsor.ai

Report on Instagram, Meta Ads, Google Ads, Google Analytics, Google Search Console, Google Business Profile, YouTube, TikTok, LinkedIn, and 350+ sources. Manage ads and posts.

By Windsor.ai

Windsor.ai for Social Media

Analyze and post organic social content across Instagram, Facebook, TikTok, YouTube, LinkedIn, Threads, and Google Business Profile. Reply to comments and reviews, and update videos and listings.

By Windsor.ai

Apollo.io

Auto-connect

Find leads by hiring and funding signals, enrich contacts, and manage outreach sequences

By Apollo.io

Jotform

Create forms, surveys, and quizzes, and analyze submissions

By Jotform
