Interactive Brokers (IBKR)

Trade, invest, analyze, and manage your portfolio across global markets

Connect your Interactive Brokers account to Claude and manage your portfolio through natural language. Ask about positions, balances, P&L, allocations, and open orders, or request real-time quotes and historical market data. You can also prompt Claude to draft trade instructions (for example, "Buy 100 shares of AAPL at a limit of $200"), which are sent to your IBKR account for your review and approval. Claude never submits orders directly to the market.

Any trading symbols displayed or discussed are for illustrative purposes only and are not intended as recommendations. Member SIPC.
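
The draft-then-approve flow described above can be pictured as a small state machine: a drafted instruction starts out pending, and only the account holder's approval makes it eligible for submission. The following is a minimal sketch using the AAPL example. Every name in it (TradeInstruction, Status, review, can_submit, and the field names) is hypothetical and is not part of the IBKR or Claude interface.

```python
from dataclasses import dataclass, replace
from decimal import Decimal
from enum import Enum


class Status(Enum):
    # Hypothetical states; the real IBKR workflow may use different ones.
    PENDING_REVIEW = "pending_review"
    APPROVED = "approved"
    REJECTED = "rejected"


@dataclass(frozen=True)
class TradeInstruction:
    """Hypothetical model of a drafted limit order."""
    side: str
    symbol: str
    quantity: int
    limit_price: Decimal
    status: Status = Status.PENDING_REVIEW  # every draft starts unapproved

    def notional(self) -> Decimal:
        """Quantity times limit price, ignoring commissions and fees."""
        return self.quantity * self.limit_price


def review(draft: TradeInstruction, approve: bool) -> TradeInstruction:
    """Record the account holder's decision and return an updated copy."""
    if draft.status is not Status.PENDING_REVIEW:
        raise ValueError("instruction has already been reviewed")
    return replace(draft, status=Status.APPROVED if approve else Status.REJECTED)


def can_submit(instruction: TradeInstruction) -> bool:
    """Only an approved instruction is eligible to reach the market."""
    return instruction.status is Status.APPROVED


# "Buy 100 shares of AAPL at a limit of $200"
draft = TradeInstruction("BUY", "AAPL", 100, Decimal("200"))
approved = review(draft, approve=True)

print(draft.notional())      # 20000
print(can_submit(draft))     # False
print(can_submit(approved))  # True
```

For a buy limit order, the notional (100 × $200 = $20,000) is the most the shares themselves would cost before fees, which makes it a useful figure to check during review.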

Tools

  • get_account_balances
  • get_account_positions
  • get_account_summary
  • get_order_instructions
  • get_orders
  • get_portfolio_allocation
  • get_price_history
  • get_price_snapshot
  • get_trades
  • search_contracts

Only use plugins from developers you trust. Anthropic does not control which tools developers make available and cannot verify that they will work as intended or that they won’t change.
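
Since a plugin's tools can change, one possible check is to compare the names it currently exposes against the ten listed on this page. The sketch below assumes you already have the current names as a list of strings. The function tool_changes and the sample name example_new_tool are hypothetical, and the check catches only added or removed names, not changes in how an existing tool behaves.

```python
from typing import Iterable

# Tool names as listed on this page.
LISTED_TOOLS = frozenset({
    "get_account_balances",
    "get_account_positions",
    "get_account_summary",
    "get_order_instructions",
    "get_orders",
    "get_portfolio_allocation",
    "get_price_history",
    "get_price_snapshot",
    "get_trades",
    "search_contracts",
})


def tool_changes(current: Iterable[str]) -> dict:
    """Hypothetical helper: report names added or removed versus the listing."""
    current_set = set(current)
    return {
        "added": sorted(current_set - LISTED_TOOLS),
        "removed": sorted(LISTED_TOOLS - current_set),
    }


# Made-up scenario: one listed tool is gone and one hypothetical tool appears.
observed = (LISTED_TOOLS - {"get_trades"}) | {"example_new_tool"}
changes = tool_changes(observed)
print(changes)  # {'added': ['example_new_tool'], 'removed': ['get_trades']}
```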

Other plugins

Stripe

Payment processing and financial infrastructure tools

By Stripe

[Retiring] Intuit QuickBooks

Retiring January 2027. Send QuickBooks invoices, estimates, and payment links; get reports, bills, customers, leads, payroll, benchmarks, and loans. Move to Intuit QuickBooks to keep working in Claude.

By Intuit QuickBooks

Era Context

Manage your personal finances using Claude

By Tinwell Labs Inc, DBA Era

PocketSmith Complete Access

Search and categorise transactions, track your budgets, analyse spending trends, forecast your net worth and monitor your cash flow. Work with your live PocketSmith data in plain language.

By PocketSmith Ltd

Intuit Credit Karma

Credit score factors & insights

By Intuit Credit Karma

Webull

Your Global Multi-Asset Trading & Analysis Powerhouse

By Webull
