Intercom

Intercom integration for Claude Code. Search conversations, analyze customer support patterns, look up contacts and companies, and install the Intercom Messenger. Connect your Intercom workspace to get real-time insights from customer data.

  • Installs: 2,952

Connect your Intercom workspace to Claude Code for real-time access to customer support data. Search conversations, analyze support patterns, look up contacts and companies, and generate comprehensive customer profiles, all from your terminal. The plugin connects through Intercom's MCP server, which gives it read-only access to your workspace data.

The plugin provides three core skills:

  • Intercom Analysis activates automatically when you ask about your support data. It retrieves conversations, identifies recurring themes, and produces pattern reports with prioritized recommendations.
  • Customer 360 builds a full customer profile by aggregating contact info, conversation history, key themes, and outstanding items into a single view.
  • Install Messenger generates production-ready backend and frontend code that adds the Intercom chat widget to your app with secure JWT-based identity verification. It supports React, Next.js, Vue, Angular, Node.js, Python, PHP, Ruby, and more.
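
To make the JWT-based identity verification concrete, here is a minimal sketch of the backend half: the server signs a short-lived token for the logged-in user, and the frontend passes that token to the Messenger. This is not the code the skill generates. The HS256 algorithm, the claim names (user_id, email, exp), the one-hour lifetime, and the function name make_messenger_jwt are assumptions for illustration; check Intercom's documentation for the claims it expects.

```python
import base64
import hashlib
import hmac
import json
import time


def b64url(data):
    # JWT segments are URL-safe base64 with the "=" padding removed.
    return base64.urlsafe_b64encode(data).rstrip(b"=").decode("ascii")


def make_messenger_jwt(user_id, email, secret, ttl_seconds=3600, now=None):
    """Hypothetical helper: sign an HS256 JWT identifying one user."""
    issued_at = int(time.time()) if now is None else now
    header = {"alg": "HS256", "typ": "JWT"}  # assumption: HS256 signing
    # Assumption: these claim names are illustrative, not a confirmed schema.
    payload = {"user_id": user_id, "email": email, "exp": issued_at + ttl_seconds}

    # The signed input is "<encoded header>.<encoded payload>".
    signing_input = ".".join(
        b64url(json.dumps(part, separators=(",", ":")).encode("utf-8"))
        for part in (header, payload)
    )
    signature = hmac.new(
        secret.encode("utf-8"), signing_input.encode("ascii"), hashlib.sha256
    ).digest()
    return f"{signing_input}.{b64url(signature)}"


# Placeholder values; load the real secret from server-side configuration.
token = make_messenger_jwt("user_123", "jane@example.com", "placeholder-secret")
print(token)
```

Signing happens on the server because anyone who holds the secret can mint a token for any user, so only the finished token should reach the browser. In production, a maintained JWT library is usually a safer choice than hand-rolled signing.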

How to use: Ask about your Intercom data in plain language and the analysis skill triggers automatically. Try prompts like "What are the top support themes this week?" or "Search Intercom for conversations about billing errors." Use /intercom:customer-360 jane@example.com to generate a full customer profile, or /intercom:install-messenger react to scaffold a secure Messenger integration (replace react with your framework of choice).
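
A prompt like "What are the top support themes this week?" comes down to three steps: keep recent conversations, assign themes, and rank them by frequency. The sketch here illustrates those steps with simple keyword matching, a swapped-in stand-in rather than the skill's actual method. The field names (created_at, body), the keyword table, the top_themes function, and the sample conversations are all hypothetical.

```python
from collections import Counter
from datetime import datetime, timedelta

# Hypothetical theme-to-keyword table, standing in for real theme detection.
THEME_KEYWORDS = {
    "billing": ("billing", "invoice", "refund"),
    "login": ("log in", "password"),
}


def top_themes(conversations, now, days=7):
    """Hypothetical helper: rank themes by how many recent conversations match."""
    cutoff = now - timedelta(days=days)
    counts = Counter()
    for conv in conversations:
        if conv["created_at"] < cutoff:  # assumed field name
            continue  # older than the reporting window
        text = conv["body"].lower()  # assumed field name
        # A conversation counts at most once per theme.
        counts.update(
            theme
            for theme, words in THEME_KEYWORDS.items()
            if any(word in text for word in words)
        )
    return counts.most_common()


# Made-up sample data; the April conversation falls outside the 7-day window.
sample = [
    {"created_at": datetime(2024, 5, 6), "body": "Billing error on my invoice"},
    {"created_at": datetime(2024, 5, 7), "body": "Refund not received"},
    {"created_at": datetime(2024, 5, 8), "body": "Cannot log in"},
    {"created_at": datetime(2024, 4, 1), "body": "Invoice question"},
]
print(top_themes(sample, now=datetime(2024, 5, 10)))
# [('billing', 2), ('login', 1)]
```

Counting each conversation once per theme keeps a single long thread that repeats a keyword from inflating the ranking.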

Other plugins

Frontend Design

Frontend design skill for UI/UX implementation

Superpowers

Core skills library for Claude Code: TDD, debugging, collaboration patterns, and proven techniques

Code Review

Automated code review for pull requests using multiple specialized agents with confidence-based scoring

Context7

Upstash Context7 MCP server for up-to-date documentation lookup. Connects to Context7's hosted remote MCP server (https://mcp.context7.com/mcp) to pull version-specific documentation and code examples directly from source repositories into your LLM context. No local Node.js or npx is required. Authenticate with Context7 when prompted.

Code Simplifier

Agent that simplifies and refines code for clarity, consistency, and maintainability while preserving functionality

Playwright

Browser automation and end-to-end testing MCP server by Microsoft. Lets Claude interact with web pages: take screenshots, fill forms, click elements, and run automated browser testing workflows.