Intercom

Access to Intercom data for better customer insights

The Intercom MCP Server gives your AI tools access to customer data: conversations, tickets, and user records. Teams across your business, not just support, can use that data in their workflows, from spotting bugs and shaping the product roadmap to refining messaging and preparing for quarterly business reviews (QBRs). Every team can act with clearer visibility into what customers need.

Tools

  • search
  • fetch
  • search_conversations
  • get_conversation
  • search_contacts
  • get_contact

Only use plugins from developers you trust. Anthropic does not control which tools developers make available and cannot verify that they will work as intended or that they won’t change.

Other plugins

HubSpot

Auto-connect

CRM context for every answer, insight, and action

By HubSpot

ClickUp

Auto-connect

Project management & collaboration for teams & agents

By ClickUp

monday.com

Auto-connect

monday.com project management & CRM for projects, tasks, portfolios, boards, workflows, milestones, dependencies, forms, dashboards, cross-project portfolio status, and critical paths.

By monday.com

Gmail

Draft replies, summarize threads, and search your inbox

By Google

Microsoft 365

Access SharePoint, OneDrive, Outlook, and Teams directly in Claude

By Anthropic

Slack

Auto-connect

Send messages, create canvases, and fetch Slack data

By Slack
