Interior Design AI

Room plan studio: turn a room brief into a finished top-down furniture plan with a style palette, saved in your MegaScenes library. Room plans are composed without a generative media model.

What’s included

  • Interior Design AI Megascenes: Connects to megascenes.com

  • room-plan-composition-megascenes: Use when the person wants a finished top-down room plan: create the finished file with MegaScenes and give them its file link.

Adobe

Design, combine, and edit with Adobe pro tools

Small Business

Pre-built small business workflows to help you run and grow your business. Supports most of the tools you already use. You approve every step that touches money or customers. Install it, then ask Claude to help you get onboarded.

Miro

Access and create new content on Miro boards

Google Drive

Search, read, and upload files instantly

Microsoft 365

Access SharePoint, OneDrive, Outlook, and Teams directly in Claude

Canva

Auto-connect

Search, create, autofill, and export Canva designs
