Intralinks DealCentre AI

AI-powered access to DealCentre AI data rooms for M&A due diligence

DealCentre AI is Intralinks' AI-enabled dealmaking platform for M&A due diligence, divestitures, and other secure financial transactions. This MCP server connects Claude directly to a user's deals: it can list and inspect deal records, browse and search a data room's folder structure, and pull AI-generated document insights such as classification, summaries, keywords, and redaction detection. Its "Ask Link" AI tool answers natural-language questions using only the deal's own documents as source material, with citations back to the underlying files.

On the transaction-management side, the server supports reviewing buyer and third-party document activity (views, downloads) on advisor-side deals, submitting or proposing due diligence questions on buyer-side deals, and creating document requests (DRLs) to obtain missing materials from counterparties. Together, these tools let dealmakers query, monitor, and drive an active M&A data room from within Claude instead of switching to the DealCentre web app.

Because these AI capabilities are embedded natively in DealCentre rather than layered on as a separate integration, every MCP tool call is scoped to the documents the authenticated user already has permission to see in the platform. The connector keeps no separate copy or cache of permissions, so it cannot serve results based on stale access rights. If access to a document is changed or revoked, the tools' results reflect that change immediately.
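
The permission model can be pictured with a minimal sketch, assuming a single live permission store that is consulted on every call. The DataRoom class, the search_documents function, and all user and document names are hypothetical and are not DealCentre's actual implementation; the point is only that a revocation shows up in the very next result.

```python
from dataclasses import dataclass, field


@dataclass
class DataRoom:
    """Hypothetical stand-in for the platform's documents and permissions."""

    documents: dict[str, str] = field(default_factory=dict)     # doc id -> text
    readers: dict[str, set[str]] = field(default_factory=dict)  # doc id -> users

    def can_view(self, user: str, doc_id: str) -> bool:
        # Reads the current permission state; no result is cached between calls.
        return user in self.readers.get(doc_id, set())


def search_documents(room: DataRoom, user: str, query: str) -> list[str]:
    """Hypothetical tool handler: return matching doc ids the user may see."""
    needle = query.lower()
    return sorted(
        doc_id
        for doc_id, text in room.documents.items()
        if room.can_view(user, doc_id) and needle in text.lower()
    )


# Illustrative data only.
room = DataRoom(
    documents={"doc-1": "Supplier contract", "doc-2": "Lease contract"},
    readers={"doc-1": {"alice"}, "doc-2": {"alice", "bob"}},
)

before = search_documents(room, "alice", "contract")  # ['doc-1', 'doc-2']
room.readers["doc-1"].discard("alice")                # access is revoked
after = search_documents(room, "alice", "contract")   # ['doc-2']
print(before, after)
```

A connector that copied the reader lists at login would keep returning doc-1 until its copy was refreshed. Checking the live store on each call closes that window.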

Tools

  • ask_deal_ai
  • create_document_request
  • get_all_deals
  • get_data_room_index
  • get_deal
  • get_deal_activity
  • get_deal_contents
  • get_document_insights
  • search_deal_contents
  • submit_question

Only use plugins from developers you trust. Anthropic does not control which tools developers make available and cannot verify that they will work as intended or that they won’t change.

Other plugins

DocSend

Manage data rooms, track engagement, and move deals forward with Dropbox DocSend in Claude

Airwallex

Manage global finances

Zoho Sign

Zoho Sign MCP Server lets AI assistants manage document signing workflows using natural language.

Papermark

Manage your data rooms and tracked documents from Claude

PaperOffice

Built for companies. Ready for AI agents. The headless DMS for Claude: search, read, extract, approve, send for signing and archive documents in your own account, with your permissions.

CiteLLM

The verification layer for answers from your PDFs
