Introhive

Power your AI with firm-wide relationship intelligence

Purpose-built for professional services firms, the Introhive MCP Server gives Claude real-time access to your firm's collective relationship network. With this server connected, Claude can identify who knows a key prospect, pinpoint at-risk accounts, surface cross-sell signals, generate meeting briefs, and more, all within your team's everyday workflow. Drawing on live relationship scores, engagement trends, and network paths, your agents go beyond answering questions and respond as if they had been at your firm for years.

Tools

  • ask_introhive

Only use plugins from developers you trust. Anthropic does not control which tools developers make available and cannot verify that they will work as intended or that they won’t change.

HubSpot

Auto-connect

CRM context for every answer, insight, and action

By HubSpot

Apollo.io

Auto-connect

Find leads by hiring and funding signals, enrich contacts, and manage outreach sequences

By Apollo.io

Shopify

Build, manage, and analyze your Shopify store

By Shopify

monday.com

Auto-connect

Project management and CRM covering projects, tasks, portfolios, boards, workflows, milestones, dependencies, forms, dashboards, cross-project portfolio status, and critical paths.

By monday.com

[Retiring] Intuit QuickBooks

Retiring January 2027. Send QuickBooks invoices, estimates, and payment links; get reports, bills, customers, leads, payroll, benchmarks, and loans. Move to Intuit QuickBooks to keep working in Claude.

By Intuit QuickBooks

Salesforce - Beta

Sell, serve, and operate at scale with Salesforce.

By Salesforce
