Intuit Accountant Suite

Bring your client books and firm permissions into Claude. Switch between clients in one conversation while keeping the same role-based access. Categorize and match transactions, reconcile accounts, close the books, and run reports such as P&L, balance sheet, A/R aging, and A/P aging. You choose which actions need your approval, and completed work is recorded in a full audit log.

Don't have an Intuit Accountant Suite account? Create a free one to get started. Running a small business? Use Intuit QuickBooks instead.
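
One way role-based access, per-action approval, and an audit log could fit together is sketched here. This is a minimal illustration, not Intuit's implementation or API: the role names, action names, client names, status strings, and the Session class are all hypothetical.

```python
from dataclasses import dataclass, field

# Hypothetical roles and actions, for illustration only.
ROLE_PERMISSIONS = {
    "bookkeeper": {"categorize", "reconcile", "run_report"},
    "partner": {"categorize", "reconcile", "run_report", "close_books"},
}


@dataclass
class Session:
    """Hypothetical conversation: one role applied to every client."""

    role: str
    needs_approval: set  # actions the user chose to gate
    audit_log: list = field(default_factory=list)

    def run(self, client, action, approved=False):
        # The role check comes first, so approval cannot widen permissions.
        if action not in ROLE_PERMISSIONS.get(self.role, set()):
            return "denied"
        # Gated actions wait until the user approves them.
        if action in self.needs_approval and not approved:
            return "pending_approval"
        # Only completed work is written to the audit log.
        self.audit_log.append((client, action))
        return "done"


session = Session(role="bookkeeper", needs_approval={"reconcile"})
print(session.run("client_a", "categorize"))                # done
print(session.run("client_b", "reconcile"))                 # pending_approval
print(session.run("client_b", "reconcile", approved=True))  # done
print(session.run("client_a", "close_books"))               # denied
```

Because the role belongs to the session rather than to a client, switching clients in this sketch leaves the permissions unchanged.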

Other plugins

Frontend Design

Frontend design skill for UI/UX implementation

Superpowers

Core skills library for Claude Code: TDD, debugging, collaboration patterns, and proven techniques

Code Review

Automated code review for pull requests using multiple specialized agents with confidence-based scoring
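
Confidence-based scoring across several agents might look roughly like this sketch. The plugin scores each finding on a 0 to 100 scale with a default threshold of 80; the function and field names are the sketch's own.

```python
def filter_findings(findings, threshold=80):
    """Hypothetical filter: keep confident findings."""
    # Scores run from 0 to 100 and 80 is the default cutoff.
    kept = [f for f in findings if f["confidence"] >= threshold]
    # Most confident findings come first.
    return sorted(kept, key=lambda f: f["confidence"], reverse=True)


# Illustrative findings from hypothetical agents.
sample = [
    {"file": "app.py", "line": 10, "issue": "null check", "confidence": 90},
    {"file": "db.py", "line": 4, "issue": "naming", "confidence": 40},
]
for item in filter_findings(sample):
    print(item["file"], item["line"], item["issue"], item["confidence"])
```

Raising the threshold trades fewer false positives for a higher chance of dropping a real issue.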

Context7

Upstash Context7 MCP server for up-to-date documentation lookup. Connects to Context7's hosted remote MCP server (https://mcp.context7.com/mcp) to pull version-specific documentation and code examples directly from source repositories into your LLM context. No local Node.js or npx is required. Authenticate with Context7 when prompted.
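
A remote MCP server entry needs a URL rather than a local command to launch, which is why no Node.js or npx is involved. This sketch builds such an entry; only the URL comes from the description, while the mcpServers layout, the "type": "http" field, the server name, and the helper function are assumptions to check against your MCP client's documentation.

```python
import json


def remote_mcp_config(name, url):
    """Hypothetical helper that builds a remote MCP server entry."""
    # Assumption: the client reads an "mcpServers" map and accepts
    # "type": "http" with a "url" for remote servers.
    return {"mcpServers": {name: {"type": "http", "url": url}}}


config = remote_mcp_config("context7", "https://mcp.context7.com/mcp")
print(json.dumps(config, indent=2))
```

The entry holds no credentials, since authentication happens when Context7 prompts for it.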

Code Simplifier

Agent that simplifies and refines code for clarity, consistency, and maintainability while preserving functionality

Playwright

Browser automation and end-to-end testing MCP server by Microsoft. Enables Claude to interact with web pages, take screenshots, fill forms, click elements, and perform automated browser testing workflows.