Intuit Accountant Suite

Categorize, reconcile, close, and report on QuickBooks client books. Built for accounting and bookkeeping firms.

Intuit Accountant Suite brings your client books and firm permissions into Claude, so your firm finishes routine work faster and has more capacity for advisory work. Switch between clients in a single conversation while keeping the same role-based access and controls. Connect bank and card accounts, categorize and match transactions as they arrive, reconcile each account to its statement, close the books, and keep every client's chart of accounts, products, customers, and vendors clean and current.
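
To make "match" and "reconcile" concrete, here is a minimal sketch of the underlying bookkeeping idea: pair bank lines with ledger entries, then compare the cleared balance to the statement. The `Txn` record, the greedy equal-amount rule, the three-day window, and the sample figures are all assumptions for illustration, not the connector's matching logic or schema.

```python
from dataclasses import dataclass
from datetime import date
from decimal import Decimal


@dataclass(frozen=True)
class Txn:  # hypothetical record shape, not the connector's schema
    id: str
    posted: date
    amount: Decimal  # positive = money in, negative = money out


def match(bank, ledger, window_days=3):  # the 3-day window is an assumption
    """Greedily pair each bank line with the closest-dated ledger entry of equal amount."""
    open_entries = list(ledger)
    pairs, unmatched = [], []
    for b in bank:
        candidates = [
            e for e in open_entries
            if e.amount == b.amount
            and abs((e.posted - b.posted).days) <= window_days
        ]
        if candidates:
            best = min(candidates, key=lambda e: abs((e.posted - b.posted).days))
            open_entries.remove(best)  # each ledger entry can be matched only once
            pairs.append((b, best))
        else:
            unmatched.append(b)
    return pairs, unmatched, open_entries


# Made-up sample data.
bank = [
    Txn("B1", date(2025, 3, 2), Decimal("1200.00")),
    Txn("B2", date(2025, 3, 5), Decimal("-85.40")),
    Txn("B3", date(2025, 3, 31), Decimal("-15.00")),  # fee not yet in the books
]
ledger = [
    Txn("L1", date(2025, 3, 1), Decimal("1200.00")),
    Txn("L2", date(2025, 3, 6), Decimal("-85.40")),
    Txn("L3", date(2025, 3, 30), Decimal("-300.00")),  # check not yet cleared
]

pairs, unmatched, outstanding = match(bank, ledger)
opening, statement_ending = Decimal("5000.00"), Decimal("6099.60")
cleared = opening + sum((e.amount for _, e in pairs), Decimal("0"))
difference = statement_ending - cleared
print(difference)  # -15.00
```

The difference equals the unrecorded fee, so recording that bank line brings the account to zero, while the uncleared check simply carries forward as outstanding.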

Get to the advisory work sooner. Ask what's driving a client's cash or margins and get the answer right from their books. Ask in plain language for a profit and loss, balance sheet, cash flow, trial balance, general ledger, or A/R or A/P aging report. You can also break down sales by customer or product, or create custom reports.
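
As one example of what such a report computes, an A/R aging report groups open invoice balances by how far past due they are. The following is a minimal sketch, assuming common 30-day buckets aged from the due date; the helper names, customers, and amounts are hypothetical, and the connector's own report settings may differ.

```python
from collections import defaultdict
from datetime import date
from decimal import Decimal

# Assumed buckets: (maximum days past due, label).
BUCKETS = [(0, "Current"), (30, "1-30"), (60, "31-60"), (90, "61-90")]


def bucket_for(due, as_of):  # hypothetical helper
    days_late = (as_of - due).days
    for limit, label in BUCKETS:
        if days_late <= limit:
            return label
    return "91+"


def ar_aging(invoices, as_of):  # hypothetical helper
    """Sum open balances per customer and aging bucket."""
    report = defaultdict(lambda: defaultdict(Decimal))
    for customer, due, balance in invoices:
        report[customer][bucket_for(due, as_of)] += balance
    return {customer: dict(row) for customer, row in report.items()}


# Made-up open invoices: (customer, due date, open balance).
invoices = [
    ("Customer A", date(2025, 4, 10), Decimal("500.00")),  # not yet due
    ("Customer A", date(2025, 3, 15), Decimal("250.00")),  # 16 days late
    ("Customer B", date(2025, 1, 20), Decimal("900.00")),  # 70 days late
    ("Customer B", date(2024, 12, 1), Decimal("120.00")),  # 120 days late
]

report = ar_aging(invoices, as_of=date(2025, 3, 31))
for customer, row in report.items():
    print(customer, row)
```

An A/P aging report follows the same pattern, with vendors and unpaid bills in place of customers and invoices.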

You stay in control. Choose which actions Claude can take on its own and which need your approval, with a full audit log of completed work. Record bills, expenses, payments, deposits, transfers, and adjusting journal entries. Create, update, send, and duplicate invoices and estimates, and set up recurring invoices.
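
The approval model can be pictured as a gate in front of each action. This is a minimal sketch of that idea, not how the connector enforces it: only the tool names come from the Tools list, while the allowlist, callbacks, and log fields are hypothetical.

```python
from datetime import datetime, timezone

# Assumed policy: these tools run on their own; all others need approval.
AUTO_ALLOWED = {"accounts_search", "bank_feed_list_transactions"}
audit_log = []


def run_tool(name, args, execute, approve):  # hypothetical gate
    """Run a tool if it is allowlisted or approved, and log completed work."""
    needs_approval = name not in AUTO_ALLOWED
    if needs_approval and not approve(name, args):
        return None  # declined: nothing is executed
    result = execute(name, args)
    audit_log.append({  # hypothetical log fields
        "at": datetime.now(timezone.utc).isoformat(),
        "tool": name,
        "args": args,
        "needed_approval": needs_approval,
    })
    return result


def fake_execute(name, args):  # stand-in for a real tool call
    return f"{name} done"


def reviewer(name, args):  # stand-in reviewer who declines deletions
    return "delete" not in name


searched = run_tool("accounts_search", {}, fake_execute, reviewer)
updated = run_tool("accounts_update", {}, fake_execute, reviewer)
deleted = run_tool("attachments_delete", {}, fake_execute, reviewer)
print([entry["tool"] for entry in audit_log])  # ['accounts_search', 'accounts_update']
```

Using an allowlist means any action you have not explicitly cleared falls back to requiring approval.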

How this relates to the Intuit QuickBooks connector: this connector is built for accountants and will include new accountant-specific features that we will roll out over the course of the beta.

Running a small business? Use the Intuit QuickBooks connector instead. If you don’t have an Intuit Accountant Suite account, you can create one for free.

Tools

  • accounts_balances
  • accounts_create
  • accounts_get
  • accounts_search
  • accounts_update
  • attachments_begin_upload
  • attachments_delete
  • attachments_link
  • attachments_search
  • attachments_upload
  • bank_feed_categorize
  • bank_feed_check_posting_status
  • bank_feed_create_rule
  • bank_feed_delete_excluded
  • bank_feed_delete_rule
  • bank_feed_get_match_candidates
  • bank_feed_list_connections
  • bank_feed_list_rules
  • bank_feed_list_transactions
  • bank_feed_review
  • bank_feed_run_read
  • bank_feed_sync
  • bank_feed_transaction_import_check
  • bank_feed_transaction_import_start

Only use plugins from developers you trust. Anthropic does not control which tools developers make available and cannot verify that they will work as intended or that they won’t change.
