Intuit Credit Karma

Credit score factors & insights

Credit Karma helps you understand your credit health. Get a breakdown of the key factors affecting your credit score, including payment history, credit utilization, credit age, credit mix, new credit inquiries, and total accounts. See how you're rated on each factor so you can take action to improve your credit.

Tools

  • get_credit_factors

Only use plugins from developers you trust. Anthropic does not control which tools developers make available and cannot verify that they will work as intended or that they won’t change.

Other plugins

Small Business

Pre-built small business workflows to help you run and grow your business. Supports most of the tools you already use. You approve every step that touches money or customers. Install it, then ask Claude to help you get onboarded.

Stripe

Payment processing and financial infrastructure tools

[Retiring] Intuit QuickBooks

Retiring January 2027. Send QuickBooks invoices, estimates, and payment links; get reports, bills, customers, leads, payroll, benchmarks, and loans. Move to Intuit QuickBooks to keep working in Claude.

Interactive Brokers (IBKR)

Trade, invest, analyze, and manage global markets

Era Context

Manage your personal finances using Claude

PocketSmith Complete Access

Search and categorise transactions, track your budgets, analyse spending trends, forecast your net worth and monitor your cashflow! Work with your live PocketSmith data in plain language.
