Intuit Developer

Build QuickBooks integrations with the Intuit Developer Platform: set up workspaces and apps, manage sandboxes, authenticate through browser OAuth, and generate verified QuickBooks API calls.

What’s included

  • build-quickbooks-app: Build or integrate QuickBooks through Intuit Developer Platform. Use for workspace/app read-create-update and confirmation, credentials/properties_id, redirect URI registration or mismatch, callback l…
  • connect-to-intuit-developer-platform: Connect Claude Code or Codex to Intuit Developer Platform and diagnose platform-session access. Use for first connection, browser MCP OAuth, missing login window, needs-auth, "No matching partner conf…

Supabase

Auto-connect

Manage databases, authentication, and storage.

Vercel

Auto-connect

Analyze, debug, and manage projects and deployments.

Cloudflare

Build websites and applications, and manage your Cloudflare account.

Netlify

Create, deploy, manage, and secure websites on Netlify.

Datadog

Auto-connect

Debug and resolve issues using Datadog telemetry.

Atlassian

Auto-connect

Search, read, and update Jira, Confluence, Bitbucket, Loom, and other Atlassian apps with your existing Atlassian permissions.
