Intuit Developer

Build and test integrations with Intuit APIs.

Intuit Developer helps developers set up an Intuit API integration from an AI-enabled development environment. It guides them through onboarding up to their first QuickBooks API call: developer authentication, workspace selection, app setup, scope selection, OAuth setup, sandbox setup, API discovery, endpoint details, and generation of the first request. It is designed for developer onboarding and API setup, not for managing QuickBooks business workflows or production accounting data.
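
To show how the scope, OAuth, sandbox, and first-request steps fit together, here is a minimal sketch that assumes a standard OAuth 2.0 authorization code flow against the QuickBooks Online sandbox. The endpoint URLs, the scope string, and the CompanyInfo path are assumptions that do not come from this listing, so check them against Intuit's documentation. The function names and placeholder values are hypothetical, and the sketch is not the code the plugin generates. It only builds the requests and does not send them.

```python
import base64
import secrets
from urllib.parse import quote, urlencode
from urllib.request import Request

# Assumed endpoints and scope; verify them against Intuit's documentation.
AUTH_URL = "https://appcenter.intuit.com/connect/oauth2"
TOKEN_URL = "https://oauth.platform.intuit.com/oauth2/v1/tokens/bearer"
SANDBOX_BASE = "https://sandbox-quickbooks.api.intuit.com"
SCOPE = "com.intuit.quickbooks.accounting"


def build_authorization_url(client_id: str, redirect_uri: str, state: str) -> str:
    """Hypothetical helper: the URL the user opens to grant the app access."""
    params = {
        "client_id": client_id,
        "response_type": "code",
        "scope": SCOPE,
        "redirect_uri": redirect_uri,
        "state": state,  # echoed back on the redirect; compare it to block CSRF
    }
    return f"{AUTH_URL}?{urlencode(params)}"


def build_token_request(
    client_id: str, client_secret: str, code: str, redirect_uri: str
) -> Request:
    """Hypothetical helper: exchange the authorization code for tokens."""
    # The client credentials travel in an HTTP Basic Authorization header.
    basic = base64.b64encode(f"{client_id}:{client_secret}".encode()).decode()
    body = urlencode(
        {"grant_type": "authorization_code", "code": code, "redirect_uri": redirect_uri}
    ).encode()
    headers = {
        "Authorization": f"Basic {basic}",
        "Content-Type": "application/x-www-form-urlencoded",
        "Accept": "application/json",
    }
    return Request(TOKEN_URL, data=body, headers=headers, method="POST")


def build_first_request(realm_id: str, access_token: str) -> Request:
    """Hypothetical helper: a read-only CompanyInfo call against the sandbox."""
    realm = quote(realm_id, safe="")  # assumed: realm_id identifies the company
    url = f"{SANDBOX_BASE}/v3/company/{realm}/companyinfo/{realm}"
    headers = {"Authorization": f"Bearer {access_token}", "Accept": "application/json"}
    return Request(url, headers=headers, method="GET")


# Placeholder values only; nothing is sent over the network here.
state = secrets.token_urlsafe(16)
print(build_authorization_url("CLIENT_ID", "http://localhost:8000/callback", state))
print(build_first_request("REALM_ID", "ACCESS_TOKEN").full_url)
```

With real credentials, each Request object could be sent with urllib.request.urlopen. A read-only call against the sandbox is a cautious first request because it exercises authentication without touching production accounting data.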

Tools

  • Intuit_developer_app_create
  • Intuit_developer_app_read
  • Intuit_developer_app_update
  • Intuit_developer_connectivity_status
  • Intuit_developer_oauth_details
  • Intuit_developer_sandbox_create
  • Intuit_developer_sandbox_delete
  • Intuit_developer_sandbox_list
  • Intuit_developer_sandbox_reset
  • Intuit_developer_workspace_read
  • Intuit_quickbooks_api_describe
  • Intuit_quickbooks_api_search

Only use plugins from developers you trust. Anthropic does not control which tools developers make available and cannot verify that they will work as intended or that they won’t change.

Atlassian

Auto-connect

Search, read and update Jira, Confluence, Bitbucket, Loom and other Atlassian apps with your existing Atlassian permissions.

By Atlassian

Linear

Auto-connect

Manage issues, projects, and team workflows in Linear.

By Linear (Linear Orbit, Inc.)

Wispr Flow

Auto-connect

Your meetings, notes, and tasks from Wispr Flow, now available as native context for Claude.

By Wispr Flow

Notion

Auto-connect

Connect your Notion workspace to search it, update it, and power workflows across tools.

By Notion

Superpowers

Core skills library for Claude Code: TDD, debugging, collaboration patterns, and proven techniques

Skills and hooks · obra/superpowers

Supabase

Auto-connect

Manage databases, authentication, and storage

By Supabase
