Intuit Mailchimp

Create marketing campaigns

Go from business goals to omnichannel campaigns in seconds. Describe your goals, and we'll generate a data-backed omnichannel strategy with ready-to-use layouts, not just text, keeping your brand consistent and saving you hours of manual work. Ready to send? Connect or create a Mailchimp account to import your assets and reach your audience.

Tools

  • campaign-planner
  • edit-campaign
  • save-to-mailchimp
  • get-email-themes
  • replace-image
  • edit-text
  • apply-theme
  • set-active-campaign
  • get-enrichment
  • get-campaign-content
  • generate-image
  • scrape-product-images

Only use plugins from developers you trust. Anthropic does not control which tools developers make available and cannot verify that they will work as intended or that they won’t change.

Other plugins

Gmail

Draft replies, summarize threads, and search your inbox

By Google

Microsoft 365

Access SharePoint, OneDrive, Outlook, and Teams directly in Claude

By Anthropic

Canva

Auto-connect

Search, create, autofill, and export Canva designs

By Canva

Slack

Auto-connect

Send messages, create canvases, and fetch Slack data

By Slack

Figma

Auto-connect

Generate diagrams and better code from Figma context

By Figma

vidIQ

Research and create content for YouTube, Instagram, and TikTok

By vidIQ
