[Retiring] Intuit QuickBooks

This connector is retiring. It leaves the directory on Dec 22, 2026 and stops working in January 2027. To keep using QuickBooks in Claude, connect Intuit QuickBooks, or Intuit Accountant Suite [Beta] if you're an accountant. Then move your automations and skills over and disconnect this connector. Until it retires, you can still send invoices, estimates and payment links, and get reports, bills, customers, payroll and loan details.

What’s included

  • analyze-payroll-cost: Analyze QuickBooks Payroll cost, payroll spend changes, top-paid employees, pay item drivers, and practical payroll cost-control ideas using connected payroll run, employee, payslip, paycheck, and com…
  • business-health-check: Synthesize a QuickBooks business health briefing from multiple Intuit QuickBooks app reports. Use when the user asks broad questions such as "how's my business doing?", "give me the big picture", "wha…
  • chase-overdue-invoices: Send payment reminders for invoices with tone matched to aging. ALWAYS use this skill when the user asks to "send a reminder", "send reminder to invoice", "remind about invoice", "send a reminder to i…
  • email-to-estimate-invoice: Turn a customer email thread into a ready-to-send QuickBooks estimate or invoice. Use when the user asks to "create an invoice from my email thread", "draft an estimate based on what I quoted this cus…
  • industry-benchmark: Benchmark the user's CONNECTED QuickBooks company against industry peers using their QuickBooks financial data. Use only when the numbers come from the user's connected QuickBooks account: "how does…
  • lending: QuickBooks Capital small-business financing, covering the QuickBooks Term Loan, Line of Credit, Intuit Business Credit Card (issued by WebBank), and the QuickBooks Business Loan Marketplace. Use to explain how the…

Small Business

Pre-built small business workflows to help you run and grow your business. Supports most of the tools you already use. You approve every step that touches money or customers. Install it, then ask Claude to help you get onboarded.

HubSpot

Auto-connect

CRM context for every answer, insight, and action

ClickUp

Auto-connect

Project management & collaboration for teams & agents

monday.com

Auto-connect

monday.com project management & CRM for projects, tasks, portfolios, boards, workflows, milestones, dependencies, forms, dashboards, cross-project portfolio status, and critical paths.

Stripe

Payment processing and financial infrastructure tools

Gmail

Draft replies, summarize threads, & search your inbox
