Intuit QuickBooks

Categorize bank transactions, reconcile accounts, send invoices, and run reports with QuickBooks in Claude.

The Intuit QuickBooks plugin brings everyday QuickBooks Online bookkeeping and accounting work into Claude. Connect your bank and card accounts, then categorize and match transactions as they arrive, reconcile each account to its statement, and keep your chart of accounts, products, customers, and vendors current. Ask in plain language for reports such as profit and loss, balance sheet, cash flow, trial balance, general ledger, or accounts receivable (A/R) and accounts payable (A/P) aging. Break down sales by customer or product to see what is driving revenue, or benchmark your results against similar businesses in your industry and region.
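
If aging reports are new to you, here is a minimal sketch of the idea: open balances are grouped by how many days they are past due. It is an illustration only, not how QuickBooks or the plugin builds its reports. The aging_report function, the 30-day buckets, and the sample invoices are all hypothetical.

```python
from datetime import date
from decimal import Decimal

# Assumed buckets: (label, maximum days past due). Real reports may differ.
BUCKETS = [("Current", 0), ("1-30", 30), ("31-60", 60), ("61-90", 90)]
OVERFLOW = "91+"  # anything older than the last bucket


def aging_report(invoices, as_of):
    """Hypothetical helper: total open balances by days past due.

    `invoices` is an iterable of (due_date, open_balance) pairs.
    """
    totals = {label: Decimal("0") for label, _ in BUCKETS}
    totals[OVERFLOW] = Decimal("0")
    for due_date, balance in invoices:
        days_late = (as_of - due_date).days  # zero or negative means not overdue
        # Pick the first bucket whose limit covers days_late, else the overflow.
        label = next(
            (name for name, limit in BUCKETS if days_late <= limit), OVERFLOW
        )
        totals[label] += balance
    return totals


# Made-up invoices, for illustration only.
sample = [
    (date(2025, 4, 15), Decimal("500.00")),   # not yet due
    (date(2025, 3, 10), Decimal("250.00")),   # 21 days past due
    (date(2024, 12, 1), Decimal("1200.00")),  # 120 days past due
]
report = aging_report(sample, as_of=date(2025, 3, 31))
for label, total in report.items():
    print(label, total)
```

The same grouping works for A/P aging if you pass in unpaid bills instead of unpaid invoices.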

It covers the transaction work, too. Create, update, send, duplicate, and schedule invoices and estimates. Set up recurring invoices and record bills, expenses, payments, deposits, transfers, and journal entries. Add customers and products, then generate and send payment links and reminders, always with a clear preview and your confirmation before anything goes out. If you manage more than one company, switch between them in a single conversation.

QuickBooks turns your business's financial data into clear insights, and it can now act on that data, too. Analyze profitability, cash flow, and balance sheet health. See who owes you money and which bills are coming due. Get fast, read-only answers about payroll and QuickBooks Capital: look up payroll details and check your QuickBooks Capital loans and peer lending benchmarks. When you need to, you can also add an employee or set base pay.

New to QuickBooks? Create your company during setup and connect your bank. Intuit QuickBooks starts categorizing and analyzing your transactions right away.

If you use the [Retiring] Intuit QuickBooks plugin, connect this Intuit QuickBooks plugin to migrate and keep using QuickBooks in Claude. [Retiring] Intuit QuickBooks will be deprecated in January.

Accountants: use Intuit Accountant Suite [Beta]. Available in the U.S. only.

Tools

  • accounts_balances
  • accounts_create
  • accounts_get
  • accounts_search
  • accounts_update
  • attachments_delete
  • attachments_search
  • attachments_upload
  • bank_feed_categorize
  • bank_feed_check_posting_status
  • bank_feed_create_rule
  • bank_feed_delete_excluded
  • bank_feed_delete_rule
  • bank_feed_get_match_candidates
  • bank_feed_list_connections
  • bank_feed_list_rules
  • bank_feed_list_transactions
  • bank_feed_review
  • bank_feed_run_read
  • bank_feed_sync
  • bank_feed_transaction_import_check
  • bank_feed_transaction_import_start
  • bank_feed_undo
  • bank_feed_update_rule

Only use plugins from developers you trust. Anthropic does not control which tools developers make available and cannot verify that they will work as intended or that they won’t change.
