Intuit TurboTax

Estimate tax refunds and connect with live tax experts

Get fast federal tax estimates and discover filing options with tools powered by Intuit TurboTax. Start with a simple tax estimator that guides you through the information you need and shows your refund or amount owed as you go. When you're ready for expert help, connect with trusted tax pros. Confident tax filing starts here.

By connecting, you agree to the Intuit TurboTax [Terms of Service](https://www.intuit.com/legal/terms/en-us/turbotax/online-license/) and acknowledge Intuit's [Global Privacy Statement](https://www.intuit.com/privacy/statement/).

Tools

  • tax_filing_options
  • tax_estimate
  • expert_search

Only use plugins from developers you trust. Anthropic does not control which tools developers make available and cannot verify that they will work as intended or that they won’t change.

Other plugins

Small Business

Pre-built small business workflows to help you run and grow your business. Supports most of the tools you already use. You approve every step that touches money or customers. Install it, then ask Claude to help you get onboarded.

Stripe

Payment processing and financial infrastructure tools

[Retiring] Intuit QuickBooks

Retiring January 2027. Send QuickBooks invoices, estimates, and payment links; get reports, bills, customers, leads, payroll, benchmarks, and loans. Move to Intuit QuickBooks to keep working in Claude.

Interactive Brokers (IBKR)

Trade, invest, analyze, and manage global markets

Era Context

Manage your personal finances using Claude

PocketSmith Complete Access

Search and categorise transactions, track your budgets and analyse spending trends, forecast your net worth and monitor your cashflow! Work with your live PocketSmith data in plain language.
