Invesco for Advisors

Tools to help solve your investing and business challenges

Connect with Invesco for solutions and practice support that can help you simplify complexity, strengthen client outcomes and grow what matters for your business.

We exist to help you and your clients succeed by solving investing problems, whether that means making better-informed portfolio decisions, finding clearer ways to navigate changing markets, strengthening client conversations and relationships, or bringing practical thinking to the challenges of building a successful practice.

Together, we can rethink what’s possible for your clients and your business.

Tools

  • get_model_positions
  • get_models
  • get_referral_script

Only use plugins from developers you trust. Anthropic does not control which tools developers make available and cannot verify that they will work as intended or that they won’t change.

Intuit QuickBooks

Categorize bank transactions, reconcile accounts, send invoices, and run reports with QuickBooks in Claude.

Intuit Accountant Suite (Beta)

Categorize, reconcile, close and report on QuickBooks client books. Built for accounting and bookkeeping firms.

Pennylane

Ask Claude about your Pennylane data with read-only access: invoices, bank transactions, ledger, financial statements and VAT.

AnythingMCP

Connect Claude to SAP, weclapp, DATEV, Odoo, Etsy, Shopware, Billbee, Sendcloud, Deutsche Bahn, Telegram, Bundesbank and 180+ business APIs, or turn any REST, SOAP, GraphQL or SQL API into MCP tools.

Gemini

Connect AI assistants to live crypto markets, prediction markets and your trading accounts, all through our secure, read-only plugin.

etoro

etoro. Where Our Collective Intelligence Meets Your Claude
