Investment Banking

Investment banking productivity tools for client and market insights, deck creation, financial analysis, and transaction management.

Build deal materials, strip profiles, pitch decks, and merger models for investment banking workflows.

You can use Investment Banking for tasks such as these, each shown with an example prompt:

CIM Builder:
"Draft a Confidential Information Memorandum for a mid-market healthcare company"

Strip Profile:
"Generate a one-page strip profile for Target Corp for our pitch book"

Merger Model:
"Run an accretion/dilution analysis for a $5B all-stock acquisition"

Buyer List:
"Build a universe of strategic and financial buyers for a B2B SaaS company"
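
To show what the Merger Model prompt is asking for, here is a minimal sketch of the core accretion/dilution arithmetic for an all-stock deal: the acquirer issues new shares to pay for the target, and pro forma earnings per share (EPS) is compared with standalone EPS. Only the $5B purchase price comes from the prompt. The function name, its parameters, and every other figure are hypothetical, and this is not the plugin's own model. It ignores fees, purchase accounting adjustments, and dilutive securities.

```python
def all_stock_accretion(acq_income, acq_shares, acq_price,
                        tgt_income, purchase_price,
                        pretax_synergies=0.0, tax_rate=0.25):
    """Hypothetical helper: simplified all-stock accretion/dilution.

    Income, purchase price, and synergies are in $M, shares in millions,
    and acq_price in $ per share. The 25% tax rate is an assumption.
    """
    standalone_eps = acq_income / acq_shares

    # All-stock deal: the full price is paid in newly issued acquirer shares.
    new_shares = purchase_price / acq_price

    # Combine both companies' earnings and add synergies after tax.
    pro_forma_income = (acq_income + tgt_income
                        + pretax_synergies * (1 - tax_rate))
    pro_forma_eps = pro_forma_income / (acq_shares + new_shares)

    return {
        "new_shares": new_shares,
        "standalone_eps": standalone_eps,
        "pro_forma_eps": pro_forma_eps,
        # Positive means accretive, negative means dilutive.
        "accretion": pro_forma_eps / standalone_eps - 1,
    }


# Illustrative inputs; only the $5B (5,000 in $M) price is from the prompt.
result = all_stock_accretion(acq_income=2000, acq_shares=500, acq_price=100,
                             tgt_income=250, purchase_price=5000)
print(f"Standalone EPS: ${result['standalone_eps']:.2f}")  # $4.00
print(f"Pro forma EPS: ${result['pro_forma_eps']:.2f}")    # $4.09
print(f"Accretion: {result['accretion']:+.2%}")            # +2.27%
```

With these inputs the acquirer trades at 25x earnings (100 / 4.00) and pays 20x for the target (5,000 / 250). In this simplified setup with no synergies, the deal is accretive whenever the acquirer's multiple is higher than the multiple it pays.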

Other plugins

Slack

Slack AI tools for users and developers: interact with your workspace via the Slack MCP server and use skills to develop Slack apps.

Data

Write SQL, explore datasets, and generate insights faster. Build visualizations and dashboards, and turn raw data into clear stories for stakeholders.

Adobe

Bring together Adobe Creative Cloud tools for images, vectors, design, and video. Edit multiple assets at once, adapt them for different platforms, and complete multi-step creative workflows for polished results.

ZoomInfo

Search companies and contacts, enrich leads, find lookalikes, and get AI-ranked contact recommendations. Pre-built skills chain multiple ZoomInfo tools into complete B2B sales workflows.

Apollo

Prospect, enrich leads, load outreach sequences, and query sales analytics with Apollo.io through a one-click MCP server integration for Claude Code and Cowork.

BigQuery

Connect to BigQuery, query your datasets, and generate insights from the data.