Invezgo

Indonesian stock market data (IDX/BEI): prices, broker summary, foreign flow, shareholders, financials, and screener, plus your Invezgo portfolio and watchlist.

Invezgo connects Claude to market data from the Indonesia Stock Exchange (IDX, known locally as Bursa Efek Indonesia or BEI). Ask in plain English or Indonesian and get answers backed by real market data for every listed stock and index, including the Jakarta Composite Index (IHSG/JCI) and LQ45.

Market data

- Real-time and historical price charts, intraday data, order book, order queue, and running trade (the trade-by-trade feed of executed transactions)

- Broker summary (bandarmologi, the practice of tracking large players through broker activity), broker accumulation and distribution, broker inventory, broker stalker, and money-flow Sankey diagrams

- Foreign flow (net buying or selling by foreign investors), top gainers and losers, top accumulation, momentum, and sector rotation

- Shareholder composition: holders with stakes above 1% and 5%, ownership by investor type from KSEI (Indonesia's central securities depository), insider transactions, and shareholder relationships

- Fundamentals: financial statements, key statistics and ratios, company profiles, corporate action calendar (dividends, rights issues, stock splits), IDX disclosures, and news

- Stock screener, price seasonality, and technical indicator charts
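
Broker accumulation and foreign flow are commonly read as net values: amount bought minus amount sold. The sketch below shows that arithmetic under that assumption. The Trade record, its fields, the broker names, and all figures are hypothetical; they are not Invezgo's data format or necessarily its calculation method.

```python
from collections import defaultdict
from dataclasses import dataclass


@dataclass(frozen=True)
class Trade:
    # Hypothetical record shape, not Invezgo's schema.
    buyer: str            # broker on the buy side
    seller: str           # broker on the sell side
    buyer_foreign: bool   # True if the buying investor is foreign
    seller_foreign: bool  # True if the selling investor is foreign
    value: int            # trade value in IDR


def broker_net(trades: list[Trade]) -> dict[str, int]:
    """Net value per broker: positive = accumulation, negative = distribution."""
    net: defaultdict[str, int] = defaultdict(int)
    for t in trades:
        net[t.buyer] += t.value
        net[t.seller] -= t.value
    return dict(net)


def foreign_net(trades: list[Trade]) -> int:
    """Foreign buys minus foreign sells: positive = net foreign buy."""
    bought = sum(t.value for t in trades if t.buyer_foreign)
    sold = sum(t.value for t in trades if t.seller_foreign)
    return bought - sold


# Made-up trades for illustration only.
trades = [
    Trade("BROKER_A", "BROKER_B", True, False, 500_000_000),
    Trade("BROKER_B", "BROKER_C", False, False, 200_000_000),
    Trade("BROKER_A", "BROKER_C", True, True, 300_000_000),
]

print(broker_net(trades))
print(foreign_net(trades))  # 500000000
```

Every trade has a buyer and a seller, so broker net values sum to zero, and a trade between two foreign investors leaves foreign flow unchanged.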

Your Invezgo account

- Read your portfolio, unrealized gain/loss, watchlists, trading journal, and trade summary, so Claude can analyze your actual positions
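
Unrealized gain/loss is the difference between an open position's current value and its cost. A minimal sketch, assuming the IDX board lot of 100 shares and ignoring fees and taxes; the function, tickers, and prices are hypothetical, and Invezgo's own figures may be computed differently.

```python
SHARES_PER_LOT = 100  # IDX board lot size


def unrealized(lots: int, avg_price: int, last_price: int) -> tuple[int, float]:
    """Hypothetical helper: return (gain in IDR, gain in percent of cost).

    Assumption: fees and taxes are ignored.
    """
    shares = lots * SHARES_PER_LOT
    cost = shares * avg_price
    gain = shares * last_price - cost
    return gain, 100 * gain / cost


# Made-up positions: ticker -> (lots, average buy price, last price).
portfolio = {
    "STOCK_A": (10, 4000, 4400),
    "STOCK_B": (5, 2000, 1800),
}

results = {ticker: unrealized(*pos) for ticker, pos in portfolio.items()}
total_gain = sum(gain for gain, _ in results.values())

print(results["STOCK_A"])  # (400000, 10.0)
print(results["STOCK_B"])  # (-100000, -10.0)
print(total_gain)          # 300000
```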

Example prompts: "Who are the biggest shareholders of BBRI?", "Show foreign net buy for BBCA this week", "Which brokers accumulated TLKM over the last month?", "Summarize my portfolio performance".
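
A question about the biggest shareholders amounts to ranking holders by stake and applying a cutoff such as 1% or 5%. The sketch below illustrates that filter, assuming "above" means strictly greater than the cutoff. The function, holder names, and share counts are hypothetical and do not describe any listed company.

```python
def holders_above(
    holdings: dict[str, int], outstanding: int, threshold_pct: float
) -> list[tuple[str, float]]:
    """Hypothetical helper: holders over the cutoff, largest stake first."""
    stakes = [(name, 100 * n / outstanding) for name, n in holdings.items()]
    # Assumption: "above" is a strict comparison.
    kept = [(name, pct) for name, pct in stakes if pct > threshold_pct]
    return sorted(kept, key=lambda item: item[1], reverse=True)


# Made-up register for a company with 1,000,000 shares outstanding.
holdings = {
    "Holder B": 60_000,
    "Holder A": 520_000,
    "Holder D": 5_000,
    "Holder C": 20_000,
}

print(holders_above(holdings, 1_000_000, 5))
# [('Holder A', 52.0), ('Holder B', 6.0)]
```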

All tools are read-only. The connector never places orders, moves funds, or changes your account. Sign in with OAuth; an Invezgo account with an active ADVANCE, PRIME, MAX, or ELITE plan is required.

Tools

  • above-five-percent
  • above-one-percent
  • batch-intraday-data
  • batch-intraday-index
  • batch-order-book
  • broker-stalker
  • broker-stalker-list
  • calendar
  • candle-brokers
  • chart
  • chart-indicator
  • disclosure
  • financial
  • flow-of-funds
  • footprint
  • free-float
  • index-chart
  • information
  • insider
  • intraday
  • intraday-data
  • intraday-index
  • intraday-inventory
  • inventory-broker

Only use plugins from developers you trust. Anthropic does not control which tools developers make available and cannot verify that they will work as intended or that they won’t change.
