Invoices & Payments for GoHighLevel

See who owes you money in GoHighLevel and for how long, send invoices and payment reminders after you approve them, set up recurring invoices, check what was paid, and record cash or bank payments. You get all MakeBox tools for GoHighLevel, not only invoices and payments: more than 700 actions for contacts, conversations, calendars, deals, workflows, emails, social posts, AI agents and more. One MakeBox plan covers all the tools and all MakeBox plugins for GoHighLevel.

What’s included

  • Makebox Ghl: Connects to mcp.makebox.ai

  • check-unpaid-invoices: Show who owes money in GoHighLevel by listing unpaid and overdue invoices by customer and by how late they are, with totals. Use when someone asks who owes me, who has not paid, which invoices are overdue, late…
  • more-gohighlevel-tools: Read or change any part of GoHighLevel other than invoices and payments, and show everything MakeBox can do there. Use when no other installed skill fits, always before the first tool call, also for a…
  • record-payment: Note on a GoHighLevel invoice that the customer already paid it outside GoHighLevel, fully or in part. Use when someone says they paid me in cash, by check, by bank transfer or on another terminal, mark this i…
  • remind-about-invoices: Write a payment reminder for each late invoice, matched to how late it is and what the customer already said, and send it from GoHighLevel by SMS or email after approval. Use when someone wants to rem…
  • review-payments: Show the money that came in through GoHighLevel over a given period, with refunds, failed payments, the biggest customers and the state of subscriptions. Use when someone asks how much did we get, collect or…
  • send-invoice: Prepare one invoice from a plain request, show the customer, line items, total and due date for review, then send it from GoHighLevel by email or SMS after approval. Use when someone says invoice, bill or charge…
  • set-recurring-invoices: Set up an invoice that GoHighLevel sends automatically every week, month or year, list existing recurring invoices, or stop one, each after approval. Use when someone says recurring, repeating, mon…
  • void-invoice: Void a wrong, duplicate or no longer needed GoHighLevel invoice after showing exactly which one it is and what voiding it leads to. Use when someone says void, cancel, delete, remove or take back an invoice, sent…
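
The kind of summary check-unpaid-invoices describes (unpaid invoices by customer and by how late they are, with totals) can be sketched in a few lines. This is a minimal sketch, not MakeBox or GoHighLevel code: the Invoice fields, the lateness ranges, the function names and the sample invoices are all hypothetical. It assumes a partial payment, like one noted with record-payment, simply lowers the balance still owed.

```python
from collections import defaultdict
from dataclasses import dataclass
from datetime import date


# Hypothetical invoice shape; not the GoHighLevel or MakeBox data model.
@dataclass
class Invoice:
    customer: str
    total_cents: int
    paid_cents: int  # includes any cash, check or bank payments recorded so far
    due: date


def lateness(days_late: int) -> str:
    """Map days past the due date to a label (the ranges are an assumption)."""
    if days_late <= 0:
        return "not overdue"
    if days_late <= 30:
        return "1-30 days"
    if days_late <= 60:
        return "31-60 days"
    return "over 60 days"


def unpaid_by_customer(invoices, today):
    """Sum the open balance per customer and per lateness label."""
    report = defaultdict(lambda: defaultdict(int))
    for inv in invoices:
        balance = inv.total_cents - inv.paid_cents
        if balance <= 0:
            continue  # fully paid invoices are left out
        report[inv.customer][lateness((today - inv.due).days)] += balance
    return {customer: dict(groups) for customer, groups in report.items()}


# Made-up sample data for illustration only.
invoices = [
    Invoice("Acme", 50000, 20000, date(2025, 3, 10)),  # partly paid
    Invoice("Acme", 10000, 0, date(2025, 1, 15)),
    Invoice("Bolt", 25000, 25000, date(2025, 2, 1)),   # fully paid
    Invoice("Cedar", 8000, 0, date(2025, 4, 15)),      # not due yet
]

report = unpaid_by_customer(invoices, date(2025, 3, 31))
for customer, groups in report.items():
    print(customer, sum(groups.values()), groups)
# Acme 40000 {'1-30 days': 30000, 'over 60 days': 10000}
# Cedar 8000 {'not overdue': 8000}
```

Amounts are kept in whole cents so the totals add up exactly, without floating-point rounding.
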