IONOS Cloud MCP

Inspect and manage IONOS Cloud infrastructure via the Model Context Protocol (MCP)

What’s included

IONOS Cloud: connector, runs on your computer

Other plugins

Supabase

Auto-connect

Manage databases, authentication, and storage

Vercel

Auto-connect

Analyze, debug, and manage projects and deployments

Cloudflare

Build websites and applications, and manage your Cloudflare account

Netlify

Create, deploy, manage, and secure websites on Netlify

Datadog

Auto-connect

Debug and resolve issues using Datadog telemetry

Atlassian

Auto-connect

Search, read, and update Jira, Confluence, Bitbucket, Loom, and other Atlassian apps with your existing Atlassian permissions
