IP Author

Patent search and analysis

Search and analyze IP Author's global patent corpus of 183 million publications and its US prosecution data. Use it to:

• Run guided prior-art, freedom-to-operate, patent-landscape, evidence-of-use, and standard-essential patent (SEP) essentiality workflows;

• Inspect application file wrappers, claims, citations, specifications, and response arguments;

• Compare examiners; and

• Prepare downloadable research artifacts.

Results are research support, not legal opinions, and should be reviewed by qualified counsel.

Tools

  • application_citations
  • application_claim_evolution
  • application_document_body
  • application_filewrapper
  • application_precedents
  • application_response_arguments
  • application_spec
  • bulk_download
  • document_status
  • document_upload
  • evidence_of_use
  • examiner_compare
  • filewrapper_search
  • freedom_to_operate
  • landscape
  • landscape_status
  • prior_art_search
  • search
  • sep_analysis

Only use plugins from developers you trust. Anthropic does not control which tools developers make available and cannot verify that they will work as intended or that they won’t change.

Other plugins

Notion

Auto-connect

Connect your Notion workspace to search, update, and power workflows across tools

By Notion

Wispr Flow

Auto-connect

Your meetings, notes, and tasks from Wispr Flow — now native context for Claude.

By Wispr Flow

Google Cloud BigQuery

BigQuery: Advanced analytical insights for agents

By Google

Atlassian

Auto-connect

Search, read, and update Jira, Confluence, Bitbucket, Loom, and other Atlassian apps with your existing Atlassian permissions.

By Atlassian

Supabase

Auto-connect

Manage databases, authentication, and storage

By Supabase

HubSpot

Auto-connect

CRM context for every answer, insight, and action

By HubSpot
