IP Legal

Runs first-pass trademark clearance and freedom-to-operate triage, screens invention disclosures for initial patentability, drafts and triages cease-and-desist letters and DMCA takedowns (send and respond), checks open source compliance, reviews IP clauses, and tracks registrations and renewal deadlines.

What’s included

  • cease-desist: Draft a cease-and-desist letter (send mode) or triage one you received (receive mode). Use when asserting your rights against an infringer with a demand letter calibrated to your enforcement posture,…
  • clearance: Trademark clearance first pass (knockout + similar-marks check) producing a flag list, not a clearance opinion. Use when a new mark is proposed, when asked whether a mark is available or to run a knoc…
  • cold-start-interview: Run the cold-start interview to learn your IP practice and write your practice profile. Use on first install when the practice profile is missing or still contains placeholders, when re-onboarding wit…
  • customize: Guided customization of your IP practice profile. Change one thing without re-running the whole cold-start interview. Adjust risk posture, escalation contacts, portfolio scope, brand protection strat…
  • fto-triage: Freedom-to-operate triage. A structured first look at potentially blocking patents, not an FTO opinion. Use when a product, process, or feature is being evaluated for blocking patents, when asked whe…
  • infringement-triage: Infringement triage across trademark, copyright, patent, and trade secret. A flag list with the factors cutting each way, not a finding. Use when assessing whether someone is infringing your IP or wh…

  • ip-renewal-watcher: Scheduled agent that reads the IP portfolio register, computes what's due, and posts a ranked deadline report. Runs weekly by default. Posts to the channel named in `~/.claude/plugins/config/claude-fo…`
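
To make the "compute what's due, then rank" step of ip-renewal-watcher concrete, here is a minimal sketch, not the plugin's actual code. The `Registration` fields, the `deadline_report` function, the 90-day horizon, the earliest-date-first ranking, and the sample rows are all hypothetical assumptions. Scheduling and posting to a channel are left out.

```python
from dataclasses import dataclass
from datetime import date, timedelta


@dataclass(frozen=True)
class Registration:
    """Hypothetical register row; the real schema may differ."""
    asset: str
    action: str
    due: date


def deadline_report(register, today, horizon_days=90):
    """Hypothetical helper: return ranked report lines for upcoming deadlines."""
    # Assumption: a 90-day look-ahead window by default.
    cutoff = today + timedelta(days=horizon_days)
    # Keep everything due on or before the cutoff, including overdue items.
    pending = [r for r in register if r.due <= cutoff]
    # Assumption: rank by earliest date, breaking ties by asset name.
    pending.sort(key=lambda r: (r.due, r.asset))

    lines = []
    for rank, r in enumerate(pending, start=1):
        days = (r.due - today).days
        status = f"overdue by {-days} days" if days < 0 else f"due in {days} days"
        lines.append(f"{rank}. {r.asset}: {r.action} ({status})")
    return lines


# Hypothetical sample rows, for illustration only.
register = [
    Registration("Mark A", "renewal", date(2025, 3, 1)),
    Registration("Patent B", "maintenance fee", date(2025, 1, 2)),
    Registration("Mark C", "renewal", date(2025, 12, 1)),  # beyond the horizon
]

report = deadline_report(register, today=date(2025, 1, 6))
for line in report:
    print(line)
# 1. Patent B: maintenance fee (overdue by 4 days)
# 2. Mark A: renewal (due in 54 days)
```

Sorting by date alone puts overdue items at the top without a separate rule, and passing `today` as an argument keeps each run reproducible.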

Small Business

Pre-built workflows to help you run and grow your small business. Supports most of the tools you already use. You approve every step that touches money or customers. Install it, then ask Claude to help you get onboarded.

Google Drive

Search, read, and upload files instantly

Microsoft 365

Access SharePoint, OneDrive, Outlook, and Teams directly in Claude

Slack

Auto-connect

Send messages, create canvases, and fetch Slack data

Notion

Auto-connect

Connect your Notion workspace to search, update, and power workflows across tools

Atlassian

Auto-connect

Search, read and update Jira, Confluence, Bitbucket, Loom and other Atlassian apps with your existing Atlassian permissions.
