IPGeolocation.io MCP Server

Official MCP server for IP geolocation, IP security, abuse contacts, ASN, timezone, astronomy, and user-agent parsing.

This is the official MCP server from ipgeolocation.io. It provides 16 tools for IP geolocation, IP security, abuse contact lookup, ASN data, timezone lookups and conversions, astronomy data, and user-agent parsing, and it supports both free and paid API plans. By default, this MCP server caps bulk operations at 1,000 items per request.
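
A client with more than 1,000 items would likely need to split its input across several bulk requests. The following is a minimal sketch of that splitting, assuming the default cap applies. The helper split_into_batches and the sample addresses are hypothetical and are not part of the server.

```python
# Default per-request cap for bulk operations in this MCP server.
DEFAULT_BULK_CAP = 1000


def split_into_batches(items: list[str], cap: int = DEFAULT_BULK_CAP) -> list[list[str]]:
    """Hypothetical helper: split items into ordered batches of at most `cap` entries."""
    if cap < 1:
        raise ValueError("cap must be at least 1")
    return [items[start:start + cap] for start in range(0, len(items), cap)]


# Hypothetical input: 2,500 private-range addresses, used only as filler.
ips = [f"10.0.{n // 256}.{n % 256}" for n in range(2500)]
batches = split_into_batches(ips)
print([len(batch) for batch in batches])  # [1000, 1000, 500]
```

Each batch could then be sent as its own bulk request. Slicing keeps the input order, so every batch maps back to a known range of the original list.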

Tools

  • lookup_ip
  • bulk_lookup_ip
  • get_my_ip
  • lookup_company
  • lookup_currency
  • lookup_network
  • check_security
  • bulk_security_check
  • get_timezone
  • convert_timezone
  • get_astronomy
  • get_astronomy_time_series
  • parse_user_agent
  • bulk_parse_user_agent
  • lookup_asn
  • get_abuse_contact
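
MCP clients invoke a tool by name with a JSON-RPC 2.0 "tools/call" request. This sketch builds such a request for lookup_ip to show the general shape of the message. The argument name ARGUMENT_NAME is a placeholder, the helper build_tool_call is hypothetical, and the address comes from a range reserved for documentation.

```python
import json


def build_tool_call(request_id: int, tool: str, arguments: dict) -> str:
    """Hypothetical helper: serialize an MCP tools/call request as JSON-RPC 2.0."""
    return json.dumps({
        "jsonrpc": "2.0",
        "id": request_id,
        "method": "tools/call",
        "params": {"name": tool, "arguments": arguments},
    })


# ARGUMENT_NAME is a placeholder; check the tool's schema.
message = build_tool_call(1, "lookup_ip", {"ARGUMENT_NAME": "203.0.113.7"})
print(message)
```

The snippet only builds the message. A client would send it over an initialized MCP session, and a "tools/list" request returns each tool's input schema with the actual argument names.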

Only use plugins from developers you trust. Anthropic does not control which tools developers make available and cannot verify that they will work as intended or that they won’t change.
