iQuota Hotels

Search live availability and book independent hotels, apartments and villas directly with the property, through the iQuota MCP server. The traveller pays the property.

  • Developer tier: Verified (verified plugins come from developers whose identity Anthropic has verified)
  • Made by: iQuota
  • Categories: Travel, Trips

What’s included

  • Iquota HotelsConnects to iquota.io

  • iquota-hotelsSearch live availability and book independent hotels, apartments and villas directly with the property through the iQuota tools. Use when a traveller asks to find or book a place to stay and wants off…

Other plugins

Booking.com

Find hotels, homes and more

Expedia

Plan travel: search flights and hotels with real-time prices and maps

Kiwi.com

Search flights in Claude

AccuWeather®

Hyper-local forecasts & alerts

lastminute.com

Search, compare and book flights, dynamic packages (flight + hotel) and hotels across global airlines and hotel suppliers.

SlickTrip

Search flights, hotels and seats, then get alerted the moment a price drops.
