Ironclad Contracts

Plain-language search for faster contract answers, plus tools to manage your contractual obligations

Ironclad's MCP server lets Claude search your contract repository and workflows using plain language. Ask things like "which MSAs are expiring in the next 90 days" or "show me vendor agreements with termination for convenience clauses" and get back the right contracts and answers instantly. The server extends Ironclad's contract search and automatically scopes results to each user's permissions, so your team spends less time searching and more time acting on what it finds.

You can also create, read, list, and update contractual obligations (type, name, description, status, owner) tied to Ironclad records. The Obligation Management tools require the Obligations add-on, and access follows the same repository-record permissions as the Ironclad product.
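
The access rules for obligations can be pictured with a minimal sketch: one check for the Obligations add-on, then a filter on the records a user may read. This is an illustration, not Ironclad's implementation. Only the five obligation fields come from the description; the class names, record_id, readable_records, has_obligations_addon, visible_obligations, the string types, and all sample values are hypothetical.

```python
from dataclasses import dataclass


@dataclass
class Obligation:
    record_id: str  # hypothetical link to the parent Ironclad record
    # The five fields named in the description; str types are an assumption.
    type: str
    name: str
    description: str
    status: str
    owner: str


@dataclass
class User:
    # Both fields are hypothetical stand-ins for Ironclad's access model.
    readable_records: set
    has_obligations_addon: bool


def visible_obligations(user, obligations):
    """Hypothetical helper: return obligations on records the user may read."""
    if not user.has_obligations_addon:
        raise PermissionError("Obligations add-on required")
    return [o for o in obligations if o.record_id in user.readable_records]


# Made-up sample data: two obligations on two different records.
obligations = [
    Obligation("rec-1", "notice", "Renewal notice", "Notify the vendor", "open", "alex"),
    Obligation("rec-2", "payment", "Annual fee", "Pay the invoice", "open", "sam"),
]
user = User(readable_records={"rec-1"}, has_obligations_addon=True)
visible = visible_obligations(user, obligations)
print([o.name for o in visible])  # ['Renewal notice']
```

In this sketch an obligation has no permissions of its own; it is visible only when its parent record is.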

Tools

  • conversational_search
  • create_obligation
  • get_obligation
  • list_obligations
  • list_obligation_types
  • update_obligation
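
An MCP client invokes tools like these with a JSON-RPC 2.0 tools/call request. The minimal sketch below only builds that message; it does not connect, authenticate, or send anything. The tool names come from the list, while build_tool_call is the example's own helper. The real argument names are defined by the input schema the server returns from tools/list.

```python
import json
from itertools import count

# Tool names as listed for the Ironclad MCP server.
TOOLS = {
    "conversational_search",
    "create_obligation",
    "get_obligation",
    "list_obligations",
    "list_obligation_types",
    "update_obligation",
}

_request_ids = count(1)  # gives each request a distinct id


def build_tool_call(name, arguments):
    """Hypothetical helper: serialize an MCP tools/call request."""
    if name not in TOOLS:
        raise ValueError(f"unknown tool: {name}")
    return json.dumps({
        "jsonrpc": "2.0",
        "id": next(_request_ids),
        "method": "tools/call",
        "params": {"name": name, "arguments": arguments},
    })


# Replace the placeholder key with the argument name from the tool's input schema.
request = build_tool_call(
    "conversational_search",
    {"<argument name from tools/list>": "which MSAs are expiring in the next 90 days"},
)
print(request)
```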

Only use plugins from developers you trust. Anthropic does not control which tools developers make available and cannot verify that they will work as intended or that they won’t change.

Google Drive

Search, read, and upload files instantly

By Google

Microsoft 365

Access SharePoint, OneDrive, Outlook, and Teams directly in Claude

By Anthropic

Slack

Auto-connect

Send messages, create canvases, and fetch Slack data

By Slack

Notion

Auto-connect

Connect your Notion workspace to search, update, and power workflows across tools

By Notion

Atlassian

Auto-connect

Search, read, and update Jira, Confluence, Bitbucket, Loom, and other Atlassian apps with your existing Atlassian permissions

By Atlassian

Linear

Auto-connect

Manage issues, projects & team workflows in Linear

By Linear (Linear Orbit, Inc.)
