IronFlock

Connect Claude to IronFlock in the cloud by signing in through your browser, then work with devices, apps, alarms, logs, and project data. To connect directly to a local installation, add the optional IronFlock Appliance plugin.

Other plugins

Frontend Design

Frontend design skill for UI/UX implementation.

Superpowers

Core skills library for Claude Code: test-driven development (TDD), debugging, collaboration patterns, and proven techniques.

Code Review

Automated code review for pull requests, using multiple specialized agents and confidence-based scoring.

Context7

Upstash Context7 MCP server for up-to-date documentation lookup. Connects to Context7's hosted remote MCP server (https://mcp.context7.com/mcp) to pull version-specific documentation and code examples directly from source repositories into your LLM context. No local Node.js or npx is required. Authenticate with Context7 when prompted.

Code Simplifier

Agent that simplifies and refines code for clarity, consistency, and maintainability while preserving functionality.

Playwright

Browser automation and end-to-end testing MCP server by Microsoft. Lets Claude interact with web pages, take screenshots, fill forms, click elements, and run automated browser testing workflows.
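
The Context7 entry describes a hosted remote MCP server, which a client reaches by URL instead of launching a local process. A minimal sketch of what registering such a server might look like, assuming the client reads a JSON config with an "mcpServers" map whose remote entries use "type" and "url" keys. Only the URL comes from the listing; the config layout, the server name "context7", and the helper add_remote_server are assumptions for illustration, not the plugin's actual setup.

```python
import json

# URL taken from the Context7 listing.
CONTEXT7_URL = "https://mcp.context7.com/mcp"


def add_remote_server(config: dict, name: str, url: str) -> dict:
    """Hypothetical helper: return a copy of config with one remote server added."""
    # Assumption: the client keeps its servers under "mcpServers".
    # Copy the map so the caller's config is left unchanged.
    servers = dict(config.get("mcpServers", {}))
    # Assumption: a remote entry uses "type" and "url". There is no local
    # command to run, so nothing here depends on Node.js or npx.
    servers[name] = {"type": "http", "url": url}
    return {**config, "mcpServers": servers}


# "context7" is an assumed name for the entry.
config = add_remote_server({}, "context7", CONTEXT7_URL)
print(json.dumps(config, indent=2))
```

The sketch stores no credentials, since the listing says to authenticate with Context7 when prompted.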