IronFlock

Connect Claude to your industrial machines and IoT data with IronFlock, bringing real-world manufacturing insights into your AI workflows.

IronFlock brings the physical world into Claude by connecting AI assistants to industrial machines, IoT devices, edge applications and operational data.

With the IronFlock connector, you can:

- Explore industrial projects, connected machines and IoT devices.

- Analyze machine telemetry, production data and operational KPIs using natural language.

- Query project databases, investigate anomalies and identify operational issues.

- Deploy, update and manage applications across distributed edge devices.

- Monitor device health, troubleshoot applications and analyze system logs.

- Configure alarms and automated data transformations.

- Interact with connected machines through application-specific tools.

- Discover industrial IoT applications and estimate deployment costs.
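
To make the database and anomaly items above concrete, here is a minimal sketch of the kind of SQL that a request such as "show readings far from each machine's average temperature" might translate to. The `telemetry` table, its columns, the sample rows, the 10 °C threshold and the `find_anomalies` helper are all hypothetical. SQLite stands in for the project database only so the sketch runs locally; the real schema and SQL dialect may differ.

```python
import sqlite3

# Assumption: hypothetical schema and made-up sample rows, not IronFlock data.
# SQLite is only a local stand-in for the project database.
conn = sqlite3.connect(":memory:")
conn.execute("CREATE TABLE telemetry (machine_id TEXT, ts INTEGER, temp_c REAL)")
conn.executemany(
    "INSERT INTO telemetry VALUES (?, ?, ?)",
    [
        ("press-1", 1, 60.0), ("press-1", 2, 61.0),
        ("press-1", 3, 59.0), ("press-1", 4, 90.0),
        ("press-2", 1, 70.0), ("press-2", 2, 71.0),
        ("press-2", 3, 69.0), ("press-2", 4, 70.0),
    ],
)

# Compare each reading with the mean temperature of its own machine.
ANOMALY_QUERY = """
SELECT t.machine_id, t.ts, t.temp_c
FROM telemetry AS t
JOIN (
    SELECT machine_id, AVG(temp_c) AS mean_c
    FROM telemetry
    GROUP BY machine_id
) AS m ON m.machine_id = t.machine_id
WHERE ABS(t.temp_c - m.mean_c) > ?
ORDER BY t.machine_id, t.ts
"""


def find_anomalies(db, threshold_c):
    """Hypothetical helper: rows deviating from the machine mean by more than threshold_c."""
    return db.execute(ANOMALY_QUERY, (threshold_c,)).fetchall()


print(find_anomalies(conn, 10.0))  # [('press-1', 4, 90.0)]
```

Using a per-machine mean keeps a machine that normally runs hotter from being flagged just because it differs from the rest of the fleet.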

IronFlock links AI to industrial operations, so engineers, production teams, system integrators and developers can work with their connected infrastructure directly through Claude.

Access is governed by scoped API keys and existing IronFlock user permissions.

An IronFlock account and API key are required.

Tools

  • ask_board_builder
  • cancel_release
  • check_app_status
  • create_alarm
  • create_app
  • create_release
  • delete_alarm
  • delete_app
  • delete_release
  • delete_transform
  • describe_chart_types
  • docs_search
  • edit_app
  • edit_release
  • estimate_project_cost
  • execute_sql
  • get_app_details
  • get_app_logs
  • get_app_repository
  • get_appliance_health
  • get_appliance_logs
  • get_build
  • get_dashboard_details
  • get_dashboard_image

Only use plugins from developers you trust. Anthropic does not control which tools developers make available and cannot verify that they will work as intended or that they won’t change.
