isolved People Cloud

Your isolved data, inside Claude

The isolved People Cloud connector gives employees self-service access to their own HR data inside Claude. Employees can check time off balances, submit time off requests, view pay history with full earnings and deduction detail, see withholding explained in plain language and review direct deposit splits with account numbers always masked.

For payroll teams, The Guardian analyzes every payroll run in real time, flags potential errors before the run closes and prepares fixes for administrator approval. Nothing commits without sign-off.
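
A minimal sketch of this flag, propose and approve pattern, assuming a payroll run is a mapping of employee ID to gross pay in cents and that a potential error is any mismatch with an expected amount. All names, the data and the mismatch rule are hypothetical; this is not isolved's API or The Guardian's actual logic.

```python
from dataclasses import dataclass


@dataclass
class ProposedFix:
    """Hypothetical record of one flagged payroll line awaiting review."""
    employee_id: str
    old_gross_cents: int
    new_gross_cents: int
    approved: bool = False  # Every fix starts unapproved.


def review_run(run: dict[str, int], expected: dict[str, int]) -> list[ProposedFix]:
    """Flag lines that differ from the expected amount, without changing the run."""
    # Assumption: a simple mismatch check stands in for real error detection.
    return [
        ProposedFix(emp, gross, expected[emp])
        for emp, gross in run.items()
        if emp in expected and gross != expected[emp]
    ]


def commit(run: dict[str, int], fixes: list[ProposedFix]) -> dict[str, int]:
    """Return a copy of the run with only the approved fixes applied."""
    updated = dict(run)
    for fix in fixes:
        if fix.approved:  # The sign-off gate: unapproved fixes are skipped.
            updated[fix.employee_id] = fix.new_gross_cents
    return updated


# Hypothetical data: employee "e2" has an extra digit in gross pay.
run = {"e1": 200_000, "e2": 1_500_000}
expected = {"e1": 200_000, "e2": 150_000}

fixes = review_run(run, expected)
before_sign_off = commit(run, fixes)  # Unchanged: nothing is approved yet.
fixes[0].approved = True              # An administrator signs off.
after_sign_off = commit(run, fixes)   # The correction for "e2" now applies.
```

Keeping review separate from commit means flagging an error never alters pay on its own; only the approval step can.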

The connector authenticates via OAuth and accesses only the data your role is authorized to see. Capabilities vary with your organization's isolved configuration and enabled services.

Tools

  • get_time_off_requests
  • get_time_off_summary
  • cancel_time_off_request
  • submit_time_off_request

Only use plugins from developers you trust. Anthropic does not control which tools developers make available and cannot verify that they will work as intended or that they won’t change.

Other plugins

Gusto

Query and analyze your Gusto data

By Gusto

Ashby

Search, analyze, and act on your recruiting data

By Ashby

Lattice

Lattice, wherever you work.

By Lattice

BambooHR

Look up employees, check time off, run reports, and manage goals and hiring

By BambooHR LLC

Deel

Manage your global workforce, right in Claude.

By Deel

Metaview

The AI platform for recruiting.

By Metaview
