Isometric

Agentic certification for the industrial economy

Isometric is the agentic certification platform for the industrial economy. Its AI agents work alongside human verifiers, reviewing every data point so that experts can reserve their judgment for the calls that matter. Isometric brings carbon removal, superpollutant reduction, and low-carbon energy, fuels, and materials onto a single platform.

Tools

  • how_to
  • isometric_docs_get
  • isometric_docs_list
  • me
  • openapi_documents_get_object
  • openapi_documents_list_objects
  • protocols_analyze
  • protocols_get_content
  • protocols_get_metadata
  • protocols_list
  • skills_get
  • skills_list
  • submit_feedback

Only use plugins from developers you trust. Anthropic does not control which tools developers make available and cannot verify that they will work as intended or that they won’t change.

Vercel

Auto-connect

Analyze, debug, and manage projects and deployments

By Vercel

Context7

Up-to-date docs for LLMs and AI code editors

By Context7

Stripe

Payment processing and financial infrastructure tools

By Stripe

Microsoft Learn

Search trusted Microsoft docs to power your development

By Microsoft

Exa

Auto-connect

Web search and code documentation search

By Exa

Clinical Trials

Access ClinicalTrials.gov data

By Anthropic
