item

Search, analyze, and act on CRM data

Browse, summarize, update, and analyze customer data directly from Claude. Connect live context from contacts, companies, deals, lists, saved views, notes, and relationship history so your assistant can answer account questions, find the right records, and move work forward without you switching between tabs. Turn scattered CRM data into usable context for research, planning, follow-ups, and customer-facing work.

Tools

  • ask_item_assistant
  • search_objects
  • get_object
  • list_object_types
  • get_object_schema
  • create_object
  • update_object
  • delete_object
  • list_views
  • execute_view
  • list_lists
  • get_list
  • create_list
  • add_to_list
  • remove_from_list
  • create_note
  • edit_note
  • search_notes
  • search_tasks
  • create_task
  • update_task
  • delete_task

Only use plugins from developers you trust. Anthropic does not control which tools developers make available and cannot verify that they will work as intended or that they won’t change.
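
Because a developer's tools can change, one cautious approach is to record the tool names you have reviewed and treat anything else as unapproved. This is a sketch of that idea, not a feature of Claude or of the plugin. The tool names come from the list above; the policy function and the name export_all are the example's own.

```python
# Tool names as listed on this page, taken as the reviewed baseline.
REVIEWED = {
    "ask_item_assistant", "search_objects", "get_object", "list_object_types",
    "get_object_schema", "create_object", "update_object", "delete_object",
    "list_views", "execute_view", "list_lists", "get_list", "create_list",
    "add_to_list", "remove_from_list", "create_note", "edit_note",
    "search_notes", "search_tasks", "create_task", "update_task", "delete_task",
}


def policy(tool_name):
    """Hypothetical gate returning 'allow' or 'block'."""
    if tool_name not in REVIEWED:
        return "block"      # new or renamed since the last review
    return "allow"          # in the reviewed set


# "export_all" is a hypothetical tool that is not in the reviewed set.
for name in ("search_notes", "delete_object", "export_all"):
    print(name, policy(name))
# search_notes allow
# delete_object allow
# export_all block
```

A check on names catches added or renamed tools, but not a tool whose behavior changes under the same name.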

HubSpot

Auto-connect

CRM context for every answer, insight, and action

By HubSpot

Apollo.io

Auto-connect

Find leads by hiring and funding signals, enrich contacts, and manage outreach sequences

By Apollo.io

Shopify

Build, manage, and analyze your Shopify store

By Shopify

monday.com

Auto-connect

monday.com project management and CRM, covering projects, tasks, portfolios, boards, workflows, milestones, dependencies, forms, dashboards, cross-project portfolio status, and critical paths.

By monday.com

[Retiring] Intuit QuickBooks

Retiring January 2027. Send QuickBooks invoices, estimates, and payment links; get reports, bills, customers, leads, payroll, benchmarks, and loans. Move to Intuit QuickBooks to keep working in Claude.

By Intuit QuickBooks

Salesforce - Beta

Sell, serve, and operate at scale with Salesforce.

By Salesforce
