itinovo CRM

Work in itinovo, the CRM for travel agencies, tour operators and destination management companies (DMCs), by talking to Claude. Turn a client's request into a draft quote, follow up on quotes awaiting an answer, load suppliers' price lists and confirmations, set up groups and events, and turn old offers into templates. Review the week's departures and prepare their documents, check the agency's numbers, record a client's emails on the booking, and enter a period's invoices and payments into the accounting software.

What’s included

  • itinovo CRM: Connects to api-crm.itinovo.com

  • confirm-with-suppliers: Ask suppliers to confirm the services of sold trips in itinovo, chase the answers still missing, and record what a supplier confirmed (code, price, option, cancellation terms, payment dates) from th…
  • follow-up-open-quotes: Find the quotes in itinovo still waiting for an answer (sent and not answered, opened, with a change request, expired, or drafts left unsent) and propose the next step for each: a follow-up task wi…
  • import-clients: Import a list of clients into itinovo from a spreadsheet, a CSV or another CRM's export, cleaning names, countries and phone numbers and updating existing clients instead of duplicating them. Use when…
  • load-supplier-price-list: Load a supplier's price list or contract (a PDF, a spreadsheet, a web page the user opened) into itinovo as a supplier record with its rates by season, room, board and occupancy. Use when the user attaches…
  • log-client-emails: Record on an itinovo booking the emails exchanged with its client in Outlook, Gmail or another mailbox, found with that mailbox's own connector, so the booking's Communications tab holds the whole his…
  • offer-to-template: Turn an offer the agency sold before (a quote in Word or PDF, an old programme) or the programme of a tour operator it works with into a reusable itinovo template, day by day with its services from th…
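
To illustrate the kind of "clean, then update instead of duplicating" step that import-clients describes, here is a minimal sketch. It is not itinovo's code or API: the column names, the country alias table, the cleaning rules, the function names and the choice to match clients by email (falling back to phone) are all assumptions, and a plain dictionary stands in for the CRM.

```python
import csv
import io
import re

# Hypothetical alias table; a real import would need a much fuller list.
COUNTRY_ALIASES = {"italy": "IT", "italia": "IT", "uk": "GB", "united kingdom": "GB"}


def clean_client(row):
    """Normalise one CSV row (assumed columns: name, email, country, phone)."""
    # Collapse repeated spaces; only re-case names typed all upper or all lower case.
    name = " ".join(row["name"].split())
    if name.isupper() or name.islower():
        name = name.title()
    country = row["country"].strip()
    country = COUNTRY_ALIASES.get(country.lower(), country)
    # Keep digits and "+", then rewrite a leading "00" prefix as "+".
    phone = re.sub(r"[^\d+]", "", row["phone"])
    if phone.startswith("00"):
        phone = "+" + phone[2:]
    return {"name": name, "email": row["email"].strip().lower(),
            "country": country, "phone": phone}


def import_clients(csv_text, existing):
    """Upsert rows into `existing` (a stand-in for the CRM); return (created, updated)."""
    created = updated = 0
    for row in csv.DictReader(io.StringIO(csv_text)):
        client = clean_client(row)
        # Assumption: a client is identified by email, or by phone if there is no email.
        key = client["email"] or client["phone"]
        if not key:
            continue  # nothing to match on, so the row is skipped
        if key in existing:
            # Overwrite only with non-empty values so known data is not erased.
            existing[key].update({k: v for k, v in client.items() if v})
            updated += 1
        else:
            existing[key] = client
            created += 1
    return created, updated


# Hypothetical sample data.
crm = {"anna@example.com": {"name": "Anna Rossi", "email": "anna@example.com",
                            "country": "IT", "phone": ""}}
export = ("name,email,country,phone\n"
          "ANNA  ROSSI,Anna@Example.com,Italia,0039 06 555 0101\n"
          "john smith,john@example.com,UK,+44 (20) 7946-0000\n")
result = import_clients(export, crm)
print(result)  # (1, 1): one client created, one updated
```

Cleaning happens before matching, so a differently capitalised email still finds the existing client.
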

Other plugins

Small Business

Pre-built workflows to help you run and grow your small business. Supports most of the tools you already use. You approve every step that touches money or customers. Install it, then ask Claude to help you get onboarded.

HubSpot

Auto-connect

CRM context for every answer, insight, and action

ClickUp

Auto-connect

Project management & collaboration for teams & agents

monday.com

Auto-connect

monday.com project management & CRM for projects, tasks, portfolios, boards, workflows, milestones, dependencies, forms, dashboards, cross-project portfolio status, and critical paths.

Microsoft 365

Access SharePoint, OneDrive, Outlook, and Teams directly in Claude

Slack

Auto-connect

Send messages, create canvases, and fetch Slack data
