iubenda: Privacy policy & cookie banner

GDPR and CCPA compliance: cookie consent, cookie scanner, and terms and conditions

Handle your website's privacy compliance by asking Claude. Generate a privacy policy, cookie policy, and terms and conditions for your website or app, then set up a cookie banner that collects consent from your visitors.

iubenda's privacy policy generator builds your policy from the services your site actually uses. Add those services from iubenda's catalog of thousands, or run the cookie scanner to find the trackers and third-party services on your live site and add the results to your policy. Configure your cookie consent banner (position, colors, and consent behavior) in plain language, and update your documents whenever your site changes.

Built for founders, agencies, and developers who need to meet the requirements of the General Data Protection Regulation (GDPR), the EU ePrivacy Directive, the California Consumer Privacy Act (CCPA) and other US state privacy laws, and privacy rules in other markets. Works with every iubenda plan, including the free one. Claude asks for confirmation before any final or permanent action, such as finalizing a policy or deleting a site.
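
The scan-then-update step amounts to comparing what the scanner finds with what your policy already lists. Here is a minimal sketch of that comparison, assuming both sides are plain lists of service names matched case-insensitively. The function `services_to_add` and the sample names are hypothetical, and iubenda's real scan results may be structured differently.

```python
def services_to_add(scanned: list[str], in_policy: list[str]) -> list[str]:
    """Hypothetical helper: scanned services the policy does not list yet."""
    # Assumption: services can be matched by name, ignoring case.
    known = {name.casefold() for name in in_policy}
    missing = []
    for name in scanned:
        key = name.casefold()
        if key not in known:
            known.add(key)  # skip later duplicates from the same scan
            missing.append(name)
    return missing


# Hypothetical sample data, not real catalog entries.
scanned = ["Example Analytics", "Example Ads", "example analytics", "Example Fonts"]
in_policy = ["Example Fonts"]

print(services_to_add(scanned, in_policy))
# ['Example Analytics', 'Example Ads']
```

Running the same comparison after each site change shows which services the policy still needs to cover.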

Tools

  • create_cookie_solution
  • create_privacy_cookie_policy
  • create_site
  • create_site_pcp_service
  • create_terms_conditions
  • delete_cookie_solution
  • delete_privacy_cookie_policy
  • delete_site
  • delete_site_pcp_service
  • delete_terms_conditions
  • get_cookie_solution
  • get_pcp_service
  • get_pricing_package
  • get_privacy_cookie_policy
  • get_scan
  • get_site
  • get_site_pcp_service
  • get_terms_conditions
  • get_user
  • list_pcp_services
  • list_site_pcp_services
  • list_sites
  • start_scan
  • update_cookie_solution
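
One way to picture how these tools fit together is a sequence of calls with a confirmation check before permanent actions. This is a rough sketch, not the plugin's implementation: only the tool names come from the list above. The `run_plan` and `needs_confirmation` helpers are the sketch's own, and tool arguments are left out because the listing does not document them.

```python
from typing import Callable


def needs_confirmation(tool: str) -> bool:
    # The listing names deleting a site as a permanent action.
    return tool == "delete_site"


def run_plan(
    plan: list[str],
    call: Callable[[str], object],
    confirm: Callable[[str], bool],
) -> list[str]:
    """Hypothetical runner: call tools in order, stop if the user declines."""
    done = []
    for tool in plan:
        if needs_confirmation(tool) and not confirm(tool):
            break  # run nothing further once a permanent step is declined
        call(tool)
        done.append(tool)
    return done


# Sample plan for a new site, ending with a permanent action.
plan = [
    "create_site",
    "start_scan",
    "get_scan",
    "create_privacy_cookie_policy",
    "create_site_pcp_service",
    "create_cookie_solution",
    "delete_site",
]

# Stand-ins: record calls instead of contacting iubenda, and decline every prompt.
calls: list[str] = []
done = run_plan(plan, call=calls.append, confirm=lambda tool: False)
print("delete_site" in done)  # False
```

Finalizing a policy also triggers a confirmation, but the tool names do not show which call does that, so the sketch gates only `delete_site`.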

Only use plugins from developers you trust. Anthropic does not control which tools developers make available and cannot verify that they will work as intended or that they won’t change.
