Ivo

Explore your contracts, ask questions with supporting evidence, and build renewal calendars with Ivo.

Connect Claude to Ivo to ask contract questions, compare terms, and retrieve extracted data with supporting quotes. Build renewal calendars with the renewal-calendar skill, or use Ivo Assistant to create AI-field definitions and extract missing field values in the rooms you can access. Fields that already have an answer are skipped; contracts and existing field definitions are never edited or deleted. Each query and Ivo Assistant’s reply are saved as a chat thread in your Ivo workspace, identified by chatId.
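
The skip-existing rule for field extraction can be pictured with a minimal sketch. It models the described behavior only and is not Ivo's implementation: `fill_missing`, the `extract` callback, the row layout (with `None` meaning "no answer yet"), and the sample contracts and field names are all hypothetical.

```python
from typing import Callable, Dict, List, Optional

# Assumption: a row maps field names to answers, and None means "no answer yet".
Row = Dict[str, Optional[str]]


def fill_missing(
    rows: Dict[str, Row],
    fields: List[str],
    extract: Callable[[str, str], str],
) -> Dict[str, Row]:
    """Hypothetical helper: extract values only for unanswered fields."""
    result: Dict[str, Row] = {}
    for contract_id, row in rows.items():
        updated = dict(row)  # Copy, so the input row is left untouched.
        for field in fields:
            if updated.get(field) is None:  # Existing answers are skipped.
                updated[field] = extract(contract_id, field)
        result[contract_id] = updated
    return result


# Hypothetical sample data, for illustration only.
rows: Dict[str, Row] = {
    "contract-a": {"renewal_date": "2030-01-31", "governing_law": None},
    "contract-b": {"renewal_date": None},
}
calls = []


def fake_extract(contract_id: str, field: str) -> str:
    """Hypothetical stand-in for extraction; records each call it receives."""
    calls.append((contract_id, field))
    return f"extracted:{field}"


filled = fill_missing(rows, ["renewal_date", "governing_law"], fake_extract)
print(len(calls))  # prints 3
```

In this model, repeating the same request is harmless: once every field has an answer, a second pass finds nothing left to extract.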

Requires a paid Ivo account with Intelligence access and permission to access the relevant contract rooms. Connect using your workspace’s MCP URL and OAuth.

Tools

  • GetRoomRows
  • GetRooms
  • PollPromise
  • QueryRepository
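
Because the connection uses MCP, a client such as Claude discovers and invokes these tools through JSON-RPC 2.0 messages. Here is a minimal sketch of the discovery message, with session initialization, transport, and OAuth left out. The `mcp_request` helper is hypothetical.

```python
import itertools
import json
from typing import Any, Dict, Optional

_ids = itertools.count(1)  # Each JSON-RPC request gets its own id.


def mcp_request(method: str, params: Optional[Dict[str, Any]] = None) -> Dict[str, Any]:
    """Hypothetical helper: build a JSON-RPC 2.0 request message."""
    message: Dict[str, Any] = {"jsonrpc": "2.0", "id": next(_ids), "method": method}
    if params is not None:
        message["params"] = params
    return message


# Ask the server which tools it offers.
list_tools = mcp_request("tools/list")

print(json.dumps(list_tools))
```

The `tools/list` response includes an `inputSchema` for each tool, which makes it the place to check the real arguments before sending a `tools/call`.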

Only use plugins from developers you trust. Anthropic does not control which tools developers make available and cannot verify that they will work as intended or that they won’t change.

Other plugins

Arca FDA, Trials & PubMed

Free biomedical research and regulatory intelligence: FDA guidance, warning letters, drug labels, device approvals, and scientific literature, with original-source citations. No account needed.

Clio

Research the law, analyze dockets, and develop case strategy with Clio Library and Clio Docket, with citations back to the sources.

DocSend

Manage data rooms, track engagement, and move deals forward with Dropbox DocSend in Claude.

Airwallex

Manage global finances.

Zoho Sign

The Zoho Sign MCP Server lets AI assistants manage document-signing workflows using natural language.

SpotDraft

Search, review, and manage contracts from your SpotDraft workspace, right inside Claude.
