J.P. Morgan Asset Management (55ip)

Develop and analyze personalized, tax-aware portfolio transition scenarios

Evaluate the potential tax implications of transitioning a client portfolio to a new investment strategy. 55ip's ActiveTax Technology® enables advisors to generate personalized Tax Transition Proposals and compare different realized capital-gain scenarios based on the client's investment and tax-budget preferences.

Consider using 55ip when you want to:

- Evaluate a proposed portfolio transition. Explore the potential tax implications of moving a client's existing holdings into a recommended investment strategy.

- Compare different tax-budget scenarios. Review multiple scenarios to understand how different levels of estimated realized capital gains could affect a proposed transition.

- Address appreciated or legacy holdings. Assess how to move a portfolio with embedded (unrealized) gains toward a new strategy while managing the potential tax consequences.

- Prepare for a client conversation. Generate a personalized Tax Transition Proposal to illustrate transition scenarios for the client. The advisor can also create a PDF from the results.

- Explore a transition before taking action. Use the proposal to evaluate alternatives before deciding how to proceed. The 55ip MCP connector generates proposals only; it does not create transactions.
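
To see why the tax budget shapes a transition, here is a minimal sketch, assuming a simple greedy rule (a fractional knapsack): sell the legacy lots with the lowest gain per dollar first, and stop once the net realized gain reaches the budget. This is not 55ip's ActiveTax Technology® method. The `Lot` type, the `transition` function, and the dollar figures are hypothetical, and the sketch ignores holding periods, tax rates, wash-sale rules, and how closely the remaining holdings track the new strategy.

```python
from dataclasses import dataclass


@dataclass(frozen=True)
class Lot:
    """Hypothetical legacy tax lot (illustrative, not a 55ip data model)."""

    name: str
    market_value: float
    cost_basis: float

    @property
    def gain(self) -> float:
        # Negative when the lot is held at a loss.
        return self.market_value - self.cost_basis


def transition(lots: list[Lot], gain_budget: float) -> tuple[float, float]:
    """Return (value sold, net gain realized) for a non-negative gain budget.

    Assumed greedy rule, not the ActiveTax method: lots with the lowest
    gain per dollar of market value are sold first.
    """
    sold = realized = 0.0
    for lot in sorted(lots, key=lambda x: x.gain / x.market_value):
        if realized + lot.gain <= gain_budget:
            fraction = 1.0  # The whole lot fits within the budget.
        else:
            # Sell only the part that uses up the remaining budget.
            fraction = (gain_budget - realized) / lot.gain
        sold += fraction * lot.market_value
        realized += fraction * lot.gain
        if fraction < 1.0:
            break  # Budget exhausted; remaining lots stay in place.
    return sold, realized


# Hypothetical holdings: one lot at a loss, two with embedded gains.
portfolio = [
    Lot("A", market_value=40_000, cost_basis=45_000),
    Lot("B", market_value=50_000, cost_basis=40_000),
    Lot("C", market_value=60_000, cost_basis=30_000),
]
total = sum(lot.market_value for lot in portfolio)

for budget in (0, 20_000, 35_000):
    sold, realized = transition(portfolio, budget)
    print(f"budget ${budget:,}: {sold / total:.0%} moved, ${realized:,.0f} realized")
# budget $0: 43% moved, $0 realized
# budget $20,000: 80% moved, $20,000 realized
# budget $35,000: 100% moved, $35,000 realized
```

In this toy case, even a $0 budget moves part of the portfolio, because the loss on lot A offsets half of the gain on lot B. A larger budget moves more of the portfolio at the cost of more realized gains.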

This connector is available to existing 55ip clients only.

Tools

- generate_proposal
- generate_proposal_pdf
- get_proposal_results
- get_proposal_status

Only use plugins from developers you trust. Anthropic does not control which tools developers make available and cannot verify that they will work as intended or that they won’t change.
