Jam

Record your screen and automatically collect context for issues

Jam's MCP server is the fast lane between Jam recordings and your dev tools. Drop a Jam link into VS Code, Cursor, Windsurf, or Claude, and the whole recording (video, console, network, logs) arrives pre-packaged. No hand-typed repro steps, no copy-pasted stack traces, no screen-share drama. Your tools get instant context, and you stay in flow.

Tools

  • getDetails
  • getConsoleLogs
  • getNetworkRequests
  • getScreenshot
  • getUserEvents
  • analyzeVideo

Only use plugins from developers you trust. Anthropic does not control which tools developers make available and cannot verify that they will work as intended or that they won’t change.

Supabase

Auto-connect

Manage databases, authentication, and storage

By Supabase

Vercel

Auto-connect

Analyze, debug, and manage projects and deployments

By Vercel

Datadog

Auto-connect

Debug and resolve issues using Datadog telemetry

By Datadog

Sentry

Search, query, and debug errors intelligently

By Sentry.io

Atlassian

Auto-connect

Search, read, and update Jira, Confluence, Bitbucket, Loom, and other Atlassian apps with your existing Atlassian permissions

By Atlassian

Linear

Auto-connect

Manage issues, projects & team workflows in Linear

By Linear (Linear Orbit, Inc.)
