Jasper

Keep every Claude session on-brand

Bring the power of Jasper into Claude, including your brand voices, audiences, style guides, knowledge base context, product details, and agents for GEO and multi-language translation. Instead of leaving you to rely on PDFs or isolated skill.md files, Jasper supplies your brand, knowledge, and guardrails directly to Claude, so every output is on-brand and grounded in your business.

Tools

  • generate-content
  • get-jasper-agents
  • get-jasper-audiences
  • get-jasper-brand-voices
  • get-jasper-style-guides
  • run-jasper-agent
  • search-knowledge-base
  • upload-attachment
  • get-jasper-geo-analyses
  • get-jasper-geo-run
  • get-jasper-geo-recommendations
  • get-jasper-geo-trends

Only use plugins from developers you trust. Anthropic does not control which tools developers make available and cannot verify that they will work as intended or that they won’t change.

Metricool Social Media Management

Schedule posts, analyze, and manage social media with AI

By Metricool

Windsor.ai

Report on Instagram, Meta Ads, Google Ads, Google Analytics, Google Search Console, Google Business Profile, YouTube, TikTok, LinkedIn & 350+ sources, and manage ads and posts.

By Windsor.ai

Windsor.ai for Social Media

Analyze and post organic social content across Instagram, Facebook, TikTok, YouTube, LinkedIn, Threads and Google Business Profile. Reply to comments and reviews, and update videos and listings.

By Windsor.ai

Supermetrics Marketing Analytics

Analyze & manage ad campaigns & social media. Get PPC, SEO, ecommerce & social media analytics for Google Ads, Meta Ads, Facebook Ads, TikTok Ads, LinkedIn Ads, Instagram, Google Analytics, Search Console & more.

By Supermetrics

Buffer

Plan, schedule and analyze your social media posts

By Buffer

Klaviyo

Report, strategize & create with real-time Klaviyo data

By Klaviyo
