Jaz Accounting

Fastest way to manage money

Built for accountants, finance teams, and the businesses they serve. IFRS-first, multi-currency, and multi-user by default. All 358 operations are reachable, but the extension does not load them all at once: it exposes 3 meta-tools and loads the operations you need on demand, so it costs about 600 tokens of context instead of the 78 KB needed to load everything up front. Ask the agent "what can you do?" for the full map.

Tools

  • get_organization
  • get_my_context
  • list_accounts
  • search_accounts
  • create_account
  • update_account
  • bulk_upsert_chart_of_accounts
  • list_contacts
  • search_contacts
  • get_contact
  • get_contact_signals
  • create_contact
  • update_contact
  • list_invoices
  • search_invoices
  • get_invoice
  • create_invoice
  • update_invoice
  • delete_invoice
  • pay_invoice
  • finalize_invoice
  • apply_credits_to_invoice
  • download_invoice_pdf
  • list_bills

Only use plugins from developers you trust. Anthropic does not control which tools developers make available and cannot verify that they will work as intended or that they won’t change.