Java LSP (Eclipse JDT.LS)

Java language server (Eclipse JDT.LS) for code intelligence

  • Installs: 33,734

Integrates the Eclipse JDT Language Server with Claude Code for Java development. Provides real-time code intelligence: syntax error detection, code completion, Javadoc hovers, semantic highlighting, and navigation features such as type search, call hierarchy, and code outline.
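A minimal sketch of the kind of file these features operate on. The class InvoiceTotals and its methods are hypothetical names chosen for illustration, and the comments describe what each feature would be expected to report rather than actual server output.

```java
import java.util.Arrays;
import java.util.List;
import java.util.Locale;

// Hypothetical example: the class and method names are illustrative only.
// A code outline would list InvoiceTotals with sum, summary, and main.
class InvoiceTotals {

    /**
     * Adds up line-item prices. A Javadoc hover on any call to this
     * method would be expected to show this text.
     *
     * @param cents prices in cents
     * @return the total in cents
     */
    static long sum(List<Long> cents) {
        long total = 0;
        for (long price : cents) {
            total += price;
        }
        return total;
    }

    /** Formats a non-negative total as units and two-digit cents. */
    static String summary(List<Long> cents) {
        // The incoming call hierarchy of sum() would include this call site.
        long total = sum(cents);
        return String.format(Locale.ROOT, "%d.%02d", total / 100, total % 100);
    }

    public static void main(String[] args) {
        System.out.println(summary(Arrays.asList(1250L, 399L))); // prints 16.49
    }
}
```

Here the call chain is main, then summary, then sum, which is the relationship a call hierarchy request on sum would walk in reverse.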

Offers editing and refactoring tools, including import organization, code actions, quick fixes, and source refactoring. Supports Java 1.8 through 24 in Maven, Gradle, and standalone Java projects. Also supports annotation processing and resolves source code for external libraries automatically.
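As one illustration of source refactoring, the sketch below shows an extract-method change written out by hand, with the code before and after side by side. TagCleaner and its method names are hypothetical, and the code the server generates for the same refactoring may differ in naming and modifiers.

```java
import java.util.ArrayList;
import java.util.Arrays;
import java.util.List;
import java.util.Locale;

// Hypothetical example: the class and method names are illustrative only.
class TagCleaner {

    // Before: the normalization expression sits inline in the loop.
    static List<String> cleanBefore(List<String> raw) {
        List<String> out = new ArrayList<>();
        for (String tag : raw) {
            out.add(tag.trim().toLowerCase(Locale.ROOT));
        }
        return out;
    }

    // After: the same expression has been moved into normalize().
    static List<String> cleanAfter(List<String> raw) {
        List<String> out = new ArrayList<>();
        for (String tag : raw) {
            out.add(normalize(tag));
        }
        return out;
    }

    // The extracted method takes the loop variable as its parameter.
    private static String normalize(String tag) {
        return tag.trim().toLowerCase(Locale.ROOT);
    }

    public static void main(String[] args) {
        List<String> raw = Arrays.asList(" Java ", "LSP");
        System.out.println(cleanBefore(raw)); // prints [java, lsp]
        System.out.println(cleanAfter(raw));  // prints [java, lsp]
    }
}
```

Both versions return the same result, since a refactoring should change structure without changing behavior.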

How to use: Once the plugin is installed, the Java language server starts automatically when you work with .java files. Claude Code then uses it for code suggestions, error diagnostics, and refactoring operations.
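One way to check that diagnostics are arriving is to add a file that compiles but contains deliberate loose ends, then ask Claude Code what problems it has. This sketch assumes default warning settings and that the file sits in one of the project's source folders; DiagnosticsProbe and countWords are hypothetical names.

```java
import java.util.Map; // Deliberately unused: assumed to be reported as a warning.

// Hypothetical example: the class and method names are illustrative only.
class DiagnosticsProbe {

    /** Counts whitespace-separated words; returns 0 for blank input. */
    static int countWords(String text) {
        int leftover = 0; // Deliberately never read: assumed to be reported as a warning.
        String trimmed = text.trim();
        return trimmed.isEmpty() ? 0 : trimmed.split("\\s+").length;
    }

    public static void main(String[] args) {
        // Uncomment the next line to trigger a type error instead of a warning.
        // int broken = "text";
        System.out.println(countWords("language server check")); // prints 3
    }
}
```

If the server is active, organizing imports should remove the Map import. A file outside the project's source folders may get only syntax errors reported.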

Requirements: Java 17+ (JDK) and the jdtls binary installed via Homebrew (brew install jdtls) on macOS or your package manager on Linux.
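A small sketch for checking both prerequisites locally, assuming macOS or Linux and assuming jdtls is expected to be reachable through PATH. PrereqCheck and its helpers are hypothetical and not part of the plugin; MIN_JAVA mirrors the stated minimum and can be raised to match your jdtls release.

```java
import java.io.File;
import java.nio.file.Files;
import java.nio.file.Path;
import java.util.Arrays;
import java.util.Optional;

// Hypothetical helper, not part of the plugin or of jdtls.
class PrereqCheck {

    static final int MIN_JAVA = 17;

    static boolean javaIsRecentEnough(int featureVersion) {
        return featureVersion >= MIN_JAVA;
    }

    // Assumption: the binary is an executable file in a directory listed in PATH.
    static Optional<Path> findOnPath(String name, String pathVar) {
        if (pathVar == null) {
            return Optional.empty();
        }
        return Arrays.stream(pathVar.split(File.pathSeparator))
                .filter(dir -> !dir.isEmpty())
                .map(dir -> Path.of(dir, name))
                .filter(p -> Files.isRegularFile(p) && Files.isExecutable(p))
                .findFirst();
    }

    public static void main(String[] args) {
        // feature() is the major version of the JVM running this program.
        int feature = Runtime.version().feature();
        System.out.println("Java " + feature + ": "
                + (javaIsRecentEnough(feature) ? "ok" : "too old"));
        System.out.println("jdtls: " + findOnPath("jdtls", System.getenv("PATH"))
                .map(Path::toString)
                .orElse("not found on PATH"));
    }
}
```

Save it as PrereqCheck.java and run java PrereqCheck.java (single-file launch works on Java 11 and later). The check reports the JVM that runs it, which may differ from the one jdtls picks up if JAVA_HOME points elsewhere.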

Other plugins

Frontend Design

Frontend design skill for UI/UX implementation

Superpowers

Core skills library for Claude Code: TDD, debugging, collaboration patterns, and proven techniques

Code Review

Automated code review for pull requests using multiple specialized agents with confidence-based scoring

Context7

Upstash Context7 MCP server for up-to-date documentation lookup. Connects to Context7's hosted remote MCP server (https://mcp.context7.com/mcp) to pull version-specific documentation and code examples directly from source repositories into your LLM context. No local Node.js or npx is required. Authenticate with Context7 when prompted.

Code Simplifier

Agent that simplifies and refines code for clarity, consistency, and maintainability while preserving functionality

Playwright

Browser automation and end-to-end testing MCP server by Microsoft. Enables Claude to interact with web pages, take screenshots, fill forms, click elements, and run automated browser tests.