Jedify

Governed, live business context for you and your agents, so they reason and act on your organization’s trusted data, definitions, and knowledge.

Jedify gives you and your AI agents a governed context layer over your organization’s data and knowledge. It connects metrics, entities, business rules, terminology, and source systems into a living Context Graph. Agents use that graph to reason, answer, and act with the right business meaning, and users don’t need to know where the underlying data lives.

The context stays synchronized as your data and business logic change, helping agents deliver more accurate, consistent, and trustworthy results across analytical and agentic workflows.
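
As a rough illustration of the idea, the sketch below links everyday business terms to one governed metric definition, so a change to the rule reaches every term that points to it. It is a toy model, not Jedify’s data model or API: the Metric and ContextGraph classes, their fields, and the sample metric, rules, and table name are all hypothetical.

```python
from dataclasses import dataclass, field, replace


# Hypothetical toy model; not Jedify's actual schema.
@dataclass(frozen=True)
class Metric:
    name: str    # canonical metric name
    entity: str  # business entity the metric describes
    rule: str    # business rule that defines the metric
    source: str  # source system that holds the underlying data


@dataclass
class ContextGraph:
    metrics: dict[str, Metric] = field(default_factory=dict)
    terms: dict[str, str] = field(default_factory=dict)  # term -> metric name

    def add(self, metric: Metric, *aliases: str) -> None:
        """Register a metric and link its name and aliases to it."""
        self.metrics[metric.name] = metric
        for term in (metric.name, *aliases):
            self.terms[term.lower()] = metric.name

    def resolve(self, term: str) -> Metric:
        """Follow a term (case-insensitively) to its governed definition."""
        return self.metrics[self.terms[term.lower()]]

    def update_rule(self, name: str, rule: str) -> None:
        """Change the rule once; every linked term sees the new value."""
        self.metrics[name] = replace(self.metrics[name], rule=rule)


# Hypothetical sample data.
graph = ContextGraph()
graph.add(
    Metric("active_customers", "customer",
           "ordered in the last 90 days", "warehouse.orders"),
    "active users",
)
graph.update_rule("active_customers", "ordered in the last 30 days")
print(graph.resolve("Active Users").rule)  # ordered in the last 30 days
```

Because terms point to a metric by name instead of holding a copy of its definition, the person asking about “active users” gets the current rule and source without knowing either in advance.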

Tools

  • ask_a_research_question
  • ask_a_single_question
  • ask_an_agent
  • ask_questions
  • check_question_status
  • contextualize
  • create_share_link
  • data_collection_strategy
  • get_questions_data
  • get_semantic_layer_entities
  • list_agents
  • logout
  • run_sql_query
  • search_semantic_layer
  • stop_question
  • wait_for_completion

Only use plugins from developers you trust. Anthropic does not control which tools developers make available and cannot verify that they will work as intended or that they won’t change.
