Jedox

Adaptable AI-driven FP&A and performance management software

Connect to Jedox, the most adaptable AI-driven software for financial planning and analysis (FP&A) and performance management

Tools

  • create_trial
  • gateway_status
  • get_trial

Only use plugins from developers you trust. Anthropic does not control which tools developers make available and cannot verify that they will work as intended or that they won’t change.

Google Cloud BigQuery

BigQuery: Advanced analytical insights for agents

By Google

Notion

Auto-connect

Connect your Notion workspace to search, update, and power workflows across tools

By Notion

Supabase

Auto-connect

Manage databases, authentication, and storage

By Supabase

Airtable

Bring your structured data to Claude

By Airtable

Cloudflare

Build websites and applications, and manage your Cloudflare account

By Cloudflare

Lovable

Auto-connect

Build, iterate, inspect, and deploy Lovable apps

By Lovable
