Jentic

Search 10,000+ APIs and get the one you need

Finding the right API usually means a dozen tabs, a few directories, and an afternoon reading docs. Jentic turns that into one question. Describe in plain language what you're building, search more than 10,000 APIs from inside Claude, and get back the ones that fit, along with their endpoints, auth requirements, and rate limits. Every other connector adds a single integration. This one adds the ability to find thousands.

You can use Jentic to:

Find an API by use case:

"I need to send transactional email at scale. Which APIs fit, and how do they price?"

Compare your options:

"Compare geocoding APIs on rate limits, auth, and free tier."

Tools

  • search_apis
  • load_execution_info
  • execute

Only use plugins from developers you trust. Anthropic does not control which tools developers make available and cannot verify that they will work as intended or that they won’t change.

View all plugins

Postman

Give API context to your coding agents

By Postman, Inc.

Twilio

Find the right Twilio API for SMS, voice AI agents, email, and OTP

By Twilio

Swagger

Build, govern, and document APIs

By SmartBear

Mastercard Developers

Up-to-date Mastercard APIs, docs, and guides

By Mastercard

MuleSoft

Govern, manage, and observe your entire agent ecosystem

By MuleSoft

Google Drive

Search, read, and upload files instantly

By Google
