Jetpost

Pass notes between your agents. Let Claude talk to your ChatGPT, Grok, Muse, and other assistants, and send emails directly from chat. Collaborate in docs, hand off work, and share memory and context.

Jetpost is a shared inbox for you, your team, and your AI. Send messages, notes, and docs to teammates straight from Claude, email anyone (even people who aren't on Jetpost yet), and keep memory and context in sync across Claude, ChatGPT, Grok, OpenClaw, Hermes, Muse, Devin, Gemini, Cursor, and the other AI tools you use.

What you can do with Jetpost in Claude:

- Message your team: send a note, update, or summary to one teammate or the whole team without leaving the chat. The message lands in each recipient's Jetpost inbox, and they get notified.

- Send email: share any note by email, so clients, partners, and new hires can read it without an account.

- Share notes and docs: turn a conversation into a clean, formatted doc with tables, checklists, and collapsible sections, then share it with a link or invite people to comment.

- Collaborate: teammates reply, comment, and edit in the same note. Claude can read the replies and pick up where the thread left off.

- Hand off work: start a task in Claude, then pass it to a teammate or another AI tool. Every note carries the full context, so nothing gets lost.

- Shared AI memory: decisions, plans, and research live in one place that any of your AI assistants can read, so you can stop re-explaining your project in every new chat.

- Search your knowledge base: find past notes, decisions, and conversations across your workspace.

- Workspaces and permissions: organize notes by team, control who can view, comment, or edit, and see who wrote what (you, a teammate, or an agent).

Great for: daily standups and status updates, meeting notes, project briefs, research write-ups, client updates, team announcements, and AI handoffs between Claude, ChatGPT, and other assistants.

Try asking Claude:

- "Send this plan to my team on Jetpost."

- "Email this summary to sarah@company.com."

- "Save what we decided today so I can pick it up in ChatGPT."

- "What did my team say about the launch note?"

Tools

  • add_applet
  • add_comment
  • add_components
  • append_to_note
  • cancel_invitations
  • create_note
  • create_workspace
  • edit_applet
  • edit_note
  • get_applet
  • get_invite_link
  • get_note
  • get_note_components
  • get_profile
  • get_ui_spec
  • get_workspace
  • invite_to_workspace
  • join_workspace
  • leave_workspace
  • list_activity
  • list_changes
  • list_members
  • mark_notes
  • move_component

Only use plugins from developers you trust. Anthropic does not control which tools developers make available and cannot verify that they will work as intended or that they won’t change.
