JFrog

Official JFrog plugin. Connect Claude Code to JFrog to manage, secure, and govern your software supply chain. Give agents the context to build secure, compliant software.

  • Installs: 273

Connect Claude Code to your JFrog Platform to simplify platform administration and bring DevSecOps context directly into the agent's development process. With this plugin, agents consume artifacts through Artifactory, where those artifacts are scanned, verified, and governed by your organization's security and compliance policies.

The plugin also places the agent's MCP (Model Context Protocol) tools under the control of the JFrog AI Catalog, which enforces centralized allow and block policies across all agent activity. This gives you a single point of control over both the artifacts flowing through your pipelines and the tools your agent may use.

Key capabilities include:

  • Vulnerability scanning, provenance verification, and curation checks on artifacts
  • Governance of MCP tools and AI assets
  • Visibility into build and artifact metadata
  • Project administration tasks such as repository creation and permission management

The plugin bundles JFrog Platform Skills and MCP tools behind simple authentication, giving the agent reliable, native access to the entire JFrog Platform.

How to use: Once the plugin is installed and authenticated, talk to Claude Code in natural language as usual. Relevant requests are routed to JFrog for action. Try prompts like:

  • "Is it safe to upgrade to package-name version X.Y.Z?"
  • "Show me curation audit events from the last 7 days."
  • "Which build produced artifact-name in repo-name?"
  • "Which MCP am I allowed to install?"
  • "Provision a new project and create a local NPM repository for it."
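
Prompts like these contain placeholders (package-name, X.Y.Z), so they can also be filled in and sent from a script. This is a minimal sketch using Claude Code's non-interactive print mode (claude -p). It assumes the claude CLI is on your PATH, the plugin is already installed and authenticated, and its tools are permitted to run without an interactive prompt. The helper names and the package example-lib are hypothetical.

```python
import shlex
import subprocess

# The first sample prompt, with its placeholders turned into format fields.
UPGRADE_PROMPT = "Is it safe to upgrade to {package} version {version}?"


def build_command(package: str, version: str) -> list:
    """Hypothetical helper: build the argv for a one-shot Claude Code query."""
    prompt = UPGRADE_PROMPT.format(package=package, version=version)
    return ["claude", "-p", prompt]


def ask(package: str, version: str) -> str:
    """Run the query and return its output.

    Assumption: the plugin is installed, authenticated, and allowed to run
    its tools non-interactively.
    """
    result = subprocess.run(
        build_command(package, version), capture_output=True, text=True, check=True
    )
    return result.stdout


if __name__ == "__main__":
    # Dry run with a hypothetical package: print the command instead of running it.
    print(shlex.join(build_command("example-lib", "2.0.0")))
    # claude -p 'Is it safe to upgrade to example-lib version 2.0.0?'
```

Passing the arguments as a list avoids shell quoting problems when a package name or version contains special characters.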

You can also orchestrate multi-step workflows, such as:

  • "Show me available repositories, download package-name from repo-name, and check it for vulnerabilities."
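
That single prompt implies three ordered steps, each feeding the next. As a rough sketch of the control flow, the example here runs them against an in-memory stand-in. FakePlatform, its methods, and all repository, package, and finding names are hypothetical and do not correspond to the plugin's actual tools.

```python
class FakePlatform:
    """Hypothetical in-memory stand-in for the JFrog tools the agent would call."""

    def __init__(self):
        # repo name -> {package name -> list of finding IDs}; all made up.
        self._repos = {
            "example-npm-local": {"example-lib": ["EXAMPLE-0001"]},
            "example-pypi-local": {"example-tool": []},
        }

    def list_repositories(self) -> list:
        return sorted(self._repos)

    def download(self, repo: str, package: str) -> str:
        if package not in self._repos[repo]:
            raise LookupError(f"{package} not found in {repo}")
        return f"{repo}/{package}"  # stands in for a downloaded file path

    def scan(self, path: str) -> list:
        repo, package = path.split("/", 1)
        return list(self._repos[repo][package])


def run_workflow(platform: FakePlatform, repo: str, package: str) -> dict:
    # Step 1: list repositories and confirm the requested one exists.
    if repo not in platform.list_repositories():
        raise LookupError(f"unknown repository: {repo}")
    # Step 2: download the package from that repository.
    path = platform.download(repo, package)
    # Step 3: check the downloaded package for vulnerabilities.
    findings = platform.scan(path)
    return {"path": path, "findings": findings, "clean": not findings}


if __name__ == "__main__":
    result = run_workflow(FakePlatform(), "example-npm-local", "example-lib")
    print(result["findings"], result["clean"])  # ['EXAMPLE-0001'] False
```

A failure at any step stops the chain, so nothing is scanned unless it was found and downloaded first.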

Install in Claude Code: claude plugin install jfrog@claude-plugins-official
Made by: JFrog

Other plugins

Frontend Design

Frontend design skill for UI/UX implementation

Superpowers

Core skills library for Claude Code: TDD, debugging, collaboration patterns, and proven techniques

Code Review

Automated code review for pull requests using multiple specialized agents with confidence-based scoring

Context7

Upstash Context7 MCP server for up-to-date documentation lookup. Connects to Context7's hosted remote MCP server (https://mcp.context7.com/mcp) to pull version-specific documentation and code examples directly from source repositories into your LLM context. No local Node.js or npx is required. Authenticate with Context7 when prompted.

Code Simplifier

Agent that simplifies and refines code for clarity, consistency, and maintainability while preserving functionality

Playwright

Browser automation and end-to-end testing MCP server by Microsoft. Enables Claude to interact with web pages, take screenshots, fill forms, click elements, and perform automated browser testing workflows.