Jitter

Turn your ideas and context into on-brand motion videos, fully editable in Jitter.

Jitter is the motion design platform that creative, brand, and marketing teams use to make high-quality social content, ad campaigns, product videos, animated graphics, and UI animations at scale.

This connector lets Claude work in your Jitter files, so you can go from a prompt to a real, editable animation, then polish it in Jitter’s timeline and export it.

With it, Claude can:

- Create new Jitter files and animations from your ideas and briefs

- Browse, inspect, and edit existing files and animations

- Capture screenshots of artboards or layers to preview the results

Try asking Claude:

- From brief to content: “Using the product launch brief we just worked on, create 3 animated social posts in Jitter.”

- On-brand creation: “Use our brand guidelines to create an animated announcement for our new feature.”

- Content at scale: “Create 5 variations of this campaign with different headlines and calls to action.”

- Repurpose content: “Adapt my product launch animation into square, vertical, and widescreen formats.”

- Iterate on existing work: “Find my Launch Campaign file and make the animations more dynamic.”

Everything Claude creates is a fully editable Jitter file. Open it in Jitter to refine, preview, and export your content.

Connecting requires a Jitter account. Sign in with OAuth and approve access to your files, including write access so Claude can create and edit designs. Claude only acts on files in your account.

Tools

- applyConf
- complete_media_upload
- create_file
- create_folder
- create_media_upload
- delete_folder
- getEditorApiReference
- get_export_url
- listTeamLibraryTokens
- list_files
- list_folders
- list_workspaces
- manageTeamLibrary
- rename_folder
- screenshotNode
- searchConf
- searchConfBatch

Only use plugins from developers you trust. Anthropic does not control which tools developers make available and cannot verify that they will work as intended or that they won’t change.
