Jobber

Get answers and take action with context from your Jobber account

Bring your Jobber business context into Claude. Get answers and take action across your clients, quotes, jobs, invoices, payments, and schedule. Use it to see what needs your attention, check who owes you money, plan upcoming work, or turn a customer email into a ready-to-review quote. Review and approve changes before they’re made.

Tools

  • create_client
  • create_property
  • create_request
  • get_client
  • get_invoice
  • get_job
  • get_property
  • get_quote
  • get_request
  • get_visit
  • search_clients
  • search_invoices
  • search_jobs
  • search_properties
  • search_quotes
  • search_requests
  • search_visits
  • update_client
  • update_property
  • update_request
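
The tool names above follow a verb_record pattern, which suggests a simple way to tell lookups from changes. This is a minimal sketch, assuming that create and update tools modify data while get and search tools only read it. Only the tool names come from this page: split_tool, operations_by_record, call_with_review, and the send and approve callbacks are hypothetical and are not part of the Jobber plugin or of Claude's own approval flow.

```python
from typing import Any, Callable

# Tool names copied from the list on this page.
TOOLS = [
    "create_client", "create_property", "create_request",
    "get_client", "get_invoice", "get_job", "get_property",
    "get_quote", "get_request", "get_visit",
    "search_clients", "search_invoices", "search_jobs", "search_properties",
    "search_quotes", "search_requests", "search_visits",
    "update_client", "update_property", "update_request",
]

# Assumption: these verbs change data; the other verbs only read it.
WRITE_VERBS = {"create", "update"}


def split_tool(tool: str) -> tuple[str, str]:
    """Hypothetical helper: split a tool name into (verb, singular record)."""
    verb, record = tool.split("_", 1)
    if record.endswith("ies"):  # properties -> property
        record = record[:-3] + "y"
    elif record.endswith("s"):  # clients -> client
        record = record[:-1]
    return verb, record


def operations_by_record(tools: list[str]) -> dict[str, set[str]]:
    """Hypothetical helper: map each record type to the verbs listed for it."""
    operations: dict[str, set[str]] = {}
    for tool in tools:
        verb, record = split_tool(tool)
        operations.setdefault(record, set()).add(verb)
    return operations


def call_with_review(
    tool: str,
    args: dict[str, Any],
    send: Callable[[str, dict[str, Any]], Any],      # hypothetical transport
    approve: Callable[[str, dict[str, Any]], bool],  # hypothetical prompt
) -> Any:
    """Run reads directly; run writes only if approved, else return None."""
    verb, _ = split_tool(tool)
    if verb in WRITE_VERBS and not approve(tool, args):
        return None
    return send(tool, args)


# Record types that have no create or update tool in the list.
read_only = sorted(
    record
    for record, verbs in operations_by_record(TOOLS).items()
    if not verbs & WRITE_VERBS
)
print(read_only)  # ['invoice', 'job', 'quote', 'visit']
```

Read this way, clients, properties, and requests have create and update tools, while invoices, jobs, quotes, and visits have only get and search tools in this list.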

Only use plugins from developers you trust. Anthropic does not control which tools developers make available and cannot verify that they will work as intended or that they won’t change.

Other plugins

HubSpot

Auto-connect

CRM context for every answer, insight, and action

By HubSpot

monday.com

Auto-connect

monday.com project management & CRM for projects, tasks, portfolios, boards, workflows, milestones, dependencies, forms, dashboards, cross-project portfolio status, and critical paths.

By monday.com

[Retiring] Intuit QuickBooks

Retiring January 2027. Send QuickBooks invoices, estimates, and payment links; get reports, bills, customers, leads, payroll, benchmarks, and loans. Move to Intuit QuickBooks to keep working in Claude.

By Intuit QuickBooks

Apollo.io

Auto-connect

Find leads by hiring and funding signals, enrich contacts, and manage outreach sequences

By Apollo.io

Atlassian

Auto-connect

Search, read and update Jira, Confluence, Bitbucket, Loom and other Atlassian apps with your existing Atlassian permissions.

By Atlassian

Shopify

Build, manage, and analyze your Shopify store

By Shopify
