Jotform

Create forms, surveys, and quizzes, and analyze submissions

Create, edit, and analyze forms directly inside Claude. Describe what you want to collect, and Jotform generates a complete form that you can refine through conversation. Whether you're building surveys, research questionnaires, client intake forms, or internal request workflows, you can update forms, review submissions, and analyze responses in natural language without leaving Claude.

Build surveys, research questionnaires, application and intake forms, request forms, lead generation forms, assessments, evaluation forms, feedback forms, quizzes, registration forms, RSVP forms, appointment booking forms, order forms, and more. Add, remove, and reorder fields, customize layouts and themes, and update your forms at any time through conversation.

View submissions in real time, filter responses using natural language, summarize feedback, compare results, identify trends, uncover recurring themes, and generate actionable insights from your form data.
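
To make filtering and theme-finding concrete, here is a minimal sketch of what a request like "show recurring themes in low-rated feedback" amounts to. It uses simple keyword matching as a stand-in technique and is not how Jotform or Claude performs the analysis. The sample rows, the field names (rating, comment), the theme keywords, and the count_themes helper are all hypothetical.

```python
from collections import Counter

# Hypothetical, made-up rows and field names; not Jotform's submission schema.
submissions = [
    {"rating": 2, "comment": "Export is slow and I need a dark mode"},
    {"rating": 5, "comment": "Love the mobile app"},
    {"rating": 1, "comment": "Slow loading on mobile"},
]

# Hypothetical keyword lists used as a stand-in for real theme detection.
THEMES = {
    "performance": ("slow", "lag"),
    "mobile": ("mobile",),
    "dark mode": ("dark mode",),
}


def count_themes(rows, max_rating):
    """Count themes among rows rated at or below max_rating."""
    counts = Counter()
    for row in rows:
        if row["rating"] > max_rating:
            continue  # Filter step: skip higher-rated responses.
        text = row["comment"].lower()
        for theme, keywords in THEMES.items():
            # Each theme is counted at most once per response.
            if any(keyword in text for keyword in keywords):
                counts[theme] += 1
    return counts


print(count_themes(submissions, max_rating=2).most_common())
# [('performance', 2), ('dark mode', 1), ('mobile', 1)]
```

Counting each theme once per response keeps a single long comment from dominating the result.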

You can use the Jotform connector to:

Create forms with natural language:

"Create an employee satisfaction survey with a 1–5 rating scale, department field, and optional comments."

"Create a language proficiency quiz with 20 multiple-choice questions and automatic scoring."

Edit existing forms:

"Open my 'Job Application' form and add a required LinkedIn profile field and an optional portfolio URL."

"Update my IT Support Request form by adding a priority dropdown and department selector."

Review and analyze submissions:

"Summarize the latest customer feedback responses and identify the most common feature requests."

"Analyze submissions from my employee evaluation form and highlight recurring strengths and improvement areas."

Tools

  • create_form
  • edit_form
  • send_feedback
  • search
  • fetch
  • upload_file
  • create_quiz
  • clone_form
  • create_smart_pdf_form
  • open_form_builder
  • generate_qr_code
  • create_submission
  • list_submissions
  • export_submissions
  • analyze_submissions
  • display_form
  • get_teams
  • api_request
  • assign_form
  • get_embed_code
  • create_app
  • edit_app
  • download_app_mobile_export
  • create_sign_document

Only use plugins from developers you trust. Anthropic does not control which tools developers make available and cannot verify that they will work as intended or that they won’t change.
