Jotform App Builder

Build and manage no-code apps with AI. Create CRM apps, event apps, school apps, and internal tools. Customize layouts, automate workflows, and publish and share apps.

Create and customize fully functional apps directly in Claude. Describe what you want to build, and Jotform App Builder generates a ready-to-use app that you can refine through conversation.

Use cases include internal tools, team workspaces, CRM apps, customer portals, employee onboarding, event registration, booking systems, product catalogs, service directories, membership communities, and business dashboards.

Customize layouts, add forms and widgets, manage users and permissions, configure payments and workflows, and publish your app, all without writing code or leaving the chat.

You can use the Jotform App Builder connector to:

Create apps with natural language:

"Create a menu app for my restaurant with food categories, prices, and online ordering"

Customize existing apps:

"Open my 'Employee Onboarding' app and add a welcome page, onboarding form, and resource section for new hires"

Manage users, data, and workflows:

"Update my 'Customer Portal' app to manage customer information, set user permissions, and automate service request workflows"

Configure and publish apps:

"Update my 'Event App' with attendee registration, payment collection, and event resources, then get it ready to share"

Tools

  • send_feedback
  • create_app
  • edit_app
  • search
  • list_submissions
  • fetch
  • download_app_mobile_export
  • get_teams
  • mcp_app_request

Only use plugins from developers you trust. Anthropic does not control which tools developers make available and cannot verify that they will work as intended or that they won’t change.

Other plugins

Atlassian

Auto-connect

Search, read, and update Jira, Confluence, Bitbucket, Loom, and other Atlassian apps with your existing Atlassian permissions.

By Atlassian

Linear

Auto-connect

Manage issues, projects, and team workflows in Linear.

By Linear (Linear Orbit, Inc.)

Wispr Flow

Auto-connect

Your meetings, notes, and tasks from Wispr Flow, now available as native context for Claude.

By Wispr Flow

Notion

Auto-connect

Connect your Notion workspace to search and update content and to power workflows across tools.

By Notion

Supabase

Auto-connect

Manage databases, authentication, and storage.

By Supabase

Vercel

Auto-connect

Analyze, debug, and manage projects and deployments.

By Vercel
