Jotform Sign

Create, share, and edit e-signature documents right inside Claude

Jotform Sign lets you create, share, and edit e-signature documents without leaving Claude.

Generate agreements, forms, and other signable documents from simple prompts, then customize fields, recipients, signing order, and workflows through conversation. Send documents for signature and streamline approvals with legally binding e-signatures that work on any device.

Use it to create contracts, onboarding paperwork, consent forms, and other documents that require signatures without starting from scratch.

Key Features

  • Generate signable documents from natural language prompts
  • Create contracts, agreements, forms, and approval documents in minutes
  • Add signature fields, dates, initials, and other fillable fields
  • Configure recipients, signing order, and approval workflows
  • Send documents for secure, legally binding e-signatures
  • Track document status and manage signed documents in one place
  • Sign and complete documents from any device

Create e-signature documents for a wide range of use cases, including:

  • Employment contracts and onboarding documents
  • Client agreements and service contracts
  • NDAs and confidentiality agreements
  • Consent and waiver forms
  • Sales proposals and approval workflows
  • Vendor and partnership agreements
  • Rental and lease agreements
  • Internal approvals, policies, and acknowledgments

Tools

  • create_sign_document
  • display_sign_document
  • edit_sign_document
  • update_sign_document_content
  • get_signers
  • update_signer
  • get_signing_status
  • send_for_signature
  • list_submissions
  • mcp_app_request
  • search

Only use plugins from developers you trust. Anthropic does not control which tools developers make available and cannot verify that they will work as intended or that they won’t change.