Juicebox

Launch sourcing agents and get candidate and usage insights from Juicebox in Claude.

Connect Juicebox to Claude to explore your sourcing insights and put agents to work finding candidates. Ask about usage, projects, and outreach, or launch a Juicebox agent straight from a job description.

Tools

  • create_agent
  • get_agent_schema
  • get_candidate_details
  • get_data
  • get_project
  • get_schema
  • manage_agent
  • ping
  • resolve
  • search_shortlist
  • start_sourcing
  • whoami

Only use plugins from developers you trust. Anthropic does not control which tools developers make available and cannot verify that those tools will work as intended or that they won’t change.

Other plugins

monday.com

Auto-connect

monday.com project management & CRM for projects, tasks, portfolios, boards, workflows, milestones, dependencies, forms, dashboards, cross-project portfolio status, and critical paths.

By monday.com

Shopify

Build, manage, and analyze your Shopify store

By Shopify

ElevenLabs

Manage your ElevenAgents voice agents in your chat

By ElevenLabs

HubSpot

Auto-connect

CRM context for every answer, insight, and action

By HubSpot

[Retiring] Intuit QuickBooks

Retiring January 2027. Send QuickBooks invoices, estimates, and payment links; get reports, bills, customers, leads, payroll, benchmarks, and loans. Move to Intuit QuickBooks to keep working in Claude.

By Intuit QuickBooks

Apollo.io

Auto-connect

Find leads by hiring and funding signals, enrich contacts, and manage outreach sequences

By Apollo.io
