Jump

Trusted AI for advisors & financial professionals

Jump is the #1 AI platform for advisors and financial professionals. The Jump connector gives Claude read-only access to the same meeting data, contacts, and documents you already see in Jump. With it, Claude can list and search meetings by date or keyword, retrieve transcript snippets and AI-generated summaries, run semantic search across meeting and document content, and look up contacts and meeting participants. All access is scoped to your authenticated Jump account; nothing is created, changed, or deleted.

Tools

  • jump_get_document_content
  • jump_get_meeting_content
  • jump_list_documents
  • jump_list_meetings_beta
  • jump_search_jump_contact
  • jump_search_meeting_participants
  • jump_search_meetings
  • jump_semantic_document_search
  • jump_semantic_meeting_search
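
As a rough illustration of how a client might call these tools, here is a minimal sketch that builds a request only for names in the list above. It assumes the connector is reached over the Model Context Protocol (MCP), whose JSON-RPC `tools/call` method takes a tool name and an arguments object; this page does not state the transport. The helper `build_tool_call` is hypothetical, and the arguments object is left empty, since the tools' parameters are not documented here.

```python
import json

# Tool names copied from the list above.
JUMP_TOOLS = frozenset({
    "jump_get_document_content",
    "jump_get_meeting_content",
    "jump_list_documents",
    "jump_list_meetings_beta",
    "jump_search_jump_contact",
    "jump_search_meeting_participants",
    "jump_search_meetings",
    "jump_semantic_document_search",
    "jump_semantic_meeting_search",
})


def build_tool_call(name, arguments, request_id=1):
    """Hypothetical helper: build a request for one of the listed tools.

    Assumption: the connector accepts MCP-style JSON-RPC "tools/call" requests.
    """
    # Reject any name that is not one of the listed tools.
    if name not in JUMP_TOOLS:
        raise ValueError(f"not a listed Jump tool: {name}")
    return {
        "jsonrpc": "2.0",
        "id": request_id,
        "method": "tools/call",
        "params": {"name": name, "arguments": arguments},
    }


# The arguments are left empty because the tool's parameters are not documented here.
request = build_tool_call("jump_semantic_meeting_search", {})
print(json.dumps(request, indent=2))
```

The sketch only builds the request and does not send it. Checking against a fixed list means a tool added or renamed later is rejected until someone reviews it.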

Only use plugins from developers you trust. Anthropic does not control which tools developers make available and cannot verify that those tools will work as intended or that they won’t change.

Other plugins

Notion

Auto-connect

Connect your Notion workspace to search, update, and power workflows across tools

By Notion

Zoom for Claude

Auto-connect

Search, recap, and act on your Zoom meetings

By Zoom

monday.com

Auto-connect

monday.com project management & CRM for projects, tasks, portfolios, boards, workflows, milestones, dependencies, forms, dashboards, cross-project portfolio status, and critical paths.

By monday.com

Google Drive

Search, read, and upload files instantly

By Google

Microsoft 365

Access SharePoint, OneDrive, Outlook, and Teams directly in Claude

By Anthropic

Slack

Auto-connect

Send messages, create canvases, and fetch Slack data

By Slack
