Juniper Square

Juniper Square is the operating system for the private markets. Query and act on your data across investor contacts, fund offerings, positions, subscriptions, documents, and more.

What’s included

  • Junipersquare: Connects to mcp.junipersquare.com

  • capital-call-follow-up: Follow up on a Juniper Square capital call. Finds every investor who still owes money on the call (including partial payers), checks that the notice was published to them and whether they opened it, s…
  • contact-import: Import a list of people into the Juniper Square CRM without creating duplicates. Reads a conference list, CSV, spreadsheet, Preqin export or pasted table, matches every row against existing contacts b…
  • data-room-builder: Build or add to a Juniper Square offering data room from the GP's own files. Reads the PPM or teaser for the deal terms, lays out the folders, uploads each file with NDA, watermark and download settin…
  • document-coverage-audit: Check, investor by investor, whether everyone in a Juniper Square fund received their K-1, 1042-S, NAV statement or account statement for a tax year or quarter, and flag what a quick search misses - f…
  • entity-org-chart: Build an investment-entity org chart for a Juniper Square workspace (boxes and lines, with ownership on every link), published as a Claude artifact, or a roll-up table of every position a fund owns. U…
  • investor-tearsheet: Prep a GP for an LP or prospect meeting with a one-page, source-attributed tearsheet built from Juniper Square data plus the organization's public footprint, published as a Claude artifact. Use when t…
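
The checks listed for capital-call-follow-up (who still owes money, whether the notice was published, whether it was opened) can be sketched roughly as below. This is a minimal illustration, not the plugin's implementation: the CallLine record, its fields, the follow_ups helper, the status labels and the sample investors and amounts are all hypothetical and do not come from Juniper Square's API.

```python
from dataclasses import dataclass
from decimal import Decimal


# Hypothetical record: one investor's share of a capital call.
@dataclass(frozen=True)
class CallLine:
    investor: str
    called: Decimal         # amount called from this investor
    paid: Decimal           # amount received so far
    notice_published: bool  # was the notice published to them?
    notice_opened: bool     # did they open it?


def follow_ups(lines):
    """Hypothetical helper: return (investor, owed, notice status) per open balance."""
    rows = []
    for line in lines:
        owed = line.called - line.paid
        if owed <= 0:
            continue  # paid in full, nothing to chase
        # Publication is checked first: an unpublished notice cannot be opened.
        if not line.notice_published:
            status = "not published"
        elif not line.notice_opened:
            status = "unopened"
        else:
            status = "opened"
        rows.append((line.investor, owed, status))
    return rows


# Made-up sample data, for illustration only.
sample = [
    CallLine("Investor A", Decimal("100000"), Decimal("100000"), True, True),
    CallLine("Investor B", Decimal("100000"), Decimal("60000"), True, True),
    CallLine("Investor C", Decimal("50000"), Decimal("0"), True, False),
    CallLine("Investor D", Decimal("25000"), Decimal("0"), False, False),
]

for investor, owed, status in follow_ups(sample):
    print(investor, owed, status)
# Investor B 40000 opened
# Investor C 50000 unopened
# Investor D 25000 not published
```

Filtering on the remaining balance, rather than on whether any payment arrived, is what keeps a partial payer such as Investor B on the list.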

HubSpot

Auto-connect

CRM context for every answer, insight, and action

monday.com

Auto-connect

monday.com project management & CRM for projects, tasks, portfolios, boards, workflows, milestones, dependencies, forms, dashboards, cross-project portfolio status, and critical paths.

Small Business

Pre-built workflows to help you run and grow your small business. Supports most of the tools you already use. You approve every step that touches money or customers. Install it, then ask Claude to help you get onboarded.

Atlassian

Auto-connect

Search, read and update Jira, Confluence, Bitbucket, Loom and other Atlassian apps with your existing Atlassian permissions.

Linear

Auto-connect

Manage issues, projects & team workflows in Linear

ClickUp

Auto-connect

Project management & collaboration for teams & agents
