JupiterOne

Use natural language to ask questions about your JupiterOne agentic security and IT asset graph and to manage alerts, rules, and dashboards.

JupiterOne is an agentic risk management platform that maps your cloud resources, identities, devices, vulnerabilities, and the relationships between them into a queryable graph. This connector lets you work with that graph in natural language: run JupiterOne Query Language (J1QL) queries against your asset inventory, explore entity types, triage active alerts, create and evaluate detection rules, review integration ingestion status, and build dashboards. Every action runs with your existing JupiterOne user permissions.
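
To give a rough sense of what querying such a graph involves, here is a minimal in-memory sketch of a question like "which hosts have a critical finding?", which in J1QL might read `FIND Host THAT HAS Finding WITH severity = "critical"`. It is a toy model, not JupiterOne's query engine: the entities, the `severity` values, and the `find_that` helper are hypothetical, and it follows relationships in one direction only.

```python
from dataclasses import dataclass, field


@dataclass
class Entity:
    """Toy graph node: a class name plus arbitrary properties."""
    cls: str
    props: dict = field(default_factory=dict)


# Hypothetical assets, keyed by an illustrative identifier.
ENTITIES = {
    "web-1": Entity("Host"),
    "db-1": Entity("Host"),
    "alice": Entity("User"),
    "finding-1": Entity("Finding", {"severity": "critical"}),
    "finding-2": Entity("Finding", {"severity": "low"}),
}

# Hypothetical relationships as (source, verb, target) triples.
EDGES = [
    ("web-1", "HAS", "finding-1"),
    ("db-1", "HAS", "finding-2"),
    ("alice", "USES", "web-1"),
]


def find_that(entities, edges, source_cls, verb, target_cls, **target_props):
    """Hypothetical helper: return sorted keys of source entities linked by
    `verb` to a target entity whose properties match `target_props`."""
    matches = set()
    for src, rel, dst in edges:
        source, target = entities[src], entities[dst]
        # Skip edges with the wrong verb or the wrong class at either end.
        if rel != verb or source.cls != source_cls or target.cls != target_cls:
            continue
        # Keep the source only if every requested target property matches.
        if all(target.props.get(k) == v for k, v in target_props.items()):
            matches.add(src)
    return sorted(matches)


critical_hosts = find_that(ENTITIES, EDGES, "Host", "HAS", "Finding", severity="critical")
print(critical_hosts)  # prints ['web-1']
```

The answer depends on the relationship between two entities rather than on either entity alone, which is why a graph suits this kind of question.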

Tools

  • create-dashboard
  • create-dashboard-widget
  • create-inline-question-rule
  • evaluate-rule
  • execute-j1ql-query
  • get-active-alerts
  • get-dashboard-details
  • get-dashboards
  • get-integration-definitions
  • get-integration-events
  • get-integration-instances
  • get-integration-job
  • get-integration-jobs
  • get-raw-data-download-url
  • get-rule-details
  • get-rule-evaluation-details
  • get-rule-evaluation-query-results
  • list-accounts
  • list-entity-types
  • list-rule-evaluations
  • list-rules
  • test-connection
  • update-dashboard
  • update-inline-question-rule

Only use plugins from developers you trust. Anthropic does not control which tools developers make available and cannot verify that they will work as intended or that they won’t change.
