Juro contracts

Query and work with contracts throughout their lifecycle to agree them faster.

Juro's MCP server lets any business user who works with contracts or contract data access contract intelligence directly from Claude.

Search and analyse contracts, build reports, create contracts from approved templates, and edit and download documents, all without leaving Claude.

Bring the power of the world's leading frontier AI lab into your contract repository, and let your business colleagues work in their AI platform of choice. Connect Juro's MCP server to Claude today to agree contracts faster.

Tools

  • create-contract
  • download-document
  • fetch
  • graphql-search
  • request-upload-url
  • update-smartfields
  • upload-document-version
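Claude invokes these tools for you, but it can help to see what a call looks like. MCP messages are JSON-RPC 2.0: a client discovers tools with "tools/list" and invokes one with "tools/call". This minimal sketch only builds those messages and sends nothing. The tool names come from the list above; the helper functions are hypothetical, and the arguments are left empty, since this page does not document Juro's input schemas.

```python
import itertools
import json

# Tool names exactly as listed for the Juro plugin.
JURO_TOOLS = frozenset({
    "create-contract",
    "download-document",
    "fetch",
    "graphql-search",
    "request-upload-url",
    "update-smartfields",
    "upload-document-version",
})

# Each JSON-RPC request needs its own id so responses can be matched to it.
request_ids = itertools.count(1)


def build_list_request():
    """Hypothetical helper: build a request asking the server for its tools."""
    return {"jsonrpc": "2.0", "id": next(request_ids), "method": "tools/list"}


def build_tool_call(name, arguments):
    """Hypothetical helper: build a tools/call request for a listed tool."""
    if name not in JURO_TOOLS:
        raise ValueError(f"unknown tool: {name}")
    return {
        "jsonrpc": "2.0",
        "id": next(request_ids),
        "method": "tools/call",
        "params": {"name": name, "arguments": arguments},
    }


list_request = build_list_request()

# Arguments are left empty; fill them in from the tool's "inputSchema".
download_request = build_tool_call("download-document", {})

print(json.dumps(list_request))
print(json.dumps(download_request))
```

The real argument names should come from the "inputSchema" that the server returns for each tool in its "tools/list" response.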

Only use plugins from developers you trust. Anthropic does not control which tools developers make available and cannot verify that they will work as intended or that they won’t change.

Other plugins

Google Drive

Search, read, and upload files instantly

By Google

Microsoft 365

Access SharePoint, OneDrive, Outlook, and Teams directly in Claude

By Anthropic

Slack

Auto-connect

Send messages, create canvases, and fetch Slack data

By Slack

Notion

Auto-connect

Connect your Notion workspace to search, update, and power workflows across tools

By Notion

Atlassian

Auto-connect

Search, read and update Jira, Confluence, Bitbucket, Loom and other Atlassian apps with your existing Atlassian permissions.

By Atlassian

Linear

Auto-connect

Manage issues, projects & team workflows in Linear

By Linear (Linear Orbit, Inc.)
