Jus AI by Jus Mundi (Light Mode)

AI-powered global arbitration intelligence

Use Jus Mundi's Light AI mode, built for speed. Find the right precedents faster, and build stronger legal strategies with the only platform purpose-built for international arbitration. Jus Mundi combines the world's largest curated arbitration database with Jus AI's agentic intelligence to help you analyze cases, identify winning arguments, and deliver verified citations across multiple jurisdictions and languages. Transform research from hours to minutes without sacrificing the accuracy your practice demands.

Tools

  • legal_research

Only use plugins from developers you trust. Anthropic does not control which tools developers make available and cannot verify that they will work as intended or that they won’t change.

Other plugins

Vercel

Analyze, debug, and manage projects and deployments

By Vercel

Context7

Up-to-date docs for LLMs and AI code editors

By Context7

Stripe

Payment processing and financial infrastructure tools

By Stripe

Microsoft Learn

Search trusted Microsoft docs to power your development

By Microsoft

CoCounsel Legal

Thomson Reuters CoCounsel Legal, in Claude

By Thomson Reuters

Midpage Legal Research

Research US case law, statutes, and regulations, plus live dockets from federal and state courts.

By Midpage
