Just Listed

Make a real estate listing video from your photos and clips, right in Claude, with smooth camera moves, a voiceover from your own recording or script, music, a title and your agent card. It also writes the listing description and social posts. Every video carries a small "Made with Just Listed" tag.

What’s included

listing-video (Skill): Make a real estate listing video (MP4) from photos and video clips, with smooth Ken Burns camera moves, transitions, a voiceover from your own recording or pasted script, music, a title and an agent…

Other plugins

Adobe

Design, combine, and edit with Adobe's professional tools

Small Business

Pre-built workflows to help you run and grow your small business. It supports most of the tools you already use, and you approve every step that touches money or customers. Install it, then ask Claude to help you get onboarded.

Miro

Access and create new content on Miro boards

Google Drive

Search, read, and upload files instantly

Microsoft 365

Access SharePoint, OneDrive, Outlook, and Teams directly in Claude

Canva

Search, create, autofill, and export Canva designs
