Justworks Official MCP Server

Access your company, employee, payroll, and time data

Connect your Justworks account and access your company's HR data within Claude. Ask questions in plain language, run reports, and pull team data instantly. Justworks MCP gives HR admins access to member rosters, payroll history, paystubs, time-off balances and requests, and deduction information. It also includes tools to create, update, and cancel deductions, invite members, and review time-off requests. Built for HR professionals who need their tools to work where they already are.

Tools

  • cancel_deductions
  • create_deductions
  • create_time_off_balances_report
  • get_company
  • get_company_business_info
  • get_member_by_id
  • get_paystub_by_id
  • get_session
  • get_time_off_balances_report_by_id
  • invite_member
  • list_company_custom_fields
  • list_custom_field_values_by_member_id
  • list_deduction_types
  • list_deductions
  • list_fees_by_payroll_id
  • list_health_enrollments
  • list_members
  • list_payrolls
  • list_paystubs_by_payroll_id
  • list_subscriptions
  • list_time_off_policies
  • list_time_off_requests
  • review_time_off_request_by_id
  • update_deductions
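
The tools above mix lookups with actions that appear to change data. A minimal sketch of how an MCP client might guard against accidental changes follows. It builds a standard MCP tools/call message (JSON-RPC 2.0) and refuses any tool whose name does not start with get_ or list_ unless the caller confirms. The helpers skips_confirmation and build_tool_call are hypothetical, and the empty arguments object is a placeholder because this listing does not give each tool's input schema.

```python
import json

# This client's own rule: tools named get_* or list_* need no confirmation.
NO_CONFIRM_PREFIXES = ("get_", "list_")


def skips_confirmation(tool_name):
    """Hypothetical helper: check the tool name against the prefix rule."""
    return tool_name.startswith(NO_CONFIRM_PREFIXES)


def build_tool_call(request_id, tool_name, arguments=None, confirmed=False):
    """Hypothetical helper: serialize an MCP tools/call request as JSON."""
    # Block any other tool unless it was explicitly approved.
    if not skips_confirmation(tool_name) and not confirmed:
        raise PermissionError(f"{tool_name} may modify data; confirm first")
    return json.dumps({
        "jsonrpc": "2.0",
        "id": request_id,
        "method": "tools/call",
        # Placeholder: real argument names come from the tool's input schema.
        "params": {"name": tool_name, "arguments": arguments or {}},
    })


# A list_ tool is allowed without confirmation.
request = build_tool_call(1, "list_members")
print(request)
```

Under the prefix rule, create_time_off_balances_report also requires confirmation. A real client would read each tool's input schema from the server's tools/list response rather than guess.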

Only use plugins from developers you trust. Anthropic does not control which tools developers make available and cannot verify that they will work as intended or that they won’t change.

Other plugins

Intuit QuickBooks

Categorize bank transactions, reconcile accounts, send invoices, and run reports with QuickBooks in Claude.

Intuit Accountant Suite (Beta)

Categorize, reconcile, close, and report on QuickBooks client books. Built for accounting and bookkeeping firms.

Pennylane

Ask Claude about your Pennylane data (read-only): invoices, bank transactions, ledger, financial statements, and VAT.

AnythingMCP

Connect Claude to SAP, weclapp, DATEV, Odoo, Etsy, Shopware, Billbee, Sendcloud, Deutsche Bahn, Telegram, Bundesbank, and 180+ business APIs, or turn any REST, SOAP, GraphQL, or SQL API into MCP tools.

Gemini

Connect AI assistants to live crypto markets, prediction markets, and your trading accounts, all through our secure, read-only plugin.

etoro

etoro. Where Our Collective Intelligence Meets Your Claude
