JuzPost - Social Media Scheduler

Free social media scheduler with low-cost paid plans. Schedule and publish posts to YouTube, Instagram, Facebook, TikTok, X, LinkedIn, Pinterest, Bluesky, Threads, Tumblr and WordPress from Claude.

What’s included

  • Juzpost: Connects to www.juzpost.com

  • setup: Connect or reconnect JuzPost, answer "what can JuzPost do", pick the workspace, and handle sign-in, disconnected-connector, workspace or access problems with the JuzPost tools. Use whenever the user m…
  • social-media-scheduler: Draft, schedule and publish social media posts to YouTube, Instagram, Facebook, TikTok, X, LinkedIn, Pinterest, Bluesky, Threads, Tumblr and WordPress with JuzPost, confirming with the user before any…

  • /post: Draft and schedule one social media post with JuzPost from a short brief, with confirmation before it is scheduled.
  • /queue: Show the JuzPost queue: scheduled, failed and draft posts, with the reason for any failure.

Gmail

Draft replies, summarize threads, and search your inbox

Microsoft 365

Access SharePoint, OneDrive, Outlook, and Teams directly in Claude

Slack

Auto-connect

Send messages, create canvases, and fetch Slack data

Shopify

Build, manage, and analyze your Shopify store

HubSpot

Auto-connect

CRM context for every answer, insight, and action

Firecrawl

Search and extract web data
