Kahoot!

Create kahoots instantly

Transform any topic, document, or link into a live, interactive learning session in seconds. Upload a PDF, paste meeting notes, or describe your idea, and AI generates a ready-to-play multiple-choice activity tailored to your needs, whether you're a teacher designing formative assessments, a manager running zero-prep icebreakers, or a student creating personalized flashcards.

Onboarding prompts:

“Turn my study notes into a kahoot I can practice with”

“Make a 10-question game from this article”

“Create a quick knowledge check for my team”

“Build an onboarding kahoot for new employees”

“Create an icebreaker game for a team meeting”

Category tags:

Quiz Maker, Interactive Quiz, Formative Assessment, Employee Training, Engagement, Education, Study Tools, Trivia, Team Meeting, Test Prep

Tools

  • create_or_update_kahoot
  • get_kahoot
  • get_kahoot_editor_url
  • get_workspaces
  • preview_kahoot

Only use plugins from developers you trust. Anthropic does not control which tools developers make available and cannot verify that they will work as intended or that they won’t change.

Other plugins

Jotform

Create forms, surveys, and quizzes, and analyze submissions

By Jotform

OpenAlex

Search 250M+ research papers, citations, and authors

By OurResearch

Claude Academy

Search, read, and work through Claude Academy courses and tutorials

By Anthropic

Quizlet

Flashcards, instantly

By Quizlet

Menti

Make Mentimeter presentations

By Mentimeter

Lacuna Research

Literature search over 2.3M ML and AI papers with full text, author profiles, and research directions

By Tiptree Systems
