Kajabi

Build and grow your Kajabi business with Claude

The Kajabi connector lets Claude manage your creator business directly inside Kajabi. Claude can build courses and coaching products, draft email broadcasts and sequences, publish blog posts and landing pages, manage offers, search contacts and products, and update your site's theme content. Read tools (search_contacts, list_orders, get_site_summary) let you analyze your audience and revenue without leaving Claude.
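
Claude issues these tool calls for you, but it can help to see roughly what one looks like. The following is a minimal sketch, assuming the connector is exposed over the Model Context Protocol (MCP), where a tool is invoked with a JSON-RPC 2.0 "tools/call" request. Only the tool name search_contacts comes from this listing; the build_tool_call helper is hypothetical, and the arguments are left empty because the listing does not show Kajabi's input schema.

```python
import json


def build_tool_call(request_id: int, name: str, arguments: dict) -> dict:
    """Hypothetical helper: wrap a tool name and its arguments in an MCP request."""
    # Assumption: the connector speaks MCP (JSON-RPC 2.0, method "tools/call").
    return {
        "jsonrpc": "2.0",
        "id": request_id,
        "method": "tools/call",
        "params": {"name": name, "arguments": arguments},
    }


# Arguments are left empty; the listing does not show this tool's parameters.
request = build_tool_call(1, "search_contacts", {})

# Serialize the request as it would be sent; nothing is transmitted here.
print(json.dumps(request, indent=2))
```

Under that assumption, read tools and content-creation tools share the same request envelope and differ only in the tool name and arguments.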

Tools

  • add_account_user
  • add_media
  • add_sequence_email
  • create_announcement
  • create_automation
  • create_blog
  • create_blog_post
  • create_broadcast
  • create_coaching
  • create_coaching_session
  • create_course
  • create_download
  • create_event
  • create_form
  • create_landing_page
  • create_navbar
  • create_navbar_link
  • create_newsletter
  • create_newsletter_post
  • create_offer
  • create_post
  • create_segment
  • create_sequence
  • create_tag

Only use plugins from developers you trust. Anthropic does not control which tools developers make available and cannot verify that they will work as intended or that they won’t change.
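
Because the available tools can change, one possible precaution is to compare the current tool names against a list you reviewed earlier. The following is a minimal sketch, assuming you can obtain both lists as sets of names. The diff_tools helper and the name hypothetical_new_tool are illustrative and are not part of Kajabi or Claude; the other names come from the tool list above.

```python
def diff_tools(reviewed: set, current: set) -> dict:
    """Hypothetical helper: report tool names added or removed since the last review."""
    return {
        "added": sorted(current - reviewed),    # present now, not reviewed before
        "removed": sorted(reviewed - current),  # reviewed before, now missing
    }


# A small subset of the listed tools, standing in for a saved snapshot.
reviewed = {"create_course", "create_offer", "create_tag"}

# Assumption: "hypothetical_new_tool" is a made-up name simulating a change.
current = {"create_course", "create_offer", "hypothetical_new_tool"}

changes = diff_tools(reviewed, current)
print(changes)
# {'added': ['hypothetical_new_tool'], 'removed': ['create_tag']}
```

A name-only comparison catches added and removed tools, but not a tool that keeps its name while its behavior changes.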

Canva

Auto-connect

Search, create, autofill, and export Canva designs

By Canva

Notion

Auto-connect

Connect your Notion workspace to search, update, and power workflows across tools

By Notion

Figma

Auto-connect

Generate diagrams and better code from Figma context

By Figma

HubSpot

Auto-connect

CRM context for every answer, insight, and action

By HubSpot

Adobe

Design, combine, and edit with Adobe pro tools

By Adobe Inc.

Wispr Flow

Auto-connect

Your meetings, notes, and tasks from Wispr Flow, now available as native context for Claude

By Wispr Flow
