Kane CLI Agent Tests

Testing skills for your coding agent. Claude reads your repo, proposes what to test, writes the tests you approve, and triages failures without weakening the checks. Local by default, no account needed. Real-browser runs with Kane CLI are optional and stay off until you allow them.

What’s included

  • kane-failure-triage: Use only when the user asks to fix, debug or triage a failing or flaky end-to-end, UI, browser, Playwright, Cypress or Kane CLI test, or a red build caused by one. Classifies the failure first, as a r…
  • kane-pr-evidence: Use only when the user asks what was tested, or asks for the testing section of a pull request description, and tests were run in this session. Writes a short Tested section: the acceptance criteria,…
  • kane-write-e2e: Use only when the user asks to add, write or generate end-to-end, UI or browser tests for approved acceptance criteria. Writes the tests in whatever the repo already uses: idiomatic Playwright, Cypres…
  • run-kane-tests: Use only when the user asks to run, execute, verify or check end-to-end tests, agent tests or the criteria in tests/kane/. Runs tests written in the repo's own framework with the repo's own runner, lo…
  • scaffold-agent-tests: Use only when the user asks to set up, scaffold, plan or write agent tests, end-to-end tests or Kane tests for the app in this repository, for example "set up agent tests for this app". Reads the repo…
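
Two rules run through these skills: use the test framework the repo already has, and keep Kane CLI runs off until you allow them. Here is a minimal sketch of that logic, assuming a Node project that lists its test framework in package.json. The function choose_runners, the allow_kane flag, the returned labels and the sample manifest are hypothetical, and the plugin itself may decide differently.

```python
import json


def choose_runners(package_json: str, allow_kane: bool = False) -> list:
    """Hypothetical helper: list the test runners to use for a repo."""
    manifest = json.loads(package_json)

    # Merge runtime and dev dependencies; either section may be missing.
    deps = {
        **manifest.get("dependencies", {}),
        **manifest.get("devDependencies", {}),
    }

    # Assumption: a framework is in use if its npm package is listed.
    runners = []
    if "@playwright/test" in deps:
        runners.append("playwright")
    if "cypress" in deps:
        runners.append("cypress")

    # Kane CLI is opt-in: it is added only when explicitly allowed.
    # "kane" is a placeholder label here, not a real command.
    if allow_kane:
        runners.append("kane")
    return runners


# Hypothetical manifest for a repo that already uses Playwright.
sample = '{"devDependencies": {"@playwright/test": "^1.0.0"}}'
print(choose_runners(sample))                   # ['playwright']
print(choose_runners(sample, allow_kane=True))  # ['playwright', 'kane']
```

Because allow_kane defaults to False, a caller that omits the flag gets only the repo's own runner.
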

Supabase

Auto-connect

Manage databases, authentication, and storage

Superpowers

Core skills library for Claude Code: TDD, debugging, collaboration patterns, and proven techniques

Vercel

Auto-connect

Analyze, debug, and manage projects and deployments

Cloudflare

Build websites and applications, and manage your Cloudflare account

Playwright

Browser automation and end-to-end testing MCP server by Microsoft. Enables Claude to interact with web pages, take screenshots, fill forms, click elements, and perform automated browser testing workflows.

Netlify

Create, deploy, manage, and secure websites on Netlify.
