Kapture Browser Automation

Control web browsers through the Model Context Protocol using Chrome DevTools

Kapture is a browser automation tool that lets AI assistants like Claude control web browsers through a Chrome DevTools extension. It bridges Model Context Protocol (MCP) clients and the browser, so you can navigate pages, interact with elements, capture screenshots, and extract information from websites.
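
To make the bridge concrete, here is a minimal sketch of the kind of message an MCP client sends to invoke a tool. The envelope is MCP's standard JSON-RPC 2.0 `tools/call` request, and `navigate` is one of Kapture's tools. The helper `make_tool_call` is this example's own, and the argument name and value are placeholders.

```python
import json


def make_tool_call(request_id: int, tool_name: str, arguments: dict) -> str:
    """Serialize an MCP tools/call request as JSON-RPC 2.0 (hypothetical helper)."""
    message = {
        "jsonrpc": "2.0",
        "id": request_id,  # lets the client match the response to this request
        "method": "tools/call",
        "params": {"name": tool_name, "arguments": arguments},
    }
    return json.dumps(message)


# Replace the placeholders with the arguments that the tool's input schema defines.
request = make_tool_call(1, "navigate", {"<argument_name>": "<value>"})
print(request)
```

In practice, the MCP client builds and sends these messages for you; the request ID, tool name and arguments change from call to call.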

Key features:

- Navigate and control browser tabs

- Click, hover over, and otherwise interact with page elements

- Fill in forms and input fields

- Capture screenshots of pages or specific elements

- Extract DOM content and query elements

- Monitor console logs in real time

- Maintain multiple simultaneous browser connections

Tools

  • list_tabs
  • tab_detail
  • navigate
  • back
  • forward
  • reload
  • show
  • click
  • hover
  • focus
  • blur
  • fill
  • select
  • keypress
  • screenshot
  • dom
  • elements
  • elementsFromPoint
  • console_logs
  • new_tab
  • close
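
The list above gives tool names but not their parameters. MCP clients discover those through the standard `tools/list` request, whose result describes each tool with a `name` and a JSON Schema `inputSchema`. Here is a minimal sketch of using that result to catch missing required arguments before making a call. The helper `missing_arguments` is this example's own, and both sample tools are placeholders.

```python
def missing_arguments(tools: list, name: str, arguments: dict) -> list:
    """Return required argument names absent from a planned call (hypothetical helper)."""
    schemas = {tool["name"]: tool["inputSchema"] for tool in tools}
    if name not in schemas:
        raise KeyError(f"unknown tool: {name}")
    # JSON Schema lists mandatory properties under "required", which may be omitted.
    required = schemas[name].get("required", [])
    return [key for key in required if key not in arguments]


# Placeholder tools; in real use, pass the tools from the server's tools/list result.
tools = [
    {"name": "example_tool_a", "inputSchema": {"type": "object", "properties": {}}},
    {
        "name": "example_tool_b",
        "inputSchema": {
            "type": "object",
            "properties": {
                "arg_1": {"type": "string"},
                "arg_2": {"type": "string"},
                "arg_3": {"type": "string"},
            },
            "required": ["arg_1", "arg_2", "arg_3"],
        },
    },
]

print(missing_arguments(tools, "example_tool_a", {}))  # []
print(missing_arguments(tools, "example_tool_b", {"arg_1": "x", "arg_2": "y"}))  # ['arg_3']
```

This check covers only the presence of required keys; a full JSON Schema validator would also verify types.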

Only use plugins from developers you trust. Anthropic does not control which tools developers make available and cannot verify that they will work as intended or that they won’t change.
