KARP Inspector Lite

Semantic codebase search for Claude Desktop. Find code by meaning, not just keywords. Zero API keys, zero setup.

Tools

  • search_code
  • grep_code
  • file_outline
  • index_project
  • reindex_file
  • file_history
  • file_diff
  • project_stats
  • set_project
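
The listing says the plugin finds code by meaning, not just keywords. Below is a minimal sketch of that difference, using the common approach of ranking by cosine similarity between vectors. It is not the plugin's code: the concept table (a toy stand-in for an embedding model), the sample files, and all function names are hypothetical.

```python
import math
import re

# A hand-made concept table stands in for a real embedding model.
CONCEPTS = {
    "auth": {"login", "authenticate", "password", "credentials"},
    "storage": {"save", "persist", "file", "disk"},
    "network": {"fetch", "download", "request", "url"},
}

# Hypothetical project: file name -> code snippet.
SNIPPETS = {
    "auth.py": "def authenticate(user, password): ...",
    "store.py": "def persist(record, file): ...",
    "client.py": "def fetch(url): ...",
}


def embed(text):
    """Count how many words of the text fall under each concept."""
    words = re.findall(r"[a-z]+", text.lower())
    return [sum(w in vocab for w in words) for vocab in CONCEPTS.values()]


def cosine(a, b):
    """Cosine similarity; 0.0 when either vector is all zeros."""
    norm = math.sqrt(sum(x * x for x in a)) * math.sqrt(sum(y * y for y in b))
    return sum(x * y for x, y in zip(a, b)) / norm if norm else 0.0


# Hypothetical index: embed each snippet once, ahead of any query.
INDEX = {name: embed(code) for name, code in SNIPPETS.items()}


def keyword_search(pattern):
    """Hypothetical helper: files whose text matches the regex."""
    return [name for name, code in SNIPPETS.items() if re.search(pattern, code)]


def semantic_search(query):
    """Hypothetical helper: files with nonzero similarity, best match first."""
    q = embed(query)
    scores = {name: cosine(q, vec) for name, vec in INDEX.items()}
    hits = [name for name, score in scores.items() if score > 0]
    return sorted(hits, key=scores.get, reverse=True)


print(keyword_search("login"))   # []
print(semantic_search("login"))  # ['auth.py']
```

The word "login" appears in none of the sample files, so the keyword search finds nothing, while the semantic search still reaches auth.py through the shared concept. In a design like this the vectors are computed up front, so an edited file has to be embedded again before search results reflect the change.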

Only use plugins from developers you trust. Anthropic does not control which tools developers make available and cannot verify that they will work as intended or that they won’t change.
