Katana Cloud Inventory

Run inventory, orders and production in Katana from Claude

Katana Cloud Inventory is inventory management software for product businesses. Bring Katana into Claude to run stock, orders and production on live data, without switching apps.

Key features:

* Set up fast: build products, variants and bills of materials (BOMs) from your website, a supplier price list or engineering drawings.

* Turn paperwork into orders: photos of production sheets become manufacturing orders, order emails become sales orders, and supplier quotes become purchase orders.

* Change things in bulk: restructure a catalog, swap a component in every BOM, or post a stocktake’s adjustments in one go.

* Plan purchasing: see sales speed and days of cover for a brand or supplier, then get a purchase order that is ready to create.

* Work across your tools: combine Katana with your store, accounting and team chat connectors, and run checks and updates on a schedule.
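
The "Plan purchasing" feature rests on two figures, sales speed and days of cover. Here is a minimal sketch of how such figures are commonly computed and turned into an order quantity. It assumes that sales speed is average units sold per day over a recent window and that days of cover is stock on hand divided by that speed. The `Variant` record, its fields, the function names and the sample numbers are all hypothetical; they are not Katana's API or data, and Katana's own definitions may differ.

```python
import math
from dataclasses import dataclass


@dataclass
class Variant:
    """Hypothetical stock record; these are not Katana's field names."""
    sku: str
    in_stock: int    # units on hand now
    on_order: int    # units already on open purchase orders
    units_sold: int  # units sold during the sales window


def sales_speed(v: Variant, window_days: int) -> float:
    """Average units sold per day (assumed definition)."""
    return v.units_sold / window_days


def days_of_cover(v: Variant, window_days: int) -> float:
    """Days until on-hand stock runs out at the current sales speed."""
    speed = sales_speed(v, window_days)
    # With no sales in the window, stock never runs out under this model.
    return math.inf if speed == 0 else v.in_stock / speed


def reorder_quantity(v: Variant, window_days: int, target_days: int) -> int:
    """Whole units to buy so stock plus open orders covers target_days."""
    needed = sales_speed(v, window_days) * target_days
    return max(0, math.ceil(needed - v.in_stock - v.on_order))


# Made-up sample: 180 units sold in 30 days, aiming for 45 days of cover.
mug = Variant(sku="MUG-01", in_stock=120, on_order=30, units_sold=180)
print(sales_speed(mug, 30))           # 6.0
print(days_of_cover(mug, 30))         # 20.0
print(reorder_quantity(mug, 30, 45))  # 120
```

Subtracting units already on order avoids buying the same stock twice. The sketch ignores supplier lead time, safety stock and seasonality, which a real purchasing plan would likely need to consider.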

Permission-aware: each user can see and change only what their Katana permissions allow. Records can’t be deleted.

Tools

* analytics-query
* analytics-tables
* api-read
* api-write
* get-endpoint
* get-guide
* list-endpoints
* report-feedback
* search-endpoints
* search-help-center

Only use plugins from developers you trust. Anthropic does not control which tools developers make available and cannot verify that they will work as intended or that they won’t change.
