Kauneonga
Anthropic verified
Work with your answering service from Claude using your own client portal login: check your messages, set up follow-up To Dos, and update who's on call and how they're reached.
- Made by Kauneonga LLC
Other plugins
Frontend Design
Anthropic verified
Frontend design skill for UI/UX implementation
Superpowers
Anthropic verified
Core skills library for Claude Code: TDD, debugging, collaboration patterns, and proven techniques
Code Review
Anthropic verified
Automated code review for pull requests using multiple specialized agents with confidence-based scoring
Context7
Anthropic verified
Upstash Context7 MCP server for up-to-date documentation lookup. Connects to Context7's hosted remote MCP server (https://mcp.context7.com/mcp) to pull version-specific documentation and code examples directly from source repositories into your LLM context. No local Node.js or npx is required. Authenticate with Context7 when prompted.
Code Simplifier
Anthropic verified
Agent that simplifies and refines code for clarity, consistency, and maintainability while preserving functionality
Playwright
Anthropic verified
Browser automation and end-to-end testing MCP server by Microsoft. Enables Claude to interact with web pages, take screenshots, fill forms, click elements, and perform automated browser testing workflows.
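
The Context7 entry describes a hosted remote MCP server, so a client needs a URL rather than a local command to launch. A minimal sketch of what such a client configuration entry might look like: only the URL comes from the listing, while the key names ("mcpServers", "type", "url"), the "http" transport value, the "context7" entry name, and the remote_server helper are assumptions for illustration, and the plugin's actual configuration may differ.

```python
import json


def remote_server(url: str) -> dict:
    """Hypothetical helper: describe a hosted MCP server reached by URL."""
    # Assumed schema: a transport type and an endpoint, with no "command"
    # key because nothing is launched locally (no Node.js or npx).
    return {"type": "http", "url": url}


# "mcpServers" and the "context7" entry name are assumed, not from the listing.
config = {
    "mcpServers": {
        "context7": remote_server("https://mcp.context7.com/mcp"),
    }
}

# Print the entry as JSON. No credentials are included, since the listing
# says authentication happens when prompted.
print(json.dumps(config, indent=2))
```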