Keel

Build & backtest Hyperliquid strategies

Keel turns your ideas into systematic strategies for Hyperliquid crypto perpetual futures (perps). Connect it to Claude, describe a strategy, and Claude builds it from Keel's strategy components, backtests it on real Hyperliquid history with fees and slippage, and explains the results.
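
To show what "with fees and slippage" means for a result, here is a minimal sketch of a cost-aware backtest. It is not Keel's engine or API. The function backtest_equity, its parameters, the cost rates, and the prices are all made up for illustration, and they are not Hyperliquid's fee schedule or data. It assumes costs scale with the change in target exposure, and it leaves out perp funding payments, margin, and liquidation.

```python
from typing import Sequence


def backtest_equity(
    prices: Sequence[float],
    positions: Sequence[float],
    fee_rate: float = 0.0005,       # assumption: placeholder fee per unit traded
    slippage_rate: float = 0.0002,  # assumption: placeholder slippage per unit traded
) -> list[float]:
    """Hypothetical helper: return an equity curve that starts at 1.0.

    positions[t] is the target exposure held from bar t to bar t + 1,
    as a fraction of equity (1 = long, -1 = short, 0 = flat).
    """
    if len(positions) != len(prices) - 1:
        raise ValueError("need one position per interval between prices")

    equity = [1.0]
    previous = 0.0  # start flat
    for t, target in enumerate(positions):
        # Charge costs on the change in target exposure only
        # (simplification: exposure drift between bars is ignored).
        cost = abs(target - previous) * (fee_rate + slippage_rate)
        bar_return = prices[t + 1] / prices[t] - 1.0
        equity.append(equity[-1] * (1.0 - cost) * (1.0 + target * bar_return))
        previous = target
    return equity


# Made-up prices: go long for one bar, then exit.
prices = [100.0, 110.0, 99.0]
positions = [1.0, 0.0]
gross = backtest_equity(prices, positions, fee_rate=0.0, slippage_rate=0.0)
net = backtest_equity(prices, positions)
print(f"gross {gross[-1]:.4f}  net {net[-1]:.4f}")
```

In this model every change in position is charged, so a strategy that trades often gives up more of its gross return than one that holds.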

With Keel in Claude you can:

- Build and edit strategies by describing them

- Backtest them and compare runs side by side

- Start from a verified strategy in the Keel library

- Keep notes on strategies and share a result by link

- Monitor how the strategies you run in Keel are performing
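
Comparing runs side by side comes down to computing the same metrics for each run. The sketch below assumes each run is an equity curve and uses two common metrics, total return and maximum drawdown. The function summarize, the run names, the numbers, and the choice of metrics are assumptions for illustration, not the output of Keel's tools.

```python
from typing import Sequence


def summarize(equity: Sequence[float]) -> dict[str, float]:
    """Hypothetical helper: total return and max drawdown of an equity curve."""
    peak = equity[0]
    max_drawdown = 0.0
    for value in equity:
        peak = max(peak, value)  # highest equity seen so far
        # Drawdown is the fractional drop from that running peak.
        max_drawdown = max(max_drawdown, 1.0 - value / peak)
    return {
        "total_return": equity[-1] / equity[0] - 1.0,
        "max_drawdown": max_drawdown,
    }


# Assumption: made-up equity curves, not real backtest results.
runs = {
    "run_a": [1.00, 1.20, 0.90, 1.10],
    "run_b": [1.00, 1.03, 1.01, 1.08],
}
results = {name: summarize(curve) for name, curve in runs.items()}

print(f"{'run':<8}{'return':>10}{'drawdown':>10}")
for name, stats in results.items():
    print(f"{name:<8}{stats['total_return']:>10.1%}{stats['max_drawdown']:>10.1%}")
```

In this made-up pair, run_a ends higher but falls much further from its peak along the way, which a single return figure would hide.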

Everything you create stays in your Keel workspace. Nothing is public unless you share it.

Claude can't move money, place orders, or run a strategy with real capital. You start and stop strategies in the Keel web app.

Keel measures the strategies you design. It does not give investment advice or recommendations, and backtest results do not predict future returns.

Tools

  • keel_backtest_compare
  • keel_backtest_positions
  • keel_backtest_run
  • keel_backtest_summarize
  • keel_backtest_watch
  • keel_components_compose_help
  • keel_components_detail_batch
  • keel_components_search
  • keel_doctor
  • keel_feedback
  • keel_help
  • keel_library_fork
  • keel_library_get
  • keel_library_list
  • keel_live_monitor
  • keel_open_in_app
  • keel_ownership_status
  • keel_plan_status
  • keel_share_create
  • keel_status
  • keel_strategy_compose
  • keel_strategy_diff
  • keel_strategy_fork
  • keel_strategy_get

Only use plugins from developers you trust. Anthropic does not control which tools developers make available and cannot verify that they will work as intended or that they won’t change.
