Keenable

Web search and clean page extraction through Keenable's hosted MCP server, with skills for everyday web research and cited multi-source research. Keyless: no signup or API key.
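
To illustrate what "keyless" means for a client, here is a minimal sketch that builds (but does not send) an opening MCP `server/discover` request with no credentials attached. Only the host, api.keenable.ai, comes from this listing. The endpoint path, client name, and helper function are placeholders, and the request format follows the MCP specification (2026-07-28) for Streamable HTTP, not Keenable's documented interface.

```python
import json
import urllib.request

# The path is a hypothetical placeholder; only the host is from the listing.
ENDPOINT = "https://api.keenable.ai/YOUR-MCP-PATH"


def build_discover_request(url: str) -> urllib.request.Request:
    """Hypothetical helper: build an MCP `server/discover` request without sending it."""
    body = {
        "jsonrpc": "2.0",
        "id": 1,
        "method": "server/discover",
        "params": {
            "_meta": {
                "io.modelcontextprotocol/protocolVersion": "2026-07-28",
                "io.modelcontextprotocol/clientInfo": {"name": "example-client", "version": "0.1.0"},  # hypothetical
                "io.modelcontextprotocol/clientCapabilities": {},
            },
        },
    }
    # Streamable HTTP transport, where the client accepts JSON or an event stream.
    # No Authorization header is set, since the service is described as keyless.
    headers = {
        "Content-Type": "application/json",
        "Accept": "application/json, text/event-stream",
        "MCP-Protocol-Version": "2026-07-28",
        "Mcp-Method": "server/discover",
    }
    return urllib.request.Request(
        url, data=json.dumps(body).encode("utf-8"), headers=headers, method="POST"
    )


request = build_discover_request(ENDPOINT)
print(request.has_header("Authorization"))  # False
```

In normal use the MCP client handles this request, so the sketch is only meant to show that no token or key appears in the request.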

What’s included

  • Keenable: Connects to api.keenable.ai

  • keenable-deep-research: Run multi-source web research with Keenable and synthesize a cited answer. Use for literature reviews, market and competitor analyses, due diligence, and detailed comparisons that one search can't cov…
  • keenable-web: Search and read the web with Keenable. Use when a task needs current information, sources for a claim, documentation, release notes, news, prices, or the content of a known URL.

Other plugins

Shopify

Build, manage, and analyze your Shopify store

Vercel

Auto-connect

Analyze, debug, and manage projects and deployments

HubSpot

Auto-connect

CRM context for every answer, insight, and action

Firecrawl

Search and extract web data

Context7

Up-to-date docs for LLMs and AI code editors

Playwright

Microsoft's MCP server for browser automation and end-to-end testing. Lets Claude interact with web pages, take screenshots, fill forms, click elements, and run automated browser testing workflows.
