Kemory Plugin

Persistent cross-session memory via Kemory: hooks that keep recall quality improving, a skill for using memory well, and opt-in session capture.

What’s included

  • Kemory: Runs on your computer

  • kemory: How to use kemory persistent memory well - recall before re-deriving, rate what you use, store durable facts as they happen, and write memories so semantic search can find them again. Load when workin…
  • kemory-setup: Get Kemory connected after installing the plugin, or diagnose it when the kemory_* tools are missing, the MCP server is unauthorised, or context injection is silent. Load when the user installs this p…

  • /login: Sign in to Kemory in the browser (no CLI to install, no API key to paste)
  • /status: Check whether Kemory is actually working (credentials, API reachability, capture and context-injection settings)

  • PostToolUse: Runs after a tool call
  • PreToolUse: Runs before a tool call
  • SessionEnd: Runs when a session ends
  • SessionStart: Runs when a session starts
  • Stop: Runs when Claude finishes responding
  • UserPromptSubmit: Runs when a prompt is submitted

Notion

Auto-connect

Connect your Notion workspace to search, update, and power workflows across tools.

Granola

Auto-connect

The AI notepad for meetings, now in Claude. Ask about your notes, transcripts and meeting context.

Zoom for Claude

Auto-connect

Search, recap, and act on your Zoom meetings.

Wispr Flow

Auto-connect

Your meetings, notes, and tasks from Wispr Flow, now available as native context for Claude.

Enterprise Search

Search across all of your company's tools in one place. Find anything across email, chat, documents, and wikis without switching between apps.

Cowork Memory

Persistent memory across Cowork sessions. Automatically recalls past decisions, file changes, insights, and errors so you never lose context between sessions. Inspired by claude-mem, rebuilt natively for Cowork.
