Kepler

Connect your Kepler account for sourced financial analysis and model building

Get citation-backed answers on public company financials, straight from SEC filings, earnings transcripts, and market data. Try prompts like "compare AAPL and MSFT gross margins over the last 4 quarters" or "build a 3-statement model for NVDA." Kepler returns verified figures, with every number traced back to its source document, page, and line item, plus downloadable Excel workbooks for model requests.

Built for financial professionals such as buy-side analysts, equity researchers, and asset managers, and for any workflow where "probably right" isn't good enough.
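
To illustrate what tracing a number to its document, page, and line item can look like, here is a minimal sketch using the standard gross margin formula, (revenue minus cost of revenue) divided by revenue. The `CitedFigure` record, the `gross_margin` helper, "ExampleCo", and all values are hypothetical placeholders, not Kepler's output format or real financial data.

```python
from dataclasses import dataclass


@dataclass(frozen=True)
class CitedFigure:
    """Hypothetical record: a number plus the place it was read from."""
    value: float
    document: str
    page: int
    line_item: str

    def cite(self) -> str:
        # Render the source as "document, page, line item".
        return f"{self.document}, p. {self.page}, {self.line_item}"


def gross_margin(revenue: CitedFigure, cost: CitedFigure) -> tuple[float, list[str]]:
    """Hypothetical helper: return the margin and the citations of both inputs."""
    if revenue.value == 0:
        raise ValueError("gross margin is undefined when revenue is zero")
    margin = (revenue.value - cost.value) / revenue.value
    return margin, [revenue.cite(), cost.cite()]


# Placeholder company and values, for illustration only.
revenue = CitedFigure(200.0, "ExampleCo 10-Q", 4, "Total revenue")
cost = CitedFigure(120.0, "ExampleCo 10-Q", 4, "Cost of revenue")

margin, sources = gross_margin(revenue, cost)
print(f"Gross margin: {margin:.1%}")  # Gross margin: 40.0%
for source in sources:
    print(source)
```

A derived ratio has no page of its own, so the sketch carries forward the citations of both inputs and lets a reviewer recompute the result from the filing.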

Tools

  • cancel_run
  • continue_research
  • continue_waiting
  • get_run_result
  • get_workbook_data
  • is_run_done
  • list_recent_runs
  • lookup_company
  • run_financial_research

Only use plugins from developers you trust. Anthropic does not control which tools developers make available and cannot verify that they will work as intended or that they won’t change.

Stripe

Payment processing and financial infrastructure tools

By Stripe

[Retiring] Intuit QuickBooks

Retiring January 2027. Send QuickBooks invoices, estimates, and payment links; get reports, bills, customers, leads, payroll, benchmarks, and loans. Move to Intuit QuickBooks to keep working in Claude.

By Intuit QuickBooks

Bigdata.com

Financial news, SEC filings, earnings call transcripts, fundamentals, sentiment, market data and stock research for AI, with every answer cited. The sources that move markets.

By RavenPack

PitchBook Premium

PitchBook data, embedded in the way you work.

By PitchBook

Financial Datasets

Access stock market data

By Financial Datasets, Inc.

Quartr

Financial data and AI infrastructure for company research.

By Quartr
