Ketryx

Search and explore regulated software lifecycle data

Ketryx MCP (Model Context Protocol) gives your AI tools direct access to your unified compliance data. Ask a compliance question and get instant, auditable answers across your entire toolchain: Jira, Jama, GitHub, TestRail, Polarion, and Azure DevOps.

Tools

  • find_projects
  • find_versions
  • get_kql_filter_context
  • list_configuration_items
  • resolve_references
  • get_item_records
  • get_items_change_history
  • hybrid_search_items
  • get_project_settings
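
An MCP client invokes tools like these by sending JSON-RPC 2.0 messages. A minimal sketch of building those messages follows. The tool names come from the list above, and tools/list and tools/call are standard MCP methods. The helper build_tool_call is hypothetical, and the argument name is left as a placeholder, since this page does not give the tools' input schemas. The connection handshake, transport, and authentication are left out.

```python
import json

# Tool names as published in the Ketryx listing.
KETRYX_TOOLS = {
    "find_projects",
    "find_versions",
    "get_kql_filter_context",
    "list_configuration_items",
    "resolve_references",
    "get_item_records",
    "get_items_change_history",
    "hybrid_search_items",
    "get_project_settings",
}


def build_tool_call(request_id: int, tool: str, arguments: dict) -> str:
    """Hypothetical helper: serialize an MCP tools/call request to JSON."""
    if tool not in KETRYX_TOOLS:
        raise ValueError(f"unknown tool: {tool}")
    return json.dumps({
        "jsonrpc": "2.0",
        "id": request_id,
        "method": "tools/call",
        "params": {"name": tool, "arguments": arguments},
    })


# Request the server's tool definitions, including each input schema.
list_request = json.dumps({"jsonrpc": "2.0", "id": 1, "method": "tools/list"})

# Replace the placeholders with an argument from the tool's inputSchema.
search_request = build_tool_call(
    2, "hybrid_search_items", {"<argument_name>": "<value>"}
)

print(list_request)
print(search_request)
```

In practice, a client would read each tool's inputSchema from the tools/list response and use the argument names found there instead of hard-coding them.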

Only use plugins from developers you trust. Anthropic does not control which tools developers make available and cannot verify that they will work as intended or that they won’t change.

PubMed

Search biomedical literature from PubMed

By Anthropic

athletedata

Connect Garmin, WHOOP, Oura, Apple Health and 40+ apps so Claude can analyse your training, sleep and HRV and send workouts straight to your watch.

By HealthspanOS AG

Clinical Trials

Access ClinicalTrials.gov data

By Anthropic

OpenAlex

Search 250M+ research papers, citations and authors

By OurResearch

Hevy

Hevy is a mobile app for tracking gym workouts. Analyse your workouts, build programs and save them to Hevy.

By Hevy Studios S.L.

bioRxiv

Access bioRxiv and medRxiv preprint data

By Anthropic
