Keyword Research by Markifact

Research keywords in Claude. Markifact's Keyword Research MCP pulls search volume, cost per click (CPC), keyword difficulty, search intent and keyword ideas from Google Ads Keyword Planner, Microsoft Ads, Semrush, Ahrefs or DataForSEO. It also adds Google Trends data and live search results, and finds the keywords competitors rank for and bid on.

Other plugins

Frontend Design

Frontend design skill for UI/UX implementation.

Superpowers

Core skills library for Claude Code: test-driven development (TDD), debugging, collaboration patterns, and proven techniques.

Code Review

Automated code review for pull requests, using multiple specialized agents and confidence-based scoring.
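
With confidence-based scoring, each finding is scored on a 0 to 100 scale and only high-confidence ones (default threshold: 80) are reported. A minimal sketch of that idea, not the plugin's actual logic: the `Finding` type, the `merge_findings` helper, and the rule of keeping the best score per location are the sketch's own.

```python
from dataclasses import dataclass


# Hypothetical record for one issue raised by one review agent.
@dataclass(frozen=True)
class Finding:
    path: str
    line: int
    message: str
    confidence: int  # scale: 0 to 100


# Hypothetical helper; 80 matches the plugin's default threshold.
def merge_findings(per_agent: list[list[Finding]], threshold: int = 80) -> list[Finding]:
    best: dict[tuple[str, int], Finding] = {}
    for findings in per_agent:
        for finding in findings:
            key = (finding.path, finding.line)
            # Keep only the highest-confidence finding for each location.
            if key not in best or finding.confidence > best[key].confidence:
                best[key] = finding
    kept = [f for f in best.values() if f.confidence >= threshold]
    # Report the most confident findings first.
    return sorted(kept, key=lambda f: f.confidence, reverse=True)


if __name__ == "__main__":
    # Made-up findings from two agents, for illustration only.
    bugs = [Finding("app.py", 10, "possible None dereference", 90)]
    style = [Finding("app.py", 22, "name could be clearer", 40)]
    for finding in merge_findings([bugs, style]):
        print(finding.path, finding.line, finding.message)
```

Raising the threshold trades missed issues for fewer false positives on the pull request.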

Context7

Upstash Context7 MCP server for up-to-date documentation lookup. Connects to Context7's hosted remote MCP server (https://mcp.context7.com/mcp) to pull version-specific documentation and code examples directly from source repositories into your LLM context. No local Node.js or npx is required. Authenticate with Context7 when prompted.
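
Because the server is remote, a client needs a URL rather than a local command to launch. A minimal sketch of what such a registration might look like: only the URL comes from the description, while the `mcpServers`, `type` and `url` keys, the `context7` entry name, and the `remote_server_config` helper are assumptions to check against your MCP client's documentation.

```python
import json

# Endpoint taken from the plugin description.
CONTEXT7_URL = "https://mcp.context7.com/mcp"


# Hypothetical helper. The key names below are an assumed config shape
# and may differ between MCP clients.
def remote_server_config(name: str, url: str) -> dict:
    # A remote entry carries a URL; there is no local command or argument list.
    return {"mcpServers": {name: {"type": "http", "url": url}}}


if __name__ == "__main__":
    # "context7" is an assumed entry name.
    print(json.dumps(remote_server_config("context7", CONTEXT7_URL), indent=2))
```

The sketch stores no credentials, since authentication happens when Context7 prompts for it.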

Code Simplifier

Agent that simplifies and refines code for clarity, consistency, and maintainability while preserving functionality.

Playwright

Browser automation and end-to-end testing MCP server by Microsoft. Lets Claude interact with web pages: take screenshots, fill forms, click elements, and run automated browser tests.