Keyword Research for Etsy

Research Etsy keywords, tags and niches: find phrases for your product, compare estimated searches against competing listings on one map, see which words top listings use, and save the best phrases to your own keyword list.

What’s included

  • Makebox: Connects to mcp.makebox.ai

  • compare-keywords: Compare a list of Etsy keywords or tags by estimated searches and competing listings, and say which to keep, swap or drop. Use when a seller pastes tags or keywords, asks which is better, or wants to…
  • find-keywords: Find Etsy keywords and tag ideas for a product, with estimated searches and competing listings when signed in. Use for research before or without writing a listing, when a seller asks for keyword idea…
  • keep-keyword-list: Save, show or clean up the seller's own Etsy keyword list in MakeBox, including phrases pasted from an eRank export. Use when a seller wants to save keywords, import an eRank CSV, see saved keywords o…
  • learn-from-top-listings: See how the top Etsy listings for a search phrase write their titles and tags and what they charge, and find words for the seller's own product. Use when a seller asks what ranks for a keyword, how th…
  • niche-report: Study a product niche on Etsy: demand, competition, leading listings and shops, and listing ideas, from a saved MakeBox report or a quick free look. Use when a seller asks if a niche is worth it, what…
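
To give a feel for the keep, swap or drop call that compare-keywords makes, here is a minimal sketch that weighs estimated searches against competing listings. It is not MakeBox's actual scoring: the searches-per-listing ratio, both thresholds, every name in the code, and the sample phrases and counts are assumptions made up for illustration.

```python
from dataclasses import dataclass

# Hypothetical thresholds, not values used by MakeBox.
MIN_SEARCHES = 100   # below this, demand is treated as too low
MIN_RATIO = 0.05     # searches per competing listing needed to keep a phrase


@dataclass(frozen=True)
class Keyword:  # hypothetical record type
    phrase: str
    searches: int  # estimated searches
    listings: int  # competing listings


def ratio(kw: Keyword) -> float:
    # Assumed score: demand per competitor; max() avoids dividing by zero.
    return kw.searches / max(kw.listings, 1)


def verdict(kw: Keyword) -> str:
    if kw.searches < MIN_SEARCHES:
        return "drop"  # too few searches, whatever the competition
    # Enough demand: keep it unless the phrase is too crowded.
    return "keep" if ratio(kw) >= MIN_RATIO else "swap"


def compare(keywords: list[Keyword]) -> list[tuple[str, str]]:
    # Highest ratio first, each phrase paired with its verdict.
    ranked = sorted(keywords, key=ratio, reverse=True)
    return [(kw.phrase, verdict(kw)) for kw in ranked]


# Placeholder phrases and counts, not real Etsy data.
sample = [
    Keyword("ceramic mug", 5000, 400000),
    Keyword("speckled ceramic mug", 600, 8000),
    Keyword("blue dotted cup gift", 20, 1000),
]

for phrase, call in compare(sample):
    print(f"{call}: {phrase}")
# keep: speckled ceramic mug
# drop: blue dotted cup gift
# swap: ceramic mug
```

In this sketch, "swap" marks a phrase with real demand but heavy competition, where a narrower variant may do better, while "drop" marks one that too few buyers search for.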

Other plugins

Shopify

Build, manage, and analyze your Shopify store

HubSpot (auto-connect)

CRM context for every answer, insight, and action

Firecrawl

Search and extract web data

Playwright

Browser automation and end-to-end testing MCP server by Microsoft. Enables Claude to interact with web pages, take screenshots, fill forms, click elements, and perform automated browser testing workflows.

Netlify

Create, deploy, manage, and secure websites on Netlify.

Lovable (auto-connect)

Build, iterate, inspect, and deploy Lovable apps
