Keyword Research Skills - Automations.app

12 read-only keyword research skills for SEO and PPC: discover keywords, analyze search intent and SERPs, cluster topics, find content gaps, assess difficulty, prioritize keywords, and review negative keywords.

  • Developer tier: Verified. Verified plugins come from developers whose identity Anthropic has verified.
  • Made by: Automations.app
  • Categories: Marketing, APIs, Websites

What’s included

  • content-gap-analysis: Find credible gaps from competitor rankings and first-party coverage. Use to distinguish related topics with missing pages from topics worth ignoring.
  • keyword-clustering: Group keyword variants by overlapping organic URLs and user intent. Use to decide which queries belong on one page and which need distinct pages.
  • keyword-difficulty: Evaluate ranking feasibility using both vendor keyword difficulty and local SERP evidence. Use to compare attainable topics without mixing provider scales.
  • keyword-discovery: Find keyword ideas from seed topics, customer language, first-party query exports, and authorized keyword data. Use when starting research for a market or product.
  • keyword-intent: Classify keyword intent using SERP evidence, mixed-intent flags, and page-format recommendations. Use before choosing a landing page or briefing content.
  • keyword-metrics-methodology: Reconcile keyword volume, CPC, difficulty, first-party performance, and forecast methodology without mixing incompatible definitions.
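
The idea behind keyword-clustering, grouping variants by overlapping organic URLs and intent, can be illustrated with a minimal sketch. This is not the plugin's own method: the function cluster_keywords, the threshold of three shared URLs, the use of union-find to merge groups, and the sample keywords, URLs, and intent labels are all hypothetical assumptions.

```python
from itertools import combinations


def cluster_keywords(serps, intents, min_shared=3):
    """Hypothetical helper: group keywords that could share one page.

    serps maps keyword -> set of organic URLs; intents maps keyword -> label.
    min_shared=3 is an assumed threshold, not a documented value.
    """
    parent = {kw: kw for kw in serps}

    def find(kw):
        # Walk up to the group's root, shortening the path along the way.
        while parent[kw] != kw:
            parent[kw] = parent[parent[kw]]
            kw = parent[kw]
        return kw

    # Merge two keywords only if intent matches and enough URLs overlap.
    for a, b in combinations(serps, 2):
        if intents[a] == intents[b] and len(serps[a] & serps[b]) >= min_shared:
            parent[find(a)] = find(b)

    # Collect keywords by root and sort for a stable result.
    groups = {}
    for kw in serps:
        groups.setdefault(find(kw), []).append(kw)
    return sorted(sorted(group) for group in groups.values())


# Hypothetical sample data; u1..u6 stand in for ranking URLs.
serps = {
    "crm software": {"u1", "u2", "u3", "u4"},
    "best crm": {"u1", "u2", "u3", "u5"},
    "what is crm": {"u1", "u2", "u3", "u6"},
}
intents = {
    "crm software": "commercial",
    "best crm": "commercial",
    "what is crm": "informational",
}

clusters = cluster_keywords(serps, intents)
print(clusters)  # [['best crm', 'crm software'], ['what is crm']]
```

In this sketch, "what is crm" shares three URLs with each of the other queries but stays separate because its intent differs, which suggests a distinct page. Merging is transitive, so two keywords can land in one cluster through an intermediate keyword even when they overlap little with each other.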

Other plugins

Shopify

Build, manage, and analyze your Shopify store

HubSpot

CRM context for every answer, insight, and action

Firecrawl

Search and extract web data

Metricool Social Media Management

Schedule posts, analyze, and manage social media with AI

Windsor.ai

Report on Instagram, Meta Ads, Google Ads, Google Analytics, Google Search Console, Google Business Profile, YouTube, TikTok, LinkedIn, and 350+ sources, and manage ads and posts.

Playwright

Browser automation and end-to-end testing MCP server by Microsoft. Enables Claude to interact with web pages, take screenshots, fill forms, click elements, and perform automated browser testing workflows.
