Kick

Search, categorize, edit, and report in Kick.

Kick is the accounting ledger that helps you scale your judgment. Connect to Kick to categorize transactions, reconcile your books, post journal entries, and run custom reports across all your businesses or clients.

Tools

  • financial_accounts_query
  • transactions_query
  • categories_query
  • classes_query
  • counterparties_query
  • rules_query
  • accounting_query
  • opening_balances_query
  • journals_query
  • documents_query
  • documents_download
  • entities_query
  • activity_query
  • tasks_query
  • reports_query
  • context_browse
  • context_resolve
  • transactions_act
  • transactions_transfer_matches_act
  • transactions_document_links_act
  • categories_act
  • classes_act
  • counterparties_act
  • rules_act

Only use plugins from developers you trust. Anthropic does not control which tools developers make available and cannot verify that they will work as intended or that they won’t change.

Stripe

Payment processing and financial infrastructure tools

By Stripe

[Retiring] Intuit QuickBooks

Retiring January 2027. Send QuickBooks invoices, estimates, and payment links; get reports, bills, customers, leads, payroll, benchmarks, and loans. Move to Intuit QuickBooks to keep working in Claude.

By Intuit QuickBooks

Xero

Access your Xero financials from any conversation

By Xero Limited

NetSuite

Connect Claude to NetSuite data for analysis and insights

By Oracle NetSuite

freee

Draft data, register it automatically, and analyze registered data across freee products

By freee K.K.

Ramp

Auto-connect

Analyze spend and handle expenses, bills, and approvals in Ramp

By Ramp
