Kindora Funder Discovery

Find funders who support causes like yours

Search 168,000+ foundations, analyze giving patterns, and explore millions of grant records directly from Claude. Make funder research a native part of your AI workflow: as a nonprofit leader, you can discover aligned funders faster, with real data on who funds causes like yours.

Tools

  • search_funders
  • get_funder_profile
  • get_990_summary
  • get_foundation_grants
  • get_ntee_codes
  • get_funder_stats
  • list_tools
  • health_check

Only use plugins from developers you trust. Anthropic does not control which tools developers make available and cannot verify that they will work as intended or that they won’t change.

Other plugins

Jotform

Create forms, surveys, and quizzes, and analyze submissions

Planning Center

Interact with your church data

Chariot

Manage your nonprofit's donor-advised fund (DAF) donations and deposits

Granted

Discover every grant opportunity in existence

Givebutter

Manage your fundraising

Jotform App Builder

Build and manage no-code apps with AI. Create CRM apps, event apps, school apps, and internal tools. Customize layouts, automate workflows, and publish and share apps.
