Kit

Email marketing for creators. Analyze newsletter performance, draft and schedule emails, manage subscribers and tags, and build sequences.

The Kit MCP connects Claude directly to your Kit account, putting your creator business in your hands. Ask questions about your audience, subscribers, broadcasts, and performance, then act on the answers immediately. Tag subscribers, manage segments, draft and schedule broadcasts, enroll contacts in sequences, and more. Your data, your AI tool, and your workflow all stay under your control.

Tools

  • add_subscriber_to_form
  • add_subscriber_to_sequence
  • bulk_add_subscribers_to_forms
  • bulk_create_custom_fields
  • bulk_create_subscribers
  • bulk_create_tags
  • bulk_delete_tags
  • bulk_remove_tags_from_subscribers
  • bulk_tag_subscribers
  • bulk_update_subscriber_custom_field_values
  • create_broadcast
  • create_custom_field
  • create_landing_page
  • create_product
  • create_sequence
  • create_sequence_email
  • create_snippet
  • create_subscriber
  • create_tag
  • create_webhook
  • delete_broadcast
  • delete_custom_field
  • delete_sequence
  • delete_sequence_email
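
To give a rough idea of how an MCP client might invoke these tools, here is a minimal sketch that builds the JSON-RPC 2.0 messages the Model Context Protocol uses for tool discovery (`tools/list`) and invocation (`tools/call`). The tool names come from the list above. The helpers `mcp_request` and `call_tool` are the sketch's own, and the arguments are placeholders to fill in from each tool's input schema. The sketch only builds and prints messages; connection setup, authentication, and transport are left out.

```python
import itertools
import json

# Source of unique request ids, so each response can be matched to its request.
_ids = itertools.count(1)


def mcp_request(method, params=None):
    """Hypothetical helper: wrap a method call in a JSON-RPC 2.0 envelope."""
    request = {"jsonrpc": "2.0", "id": next(_ids), "method": method}
    if params is not None:
        request["params"] = params
    return request


def call_tool(name, arguments):
    """Hypothetical helper: build a tools/call request for one named tool."""
    return mcp_request("tools/call", {"name": name, "arguments": arguments})


# Ask the server which tools it exposes and which inputs they accept.
list_request = mcp_request("tools/list")

# Placeholder arguments: fill in from the tool's input schema.
tag_request = call_tool("create_tag", {"<argument_name>": "<value>"})

# Placeholder arguments: fill in from the tool's input schema.
enroll_request = call_tool(
    "add_subscriber_to_sequence",
    {"<argument_name>": "<value>"},
)

# Print each message as one line of JSON; nothing is sent anywhere.
for message in (list_request, tag_request, enroll_request):
    print(json.dumps(message))
```

The `tools/list` request comes first because its response includes an input schema for each tool, which is where a client would find the real argument names instead of guessing them.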

Only use plugins from developers you trust. Anthropic does not control which tools developers make available and cannot verify that they will work as intended or that they won’t change.

Other plugins

Notion

Auto-connect

Connect your Notion workspace to search, update, and power workflows across tools

By Notion

ClickUp

Auto-connect

Project management and collaboration for teams and agents

By ClickUp

Wispr Flow

Auto-connect

Your meetings, notes, and tasks from Wispr Flow, now available as native context for Claude.

By Wispr Flow

Google Cloud BigQuery

BigQuery: Advanced analytical insights for agents

By Google

Gmail

Draft replies, summarize threads, and search your inbox

By Google

Microsoft 365

Access SharePoint, OneDrive, Outlook, and Teams directly in Claude

By Anthropic
