Kiteworks MCP Server

Securely connect AI assistants to your Kiteworks instance for file, folder, and search operations

The Kiteworks MCP Server enables Large Language Model (LLM) applications to securely interact with your Kiteworks instance through the Model Context Protocol (MCP). It provides AI assistants with the ability to manage files, folders, and user information within your Kiteworks environment while maintaining enterprise-grade security.
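
As a rough picture of what that interaction looks like, here is a minimal sketch of the JSON-RPC 2.0 messages an MCP client sends to discover a server's tools (`tools/list`) and invoke one (`tools/call`). The helper functions are hypothetical, and `<tool-name>` and `<argument-name>` stand for a tool name and argument from the server's `tools/list` response.

```python
import itertools
import json

# Each JSON-RPC request carries a unique id so responses can be matched to it.
_ids = itertools.count(1)


def rpc_request(method, params=None):
    """Build a JSON-RPC 2.0 request object (hypothetical helper)."""
    message = {"jsonrpc": "2.0", "id": next(_ids), "method": method}
    if params is not None:
        message["params"] = params
    return message


def call_tool(name, arguments):
    """Build an MCP tools/call request (hypothetical helper)."""
    return rpc_request("tools/call", {"name": name, "arguments": arguments})


# Step 1: ask the server which tools it exposes.
list_request = rpc_request("tools/list")

# Step 2: invoke a tool, using a name and arguments from the tools/list response.
tool_request = call_tool("<tool-name>", {"<argument-name>": "quarterly report"})

print(json.dumps(list_request))
print(json.dumps(tool_request))
```

In practice, the AI assistant's MCP client handles this exchange for you and picks tool names and arguments from the `tools/list` response.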

[Documentation](https://developer.kiteworks.com/mcp-landing-page.htm)

**Key Features:**

- File Management: Upload, download, read, rename, move, and delete files, or create new files from supplied content

- Folder Operations: Navigate folder hierarchies and create, rename, move, and delete folders

- Search: Find files and folders by name, path, content, or date range

- User Information: Access current user details and authentication status

- OAuth 2.1 Security: Authorization Code flow with PKCE
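
To show what PKCE adds to the Authorization Code flow, here is a minimal sketch of the client side using the standard `S256` challenge method from RFC 7636. The authorization URL, client ID, redirect URI, and helper names are hypothetical placeholders, not actual Kiteworks values.

```python
import base64
import hashlib
import secrets
from urllib.parse import urlencode

# Assumptions: placeholder values, not real Kiteworks endpoints or credentials.
AUTHORIZE_URL = "https://kiteworks.example.com/oauth/authorize"
CLIENT_ID = "example-client-id"
REDIRECT_URI = "http://127.0.0.1:8765/callback"


def b64url(data):
    """Base64url-encode bytes without padding, as PKCE requires."""
    return base64.urlsafe_b64encode(data).rstrip(b"=").decode("ascii")


def make_verifier():
    """Return a random 43-character code verifier built from 32 random bytes."""
    return b64url(secrets.token_bytes(32))


def make_challenge(verifier):
    """Derive the S256 challenge: BASE64URL(SHA256(verifier))."""
    return b64url(hashlib.sha256(verifier.encode("ascii")).digest())


def authorization_url(challenge, state):
    """Build the URL the user opens to sign in; it carries only the challenge."""
    query = urlencode({
        "response_type": "code",
        "client_id": CLIENT_ID,
        "redirect_uri": REDIRECT_URI,
        "state": state,
        "code_challenge": challenge,
        "code_challenge_method": "S256",
    })
    return f"{AUTHORIZE_URL}?{query}"


def token_request_body(code, verifier):
    """Build the form fields for exchanging the code; this reveals the verifier."""
    return {
        "grant_type": "authorization_code",
        "code": code,
        "redirect_uri": REDIRECT_URI,
        "client_id": CLIENT_ID,
        "code_verifier": verifier,
    }


verifier = make_verifier()
url = authorization_url(make_challenge(verifier), secrets.token_urlsafe(16))
print(url)
```

The authorization server hashes the verifier sent in the token request and compares it with the earlier challenge, so an intercepted authorization code cannot be redeemed without the verifier.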
