KitScout

Let AI look beyond the question. Before you build something new, KitScout researches first, weighs every route (including not building at all), and asks you only for what you alone know. It finds and verifies the right MCP server, skill or plugin for each step and, on request, checks the agent tools you already have.

What’s included

  • Kitscout: Connects to mcp.kitscout.dev
  • before-you-build: Use before writing code when the user asks to build or automate something new - an app, program, bot, script, pipeline or integration ("make a program that...", "how do I automate...", "where do I sta…
  • check-my-stack: Check the user's installed agent tools (MCP servers and Claude Code plugins) - which fail to connect on this machine, or are archived, deprecated, renamed, abandoned or down - and suggest replacements…
  • find-agent-tools: Use when the user asks which tool, MCP server, Agent Skill or Claude Code plugin to use for a product or task, wants to connect an app to their agent, or is about to install a tool found on the web ("…
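
The kind of triage check-my-stack describes can be pictured with a minimal sketch. It is not KitScout's own code: InstalledTool, Finding, check_stack and the sample tool names are hypothetical, and the sketch assumes the connection result, upstream status and candidate replacement for each tool have already been gathered. Only the failure categories come from the skill description.

```python
from dataclasses import dataclass
from typing import List, Optional

# Upstream states listed in the check-my-stack description.
PROBLEM_STATUSES = {"archived", "deprecated", "renamed", "abandoned", "down"}


@dataclass(frozen=True)
class InstalledTool:
    """Hypothetical record for one MCP server or Claude Code plugin."""
    name: str
    connects: bool                     # assumed: result of a local connection test
    upstream_status: str               # assumed: e.g. "active" or "archived"
    replacement: Optional[str] = None  # assumed: found by an earlier lookup


@dataclass(frozen=True)
class Finding:
    """Hypothetical report entry for a tool that needs attention."""
    name: str
    reasons: List[str]
    suggestion: Optional[str]


def check_stack(tools: List[InstalledTool]) -> List[Finding]:
    """Return one finding per unhealthy tool; healthy tools are skipped."""
    findings = []
    for tool in tools:
        reasons = []
        # Local problem: the tool does not connect on this machine.
        if not tool.connects:
            reasons.append("fails to connect")
        # Upstream problem: checked even when the tool still connects.
        if tool.upstream_status in PROBLEM_STATUSES:
            reasons.append(tool.upstream_status)
        if reasons:
            findings.append(Finding(tool.name, reasons, tool.replacement))
    return findings


if __name__ == "__main__":
    # Hypothetical tool names, for illustration only.
    sample = [
        InstalledTool("example-healthy", True, "active"),
        InstalledTool("example-old", True, "archived", "example-new"),
        InstalledTool("example-broken", False, "down"),
    ]
    for finding in check_stack(sample):
        print(finding.name, finding.reasons, finding.suggestion)
```

Keeping the local check separate from the upstream check matters because a tool can still connect today while its project is already archived or deprecated.
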

Atlassian

Auto-connect

Search, read and update Jira, Confluence, Bitbucket, Loom and other Atlassian apps with your existing Atlassian permissions.

Superpowers

Core skills library for Claude Code: TDD, debugging, collaboration patterns, and proven techniques

Supabase

Auto-connect

Manage databases, authentication, and storage

Vercel

Auto-connect

Analyze, debug, and manage projects and deployments

Linear

Auto-connect

Manage issues, projects & team workflows in Linear

Context7

Up-to-date docs for LLMs and AI code editors
