Kiwi.com

Search flights in Claude

Brings flight search directly into Claude. The Kiwi connector supports one-way and round-trip searches, flexible dates, multiple passengers, and all cabin classes. Works with Claude and Claude Desktop.

Tools

  • search-flight
  • feedback-to-devs

Only use plugins from developers you trust. Anthropic does not control which tools developers make available and cannot verify that they will work as intended or that they won’t change.

Booking.com

Find hotels, homes and more

By Booking BV

Expedia

Plan travel: search flights and hotels with real-time prices and maps

By Expedia Group

AccuWeather®

Hyper-local forecasts & alerts

By AccuWeather Inc.

lastminute.com

Search, compare and book flights, hotels and dynamic packages (flight + hotel) across global airlines and hotel suppliers.

By lastminute.com

SlickTrip

Search flights, hotels and seats, then get alerted the moment a price drops.

By SlickTrip

Trivago

Use trivago's powerful metasearch to find your ideal hotel and compare prices from multiple providers.

By trivago
