Klaviyo

Report, strategize & create with real-time Klaviyo data

Chat directly with Klaviyo to report, strategize, and launch faster. Ask for performance summaries, content and copy, optimization opportunities, and profile insights. The AI responds with the full context of your Klaviyo data.

Tools

  • get_account_details
  • get_campaigns
  • get_campaign
  • create_campaign
  • assign_template_to_campaign_message
  • get_catalog_items
  • get_events
  • get_metrics
  • get_metric
  • query_metric_aggregates
  • get_flows
  • get_flow
  • get_lists
  • get_list
  • get_segments
  • get_segment
  • upload_image_from_url
  • get_profiles
  • get_profile
  • create_profile
  • update_profile
  • subscribe_profile_to_marketing
  • unsubscribe_profile_from_marketing
  • get_campaign_report
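
The list above mixes tools that appear to only read data with tools that appear to change it. Here is a minimal sketch that separates the two, assuming the name prefix reflects behavior (get_ and query_ read, everything else writes). The listing does not confirm that rule, and READ_PREFIXES and split_by_effect are hypothetical names, not part of the plugin.

```python
# Tool names copied from the Klaviyo listing.
TOOLS = [
    "get_account_details", "get_campaigns", "get_campaign", "create_campaign",
    "assign_template_to_campaign_message", "get_catalog_items", "get_events",
    "get_metrics", "get_metric", "query_metric_aggregates", "get_flows",
    "get_flow", "get_lists", "get_list", "get_segments", "get_segment",
    "upload_image_from_url", "get_profiles", "get_profile", "create_profile",
    "update_profile", "subscribe_profile_to_marketing",
    "unsubscribe_profile_from_marketing", "get_campaign_report",
]

# Assumption: these prefixes mark read-only tools (inferred from names only).
READ_PREFIXES = ("get_", "query_")


def split_by_effect(tools):
    """Hypothetical helper: return (reads, writes), preserving input order."""
    reads = [name for name in tools if name.startswith(READ_PREFIXES)]
    # Any name without a read prefix is treated as state-changing.
    writes = [name for name in tools if not name.startswith(READ_PREFIXES)]
    return reads, writes


reads, writes = split_by_effect(TOOLS)
print(len(reads), len(writes))  # prints: 17 7
```

Treating unrecognized prefixes as writes is the cautious default: an unfamiliar tool lands in the group that deserves a closer look.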

Only use plugins from developers you trust. Anthropic does not control which tools developers make available and cannot verify that they will work as intended or that they won’t change.
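
Because a plugin's tools may change, one option is to compare the names you reviewed earlier with the names offered now. Here is a minimal sketch, assuming you already have both sets of names. diff_tools and hypothetical_new_tool are invented for illustration, and the sample change does not describe a real Klaviyo update.

```python
def diff_tools(reviewed, current):
    """Hypothetical helper: report tool names added or removed since review."""
    reviewed_set, current_set = set(reviewed), set(current)
    return {
        "added": sorted(current_set - reviewed_set),    # new since the review
        "removed": sorted(reviewed_set - current_set),  # no longer offered
    }


# A small subset of the listed Klaviyo tool names, used as the snapshot.
reviewed = ["get_profiles", "get_profile", "create_profile"]
# Assumption: made-up later state; hypothetical_new_tool is not a real tool.
current = ["get_profiles", "get_profile", "hypothetical_new_tool"]

changes = diff_tools(reviewed, current)
print(changes)
# prints: {'added': ['hypothetical_new_tool'], 'removed': ['create_profile']}
```

This compares names only, so it would miss a tool whose behavior changed while its name stayed the same.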

Gmail

Draft replies, summarize threads, and search your inbox

By Google

Microsoft 365

Access SharePoint, OneDrive, Outlook, and Teams directly in Claude

By Anthropic

Slack

Auto-connect

Send messages, create canvases, and fetch Slack data

By Slack

Shopify

Build, manage, and analyze your Shopify store

By Shopify

HubSpot

Auto-connect

CRM context for every answer, insight, and action

By HubSpot

Metricool Social Media Management

Schedule posts, analyze, and manage social media with AI

By Metricool