Klaviyo Skills – Automations.app

12 Klaviyo skills for ecommerce flows, audiences, consent, email and SMS, signup forms, campaign testing, reporting, deliverability, and read-only API planning.

What’s included

  • klaviyo-ab-testing: Design and interpret Klaviyo campaign, flow, or form tests with a clear hypothesis and decision rule.
  • klaviyo-account-audit: Audit a Klaviyo account using sanitized settings and aggregate reports; prioritize flow, consent, deliverability, and reporting fixes.
  • klaviyo-api-readonly: Design or review authorized, read-only Klaviyo data access using current API revisions, minimal scopes, cursor pagination, and rate limits.
  • klaviyo-campaign-drafts: Draft a Klaviyo email campaign or newsletter with copy, targeting, exclusions, dynamic fallbacks, and pre-send QA.
  • klaviyo-deliverability: Diagnose changes in Klaviyo email delivery and engagement using redacted reports, branded sending-domain status, and suppression and complaint signals.
  • klaviyo-email-and-sms-coordination: Plan coordinated Klaviyo email and SMS touches without treating the two channels' permissions or frequency controls as interchangeable.
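
To illustrate the kind of decision rule klaviyo-ab-testing refers to, here is a minimal sketch using a pooled two-proportion z-test. The choice of test, the `decide` function, the `alpha` and `min_lift` thresholds, and the counts are all illustrative assumptions, not the skill's actual method or real campaign data.

```python
import math


def decide(conv_a, n_a, conv_b, n_b, alpha=0.05, min_lift=0.005):
    """Hypothetical rule: return "A", "B", or "inconclusive".

    Assumption: alpha, min_lift, and sample sizes are fixed before sending.
    """
    rate_a, rate_b = conv_a / n_a, conv_b / n_b
    # Pooled rate under the null hypothesis that both variants convert equally.
    pooled = (conv_a + conv_b) / (n_a + n_b)
    std_err = math.sqrt(pooled * (1 - pooled) * (1 / n_a + 1 / n_b))
    if std_err == 0:  # Nobody (or everybody) converted: nothing to compare.
        return "inconclusive"
    z = (rate_b - rate_a) / std_err
    # Two-sided p-value from the standard normal distribution.
    p_value = math.erfc(abs(z) / math.sqrt(2))
    # Require both statistical significance and a difference worth acting on.
    if p_value >= alpha or abs(rate_b - rate_a) < min_lift:
        return "inconclusive"
    return "B" if rate_b > rate_a else "A"


# Made-up counts: 2.0% vs. 2.6% conversion on 10,000 recipients each.
print(decide(200, 10_000, 260, 10_000))  # B
```

Fixing the thresholds before the send keeps the rule from being adjusted to fit the result.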
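
The cursor pagination and rate-limit handling that klaviyo-api-readonly mentions might look like this minimal sketch. It assumes a JSON:API-style body (`data` plus `links.next`) and HTTP 429 responses with a `Retry-After` value in seconds; check both against the current API revision. `read_all`, `fetch`, and the page names are hypothetical, not part of the skill or of a Klaviyo SDK.

```python
import time


def read_all(fetch, url, max_retries=5, sleep=time.sleep):
    """Hypothetical helper: yield every record by following cursor links.

    Assumption: fetch(url) issues a GET with a read-only key and returns
    (status, headers, body).
    """
    while url:
        for attempt in range(max_retries + 1):
            status, headers, body = fetch(url)
            if status != 429:
                break
            if attempt == max_retries:
                raise RuntimeError("still rate limited after retries")
            # Prefer the server's delay; otherwise back off exponentially.
            sleep(float(headers.get("Retry-After", 2 ** attempt)))
        if status != 200:
            raise RuntimeError(f"unexpected status {status}")
        yield from body.get("data", [])
        # A missing or null next link marks the last page.
        url = body.get("links", {}).get("next")


# Canned responses stand in for the network: one 429, then two pages.
responses = iter([
    (429, {"Retry-After": "1"}, {}),
    (200, {}, {"data": [1, 2], "links": {"next": "page-2"}}),
    (200, {}, {"data": [3], "links": {"next": None}}),
])
waits = []
records = list(read_all(lambda _: next(responses), "page-1", sleep=waits.append))
print(records, waits)  # [1, 2, 3] [1.0]
```

Passing in `fetch` keeps credentials, scopes, and the API revision out of the paging logic, so that logic can be reviewed without live account access.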

Small Business

Pre-built workflows to help you run and grow your small business. Supports most of the tools you already use. You approve every step that touches money or customers. Install it, then ask Claude to help you get onboarded.

Shopify

Build, manage, and analyze your Shopify store

Gmail

Draft replies, summarize threads, and search your inbox

Microsoft 365

Access SharePoint, OneDrive, Outlook, and Teams directly in Claude

Slack

Auto-connect

Send messages, create canvases, and fetch Slack data

HubSpot

Auto-connect

CRM context for every answer, insight, and action
