Klue
Anthropic verified
Competitive research for Klue: grounded seller guidance on competitors, positioning, objections, win/loss, buyer feedback, and deals, with a connection to Klue's MCP server.
- Made by Klue
Other plugins
Frontend Design
Anthropic verified
Frontend design skill for UI/UX implementation.
Superpowers
Anthropic verified
Core skills library for Claude Code: test-driven development (TDD), debugging, collaboration patterns, and proven techniques.
Code Review
Anthropic verified
Automated code review for pull requests using multiple specialized agents with confidence-based scoring.
Context7
Anthropic verified
Upstash Context7 MCP server for up-to-date documentation lookup. Connects to Context7's hosted remote MCP server (https://mcp.context7.com/mcp) to pull version-specific documentation and code examples directly from source repositories into your LLM context. No local Node.js or npx is required. Authenticate with Context7 when prompted.
Code Simplifier
Anthropic verified
Agent that simplifies and refines code for clarity, consistency, and maintainability while preserving functionality.
Playwright
Anthropic verified
Browser automation and end-to-end testing MCP server by Microsoft. Enables Claude to interact with web pages, take screenshots, fill forms, click elements, and perform automated browser testing workflows.
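To illustrate why the Context7 entry needs no local Node.js or npx, here is a minimal sketch of a client configuration for a hosted MCP server. Only the URL comes from the listing. The mcpServers/type/url layout, the server name "context7", and the helper remote_mcp_entry are assumptions for illustration, not the plugin's actual configuration.

```python
import json


def remote_mcp_entry(name: str, url: str) -> dict:
    """Hypothetical helper: describe one remote MCP server by its URL."""
    # Assumption: the client reads an "mcpServers" map whose entries
    # can name an HTTP transport and an endpoint URL.
    return {"mcpServers": {name: {"type": "http", "url": url}}}


# The URL is from the Context7 listing; the name "context7" is assumed.
config = remote_mcp_entry("context7", "https://mcp.context7.com/mcp")

# Serialize to JSON so it could be pasted into a client config file.
config_json = json.dumps(config, indent=2)
print(config_json)
```

The entry holds an endpoint rather than a command to launch, so the client has no local server process to start. No credentials appear in the sketch because the listing says to authenticate with Context7 when prompted.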