Klue

Access competitive intelligence, win-loss data, and deal support

Connect Klue to Claude to get instant, cited answers based on trusted competitive intelligence and win-loss data.

With Klue’s Model Context Protocol (MCP) server, sellers get real-time, cited answers on positioning, objections, and next steps for their in-flight deals. Product marketing managers (PMMs) can analyze win-loss patterns and competitive signals, research the voice of the buyer, and update content in Klue directly from Claude.

Tools

  • klue-cards_extract_cards
  • klue-cards_extract_battlecards
  • klue-cards_create_card
  • klue-cards_update_card
  • klue-cards_delete_cards
  • klue-cards_create_battlecard
  • klue-cards_update_battlecard
  • klue-cards_delete_battlecards
  • klue-content_search_win_loss_transcripts
  • klue-content_list_win_loss_transcripts
  • klue-content_get_win_loss_transcript
  • klue-content_search_win_loss_reports
  • klue-content_list_win_loss_reports
  • klue-content_get_win_loss_report
  • klue-answers_match-smart-answers
  • klue-cards_search
  • klue-cards_fetch
  • deals_find-opportunities
  • deals_get-buyer-requirements
  • deals_get-competitors
  • deals_get-recent-deal-tips
  • deals_get-deal-tip
  • klue-content_report_data_gap
  • klue-content_search_klue_content
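
To show how these tools might be invoked for an in-flight deal, here is a minimal sketch that builds MCP `tools/call` requests as JSON-RPC 2.0 messages. The tool names come from the list above. The `build_tool_call` helper is the example’s own, and the arguments are left empty, since this page does not publish Klue’s input schemas.

```python
import json


def build_tool_call(request_id: int, name: str, arguments: dict) -> str:
    """Example helper: serialize one MCP tools/call request."""
    return json.dumps({
        "jsonrpc": "2.0",
        "id": request_id,
        "method": "tools/call",
        "params": {"name": name, "arguments": arguments},
    })


# Arguments are left empty: fill them in from each tool's input schema.
steps = [
    ("deals_find-opportunities", {}),
    ("deals_get-competitors", {}),
    ("klue-cards_search", {}),
]

# Give each request a unique id so responses can be matched to it.
messages = [
    build_tool_call(i, name, args)
    for i, (name, args) in enumerate(steps, start=1)
]

for message in messages:
    print(message)
```

The sketch only builds the messages; it does not send them. A real client would read each tool’s input schema from the server’s `tools/list` response and fill in the arguments from it.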

Only use plugins from developers you trust. Anthropic does not control which tools developers make available and cannot verify that they will work as intended or that they won’t change.
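
Because the available tools can change, one possible safeguard is to compare the tools a server currently advertises against a previously approved set and flag the ones that appear to modify data. This is a rough sketch, not a Klue or Anthropic feature. The helper names, the verb list, and the sample sets are assumptions, and it guesses behavior from the verb after the first underscore in each name.

```python
# ASSUMPTION: these leading verbs indicate a tool that writes data.
WRITE_VERBS = {"create", "update", "delete", "report"}


def looks_like_write(name: str) -> bool:
    """Hypothetical helper: check the verb after the first underscore."""
    _, _, action = name.partition("_")
    verb = action.replace("-", "_").split("_")[0]
    return verb in WRITE_VERBS


def review_tools(approved: set, advertised: set) -> dict:
    """Hypothetical helper: list added, removed, and write-like tools."""
    return {
        "added": sorted(advertised - approved),
        "removed": sorted(approved - advertised),
        "writes": sorted(n for n in advertised if looks_like_write(n)),
    }


# Illustrative sets built from names in the tool list.
approved = {"klue-cards_search", "deals_get-deal-tip"}
advertised = {"klue-cards_search", "klue-cards_delete_cards"}

result = review_tools(approved, advertised)
print(result)
```

A name is only a hint about what a tool does, so a check like this can prompt a manual review but cannot replace one.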
