Knock

Skills and MCP tools for building notifications with Knock

What’s included

  • Knock: Connects to mcp.knock.app

  • knock-cli: Guidelines for working with the Knock CLI to manage workflows, templates, and other notification resources in a Knock project.
  • knock-in-app-ui: Guidance for implementing Knock in-app UI in a web app, with a focus on setting up, rendering, and debugging Knock guides in React.
  • knock-lifecycle-opportunities: Scan a product codebase for activation, engagement, and retention moments and recommend lifecycle messaging opportunities. Use when finding onboarding, churn, trial, or habit-forming notification cand…
  • knock-migrate-to-knock: Investigate existing messaging infrastructure in a codebase and recommend how it maps to Knock. Use when migrating from Braze, Courier, Customer.io, Iterable, SendGrid, or custom notification code, or…
  • knock-notification-best-practices: Comprehensive guidelines for designing, writing, and implementing effective notification systems across email, push, SMS, in-app, and chat channels.
  • knock-product-messaging-strategy: Design a cross-channel product messaging system that drives activation, engagement, and retention while controlling fatigue. Use when planning lifecycle messaging, auditing notification strategy, prio…
  • knock-setup: Connect Knock to your coding agent, discover and build notification workflows, and recommend how to trigger them from your application.

Supabase

Auto-connect

Manage databases, authentication, and storage

Lovable

Auto-connect

Build, iterate, inspect, and deploy Lovable apps

Figma

Auto-connect

Generate diagrams and better code from Figma context

Superpowers

Core skills library for Claude Code: TDD, debugging, collaboration patterns, and proven techniques

Vercel

Auto-connect

Analyze, debug, and manage projects and deployments

Cloudflare

Build websites and applications, and manage your Cloudflare account
