Knowledge Catalog

Connect to Knowledge Catalog to discover, manage, monitor, and govern data and AI artifacts across your data platform

  • Installs: 619

Other plugins

Frontend Design

Frontend design skill for UI/UX implementation

Superpowers

Core skills library for Claude Code: TDD, debugging, collaboration patterns, and proven techniques

Code Review

Automated code review for pull requests using multiple specialized agents with confidence-based scoring

Context7

Upstash Context7 MCP server for up-to-date documentation lookup. Connects to Context7's hosted remote MCP server (https://mcp.context7.com/mcp) to pull version-specific documentation and code examples directly from source repositories into your LLM context. No local Node.js or npx is required. Authenticate with Context7 when prompted.
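
To show why a hosted server needs no local runtime, here is a minimal sketch that builds a client config entry for it. Only the URL comes from the plugin description. The helper `remote_server_entry`, the server name `context7`, and the keys `mcpServers`, `type`, and `url` are assumptions, and this is not necessarily the plugin's actual configuration.

```python
import json

# Endpoint taken from the plugin description.
CONTEXT7_URL = "https://mcp.context7.com/mcp"


def remote_server_entry(name: str, url: str) -> dict:
    """Hypothetical helper: describe a remote MCP server by URL only."""
    # Assumption: the client accepts the keys "mcpServers", "type", and "url".
    # There is no launch command, so no local process has to be started.
    return {"mcpServers": {name: {"type": "http", "url": url}}}


# Assumption: "context7" is an arbitrary label chosen for this sketch.
config = remote_server_entry("context7", CONTEXT7_URL)
print(json.dumps(config, indent=2))
```

The entry holds no credentials, on the assumption that authentication happens interactively when Context7 prompts for it.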

Code Simplifier

Agent that simplifies and refines code for clarity, consistency, and maintainability while preserving functionality

Playwright

Browser automation and end-to-end testing MCP server by Microsoft. Enables Claude to interact with web pages, take screenshots, fill forms, click elements, and perform automated browser testing workflows.