What’s included

  • koalafix: The team's shared memory in KoalaFix, holding facts, decisions, conventions and who is working on what, each with who checked it and when. Use it before acting on, or answering a question about, the u…
  • start: Connects KoalaFix and shows what it does, in about a minute. Use when the user has just added or installed KoalaFix, asks how to start, set up, connect or sign in to KoalaFix, asks whether KoalaFix is…

Atlassian

Auto-connect

Search, read and update Jira, Confluence, Bitbucket, Loom and other Atlassian apps with your existing Atlassian permissions.

Linear

Auto-connect

Manage issues, projects, and team workflows in Linear.

Wispr Flow

Auto-connect

Your meetings, notes, and tasks from Wispr Flow, now available as native context for Claude.

Notion

Auto-connect

Connect your Notion workspace to search it, update it, and power workflows across tools.

Superpowers

Core skills library for Claude Code: test-driven development (TDD), debugging, collaboration patterns, and proven techniques.

Supabase

Auto-connect

Manage databases, authentication, and storage in Supabase.
