KoalaFix

One memory for every AI tool on your team. Facts show who checked them and when, and agents can see who is working on what.

KoalaFix is one shared memory for a software team that uses more than one AI tool. Claude, Claude Code and the other AI assistants your team uses connect to the same hosted server over MCP, so a note saved from one assistant can be recalled from another.

Ten tools (the last item covers two, one to search and one to read):

- Recall memory. Ask what your team already knows. You get a verdict first, then the facts, notes and teammates' work.

- Remember a note. Record a team decision, rule or fact under a name. Earlier values stay in its history.

- Verify a fact. Mark that a fact's source still holds, or record the new value.

- Track work. Claim a task, see overlapping work, then finish the task or hand it to a teammate.

- List open items. See what is waiting on you or the team, who owns it and how it closes.

- Settle an item. Retire a note, dismiss an item, undo, resolve a disagreement, or erase a note for good.

- Share to the team. Copy one of your private notes to the team when you ask.

- Save a new note. Keep a private note that only you can see (though a full export of your organisation includes it).

- Search and read help pages. Answer "how do I..." questions from KoalaFix's own docs.
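
The way remembering and verifying fit together can be sketched with a small in-memory model. This is not KoalaFix's code: the `Fact` fields, the function signatures and the sample values are all assumptions.

```python
from dataclasses import dataclass, field
from datetime import date
from typing import Optional


@dataclass
class Fact:
    # Hypothetical record layout.
    value: str
    history: list = field(default_factory=list)  # earlier values, oldest first
    checked_by: Optional[str] = None
    checked_on: Optional[date] = None


facts = {}


def remember(name: str, value: str) -> None:
    """Store a value under a name and keep any earlier value in history."""
    fact = facts.get(name)
    if fact is None:
        facts[name] = Fact(value)
    elif fact.value != value:
        fact.history.append(fact.value)
        fact.value = value


def verify(name: str, who: str, on: date, new_value: Optional[str] = None) -> None:
    """Record who checked the fact and when, optionally with a new value."""
    if new_value is not None:
        remember(name, new_value)
    facts[name].checked_by = who
    facts[name].checked_on = on


remember("deploy-branch", "main")
verify("deploy-branch", "ana", date(2025, 1, 10), new_value="release")
print(facts["deploy-branch"])
```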

When two people save different values under the same name, the value with more standing wins; a tie opens a dispute for a person to settle.

KoalaFix keeps three kinds of data: what you and your agents save; the topic of any team search that found nothing (secrets removed), for 14 days; and a record of which facts each person was shown, for 90 days. The server receives only what Claude sends in a tool call, and it refuses notes that look like secrets or keys.
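
The two retention windows can be read as a simple lookup, sketched here. The 14 and 90 day figures come from the listing. The record names are assumptions.

```python
from datetime import date, timedelta

# Hypothetical record names mapped to the stated retention windows.
RETENTION = {
    "empty_search_topic": timedelta(days=14),
    "facts_shown": timedelta(days=90),
}


def is_expired(kind: str, created: date, today: date) -> bool:
    """Return True once a record is older than its retention window."""
    window = RETENTION[kind]
    return today - created > window


created, today = date(2025, 1, 1), date(2025, 1, 20)  # 19 days apart
print(is_expired("empty_search_topic", created, today))  # True
print(is_expired("facts_shown", created, today))  # False
```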

Recall does not edit saved facts or notes; it logs what was read, extends your own work leases and can flag repeated unanswered team searches. KoalaFix does not fetch memory exports from other services. If you paste an export from another assistant, it is saved as a private note: search your private memory to find it, retire it to hide it, or erase the original to delete it along with any team copies.
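
The difference between retiring and erasing can be sketched with a toy store that links each team copy to the private note it came from. The `Note` fields and the function signatures are assumptions, not KoalaFix's API.

```python
from dataclasses import dataclass
from itertools import count
from typing import Optional


@dataclass
class Note:
    # Hypothetical record layout.
    text: str
    scope: str  # "private" or "team"
    origin: Optional[int] = None  # id of the private note a team copy came from
    retired: bool = False


notes = {}
ids = count(1)


def save(text: str) -> int:
    """Store a private note and return its id."""
    note_id = next(ids)
    notes[note_id] = Note(text, "private")
    return note_id


def share(note_id: int) -> int:
    """Copy a private note to the team, linked back to the original."""
    copy_id = next(ids)
    notes[copy_id] = Note(notes[note_id].text, "team", origin=note_id)
    return copy_id


def retire(note_id: int) -> None:
    """Hide a note but keep it stored."""
    notes[note_id].retired = True


def erase(note_id: int) -> None:
    """Delete the original and every team copy made from it."""
    doomed = [k for k, n in notes.items() if k == note_id or n.origin == note_id]
    for key in doomed:
        del notes[key]


original = save("pasted memory export")
share(original)
retire(original)
after_retire = len(notes)
erase(original)
after_erase = len(notes)
print(after_retire, after_erase)  # 2 0
```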

Built for software teams of 3 to 15 people. Questions: support@koalafix.com

Tools

  • docs_read
  • docs_search
  • open
  • recall
  • remember
  • save
  • settle
  • share
  • verify
  • work

Only use plugins from developers you trust. Anthropic does not control which tools developers make available and cannot verify that they will work as intended or that they won’t change.
