Kolena
Anthropic verified
Run documents through your Kolena Agents from a conversation, follow processing, and read the results, using your own Kolena sign-in and permissions.
- Made by Kolena
Other plugins
Frontend Design
Anthropic verified
Frontend design skill for UI/UX implementation.
Superpowers
Anthropic verified
Core skills library for Claude Code: TDD, debugging, collaboration patterns, and proven techniques.
Code Review
Anthropic verified
Automated code review for pull requests using multiple specialized agents with confidence-based scoring.
Context7
Anthropic verified
Upstash Context7 MCP server for up-to-date documentation lookup. Connects to Context7's hosted remote MCP server (https://mcp.context7.com/mcp) to pull version-specific documentation and code examples directly from source repositories into your LLM context. No local Node.js or npx is required. Authenticate with Context7 when prompted.
Code Simplifier
Anthropic verified
Agent that simplifies and refines code for clarity, consistency, and maintainability while preserving functionality.
Playwright
Anthropic verified
Browser automation and end-to-end testing MCP server by Microsoft. Enables Claude to interact with web pages, take screenshots, fill forms, click elements, and perform automated browser testing workflows.