Kolena

Codify document workflows. Run them on everything. Act on what they find.

From inside Claude, turn your team's recurring document review into a Kolena Agent. Go beyond reading one file at a time: describe the fields, the checks, and the judgment calls in natural language, and Kolena codifies them into an Agent that applies the same rules to every lease, invoice, or filing that arrives afterwards. Then ask questions like "Which invoices weren't approved last week, and why?" and get the answer the workflow exists to produce: the exceptions to chase, the renewal dates, the figures that feed your model, each traced to the page it came from.
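
To make the idea concrete, here is a minimal sketch of what codified rules might look like once fields have been extracted: the same checks run on every invoice, and each exception keeps its source page. It is not Kolena's API or implementation. The Invoice type, the field names, the two checks, the 10,000 limit, the find_exceptions helper, and the sample invoices are all hypothetical, and simple predicates stand in for rules you would describe in natural language.

```python
from dataclasses import dataclass
from datetime import date
from typing import Any, Dict, List, Tuple


@dataclass
class Invoice:
    """Hypothetical extraction result; not a Kolena type."""
    number: str
    received: date
    # Maps each field name to (extracted value, source page).
    fields: Dict[str, Tuple[Any, int]]


# Hypothetical checks: (field, predicate that must hold, reason on failure).
CHECKS = [
    ("amount", lambda v: v <= 10_000, "amount exceeds approval limit"),
    ("po_number", lambda v: bool(v), "missing purchase order number"),
]


def find_exceptions(
    invoices: List[Invoice], start: date, end: date
) -> List[Tuple[str, str, int]]:
    """Hypothetical helper: return (invoice, reason, page) per failed check."""
    found = []
    for invoice in invoices:
        # Skip invoices received outside the inclusive date window.
        if not start <= invoice.received <= end:
            continue
        for field, passes, reason in CHECKS:
            value, page = invoice.fields[field]
            if not passes(value):
                found.append((invoice.number, reason, page))
    return found


# Made-up sample data for illustration only.
invoices = [
    Invoice("INV-1", date(2024, 5, 7), {"amount": (480, 1), "po_number": ("PO-77", 1)}),
    Invoice("INV-2", date(2024, 5, 9), {"amount": (12_500, 2), "po_number": ("", 1)}),
    Invoice("INV-3", date(2024, 4, 29), {"amount": (20_000, 1), "po_number": ("PO-12", 1)}),
]

exceptions = find_exceptions(invoices, date(2024, 5, 6), date(2024, 5, 12))
for number, reason, page in exceptions:
    print(f"{number}: {reason} (page {page})")
# INV-2: amount exceeds approval limit (page 2)
# INV-2: missing purchase order number (page 1)
```

Storing the page alongside each value is what lets every reported exception point back to its source.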

Tools

  • kolena_create_agent
  • kolena_create_folder
  • kolena_create_prompt
  • kolena_create_upload_target
  • kolena_delete_prompt
  • kolena_download_run_documents
  • kolena_get_agent
  • kolena_get_billing_summary
  • kolena_get_run
  • kolena_list_accounts
  • kolena_list_agents
  • kolena_list_folders
  • kolena_list_run_results
  • kolena_list_runs
  • kolena_list_usage_records
  • kolena_list_workspaces
  • kolena_run_prompts
  • kolena_update_agent
  • kolena_update_folder
  • kolena_update_prompt

Only use plugins from developers you trust. Anthropic does not control which tools developers make available and cannot verify that they will work as intended or that they won’t change.

Other plugins

Notion

Auto-connect

Connect your Notion workspace to search and update content and power workflows across tools.

Atlassian

Auto-connect

Search, read, and update Jira, Confluence, Bitbucket, Loom, and other Atlassian apps with your existing Atlassian permissions.

Supabase

Auto-connect

Manage databases, authentication, and storage.

Linear

Auto-connect

Manage issues, projects, and team workflows in Linear.

Small Business

Pre-built workflows to help you run and grow your small business. Supports most of the tools you already use. You approve every step that touches money or customers. Install it, then ask Claude to help you get onboarded.

Cloudflare

Build websites and applications, and manage your Cloudflare account.
