Kombai
Anthropic verified
Design and build user interfaces with the installed Kombai desktop app from Claude Code.
Other plugins
Frontend Design
Anthropic verified
Frontend design skill for UI/UX implementation.
Superpowers
Anthropic verified
Core skills library for Claude Code: test-driven development (TDD), debugging, collaboration patterns, and proven techniques.
Code Review
Anthropic verified
Automated code review for pull requests using multiple specialized agents with confidence-based scoring.
Context7
Anthropic verified
Upstash Context7 MCP server for up-to-date documentation lookup. Connects to Context7's hosted remote MCP server (https://mcp.context7.com/mcp) to pull version-specific documentation and code examples directly from source repositories into your LLM context. No local Node.js or npx is required. Authenticate with Context7 when prompted.
Code Simplifier
Anthropic verified
Agent that simplifies and refines code for clarity, consistency, and maintainability while preserving functionality.
Playwright
Anthropic verified
Browser automation and end-to-end testing MCP server by Microsoft. Enables Claude to interact with web pages, take screenshots, fill forms, click elements, and perform automated browser testing workflows.
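
The Context7 entry above describes a hosted remote MCP server that needs no local Node.js or npx. The minimal sketch below shows what a client configuration for such a server might look like. Only the URL comes from the listing; the helper `remote_mcp_config`, the server name "context7", and the keys "mcpServers", "type", and "url" are assumptions for illustration and may differ from the plugin's actual configuration.

```python
import json


def remote_mcp_config(name: str, url: str) -> dict:
    """Hypothetical helper: build a config entry for a remote MCP server."""
    # Assumed schema: the "mcpServers", "type", and "url" keys are illustrative.
    # The entry holds only an endpoint, with no local command to launch.
    return {"mcpServers": {name: {"type": "http", "url": url}}}


# The URL comes from the listing; the name "context7" is an assumed label.
config = remote_mcp_config("context7", "https://mcp.context7.com/mcp")
print(json.dumps(config, indent=2))
```

The sketch stores no credentials, since the listing says authentication happens when Context7 prompts for it.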