Kotlin LSP

Kotlin language server for Claude Code, providing code intelligence, refactoring, and analysis.

  • Installs: 24,127

The Kotlin LSP plugin connects Claude Code to JetBrains' official Kotlin Language Server. Built on IntelliJ IDEA technology, the server provides IDE-quality code intelligence for Kotlin source files (.kt) and Kotlin script files (.kts).

Key features include semantic highlighting, code completion, on-the-fly diagnostics, navigation to Kotlin and Java sources, code actions (quick fixes and inspections), import organization, rename refactoring, and documentation on hover. The plugin is optimized for JVM-only Kotlin projects built with Gradle.
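To get a rough idea of whether a project fits the JVM-only Gradle profile, you could inspect its root build script. This is a minimal sketch and not part of the plugin: the classify_gradle_build helper and its output labels are hypothetical, and the text match assumes Gradle plugins are declared by ID in the root build file.

```shell
#!/bin/sh
# Hypothetical helper: guess the project type from its root Gradle build file.
# Assumption: plugins are declared by ID in build.gradle.kts or build.gradle.
classify_gradle_build() {
  for file in "$1/build.gradle.kts" "$1/build.gradle"; do
    [ -f "$file" ] || continue
    # Check multiplatform and Android first, since they rule out JVM-only.
    if grep -Eq 'multiplatform|com\.android' "$file"; then
      echo "not-jvm-only"
    elif grep -Eq 'kotlin\("jvm"\)|org\.jetbrains\.kotlin\.jvm' "$file"; then
      echo "jvm-only"
    else
      echo "unknown"
    fi
    return 0
  done
  # Neither build file exists in the given directory.
  echo "no-gradle-build"
}

# Inspect the current directory.
classify_gradle_build .
```

Builds that apply plugins through version-catalog aliases or only in subprojects may be misreported or come back as unknown, so treat the result as a hint.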

How to use: Install the Kotlin LSP CLI with Homebrew by running brew install JetBrains/utils/kotlin-lsp (requires Java 17 or later). Once the CLI is installed, the plugin activates automatically when you work with Kotlin files, providing code suggestions, error diagnostics, and refactoring as you develop.
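The two prerequisites (Java 17 or later and the CLI) can be checked with a short script. This is a minimal sketch: the java_major and java_ok helpers are hypothetical, and it assumes the Homebrew formula puts an executable named kotlin-lsp on your PATH.

```shell
#!/bin/sh
# Hypothetical helper: extract the major version from `java -version` output.
java_major() {
  version=$(printf '%s\n' "$1" | sed -n 's/.* version "\([^"]*\)".*/\1/p' | head -n 1)
  # Legacy releases report 1.x (for example 1.8.0), so drop the leading "1.".
  case "$version" in
    1.*) version=${version#1.} ;;
  esac
  # Keep only the leading digits.
  printf '%s\n' "${version%%[!0-9]*}"
}

# Hypothetical helper: succeed when the reported major version is 17 or later.
java_ok() {
  major=$(java_major "$1")
  [ -n "$major" ] && [ "$major" -ge 17 ]
}

# `java -version` writes to stderr, so redirect it to stdout for capture.
if java_ok "$(java -version 2>&1)"; then
  echo "Java 17+ found"
else
  echo "Java 17+ not found"
fi

# Assumption: the installed executable is named kotlin-lsp.
if command -v kotlin-lsp >/dev/null 2>&1; then
  echo "kotlin-lsp found"
else
  echo "kotlin-lsp not found; run: brew install JetBrains/utils/kotlin-lsp"
fi
```

The script only reports what it finds and installs nothing, so it is safe to run both before and after the Homebrew step.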

Other plugins

Frontend Design

Frontend design skill for UI/UX implementation

Superpowers

Core skills library for Claude Code: TDD, debugging, collaboration patterns, and proven techniques

Code Review

Automated code review for pull requests using multiple specialized agents with confidence-based scoring

Context7

Upstash Context7 MCP server for up-to-date documentation lookup. Connects to Context7's hosted remote MCP server (https://mcp.context7.com/mcp) to pull version-specific documentation and code examples directly from source repositories into your LLM context. No local Node.js or npx is required. Authenticate with Context7 when prompted.

Code Simplifier

Agent that simplifies and refines code for clarity, consistency, and maintainability while preserving functionality

Playwright

Browser automation and end-to-end testing MCP server by Microsoft. Enables Claude to interact with web pages, take screenshots, fill forms, click elements, and perform automated browser testing workflows.