Kotlin LSP

Real-time Kotlin code intelligence for Claude: instant diagnostics, go-to-definition, find-references, and type info via kotlin-language-server.

  • Developer tier: Verified (verified plugins come from developers whose identity Anthropic has verified)
  • Categories: Engineering, Code

What’s included

kotlin-lsp (Skill): Real-time Kotlin code intelligence via kotlin-language-server. Gives Claude instant error detection, go-to-definition, find-references, and type info for .kt and .kts files. Trigger on: "kotlin lsp",…
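
To make these features concrete, here is a minimal sketch of the Language Server Protocol (LSP) requests a client would typically send for them. It assumes the features map to the standard LSP methods textDocument/definition, textDocument/references, and textDocument/hover; the listing does not say how the plugin itself drives the server. The file URI, the Kotlin snippet, and the helpers frame and position_request are hypothetical.

```python
import json


def frame(message: dict) -> bytes:
    """Hypothetical helper: prefix a JSON-RPC message with the LSP Content-Length header."""
    body = json.dumps(message).encode("utf-8")
    # Content-Length counts bytes of the body; a blank line ends the header.
    return f"Content-Length: {len(body)}\r\n\r\n".encode("ascii") + body


def position_request(request_id: int, method: str, uri: str,
                     line: int, character: int, **extra) -> dict:
    """Hypothetical helper: build a request that points at one position in a file."""
    params = {
        "textDocument": {"uri": uri},
        # LSP lines and characters are zero-based.
        "position": {"line": line, "character": character},
        **extra,
    }
    return {"jsonrpc": "2.0", "id": request_id, "method": method, "params": params}


# Hypothetical file and contents, used only for illustration.
URI = "file:///project/src/Main.kt"
SOURCE = 'fun greet(name: String) = "Hello, $name"\n\nfun main() = println(greet("Kotlin"))\n'

# Locate the call to greet on the third line. The source is ASCII, so the
# string index equals the default LSP offset (UTF-16 code units).
line = 2
character = SOURCE.splitlines()[line].index("greet")

# Assumed mapping: go-to-definition, find-references, type info (hover).
requests = [
    position_request(1, "textDocument/definition", URI, line, character),
    position_request(2, "textDocument/references", URI, line, character,
                     context={"includeDeclaration": True}),
    position_request(3, "textDocument/hover", URI, line, character),
]

for request in requests:
    print(frame(request).decode("utf-8"))
```

A real session would first exchange initialize and initialized, then open the file with textDocument/didOpen. Error detection usually needs no request of its own: LSP servers commonly push errors to the client as textDocument/publishDiagnostics notifications.
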

Other plugins

Superpowers

Core skills library for Claude Code: TDD, debugging, collaboration patterns, and proven techniques

Supabase

Auto-connect

Manage databases, authentication, and storage

Playwright

Browser automation and end-to-end testing MCP server by Microsoft. Enables Claude to interact with web pages, take screenshots, fill forms, click elements, and perform automated browser testing workflows.

Cloudflare

Build websites and applications, and manage your Cloudflare account

Atlassian

Auto-connect

Search, read and update Jira, Confluence, Bitbucket, Loom and other Atlassian apps with your existing Atlassian permissions.

Figma

Auto-connect

Generate diagrams and better code from Figma context
