Kowalah

For marketing team leaders rebuilding how their team works. Start from a reference process for your function, with KPIs and sourced benchmarks, so you can see what good looks like. Tell Kowalah what you're working on, such as a campaign, an event or leads going cold, and it drafts the plan, brief or reply. With a Kowalah account, the team's context, processes and goals sit in one place, so everyone works from the same playbook.

What’s included

  • Kowalah: Connects to mcp.kowalah.com

  • buyer-enablement-tools: What do buyers find and use before they talk to us, and what can we give them to make the case internally? Run a buyer experience audit (what AI assistants, search, review sites and communities say, w…
  • campaign-planning: How do we plan a campaign that actually moves pipeline? Who it's for, what it says, which channels, what it costs, who does what, and how you'll know it worked. Not for events (`event-programme`), lau…
  • churn-reduction: Which customers are at risk, and what do we do? Run, improve or set up how your team keeps and grows customers, alongside customer success. Spot the ones at risk of leaving and act in time, treat rene…
  • content-production: How do we get more good content out without it all going through me? Run, improve or set up how your team takes content from brief to draft, review, approval, publishing, reuse and measurement, with o…
  • customer-advocacy: We need case studies, references and reviews. Who's asking customers? Run, improve or set up how your team finds happy customers, asks them at the right moment, gets their approval, produces the story…
  • customer-interviews: When did we last talk to customers about why they bought? Run, improve or set up a standing programme of customer interviews by persona, covering why people buy, expand, renew and leave, and turn what…

Wispr Flow

Auto-connect

Your meetings, notes, and tasks from Wispr Flow, now native context for Claude.

Notion

Auto-connect

Connect your Notion workspace to search it, update it, and power workflows across tools.

Atlassian

Auto-connect

Search, read and update Jira, Confluence, Bitbucket, Loom and other Atlassian apps with your existing Atlassian permissions.

Vercel

Auto-connect

Analyze, debug, and manage projects and deployments.

HubSpot

Auto-connect

CRM context for every answer, insight, and action.

Linear

Auto-connect

Manage issues, projects, and team workflows in Linear.
