Kpler

Explore Kpler's maritime and commodities intelligence

The Kpler MCP (Model Context Protocol) connector gives Claude read-only access to Kpler's maritime and commodities intelligence: analyst-verified trade flows, AIS (Automatic Identification System) vessel tracking, port calls, refinery operations, freight markets, compliance risk, and supply/demand balances. Ask questions in plain English instead of writing API calls or SQL. The connector is built for the analysts, traders, compliance officers, and operators who already use Kpler day to day, and it cannot modify any data in Kpler's systems.

Tools

  • kpler_get_ais_historical
  • kpler_get_ais_latest
  • kpler_get_arbitrage_benchmarks
  • kpler_get_arbitrage_combinations
  • kpler_get_arbitrage_products
  • kpler_get_arbitrage_regions
  • kpler_get_arbitrage_timeseries
  • kpler_get_arbitrage_timeseries_rolling
  • kpler_get_cargo_fleet_metrics
  • kpler_get_fleet_metrics_vessels
  • kpler_get_flows
  • kpler_get_lng_diversions
  • kpler_get_port_calls_v1
  • kpler_get_trades
  • kpler_get_compliance_screening
  • kpler_get_vessel_risks
  • kpler_get_congestion_series
  • kpler_get_congestion_vessels
  • kpler_get_fleet_development_series
  • kpler_get_fleet_development_vessels
  • kpler_get_fleet_utilization_series
  • kpler_get_fleet_utilization_vessels
  • kpler_get_freight_fixtures
  • kpler_get_freight_metrics_series_alt
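To show roughly what a plain-English question turns into, here is a minimal sketch of an MCP `tools/call` request (JSON-RPC 2.0) for one of the listed tools. The tool names come from the list; the `build_tool_call` helper is hypothetical, and `<argument_name>` and `<value>` stand in for the tool's arguments, since the tools' input schemas are not given here. The sketch only builds the message and sends nothing.

```python
import json

# A few of the tool names from the list above.
KPLER_TOOLS = {
    "kpler_get_ais_latest",
    "kpler_get_flows",
    "kpler_get_port_calls_v1",
}


def build_tool_call(request_id: int, name: str, arguments: dict) -> str:
    """Hypothetical helper: serialize an MCP tools/call request as JSON."""
    # Reject names outside the known set before building the message.
    if name not in KPLER_TOOLS:
        raise ValueError(f"unknown tool: {name}")
    return json.dumps({
        "jsonrpc": "2.0",
        "id": request_id,
        "method": "tools/call",
        "params": {"name": name, "arguments": arguments},
    })


# Replace <argument_name> and <value> with an argument from the tool's inputSchema.
request = build_tool_call(
    1, "kpler_get_ais_latest", {"<argument_name>": "<value>"}
)
print(request)
```

In practice the MCP client sends this message for you. The real argument names come from each tool's `inputSchema`, which the server returns in its `tools/list` response.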

Only use plugins from developers you trust. Anthropic does not control which tools developers make available and cannot verify that they will work as intended or that they won’t change.
