Krea

Krea AI skills: generation workflows, marketing creative, product motion, and packaging design.

What’s included

  • Krea: Connects to api.krea.ai

  • faceless-video: Create finished multi-scene, narrator-led faceless explainers, documentaries, educational stories, myth or fairy-tale retellings, kids' stories, and narrated picture stories. Do not use for single clip…
  • krea-generate: Use before any image, video, edit, or enhancement generation (beyond the simplest one-shot request) for model recommendations and prompting guides. Route marketing, campaign, UGC, marketplace, and pai…
  • krea-marketing: Use for marketing and paid-social creative: packaging design and mockups, product photoshoots, marketplace cards, static/UGC/video ads, campaign key visuals, ad storyboards, product launches, and Meta…
  • krea-motion: Use for product, brand, and marketing motion: animating a product still, render, logo, or mark; reveal films; web and PDP loops. Not for anime, character, or narrative animation; use krea-generate fo…

Other plugins

Canva

Auto-connect

Search, create, autofill, and export Canva designs

Figma

Auto-connect

Generate diagrams and better code from Figma context

Frontend Design

Frontend design skill for UI/UX implementation

vidIQ

Research and create for YouTube, Instagram & TikTok

Metricool Social Media Management

Schedule posts, analyze, and manage social media with AI

Adobe

Design, combine, and edit with Adobe pro tools
