Krisp

Add context from your meetings via transcripts and notes.

Connect your meeting history to AI tools so past decisions, action items, and conversation context are easy to find and use.

Tools

  • date_time
  • get_multiple_documents
  • get_user_preferences
  • list_action_items
  • list_activities
  • list_upcoming_meetings
  • search_meetings

Only use plugins from developers you trust. Anthropic does not control which tools developers make available and cannot verify that they will work as intended or that they won’t change.

Other plugins

Wispr Flow

Auto-connect

Your meetings, notes, and tasks from Wispr Flow, now available as native context for Claude.

By Wispr Flow

Notion

Auto-connect

Connect your Notion workspace to search and update its content and to power workflows across tools.

By Notion

Atlassian

Auto-connect

Search, read, and update Jira, Confluence, Bitbucket, Loom, and other Atlassian apps with your existing Atlassian permissions.

By Atlassian

HubSpot

Auto-connect

CRM context for every answer, insight, and action.

By HubSpot

Linear

Auto-connect

Manage issues, projects, and team workflows in Linear.

By Linear (Linear Orbit, Inc.)

Granola

Auto-connect

The AI notepad for meetings, now in Claude. Ask about your notes, transcripts, and meeting context.

By Granola
