# Kubernetes MCP Server

MCP server for interacting with Kubernetes clusters via kubectl

This MCP server connects to a Kubernetes cluster and manages it.

By default, the server loads kubeconfig from `~/.kube/config`.
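
To see what that default file contains, you can point kubectl at it explicitly. This is a minimal sketch, assuming a POSIX shell; `list_default_contexts` is a hypothetical helper name, not part of the server.

```shell
# Hypothetical helper: list the contexts in the server's default kubeconfig.
list_default_contexts() {
  config="$HOME/.kube/config"

  # Stop early if the file is missing or unreadable.
  if [ ! -r "$config" ]; then
    echo "no readable kubeconfig at $config" >&2
    return 1
  fi

  # --kubeconfig pins kubectl to this file, overriding any KUBECONFIG variable.
  kubectl --kubeconfig "$config" config get-contexts
}
```

Run `list_default_contexts` and look for the row marked `*`, which is the current context.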

The server automatically connects to your current kubectl context. Make sure you have:

1. kubectl installed and in your PATH

2. A valid kubeconfig file with contexts configured

3. Access to a Kubernetes cluster configured for kubectl (e.g. minikube, Rancher Desktop, or GKE)

4. Optional: Helm v3 installed and in your PATH.
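
The four requirements above can be checked in order with a short script. This is a rough sketch, assuming a POSIX shell; the helper name `check_prereqs`, its messages, and the 5-second timeout are illustrative choices rather than part of the server.

```shell
# Hypothetical helper: check each prerequisite and stop at the first hard failure.
check_prereqs() {
  # 1. kubectl must be resolvable from PATH.
  if ! command -v kubectl >/dev/null 2>&1; then
    echo "FAIL: kubectl not found in PATH"
    return 1
  fi

  # 2. The kubeconfig must have a current context set.
  if ! ctx=$(kubectl config current-context 2>/dev/null); then
    echo "FAIL: no current kubectl context"
    return 1
  fi

  # 3. The cluster behind that context must respond (5s timeout is an assumption).
  if ! kubectl cluster-info --request-timeout=5s >/dev/null 2>&1; then
    echo "FAIL: context $ctx is unreachable"
    return 1
  fi

  # 4. Helm v3 is optional, so a missing or different version only warns.
  case "$(helm version --short 2>/dev/null)" in
    v3.*) ;;
    *) echo "WARN: Helm v3 not found" ;;
  esac

  echo "OK: context $ctx is reachable"
}
```

Calling `check_prereqs` returns a non-zero status if any of the first three requirements is not met.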

You can verify your connection by asking Claude to list your pods or create a test deployment.

If you run into errors, open a standard terminal and run `kubectl get pods` to check that you can connect to your cluster without credential issues.
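
If that command fails, the active context and your permissions are reasonable things to look at first. A minimal sketch of that check follows; `diagnose_connection` is a hypothetical name and the 10-second timeout is an assumption.

```shell
# Hypothetical helper: try `kubectl get pods`, then print hints if it fails.
diagnose_connection() {
  # Discard the pod list but leave kubectl's error messages visible on stderr.
  # The 10s timeout is an assumption.
  if kubectl get pods --request-timeout=10s >/dev/null; then
    echo "connection OK"
    return 0
  fi

  # Show which context kubectl is using.
  echo "context: $(kubectl config current-context 2>&1)"
  # Ask the API server whether the current credentials may list pods.
  echo "can list pods: $(kubectl auth can-i list pods 2>&1)"
  return 1
}
```

An answer of `no` suggests a permissions problem, while a connection or authentication error points more toward the network or the credentials in your kubeconfig.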

## Features

- [x] Connect to a Kubernetes cluster

- [x] Unified kubectl API for managing resources

  - Get or list resources with `kubectl_get`
  - Describe resources with `kubectl_describe`
  - Create resources with `kubectl_create`
  - Apply YAML manifests with `kubectl_apply`
  - Delete resources with `kubectl_delete`
  - Get logs with `kubectl_logs`
  - And more
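
The tool names mirror kubectl subcommands, so a plain kubectl session gives a rough picture of the operations they cover. This sketch assumes that correspondence and is not the server's implementation; the helper `demo_lifecycle`, the deployment name `mcp-demo`, the `nginx` image, and the timeout are all hypothetical.

```shell
# Hypothetical walkthrough: create, inspect, and delete a test deployment.
demo_lifecycle() {
  name="mcp-demo" # assumed name; pick one that is unused in your namespace

  # Generate a manifest client-side, then apply it (nginx is an assumed image).
  kubectl create deployment "$name" --image=nginx --dry-run=client -o yaml |
    kubectl apply -f - || return 1

  # Wait for the rollout, then get, describe, and read logs.
  # Record any failure so that cleanup still runs.
  rc=0
  {
    kubectl rollout status "deployment/$name" --timeout=60s &&
      kubectl get deployment "$name" &&
      kubectl describe deployment "$name" &&
      kubectl logs "deployment/$name" --tail=10
  } || rc=$?

  # Remove the test deployment whether or not the inspection steps succeeded.
  kubectl delete deployment "$name"
  return "$rc"
}
```

Running `demo_lifecycle` creates and deletes a real resource in the current context, so a local cluster such as minikube is the safer place to try it.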

## Tools

- `ping`
- `cleanup`
- `kubectl_get`
- `kubectl_describe`
- `kubectl_apply`
- `kubectl_delete`
- `kubectl_create`
- `kubectl_logs`
- `kubectl_patch`
- `kubectl_rollout`
- `kubectl_scale`
- `kubectl_context`
- `kubectl_generic`
- `install_helm_chart`
- `upgrade_helm_chart`
- `uninstall_helm_chart`
- `explain_resource`
- `list_api_resources`
- `node_management`
- `exec_in_pod`
- `port_forward`
- `stop_port_forward`

Only use plugins from developers you trust. Anthropic does not control which tools developers make available and cannot verify that they will work as intended or that they won’t change.
