Kuliko AI

Your Learning Companion

AI made answers easy. Kuliko helps you stay ready.

Connect your Kuliko study library to instantly turn your notes, PDFs, slides, and documents into flashcards, quizzes, summaries, and mind maps that help you understand what you're learning, not just memorize it.

Built on proven learning techniques such as spaced repetition and active recall, Kuliko helps you prepare with confidence for exams, interviews, presentations, certifications, and the moments that matter most.
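
To see how spaced repetition and active recall fit together, here is a minimal sketch using a Leitner-style box schedule: you try to recall a card from memory, a correct answer pushes its next review further out, and a miss brings it back soon. The Leitner approach is a stand-in chosen for illustration, not Kuliko's own scheduler, and the Card class, the review and due_cards helpers, the interval lengths, and the sample deck are all hypothetical.

```python
from dataclasses import dataclass
from datetime import date, timedelta

# Assumption: illustrative intervals in days, one per Leitner box (not Kuliko's values).
INTERVALS_DAYS = [1, 2, 4, 8, 16]


@dataclass
class Card:
    """Hypothetical flashcard with its current box and next review date."""
    prompt: str
    due: date
    box: int = 0


def review(card: Card, recalled: bool, today: date) -> None:
    """Hypothetical helper: reschedule a card after a recall attempt."""
    if recalled:
        # Move up one box, stopping at the last (longest) interval.
        card.box = min(card.box + 1, len(INTERVALS_DAYS) - 1)
    else:
        # A miss sends the card back to the first (shortest) interval.
        card.box = 0
    card.due = today + timedelta(days=INTERVALS_DAYS[card.box])


def due_cards(cards: list, today: date) -> list:
    """Hypothetical helper: return the cards scheduled on or before today."""
    return [card for card in cards if card.due <= today]


# Hypothetical two-card deck, both due on the first day.
start = date(2025, 1, 1)
deck = [
    Card("What is active recall?", start),
    Card("What is spaced repetition?", start),
]
review(deck[0], recalled=True, today=start)   # box 1, due in 2 days
review(deck[1], recalled=False, today=start)  # box 0, due in 1 day

next_day = start + timedelta(days=1)
print([card.prompt for card in due_cards(deck, next_day)])
# ['What is spaced repetition?']
```

Under these assumptions, cards you miss come back sooner than cards you know, so review time shifts toward the material that needs more practice.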

Whether you're reviewing a single chapter or mastering an entire course, Kuliko adapts to how you learn, tracks your progress, and helps you focus on what to practice next.

Everything stays connected to your Kuliko account, so your subjects, study materials, and progress are always available wherever you learn.

Stay Ready with Kuliko

- Generate flashcards, quizzes, summaries, and mind maps from your own notes

- Study with spaced repetition and active recall

- Build real understanding instead of memorizing answers

- Organize every subject in one study library

- Prepare for exams, interviews, presentations, and more

- Learn with confidence using AI designed for mastery, not shortcuts

Finding an answer isn't the same as being ready.

Stay Ready.

Tools

  • add_share_group_member
  • create_share_group
  • create_subject
  • create_text_document
  • generate_learning_resources
  • get_document
  • get_document_text
  • get_flashcard_due_counts
  • get_quiz_questions
  • get_quiz_results
  • get_quiz_status
  • get_share_group
  • get_subscription
  • list_documents
  • list_learning_resources
  • list_outgoing_shares
  • list_quiz_attempts
  • list_share_groups
  • list_subjects
  • remove_share_group_member
  • revoke_share
  • save_flashcards
  • save_html_artifact
  • save_notes

Only use plugins from developers you trust. Anthropic does not control which tools developers make available and cannot verify that they will work as intended or that they won’t change.
