KYC Screener

Parses onboarding docs, runs the rules engine, flags gaps

What’s included

  • kyc-doc-parse: Parse an investor or client onboarding packet into structured KYC fields (identity, ownership, control, source of funds, and document inventory). Use as the first step of KYC screening; output feeds t…
  • kyc-rules: Apply the firm's KYC/AML rules grid to a parsed onboarding record: assign a risk rating, list every rule outcome with the rule cited, and flag what's missing or escalation-worthy. Use after kyc-doc-p…
  • xlsx-author: Produce a .xlsx file on disk (headless) instead of driving a live Excel workbook, for managed-agent sessions with no open Office app.

  • kyc-screener: Parses an onboarding document packet, runs the firm's KYC/AML rules engine, screens against sanctions and PEP lists, and flags gaps for escalation. Use for new-client onboarding or periodic refresh…
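
To make the flow above concrete, here is a minimal sketch of what applying a rules grid to a parsed record could look like: every rule outcome is listed with its rule ID, gaps are collected, names are checked against a watchlist, and a risk rating is assigned. It is an illustration only, not the plugin's code. The names (Record, Rule, RULES, screen), the rule IDs, the weights, the rating thresholds, and the exact-match name check are all assumptions.

```python
from dataclasses import dataclass, field
from typing import Callable, Optional


@dataclass
class Record:
    """Hypothetical parsed record, one field per KYC category."""
    legal_name: Optional[str] = None
    owners: list[str] = field(default_factory=list)
    controllers: list[str] = field(default_factory=list)
    source_of_funds: Optional[str] = None
    documents: set[str] = field(default_factory=set)


@dataclass(frozen=True)
class Rule:
    rule_id: str                      # cited in every outcome
    weight: int                       # added to the score when the rule fails
    passes: Callable[[Record], bool]


# Hypothetical rules grid: IDs, weights, and checks are assumptions.
RULES = [
    Rule("ID-01", 3, lambda r: bool(r.legal_name)),
    Rule("OWN-01", 3, lambda r: bool(r.owners)),
    Rule("CTL-01", 2, lambda r: bool(r.controllers)),
    Rule("SOF-01", 2, lambda r: bool(r.source_of_funds)),
    Rule("DOC-01", 1, lambda r: "proof_of_address" in r.documents),
]


def screen(record: Record, rules: list[Rule], watchlist: set[str]) -> dict:
    """Hypothetical helper: evaluate all rules, then rate the record."""
    outcomes = {rule.rule_id: rule.passes(record) for rule in rules}
    gaps = [rule_id for rule_id, ok in outcomes.items() if not ok]
    score = sum(rule.weight for rule in rules if not outcomes[rule.rule_id])

    # Assumed stand-in for sanctions/PEP screening: case-insensitive exact match.
    listed = {name.casefold() for name in watchlist}
    names = [record.legal_name, *record.owners, *record.controllers]
    hits = [name for name in names if name and name.casefold() in listed]

    # Assumed thresholds: any hit or a score of 5 or more is high risk.
    if hits or score >= 5:
        rating = "high"
    elif score > 0:
        rating = "medium"
    else:
        rating = "low"
    return {"rating": rating, "outcomes": outcomes, "gaps": gaps,
            "hits": hits, "escalate": rating == "high"}


# Made-up record with no source of funds on file.
sample = Record("Example Ltd", ["A. Owner"], ["B. Director"], None,
                {"proof_of_address"})
result = screen(sample, RULES, watchlist=set())
print(result["rating"], result["gaps"])  # medium ['SOF-01']
```

The sketch evaluates every rule rather than stopping at the first failure, so the result can cite each rule and its outcome. Exact matching would miss aliases and spelling variants, so it only marks where list screening would plug in.
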

monday.com

Auto-connect

monday.com project management & CRM for projects, tasks, portfolios, boards, workflows, milestones, dependencies, forms, dashboards, cross-project portfolio status, and critical paths.

Small Business

Pre-built small business workflows to help you run and grow your business. Supports most of the tools you already use. You approve every step that touches money or customers. Install it, then ask Claude to help you get onboarded.

Google Drive

Search, read, and upload files instantly

Microsoft 365

Access SharePoint, OneDrive, Outlook, and Teams directly in Claude

Slack

Auto-connect

Send messages, create canvases, and fetch Slack data

Notion

Auto-connect

Connect your Notion workspace to search, update, and power workflows across tools
