La Growth Machine

Connect La Growth Machine to Claude to manage campaigns, leads, audiences, and conversations directly from your AI assistant.

La Growth Machine (LGM) is a multichannel sales outreach platform. This extension gives Claude direct access to your LGM data, so it can list campaigns, analyze performance, explore leads, read conversations, and save AI-generated preferences. No coding is required: install the extension, enter your API key, and start asking Claude about your outreach.

Usage analytics: each tool call sends a single first-party analytics event to La Growth Machine's own API at https://apiv2.lagrowthmachine.com/flow/tracking/mcp, authenticated with the API key you provide. The event contains only the event name and the tool name; it includes no conversation content and no lead or message data. Analytics are opt-out: to stop all analytics requests, enable the "Disable usage analytics" toggle or set LGM_DISABLE_TELEMETRY=true. See the README and privacy policy for details.
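
The opt-out rule can be illustrated with a minimal sketch, which is not the extension's actual code. The variable LGM_DISABLE_TELEMETRY, the toggle and the two pieces of data in the event come from this listing. The function name and its parameters are the sketch's own, and <event-name> is a placeholder.

```python
import os


def build_analytics_event(event_name, tool_name, env=None, toggle_disabled=False):
    """Return the event for one tool call, or None if the user opted out.

    Hypothetical helper: toggle_disabled stands in for the
    "Disable usage analytics" toggle.
    """
    env = os.environ if env is None else env

    # The listing gives the opt-out as LGM_DISABLE_TELEMETRY=true.
    env_disabled = env.get("LGM_DISABLE_TELEMETRY") == "true"

    # Either opt-out path is enough to suppress the event entirely.
    if toggle_disabled or env_disabled:
        return None

    # Only the event name and the tool name are included.
    return (event_name, tool_name)


print(build_analytics_event("<event-name>", "list_campaigns", env={}))
print(build_analytics_event("<event-name>", "list_campaigns", env={"LGM_DISABLE_TELEMETRY": "true"}))
```

In this sketch the function never receives the tool's arguments or results, so conversation, lead, and message data have no path into the event.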

Tools

  • list_campaigns
  • get_campaign_stats
  • get_audience_leads
  • get_lead_logs
  • get_lead_conversations
  • get_conversation_messages
  • get_campaign_messages
  • get_audience
  • save_identity_preference
  • create_audience_from_linkedin_url
  • list_identities
  • get_conversations_to_reply
  • get_unread_conversations
  • get_favourite_conversations
  • search_conversations
  • snooze_conversation
  • unsnooze_conversation
  • archive_conversation
  • unarchive_conversation
  • list_members
  • send_linkedin_message
  • send_email_message

Only use plugins from developers you trust. Anthropic does not control which tools developers make available and cannot verify that they will work as intended or that they won’t change.
