Lacuna Research

Literature search over 2.3M ML and AI papers with full text, author profiles and research directions.

Lacuna is a knowledge graph of machine learning and AI research, built for literature reviews, related-work searches and prior-work checks.

Search over 2.3 million papers and preprints from arXiv, OpenReview and major ML venues (NeurIPS, ICML, ICLR, CVPR, ACL and more), 215,000 authors, 6,200 venues, and 28,000 research directions across deep learning, computer science and AI.
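
To give a feel for what a knowledge graph adds over plain keyword search, here is a minimal sketch that links authors, papers, venues and research directions, then walks two hops to find who works on a direction. The relation names, node IDs and the authors_in_direction helper are hypothetical placeholders, not Lacuna's actual schema or data.

```python
from collections import defaultdict

# Hypothetical schema and placeholder IDs; not Lacuna's real data model.
# Each edge is a (source, relation, target) triple.
EDGES = [
    ("author:A", "wrote", "paper:1"),
    ("author:B", "wrote", "paper:1"),
    ("author:B", "wrote", "paper:2"),
    ("author:C", "wrote", "paper:3"),
    ("paper:1", "in_direction", "direction:X"),
    ("paper:2", "in_direction", "direction:X"),
    ("paper:3", "in_direction", "direction:Y"),
    ("paper:1", "published_at", "venue:V"),
]

# Reverse index: (relation, target) -> set of sources pointing at that target.
incoming = defaultdict(set)
for source, relation, target in EDGES:
    incoming[(relation, target)].add(source)


def authors_in_direction(direction):
    """Hypothetical helper: walk direction <- papers <- authors."""
    authors = set()
    for paper in incoming.get(("in_direction", direction), set()):
        authors |= incoming.get(("wrote", paper), set())
    return sorted(authors)


print(authors_in_direction("direction:X"))  # ['author:A', 'author:B']
```

The same two-hop walk, started from a venue node and the published_at relation, would list the authors publishing at that venue.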

With this connector, Claude can:

- search papers, authors, venues, institutions and research directions

- look up a paper by arXiv ID, DOI or OpenReview link

- read a paper's summary, figures and full text, and see its related papers

- find researchers working on a topic, at an institution, or publishing at a venue

- map a research area: main lines of work, leading authors and generated research hypotheses

- find code repositories, datasets and models linked to papers (GitHub, Hugging Face, Zenodo)
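
The paper lookup accepts three kinds of identifier. As a rough sketch of how they differ, the code below tells them apart by shape. The classify_identifier helper, its patterns and the sample IDs are assumptions for illustration, not Lacuna's parser, and the arXiv pattern covers only the current YYMM.NNNN(N) format.

```python
import re
from urllib.parse import parse_qs, urlparse

# Assumed patterns for illustration only; not Lacuna's own matching rules.
# Current-style arXiv ID with optional "arXiv:" prefix and version suffix.
ARXIV = re.compile(r"(?:arxiv:)?(\d{4}\.\d{4,5}(?:v\d+)?)", re.IGNORECASE)
# DOI: "10." + registrant code + "/" + suffix, optionally prefixed.
DOI = re.compile(r"(?:doi:|https?://doi\.org/)?(10\.\d{4,9}/\S+)", re.IGNORECASE)


def classify_identifier(text):
    """Hypothetical helper: return (kind, id), or None if unrecognized."""
    text = text.strip()
    if match := ARXIV.fullmatch(text):
        return ("arxiv", match.group(1))
    if match := DOI.fullmatch(text):
        return ("doi", match.group(1))
    url = urlparse(text)
    if url.hostname == "openreview.net":
        # Assumes the link carries the paper ID in its "id" query parameter.
        ids = parse_qs(url.query).get("id")
        if ids:
            return ("openreview", ids[0])
    return None


# Placeholder identifiers, chosen only for their shape.
print(classify_identifier("arXiv:2101.00001v2"))  # ('arxiv', '2101.00001v2')
print(classify_identifier("doi:10.1234/example"))  # ('doi', '10.1234/example')
```

Anything that returns None, such as a bare title, would be a candidate for search rather than direct lookup.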

All tools are read-only and accessible without an account.

Tools

  • get_author_context
  • get_author_directions
  • get_author_neighbors
  • get_author_papers
  • get_direction
  • get_direction_papers
  • get_hypothesis
  • get_institution_authors
  • get_institution_context
  • get_paper
  • get_resource
  • get_venue_context
  • search_lacuna
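
Claude calls these tools on your behalf, but it can help to see roughly what a call looks like. This minimal sketch assumes the connector speaks the Model Context Protocol (MCP), where tools are invoked with a JSON-RPC 2.0 tools/call request. The tool names come from the list above; build_call is the example's own helper, and <argument_name> is a placeholder, since the real argument names are not listed here.

```python
import json

# Tool names as listed on this page.
TOOLS = {
    "get_author_context", "get_author_directions", "get_author_neighbors",
    "get_author_papers", "get_direction", "get_direction_papers",
    "get_hypothesis", "get_institution_authors", "get_institution_context",
    "get_paper", "get_resource", "get_venue_context", "search_lacuna",
}


def build_call(request_id, tool, arguments):
    """Hypothetical helper: serialize an MCP tools/call request (MCP is assumed)."""
    if tool not in TOOLS:
        raise ValueError(f"unknown tool: {tool}")
    return json.dumps({
        "jsonrpc": "2.0",
        "id": request_id,
        "method": "tools/call",
        "params": {"name": tool, "arguments": arguments},
    })


# Replace <argument_name> with a name from the tool's input schema.
request = build_call(1, "search_lacuna", {"<argument_name>": "graph neural networks"})
print(request)
```

If the MCP assumption holds, a client would read each tool's real input schema from a tools/list response instead of guessing argument names.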

Only use plugins from developers you trust. Anthropic does not control which tools developers make available and cannot verify that they will work as intended or that they won’t change.
