Landbot
Anthropic verified
Build and publish AI agents and chatbots in Landbot from your coding agent: qualify leads, book meetings, and answer customer questions on your site and on WhatsApp.
- Made by Landbot
Other plugins
Frontend Design
Anthropic verified
Frontend design skill for UI/UX implementation
Superpowers
Anthropic verified
Core skills library for Claude Code: TDD, debugging, collaboration patterns, and proven techniques
Code Review
Anthropic verified
Automated code review for pull requests using multiple specialized agents with confidence-based scoring
Context7
Anthropic verified
Upstash Context7 MCP server for up-to-date documentation lookup. Connects to Context7's hosted remote MCP server (https://mcp.context7.com/mcp) to pull version-specific documentation and code examples directly from source repositories into your LLM context. No local Node.js or npx is required. Authenticate with Context7 when prompted.
Code Simplifier
Anthropic verified
Agent that simplifies and refines code for clarity, consistency, and maintainability while preserving functionality
Playwright
Anthropic verified
Browser automation and end-to-end testing MCP server by Microsoft. Enables Claude to interact with web pages, take screenshots, fill forms, click elements, and perform automated browser testing workflows.
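
To illustrate why the Context7 plugin needs no local Node.js or npx, here is a minimal sketch of a client config entry for a hosted MCP server. Only the URL comes from the listing. The `mcpServers`, `type`, and `url` keys and the `"http"` transport value are assumptions about the client's config format, and the helper `remote_mcp_config` and the server name `context7` are hypothetical.

```python
import json


def remote_mcp_config(name: str, url: str) -> str:
    """Hypothetical helper: return JSON text describing one remote MCP server."""
    # Assumption: the client reads a "mcpServers" map, and a remote entry
    # needs only a transport type and a URL (no local command to launch).
    entry = {"type": "http", "url": url}
    return json.dumps({"mcpServers": {name: entry}}, indent=2)


# The URL is from the listing; the name "context7" is an assumed label.
config = remote_mcp_config("context7", "https://mcp.context7.com/mcp")
print(config)
```

The entry holds an address rather than a command to run, and it contains no credentials because the listing says you authenticate with Context7 when prompted.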