Langfuse

Skills for working with Langfuse, the open-source LLM engineering platform for tracing, prompt management, and evaluation.

  • Installs: 444

Work with Langfuse directly from Claude Code. This plugin provides skills for setting up tracing and observability in your LLM applications, migrating hardcoded prompts into Langfuse's managed prompt system, querying traces and datasets through the Langfuse CLI, configuring CI/CD experiment gates for automated regression checks, and looking up Langfuse documentation, SDK usage, and integration guides.
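To give a sense of what migrating a hardcoded prompt can involve, here is a minimal sketch of one mechanical step: rewriting placeholders. It assumes your prompts are Python str.format templates and that the managed prompt uses double-brace variables such as {{name}}. The helper to_double_brace and the sample prompt are hypothetical and are not part of the plugin or the Langfuse SDK.

```python
from string import Formatter


def to_double_brace(template: str) -> tuple[str, list[str]]:
    """Hypothetical helper: rewrite {name} fields as {{name}} and list them."""
    parts: list[str] = []
    variables: list[str] = []
    # Formatter.parse splits the template into literal text and fields.
    for literal, field, spec, conversion in Formatter().parse(template):
        parts.append(literal)
        if field is None:
            continue  # literal text only, no placeholder here
        # Assumption: the target syntax supports plain names only, so
        # positional fields, attribute access, and format specs are rejected.
        if not field.isidentifier() or spec or conversion:
            raise ValueError(f"needs manual migration: {field!r}")
        parts.append("{{" + field + "}}")
        if field not in variables:
            variables.append(field)  # keep first-seen order, no duplicates
    return "".join(parts), variables


# Hypothetical hardcoded prompt found in a codebase.
prompt, names = to_double_brace("Summarize {doc} for {audience}.")
print(prompt)  # Summarize {{doc}} for {{audience}}.
print(names)   # ['doc', 'audience']
```

Raising an error on fields such as {price:.2f} is deliberate: that formatting logic has to move into application code, so it is safer to flag it than to drop it silently.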

Key capabilities include:

  • A guided instrumentation workflow that assesses your current setup and adds proper span hierarchy, token tracking, and PII masking
  • A prompt migration skill that inventories your codebase's prompts and moves them to Langfuse with versioning and labeling
  • Error analysis and LLM judge calibration references
  • CI/CD gating via the langfuse/experiment-action GitHub Action for automated quality checks on pull requests
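PII masking generally means scrubbing inputs and outputs before they are recorded in a trace. The following is a minimal sketch, assuming trace payloads are nested dicts, lists, and strings. The function mask_pii, the regex, and the placeholder text are hypothetical; the sketch covers email addresses only and is not necessarily what the plugin generates.

```python
import re
from typing import Any

# Assumption: a deliberately simple pattern, not a full email validator.
EMAIL = re.compile(r"[\w.+-]+@[\w-]+(?:\.[\w-]+)+")


def mask_pii(data: Any) -> Any:
    """Hypothetical helper: return a copy of data with emails redacted."""
    if isinstance(data, str):
        return EMAIL.sub("[REDACTED_EMAIL]", data)
    if isinstance(data, dict):
        # Only values are masked; keys are left unchanged.
        return {key: mask_pii(value) for key, value in data.items()}
    if isinstance(data, (list, tuple)):
        # Tuples come back as lists, as they would after JSON serialization.
        return [mask_pii(item) for item in data]
    return data  # numbers, booleans, and None pass through untouched


# Hypothetical trace payload.
payload = {
    "messages": [{"role": "user", "content": "Contact ada@example.com."}],
    "tokens": 12,
}
masked = mask_pii(payload)
print(masked["messages"][0]["content"])  # Contact [REDACTED_EMAIL].
```

Returning a copy keeps the application's own data intact while the trace receives the redacted version. Check the Langfuse SDK documentation for how to register a masking function and which signature it expects.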

How to use: Ask Claude for help with Langfuse tasks in plain language, for example:

  • "Set up Langfuse tracing in my project"
  • "Migrate my hardcoded prompts to Langfuse"
  • "Query my recent traces using the Langfuse CLI"
  • "Add a Langfuse experiment gate to my CI pipeline"
  • "How do I capture user feedback with Langfuse?"

The plugin automatically fetches the latest Langfuse docs and uses langfuse-cli to interact with your Langfuse instance.
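If you ask for an experiment gate, the underlying idea is to fail the build when evaluation scores drop. Here is a minimal sketch of that decision, assuming each run yields one average score per metric and that higher is better. The function find_regressions, the metric names, the scores, and the tolerance are hypothetical; this is not the logic or configuration of langfuse/experiment-action.

```python
def find_regressions(
    baseline: dict[str, float],
    candidate: dict[str, float],
    tolerance: float = 0.02,  # hypothetical allowed drop per metric
) -> list[str]:
    """Hypothetical helper: list metrics that regressed beyond tolerance."""
    failed: list[str] = []
    for metric, base_score in baseline.items():
        score = candidate.get(metric)
        # A missing metric counts as a failure so a broken evaluator
        # cannot let a pull request pass unnoticed.
        if score is None or base_score - score > tolerance:
            failed.append(metric)
    return failed


# Made-up scores for illustration only.
baseline = {"accuracy": 0.90, "faithfulness": 0.80}
candidate = {"accuracy": 0.85, "faithfulness": 0.79}

failed = find_regressions(baseline, candidate)
# A CI script would pass this to sys.exit(); nonzero fails the job.
exit_code = 1 if failed else 0
print(failed, exit_code)  # ['accuracy'] 1
```

A small tolerance matters because LLM outputs and judge scores can vary between runs, so a gate with no slack could fail on noise alone.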

Other plugins

Frontend Design

Frontend design skill for UI/UX implementation

Superpowers

Core skills library for Claude Code: TDD, debugging, collaboration patterns, and proven techniques

Code Review

Automated code review for pull requests using multiple specialized agents with confidence-based scoring

Context7

Upstash Context7 MCP server for up-to-date documentation lookup. Connects to Context7's hosted remote MCP server (https://mcp.context7.com/mcp) to pull version-specific documentation and code examples directly from source repositories into your LLM context. No local Node.js or npx is required. Authenticate with Context7 when prompted.

Code Simplifier

Agent that simplifies and refines code for clarity, consistency, and maintainability while preserving functionality

Playwright

Browser automation and end-to-end testing MCP server by Microsoft. Enables Claude to interact with web pages, take screenshots, fill forms, click elements, and perform automated browser testing workflows.