Langfuse Observability

The Langfuse x Claude Code Observability Plugin

  • Installs: 575

Instruments Claude Code sessions with OpenTelemetry-compatible tracing and sends the traces to Langfuse, where you can inspect model calls, token usage, latency, and agent execution flow.
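
A minimal sketch of how one trace can carry all four signals, assuming the OTLP/JSON span layout and OpenTelemetry's `gen_ai.*` attribute names. It is not the plugin's code: the `make_span` helper, the span names, the model name, the timings, and the token counts are all hypothetical.

```python
import json
import secrets
import time


def make_span(trace_id, name, start_ns, end_ns, attrs, parent_id=None):
    """Hypothetical helper: build one span in the OTLP/JSON shape."""
    span = {
        "traceId": trace_id,
        "spanId": secrets.token_hex(8),  # 8 bytes, hex-encoded
        "name": name,
        # OTLP/JSON encodes 64-bit integers as decimal strings.
        "startTimeUnixNano": str(start_ns),
        "endTimeUnixNano": str(end_ns),
        "attributes": [
            {
                "key": key,
                "value": {"intValue": str(value)}
                if isinstance(value, int)
                else {"stringValue": value},
            }
            for key, value in attrs.items()
        ],
    }
    if parent_id is not None:
        # Parent links let a backend rebuild the execution flow as a tree.
        span["parentSpanId"] = parent_id
    return span


MS = 1_000_000  # nanoseconds per millisecond
trace_id = secrets.token_hex(16)  # 16 bytes, shared by every span in the trace
t0 = time.time_ns()

# Assumption: one root span per session and one child span per model call.
session = make_span(trace_id, "session", t0, t0 + 1500 * MS, {})
model_call = make_span(
    trace_id,
    "model_call",
    t0 + 100 * MS,
    t0 + 1300 * MS,
    {
        "gen_ai.request.model": "example-model",  # placeholder name
        "gen_ai.usage.input_tokens": 850,  # illustrative value
        "gen_ai.usage.output_tokens": 120,  # illustrative value
    },
    parent_id=session["spanId"],
)

payload = {"resourceSpans": [{"scopeSpans": [{"spans": [session, model_call]}]}]}
body = json.dumps(payload)  # serialized here but not sent anywhere

# Latency is the difference between a span's end and start timestamps.
latency_ms = (
    int(model_call["endTimeUnixNano"]) - int(model_call["startTimeUnixNano"])
) // MS
print(latency_ms)  # 1200
```

In this layout, the model name and token usage are attributes, latency comes from the timestamps, and execution flow comes from the parent links.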

Other plugins

Frontend Design

Frontend design skill for UI/UX implementation

Superpowers

Core skills library for Claude Code: TDD, debugging, collaboration patterns, and proven techniques

Code Review

Automated code review for pull requests using multiple specialized agents with confidence-based scoring
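
A sketch of confidence-based scoring: each finding is scored on a 0 to 100 confidence scale, and findings below the default threshold of 80 are dropped. The `Finding` type and the sample findings are hypothetical.

```python
from dataclasses import dataclass


@dataclass(frozen=True)
class Finding:
    """Hypothetical record of one agent's review comment."""
    agent: str
    path: str
    line: int
    message: str
    confidence: int  # scale: 0 to 100


def select_findings(findings, threshold=80):  # default threshold: 80
    # Drop anything below the threshold, then list the most confident first.
    kept = [f for f in findings if f.confidence >= threshold]
    return sorted(kept, key=lambda f: f.confidence, reverse=True)


sample = [
    Finding("bugs", "app.py", 10, "possible None dereference", 85),
    Finding("security", "app.py", 10, "unchecked input", 92),
    Finding("style", "app.py", 22, "long function", 40),
]
selected = select_findings(sample)
print([f.agent for f in selected])  # ['security', 'bugs']
```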

Context7

Upstash Context7 MCP server for up-to-date documentation lookup. Connects to Context7's hosted remote MCP server (https://mcp.context7.com/mcp) to pull version-specific documentation and code examples directly from source repositories into your LLM context. No local Node.js or npx is required. Authenticate with Context7 when prompted.
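
A small sketch of why nothing needs to run locally: a remote server entry names a URL instead of a command to launch. Only the URL comes from the listing; the `mcpServers` layout, the `type` value, and the `context7` key are assumptions about a typical MCP client config, not the plugin's own file.

```python
import json

# Assumption: an "mcpServers" map keyed by a name of your choosing.
config = {
    "mcpServers": {
        "context7": {
            "type": "http",  # assumed label for a remote HTTP transport
            "url": "https://mcp.context7.com/mcp",
            # No "command" key: the client starts no local process.
        }
    }
}

config_text = json.dumps(config, indent=2)
print(config_text)
```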

Code Simplifier

Agent that simplifies and refines code for clarity, consistency, and maintainability while preserving functionality

Playwright

Browser automation and end-to-end testing MCP server by Microsoft. Enables Claude to interact with web pages, take screenshots, fill forms, click elements, and perform automated browser testing workflows.