Laravel Boost

MCP server and development toolkit for Laravel. Assists with Artisan commands, Eloquent queries, routing, migrations, and framework-specific code generation.

  • Installs: 21,924

Laravel Boost is a Model Context Protocol (MCP) server that acts as a development toolkit for Laravel applications. It connects to your project through Artisan, Laravel's command-line interface, and offers context-aware help with common workflows: Eloquent database queries, route management, schema migrations, and framework-specific code generation.

The plugin starts its MCP server with php artisan boost:mcp, which gives Claude direct access to your application's structure and capabilities. With that context, Claude can follow Laravel's conventions and best practices as it helps you code.
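
To show how an MCP client might launch that command, here is a minimal sketch that prints a server entry in the mcpServers/command/args layout commonly used by MCP clients. Only the php artisan boost:mcp command comes from this listing. The layout, the server name laravel-boost, and the helper boost_mcp_config are assumptions for illustration, and the plugin's bundled configuration may look different.

```shell
#!/bin/sh
# Hypothetical helper: prints an MCP server entry to stdout instead of
# writing a file, so no existing configuration gets overwritten.
boost_mcp_config() {
  # Assumption: the mcpServers/command/args layout and the name "laravel-boost".
  # The command "php artisan boost:mcp" is split into an executable and its args.
  cat <<'EOF'
{
  "mcpServers": {
    "laravel-boost": {
      "command": "php",
      "args": ["artisan", "boost:mcp"]
    }
  }
}
EOF
}

boost_mcp_config
```

Because artisan is given as a relative path, an entry like this assumes the client starts the server from the Laravel project root and that the project has the Boost package installed.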

How to use: Ask Claude to help with Laravel-specific tasks such as:

  • "generate a migration for a posts table with title and content columns"
  • "create an Eloquent model with relationships"
  • "set up API routes for a resource controller"
  • "run artisan commands to clear cache and optimize the application"
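
As a rough guide to what those prompts involve, the sketch below pairs each one with standard Artisan commands you could run by hand. The names Post and PostController, the artisan wrapper function, and the DRY_RUN switch are hypothetical, and Claude may take different steps for the same request. By default the script only prints the commands.

```shell
#!/bin/sh
# Hypothetical switch: 1 prints each command, any other value runs it.
DRY_RUN="${DRY_RUN:-1}"

# Hypothetical wrapper around "php artisan"; run it from the project root.
artisan() {
  if [ "$DRY_RUN" = "1" ]; then
    printf '%s\n' "php artisan $*"
  else
    php artisan "$@"
  fi
}

# Migration stub for the posts table (title and content columns are added by editing it).
artisan make:migration create_posts_table --create=posts

# Eloquent model; "Post" is an assumed name, and relationships are added as methods.
artisan make:model Post

# API resource controller; "PostController" is an assumed name.
artisan make:controller PostController --api

# List registered routes to check the result once the routes are defined.
artisan route:list

# Flush the application cache, then cache framework bootstrap files.
artisan cache:clear
artisan optimize
```

The make: commands only scaffold files. The columns, relationships, and route definitions still have to be written in PHP, which is the part where project context matters most.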

Other plugins

Frontend Design

Frontend design skill for UI/UX implementation

Superpowers

Core skills library for Claude Code: TDD, debugging, collaboration patterns, and proven techniques

Code Review

Automated code review for pull requests using multiple specialized agents with confidence-based scoring

Context7

Upstash Context7 MCP server for up-to-date documentation lookup. Connects to Context7's hosted remote MCP server (https://mcp.context7.com/mcp) to pull version-specific documentation and code examples directly from source repositories into your LLM context. No local Node.js or npx is required. Authenticate with Context7 when prompted.

Code Simplifier

Agent that simplifies and refines code for clarity, consistency, and maintainability while preserving functionality

Playwright

Microsoft's MCP server for browser automation and end-to-end testing. Lets Claude interact with web pages, take screenshots, fill forms, click elements, and run automated browser tests.