lastminute.com

Search, compare and book flights, dynamic packages (flight + hotel) and hotels across global airlines and hotel suppliers.

Access real-time flight and hotel data directly through Claude to search, compare, and book flights, dynamic packages (flight + hotel), and hotels across a global network of airlines and hotel suppliers. Instant price comparisons, flexible filters, and intelligent recommendations bring Claude's capabilities into your travel planning. Flight, dynamic package, and hotel search is powered by lastminute.com.

Tools

  • search_flights

Only use plugins from developers you trust. Anthropic does not control which tools developers make available and cannot verify that they will work as intended or that they won’t change.

Other plugins

Booking.com

Find hotels, homes and more

By Booking BV

Expedia

Plan travel: search flights and hotels with real-time prices and maps

By Expedia Group

Kiwi.com

Search flights in Claude

By Kiwi.com

AccuWeather®

Hyper-local forecasts & alerts

By AccuWeather Inc.

SlickTrip

Search flights, hotels and seats, then get alerted the moment a price drops.

By SlickTrip

Trivago

Use trivago's powerful metasearch to find your ideal hotel and compare prices from multiple providers.

By trivago
