LatchBio

Analyze data and launch bioinformatics workflows

The Latch MCP connects Latch to Claude so you can browse data, launch bioinformatics workflows, and monitor their executions. Run serverless bioinformatics pipelines written in Nextflow or Python without leaving Claude.
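
For a rough picture of what happens under the hood, MCP clients invoke a server's tools by sending JSON-RPC 2.0 "tools/call" requests. Here is a minimal sketch of such a request for the list_files tool. The helper build_tool_call is hypothetical, and the arguments are left empty; the real argument names come from the input schema the server publishes for each tool.

```python
import json


def build_tool_call(request_id: int, tool_name: str, arguments: dict) -> str:
    """Hypothetical helper: serialize an MCP tools/call request as JSON-RPC 2.0."""
    return json.dumps({
        "jsonrpc": "2.0",
        "id": request_id,  # lets the client match the response to this request
        "method": "tools/call",
        "params": {"name": tool_name, "arguments": arguments},
    })


# Arguments are left empty here; fill them in from the tool's input schema.
request = build_tool_call(1, "list_files", {})
print(request)
```

When you use the plugin, these requests are built for you from your prompts, so you would not normally write them by hand.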

Tools

  • list_files
  • get_file
  • list_workflows
  • get_workflow_schema
  • launch_workflow
  • list_executions
  • get_execution
  • get_task_logs
  • list_workspaces

Only use plugins from developers you trust. Anthropic does not control which tools developers make available and cannot verify that they will work as intended or that they won’t change.

Other plugins

Supabase

Auto-connect

Manage databases, authentication, and storage

By Supabase

Vercel

Auto-connect

Analyze, debug, and manage projects and deployments

By Vercel

Google Drive

Search, read, and upload files instantly

By Google

Microsoft 365

Access SharePoint, OneDrive, Outlook, and Teams directly in Claude

By Anthropic

Slack

Auto-connect

Send messages, create canvases, and fetch Slack data

By Slack

Notion

Auto-connect

Connect your Notion workspace to search, update, and power workflows across tools

By Notion
