LaTeX to PDF

Get a resume, CV, cover letter, paper or set of slides as a PDF. Claude writes the LaTeX, or takes your .tex file or zipped project from a link, compiles it, checks the first page and the warnings, and gives you the PDF.
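
For a rough idea of what the compile-and-check step involves, here is a minimal local sketch, not the plugin's own code. It assumes pdflatex is installed and on your PATH. The names compile_tex and find_warnings are hypothetical, and the warning pattern is an assumption that covers only common LaTeX log messages. It leaves out the first-page check.

```python
import re
import subprocess
from pathlib import Path

# Assumption: match only LaTeX, package and class warnings, plus
# overfull or underfull boxes. Other log messages are ignored.
WARNING = re.compile(
    r"(?:LaTeX|Package|Class)\b.*Warning:|(?:Overfull|Underfull) \\[hv]box"
)


def find_warnings(log_text):
    """Hypothetical helper: return the first line of each matching warning."""
    return [line for line in log_text.splitlines() if WARNING.match(line)]


def compile_tex(tex_path):
    """Hypothetical helper: compile a .tex file, return (pdf_path, warnings)."""
    tex = Path(tex_path).resolve()
    # Run twice so cross-references written on the first pass can resolve.
    for _ in range(2):
        subprocess.run(
            ["pdflatex", "-interaction=nonstopmode", "-halt-on-error", tex.name],
            cwd=tex.parent,
            check=True,  # raise CalledProcessError if compilation fails
            capture_output=True,
        )
    # latin-1 can decode any byte, so unusual characters in the log are safe.
    log_text = tex.with_suffix(".log").read_text(encoding="latin-1")
    return tex.with_suffix(".pdf"), find_warnings(log_text)
```

Reading the log matters because pdflatex can still produce a PDF when a reference is undefined or a line runs into the margin.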

What’s included

  • Pagespool for LaTeX: Connects to api.pagespool.com

  • latex-to-pdf: Use before writing or compiling LaTeX, for example when someone wants a resume, CV, cover letter, paper, thesis, report or Beamer slides as a PDF, has a .tex file or an Overleaf project to compile, or…

Adobe

Design, combine, and edit with Adobe pro tools

Small Business

Pre-built workflows to help you run and grow your small business. Supports most of the tools you already use. You approve every step that touches money or customers. Install it, then ask Claude to help you get onboarded.

Miro

Access and create new content on Miro boards

Google Drive

Search, read, and upload files instantly

Microsoft 365

Access SharePoint, OneDrive, Outlook, and Teams directly in Claude

Canva

Search, create, autofill, and export Canva designs
