Lattice

Lattice, wherever you work.

Performance management doesn't happen only in performance management software. It happens in meetings, feedback, goals, updates, and increasingly in the AI tool you open before your email. Lattice MCP connects that context to Claude, so employees can submit updates and managers can draft stronger reviews and prepare for people conversations, all without leaving the chat. It brings Lattice data into the flow of work, grounded in the same permissions customers already trust.

Tools

  • whoami
  • find-employees
  • find-reports
  • find-ancestors
  • list-departments
  • get-draft-reviews
  • submit-review
  • find-reviews
  • get-review-cycles
  • get-review-context-for-reviewee
  • get-review-packet-for-reviewee
  • save-draft-review
  • validate-draft-review
  • list-updates-for-employee
  • get-current-update-draft
  • save-draft-update
  • find-feedback
  • list-goals-for-employees
  • list-grow-competencies-for-employees
  • find-one-on-ones
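
To show roughly how an MCP client reaches these tools, here is a minimal sketch that builds the JSON-RPC 2.0 messages MCP uses for tools/list and tools/call. The tool name comes from the list above, and the helper functions are hypothetical. The sketch only builds messages and leaves out tool arguments, connection setup, authentication, and transport.

```python
import itertools
import json

# Each JSON-RPC request in a session gets its own id.
_ids = itertools.count(1)


def build_request(method, params=None):
    """Hypothetical helper: wrap a method call in a JSON-RPC 2.0 envelope."""
    request = {"jsonrpc": "2.0", "id": next(_ids), "method": method}
    if params is not None:
        request["params"] = params
    return request


def build_tool_call(name, arguments=None):
    """Hypothetical helper: build an MCP tools/call request for one tool."""
    return build_request("tools/call", {"name": name, "arguments": arguments or {}})


# Ask the server which tools it offers and what inputs they accept.
discovery = build_request("tools/list")

# Arguments are left empty here; fill them in from the tool's input schema.
whoami_call = build_tool_call("whoami")

# Print each message as it would be serialized before sending.
for message in (discovery, whoami_call):
    print(json.dumps(message))
```

In practice Claude sends these requests for you, and the actual argument names for each tool come from the input schemas returned by tools/list.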

Only use plugins from developers you trust. Anthropic does not control which tools developers make available and cannot verify that they will work as intended or that they won’t change.

Gusto

Query and analyze your Gusto data

By Gusto

Ashby

Search, analyze, and act on your recruiting data

By Ashby

BambooHR

Look up employees, check time off, run reports, and manage goals and hiring

By BambooHR LLC

Deel

Manage your global workforce, right in Claude.

By Deel

Metaview

The AI platform for recruiting.

By Metaview

Teamtailor

Chat with your recruitment data: jobs, candidates, pipelines, and todos from Teamtailor.

By Teamtailor
