LaunchDarkly

LaunchDarkly agent skills and MCP servers for feature flag management, AgentControl, and metrics

Take control of your code and agents at runtime, right from Claude. The LaunchDarkly plugin connects Claude to LaunchDarkly's hosted MCP server and adds skills for CodeControl and AgentControl, so you can control releases, experiments, and AI behavior in production without leaving your editor.

CodeControl: Claude creates feature flags that follow your codebase's existing patterns and wraps new code in them. It manages targeting, rules, and progressive rollouts in each environment. It audits your project for stale or fully launched flags and removes finished flags from your code, using LaunchDarkly as the source of truth so production behavior doesn't change. Metrics skills help you choose the right metric for an experiment or rollout, create it, and add the track() call to your code. The Release Autopilot skill turns on GitHub auto-flagging and auto-releasing, and explains why a pull request wasn't classified.
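
To make flag wrapping and metric tracking concrete, here is a minimal sketch of code guarded by a flag with a track() call added. FakeFlagClient is a hypothetical in-memory stand-in, not the LaunchDarkly SDK. Its method signatures, the checkout function, and the checkout-completed event key are assumptions for illustration, and the code Claude generates would follow your own codebase and SDK.

```python
class FakeFlagClient:
    """Hypothetical in-memory stand-in for a flag client (not the LaunchDarkly SDK)."""

    def __init__(self, enabled_for):
        self.enabled_for = enabled_for  # flag key -> set of user keys that get True
        self.events = []                # recorded metric events

    def variation(self, flag_key, user_key, default):
        # Fall back to the default when the flag is unknown.
        if flag_key not in self.enabled_for:
            return default
        return user_key in self.enabled_for[flag_key]

    def track(self, event_key, user_key, metric_value=None):
        # Store the event so a metric could aggregate it later.
        self.events.append((event_key, user_key, metric_value))


def checkout(client, user_key, total):
    """Hypothetical checkout entry point wrapped in the new-checkout flag."""
    if client.variation("new-checkout", user_key, False):
        flow = "new"
    else:
        flow = "legacy"
    # Track on both paths so the two flows can be compared (event key is assumed).
    client.track("checkout-completed", user_key, metric_value=total)
    return flow


client = FakeFlagClient({"new-checkout": {"alice"}})
print(checkout(client, "alice", 42.0))  # new
print(checkout(client, "bob", 19.5))    # legacy
```

Defaulting to False keeps users on the legacy path when the flag is missing. Once the flag is fully launched, cleanup amounts to deleting the conditional and keeping the winning branch.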

AgentControl: Claude creates and updates configs for your agents, tries different models and prompts as variations, attaches tools for function calling, and targets variations to the right users. It also adds online evals with custom LLM-as-a-judge evaluators so you can watch quality in production.
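
The general idea behind an online LLM-as-a-judge eval can be sketched as follows: sample a fraction of live interactions, ask a judge model to score each one, and aggregate the scores. This is a sketch of the pattern, not LaunchDarkly's implementation. The prompt wording, the 0 to 1 scale, sample_rate, and every function name are assumptions, and fake_judge stands in for a real model call.

```python
import random
from statistics import mean


def build_judge_prompt(question, answer):
    # Hypothetical rubric; a real evaluator would define its own criteria.
    return (
        "Rate how well the answer resolves the question, from 0 to 1. "
        "Reply with the number only.\n"
        f"Question: {question}\nAnswer: {answer}"
    )


def run_online_eval(interactions, call_judge, sample_rate, rng):
    """Return the mean judge score over a sample, or None if nothing was scored."""
    scores = []
    for question, answer in interactions:
        if rng.random() >= sample_rate:
            continue  # not sampled
        reply = call_judge(build_judge_prompt(question, answer))
        try:
            score = float(reply.strip())
        except ValueError:
            continue  # skip replies that are not a number
        if 0.0 <= score <= 1.0:
            scores.append(score)  # keep only in-range scores
    return mean(scores) if scores else None


def fake_judge(prompt):
    # Hypothetical stand-in for a judge model: rewards answers that mention Settings.
    return "1.0" if "Settings" in prompt else "0.0"


interactions = [
    ("How do I reset my password?", "Open Settings and choose Reset password."),
    ("How do I cancel my plan?", "I don't know."),
]
print(run_online_eval(interactions, fake_judge, 1.0, random.Random(0)))  # 0.5
```

Sampling bounds the cost of judge calls, and discarding malformed replies keeps one bad response from skewing the average.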

How to use: Install the plugin and sign in to LaunchDarkly when prompted. Then ask Claude for what you need, for example:

  • "Create a flag for the new checkout flow and wrap the code in it."
  • "Which flags are stale and safe to remove?"
  • "Roll out new-checkout to 10% of users in production."
  • "Add an online eval to my support-bot agent config."

Skills are also available directly as /launchdarkly:<skill-name>.
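
To illustrate what rolling out new-checkout to 10% of users means, here is a minimal sketch using deterministic hash bucketing, a common technique for percentage rollouts. It is not LaunchDarkly's bucketing algorithm: the SHA-256 hash, the 100 buckets, the key format, and the in_rollout name are all assumptions.

```python
import hashlib


def in_rollout(flag_key, user_key, percent):
    """Hypothetical check: is this user inside the rollout percentage?"""
    # Hash flag and user together so each flag gets its own assignment (format assumed).
    digest = hashlib.sha256(f"{flag_key}:{user_key}".encode()).digest()
    # Map the first 8 bytes of the digest to a bucket from 0 to 99.
    bucket = int.from_bytes(digest[:8], "big") % 100
    return bucket < percent


# Hypothetical user keys, used to estimate the share that sees the new flow.
users = [f"user-{i}" for i in range(10_000)]
share = sum(in_rollout("new-checkout", u, 10) for u in users) / len(users)
print(f"{share:.1%} of users see new-checkout")
```

Because a user's bucket never changes in this scheme, raising the percentage only adds users: anyone included at 10% stays included at 25%.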

What’s included

  • LaunchDarkly: Connects to mcp.launchdarkly.com

  • agent-graphs: Create and manage agent graphs, which are directed graphs of configs connected by edges with handoff logic. Use when building multi-agent workflows where configs route to each other.
  • alert-investigation: Investigates a firing or recently fired observability alert: finds the firing and replays the value it evaluated, decides whether the alert is chronic noise or a new problem, reuses any automatic inve…
  • apply: Apply LaunchDarkly SDK onboarding: install the dependency (or dual-SDK pair), configure the environment and secrets with consent, add initialization at the entrypoint(s), and verify that the code compiles. Nested under sdk-install; the next step is run.
  • built-in-metrics: Instrument an existing codebase so LaunchDarkly records config metrics (duration, tokens, success/error, tool calls). Walks the ladder (convenience function → config() with a handler package → custom…
  • configs-create: Create and configure configs in LaunchDarkly. Helps you choose between agent and completion mode, create the config, add variations with models and prompts, and verify the setup.
  • configs-targeting: Configure config targeting rules to control which variations are served to different users. Enable percentage rollouts, attribute-based rules, segment targeting, and guarded rollouts.
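
The structure that agent-graphs describes, configs as nodes and handoff logic on the edges, can be sketched as a small routing table. This is an illustration rather than LaunchDarkly's data model: the config names, the keyword conditions, the first-match rule, and the max_hops limit are all hypothetical.

```python
# Hypothetical graph: config name -> ordered list of (handoff condition, target config).
AGENT_GRAPH = {
    "triage": [
        (lambda text: "refund" in text, "billing"),
        (lambda text: "error" in text, "tech-support"),
    ],
    "tech-support": [(lambda text: "outage" in text, "incident")],
    "billing": [],
    "incident": [],
}


def route(graph, start, message, max_hops=10):
    """Follow the first matching edge until no handoff applies; return the path taken."""
    text = message.lower()
    path = [start]
    for _ in range(max_hops):
        edges = graph[path[-1]]
        target = next((dest for matches, dest in edges if matches(text)), None)
        if target is None:
            return path  # the current config handles the message
        path.append(target)
    # Configs can route to each other, so guard against endless cycles.
    raise RuntimeError("too many handoffs")


print(route(AGENT_GRAPH, "triage", "Login error during the outage"))
# ['triage', 'tech-support', 'incident']
```

Keeping handoff rules on the edges lets you add or reroute an agent without changing the routing loop.
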