LaunchNotes
Anthropic verified
Bring LaunchNotes into your AI assistant: draft announcements, turn feedback into roadmap items, and recap how your launches land, all in your own voice.
Other plugins
Frontend Design
Anthropic verified
Frontend design skill for UI/UX implementation
Superpowers
Anthropic verified
Core skills library for Claude Code: TDD, debugging, collaboration patterns, and proven techniques
Code Review
Anthropic verified
Automated code review for pull requests using multiple specialized agents with confidence-based scoring
Context7
Anthropic verified
Upstash Context7 MCP server for up-to-date documentation lookup. Connects to Context7's hosted remote MCP server (https://mcp.context7.com/mcp) to pull version-specific documentation and code examples directly from source repositories into your LLM context. No local Node.js or npx is required. Authenticate with Context7 when prompted.
Code Simplifier
Anthropic verified
Agent that simplifies and refines code for clarity, consistency, and maintainability while preserving functionality
Playwright
Anthropic verified
Browser automation and end-to-end testing MCP server by Microsoft. Enables Claude to interact with web pages, take screenshots, fill forms, click elements, and perform automated browser testing workflows.
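
Context7 and Playwright are both MCP servers, but Context7 is reached over a hosted URL with no local Node.js or npx. A minimal sketch of how that difference might look in a client configuration follows. Only the Context7 URL comes from the listing. The `mcpServers` layout, the `type`, `url`, `command`, and `args` keys, the server names, the `@playwright/mcp@latest` package, running Playwright locally through npx, and the `build_mcp_config` helper are all assumptions for illustration, not the plugins' confirmed setup.

```python
import json

# From the listing: Context7's hosted remote MCP endpoint.
CONTEXT7_URL = "https://mcp.context7.com/mcp"


def build_mcp_config():
    """Hypothetical helper: return an MCP client config as a dict."""
    # Assumption: the client reads an "mcpServers" map using these keys.
    return {
        "mcpServers": {
            # Remote server: only a URL, so no local process is launched.
            "context7": {"type": "http", "url": CONTEXT7_URL},
            # Assumption: Playwright runs locally via npx under this package name.
            "playwright": {
                "command": "npx",
                "args": ["@playwright/mcp@latest"],
            },
        }
    }


if __name__ == "__main__":
    # Print the config as indented JSON.
    print(json.dumps(build_mcp_config(), indent=2))
```

The Context7 entry carries no credentials in this sketch because authentication happens when Context7 prompts for it.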