Law Student

Drills you Socratically, briefs cases, builds outlines, runs bar prep sessions tuned to your jurisdiction, grades IRAC practice, and plans your study schedule, all without ever writing the work for you.

What’s included

  • bar-prep-questions: Bar prep questions (MBE or essay) targeted at your weak subjects and bar jurisdiction. Tracks misses and returns to recurring patterns. Use when the user says "bar prep", "MBE questions", "practice essay",…
  • case-brief: Brief a case in your preferred format. In drill-me mode, makes the student state the holding first. Use when the user says "brief [case]", "what's the holding in", or "case brief", or pastes a case.
  • cold-call-prep: Prep for a cold call. Predicts the professor's likely questions and drills them Socratically, flagging where you're shaky so you know what to re-read before class. Use when the user says "prep for clas…
  • cold-start-interview: About-you interview and materials intake, covering classes, bar jurisdiction, learning style (drill-me vs. explain-to-me), past outlines, graded essays, old exams, MBE sets, syllabi, and papers. Use on a fresh ins…
  • customize: Guided customization of your law-student study profile. Change one thing without re-running the whole cold-start interview. Adjust current classes, learning style, outline preferences, bar prep subje…
  • exam-forecast: Analyze past exams from the same professor to surface patterns (subject weighting, recurring issue-spot traps, favored hypo types, policy-vs-doctrine mix) and forecast likely emphases for the upcomi…

Notion

Auto-connect

Connect your Notion workspace to search, update, and power workflows across tools

Vercel

Auto-connect

Analyze, debug, and manage projects and deployments

PubMed

Search biomedical literature from PubMed

Granola

Auto-connect

The AI notepad for meetings, now in Claude. Ask about your notes, transcripts, and meeting context.

Firecrawl

Search and extract web data

Context7

Up-to-date docs for LLMs and AI code editors
