Lawstronaut

52+ million verified legal records, sourced directly from official authorities.

Connect Claude to the Lawstronaut MCP, a fast, developer-friendly Model Context Protocol server. Access legislation, regulations, case law, regulatory guidance, enforcement actions, legislative history, and more across 170+ jurisdictions. Built for AI-powered legal research, compliance workflows, and enterprise automation, Lawstronaut delivers continuously updated legal data with comprehensive jurisdictional coverage, and every result is traceable to its official source.
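
For developers, a minimal sketch of the JSON-RPC 2.0 message an MCP client sends to discover a server's tools. The tools/list method comes from the MCP specification. The mcp_request helper is hypothetical.

```python
import itertools
import json

# Each JSON-RPC request carries its own id; this counter starts at 1.
_ids = itertools.count(1)


def mcp_request(method, params=None):
    """Hypothetical helper: serialize one JSON-RPC 2.0 request."""
    message = {"jsonrpc": "2.0", "id": next(_ids), "method": method}
    if params is not None:
        message["params"] = params
    return json.dumps(message)


# Ask the server which tools it offers, along with their input schemas.
discover = mcp_request("tools/list")

print(discover)
```

The sketch only builds the message. A real session also needs the MCP initialization handshake and a transport, and the tools/list response is the place to check each tool's actual arguments.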

Plans start at $15 per user per month. Research, draft, automate compliance, and build legal AI workflows on data that stays up to date as the law changes.

Tools

  • list_jurisdictions
  • list_portals
  • list_domains
  • list_subdomains
  • list_categories
  • list_subcategories
  • list_law_types
  • list_authority_types
  • list_issuing_authorities
  • list_documents
  • get_document_text
  • get_markdown
  • get_document_with_version
  • get_source_url
  • horizon_scan

Only use plugins from developers you trust. Anthropic does not control which tools developers make available and cannot verify that they will work as intended or that they won’t change.

General Legal

Submit contracts for attorney review, answer the attorneys' questions, and get redlined documents back without leaving Claude.

By General Legal

RIA Sign

Electronic document signing via WhatsApp

By RIA

Harvey

Answer legal queries, search vaults, and conduct research

By Harvey

Datasite

Manage your M&A data room from Claude

By Datasite

Arca FDA, Trials & PubMed

Free biomedical research and regulatory intelligence: FDA guidance, warning letters, drug labels, device approvals, and scientific literature, with original-source citations. No account needed.

By Arca

Zoho Sign

The Zoho Sign MCP Server lets AI assistants manage document-signing workflows using natural language.

By Zoho Corporation
