Lawtern

Verified sources of Polish and EU law (legislation, case law, decisions, registers, calculators) through the Lawtern MCP connector, plus a package of law-firm skills: research, entity verification, and contract analysis and drafting. Answers are for information only and do not constitute legal advice.

What’s included

  • Lawtern: Connects to mcp.lawtern.com

  • asystent: Entry point for working with Polish and EU law in Lawtern when a request is general or spans several areas at once. Identifies the task, establishes the missing facts, and routes to the appropriate skill in Lawte…
  • orzecznictwo: Research into Polish, CJEU, and ECtHR case law with Lawtern: material for a pleading, the state of the case law, arguments for and against a thesis, judgment summaries, checking case reference numbers. Use when the user asks „czy są w…
  • podmioty: Verification of a counterparty, client, or company in registers through Lawtern: KRS (extract and representation history), CEIDG, REGON, the VAT White List (Biała Lista VAT) and bank account, VIES, beneficial owners (CRBR), …
  • pytanie-prawne: Answers a legal question under Polish or EU law (civil, labor, real estate, inheritance, family, criminal and petty offenses, consumer, tax, administrative, data protection, personal righ…
  • redakcja: Linguistic, stylistic, and formal editing of Polish legal texts using Lawtern's editing rules: contracts, settlements, terms and conditions, clauses, pleadings, letters to ZUS, public offices, and other authorities, opinions,…
  • spory: Litigation and proceedings before authorities under Polish law with Lawtern: analysis of a statement of claim or pleading, assessment of prospects, statement of defense, reply, objection, appeal, statement of claim, case-file chronology (including criminal files), questions for wit…
  • terminy: Legal calculations with Lawtern's calculators: the end of a civil-law or procedural time limit (including for e-Doręczenia, PUE ZUS, and the information portal), limitation periods, statutory interest, interest for late payment, and interest in transac…
  • umowy: Analysis, risk audit, editing, and drafting of contracts, annexes, settlements, and terms and conditions under Polish law (B2B, IT, IP, SaaS, NDA, body leasing, legal services), with provisions, clauses, and party data check…

monday.com

Auto-connect

monday.com project management & CRM for projects, tasks, portfolios, boards, workflows, milestones, dependencies, forms, dashboards, cross-project portfolio status, and critical paths.

Small Business

Pre-built small business workflows to help you run and grow your business. Supports most of the tools you already use. You approve every step that touches money or customers. Install it, then ask Claude to help you get onboarded.

Atlassian

Auto-connect

Search, read and update Jira, Confluence, Bitbucket, Loom and other Atlassian apps with your existing Atlassian permissions.

HubSpot

Auto-connect

CRM context for every answer, insight, and action

Linear

Auto-connect

Manage issues, projects & team workflows in Linear

ClickUp

Auto-connect

Project management & collaboration for teams & agents
