Lawve AI

Discover expert-written skills for legal work

Browse a curated library of legal AI skills written by practicing lawyers, in-house counsel, and legal technologists. Each skill covers a specific workflow, such as contract review, NDA analysis, GDPR compliance, legal drafting, or jurisdiction-specific research. Search the catalog from inside Claude to find the skill that fits your task, then preview its practitioner-authored instructions. Bring expert guidance into your workflow, whether you're at a law firm, working in-house, or building legal tech.

Tools

  • lawvable_search_skills
  • lawvable_get_skill_manifest

Only use plugins from developers you trust. Anthropic does not control which tools developers make available and cannot verify that they will work as intended or that they won’t change.

Other plugins

iManage Work

Governed knowledge. AI ready.

By iManage LLC

CoCounsel Legal

Thomson Reuters CoCounsel Legal, in Claude

By Thomson Reuters

Arca FDA, Trials & PubMed

Free biomedical research and regulatory intelligence: FDA guidance, warning letters, drug labels, device approvals, and scientific literature, with original-source citations. No account needed.

By Arca

Filevine

Connect Claude through the Filevine API to securely access and work with Filevine data and functionality.

By Filevine

8am MyCase

Connect your MyCase practice data to Claude to look up and update matters, contacts, tasks, time, and billing without leaving your AI workspace.

By 8am

NetDocuments

Securely access your documents in NetDocuments

By NetDocuments
