LawVu

Operating system for in-house legal teams

LawVu is the legal operating system for in-house corporate legal teams, combining matter management, contract lifecycle management, spend, intake, documents, and a knowledge base in one unified platform.

Connect Claude to the operational data your legal team relies on every day. Without leaving Claude, you can search and retrieve matters and contracts in natural language, generate status summaries and reports, get answers grounded in your internal legal knowledge base, create new matters or intake requests, update matter status, and create tasks.

You can also combine LawVu data with information from other connected systems, such as CRM or HR platforms, for cross-system reporting and analysis.
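
A minimal sketch of one such cross-system report, counting unsigned contracts per CRM account owner. The records, field names, status values, and the choice to match on counterparty name are all assumptions for illustration, not LawVu or CRM data formats.

```python
from collections import Counter

# Hypothetical records; field names and values are made up for this example.
contracts = [
    {"counterparty": "Acme Ltd", "status": "In review"},
    {"counterparty": "ACME  Ltd", "status": "In review"},
    {"counterparty": "Acme Ltd", "status": "Signed"},
    {"counterparty": "Globex", "status": "In review"},
]
crm_accounts = [{"name": "Acme Ltd", "owner": "Sam"}]


def normalize(name: str) -> str:
    """Lowercase and collapse whitespace so small spelling differences still match."""
    return " ".join(name.lower().split())


def open_contracts_by_owner(contracts: list[dict], accounts: list[dict]) -> Counter:
    """Count unsigned contracts per CRM owner, joining on counterparty name."""
    owners = {normalize(a["name"]): a["owner"] for a in accounts}
    return Counter(
        # Contracts with no CRM match are kept in their own bucket, not dropped.
        owners.get(normalize(c["counterparty"]), "unmatched")
        for c in contracts
        if c["status"] != "Signed"
    )


report = open_contracts_by_owner(contracts, crm_accounts)
print(dict(report))  # prints {'Sam': 2, 'unmatched': 1}
```

Matching on names is fragile, so a shared identifier between the two systems would be a better join key where one exists.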

Access is scoped to each user's own permissions and record access in LawVu, with a full audit trail.
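
The general pattern of per-user access plus an audit trail can be sketched as follows. This is a toy model, assuming a simple member list per record and an in-memory log; the names, fields, and access rule are hypothetical and do not describe how LawVu implements permissions or auditing.

```python
from datetime import datetime, timezone

# Hypothetical data: each matter lists the users allowed to read it.
MATTERS = {"m-1": {"title": "Vendor NDA review", "members": {"alex"}}}
AUDIT_LOG: list[dict] = []


def read_matter_as(user: str, matter_id: str) -> str:
    """Hypothetical helper: return a matter title if the user has access."""
    matter = MATTERS.get(matter_id)
    allowed = matter is not None and user in matter["members"]
    # Record the attempt before enforcing it, so denied requests are logged too.
    AUDIT_LOG.append({
        "time": datetime.now(timezone.utc).isoformat(),
        "user": user,
        "matter": matter_id,
        "allowed": allowed,
    })
    if not allowed:
        raise PermissionError(f"{user} cannot read {matter_id}")
    return matter["title"]


print(read_matter_as("alex", "m-1"))  # prints Vendor NDA review
try:
    read_matter_as("kim", "m-1")
except PermissionError as err:
    print(err)  # prints kim cannot read m-1
```

In this model the same request gives different results for different users, and both outcomes appear in the log.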

Tools

  • add_contract_status_message
  • add_field_option
  • add_matter_status_message
  • create_contract
  • create_matter
  • create_matter_conversation
  • create_matter_conversation_message
  • create_matter_legal_note
  • create_task
  • delete_contract_status_message
  • delete_legal_note
  • delete_matter_conversation
  • delete_matter_conversation_message
  • delete_matter_status_message
  • explain_tool
  • get_article
  • get_contract
  • get_contract_creation_schema
  • get_matter
  • get_matter_creation_schema
  • get_my_profile
  • join_contract
  • join_matter
  • list_articles
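
Each tool name above begins with a verb, which suggests a simple way to sort tools by risk when deciding which calls to review. The sketch below assumes the verb reflects what a tool does (for example, that get_ tools only read); the mapping and the confirmation rule are hypothetical and worth checking against each tool's own description.

```python
# Assumption: the leading verb of a tool name indicates its effect.
EFFECT_BY_VERB = {
    "explain": "read",
    "get": "read",
    "list": "read",
    "add": "write",
    "create": "write",
    "join": "write",
    "delete": "delete",
}


def effect(tool_name: str) -> str:
    """Classify a tool by the text before its first underscore."""
    verb = tool_name.split("_", 1)[0]
    return EFFECT_BY_VERB.get(verb, "unknown")


def needs_confirmation(tool_name: str) -> bool:
    """Hypothetical policy: confirm everything that is not a known read."""
    return effect(tool_name) != "read"


for name in ("get_matter", "create_task", "delete_legal_note"):
    print(name, effect(name), needs_confirmation(name))
# get_matter read False
# create_task write True
# delete_legal_note delete True
```

Unrecognized verbs fall into "unknown" and require confirmation, which is the cautious default if the set of tools changes.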

Only use plugins from developers you trust. Anthropic does not control which tools developers make available and cannot verify that those tools will work as intended or that they won’t change.

Other plugins

Atlassian

Auto-connect

Search, read and update Jira, Confluence, Bitbucket, Loom and other Atlassian apps with your existing Atlassian permissions.

By Atlassian

Linear

Auto-connect

Manage issues, projects & team workflows in Linear

By Linear (Linear Orbit, Inc.)

ClickUp

Auto-connect

Project management & collaboration for teams & agents

By ClickUp

monday.com

Auto-connect

monday.com project management & CRM for projects, tasks, portfolios, boards, workflows, milestones, dependencies, forms, dashboards, cross-project portfolio status, and critical paths.

By monday.com

Google Drive

Search, read, and upload files instantly

By Google

Microsoft 365

Access SharePoint, OneDrive, Outlook, and Teams directly in Claude

By Anthropic
