LawY

Efficiently work with your legal matters and documents from within Claude.

Work with your LawY matters directly from Claude. The LawY MCP server lets you read, write and move documents within your matters. Document content is indexed for both keyword and meaning-based search, helping you find relevant information and work more efficiently across large matters.
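
This listing does not say whether or how LawY combines keyword and meaning-based results. As an illustration only, here is a minimal sketch of one common way to merge two ranked lists, reciprocal rank fusion (RRF). The technique, the function name, the constant k = 60, and the file names are all assumptions, not LawY's implementation.

```python
def reciprocal_rank_fusion(rankings, k=60):
    """Merge ranked lists of document IDs into a single ranking.

    Assumption: RRF with k=60 is an illustrative choice, not LawY's method.
    """
    scores = {}
    for ranking in rankings:
        for rank, doc_id in enumerate(ranking, start=1):
            # Each list contributes 1 / (k + rank), so earlier ranks count more.
            scores[doc_id] = scores.get(doc_id, 0.0) + 1.0 / (k + rank)
    # Highest score first; ties are broken by ID for a stable order.
    return sorted(scores, key=lambda doc_id: (-scores[doc_id], doc_id))


# Hypothetical results from each kind of search, best match first.
keyword_hits = ["lease.pdf", "invoice.pdf", "memo.docx"]
semantic_hits = ["memo.docx", "lease.pdf", "letter.pdf"]

merged = reciprocal_rank_fusion([keyword_hits, semantic_hits])
print(merged)  # ['lease.pdf', 'memo.docx', 'invoice.pdf', 'letter.pdf']
```

In this example, the two documents found by both searches rank above those found by only one. Because RRF uses ranks rather than raw scores, the two searches do not need comparable scoring scales.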

Tools

  • add_document
  • create_folder
  • list_granted_documents
  • list_granted_folders
  • list_granted_matters
  • move_document
  • read_document_text
  • read_original_document
  • request_document_upload
  • search_granted_documents
  • update_existing_document
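
MCP clients invoke tools like these with a JSON-RPC 2.0 "tools/call" request. The sketch below builds such a request for search_granted_documents. Only the tool name comes from the list above; the helper function is hypothetical, and the arguments are left empty. The real argument schema would come from the server's "tools/list" response.

```python
import json


def build_tool_call(request_id, tool_name, arguments):
    """Hypothetical helper: serialize an MCP tools/call request as JSON-RPC 2.0."""
    return json.dumps({
        "jsonrpc": "2.0",
        "id": request_id,  # echoed in the response so it can be matched up
        "method": "tools/call",
        "params": {"name": tool_name, "arguments": arguments},
    })


# Fill in the arguments from the schema in the server's tools/list response.
message = build_tool_call(1, "search_granted_documents", {})
print(message)
```

When the plugin is used from Claude, the client sends these requests on your behalf, so the sketch is only meant to show the shape of the message.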

Only use plugins from developers you trust. Anthropic does not control which tools developers make available and cannot verify that they will work as intended or that they won’t change.

Other plugins

Wispr Flow

Auto-connect

Your meetings, notes, and tasks from Wispr Flow, now available as native context for Claude.

Notion

Auto-connect

Connect your Notion workspace to search, update, and power workflows across tools.

Atlassian

Auto-connect

Search, read and update Jira, Confluence, Bitbucket, Loom and other Atlassian apps with your existing Atlassian permissions.

HubSpot

Auto-connect

CRM context for every answer, insight, and action.

Linear

Auto-connect

Manage issues, projects, and team workflows in Linear.

Granola

Auto-connect

The AI notepad for meetings, now in Claude. Ask about your notes, transcripts and meeting context.
