Layerz: Financial Models

Budgets, forecasts, business plans, and cash flow plans that your agent builds and maintains as live financial models made of items, formulas, dependencies, and scenarios. Five skills (first session, business plan, monthly close, scenarios and cash, review and fix) run on top of the hosted Layerz MCP server. Models are versioned and export to standard Excel files with live formulas.
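
A minimal sketch of how items, formulas, dependencies, and scenarios could fit together in a live model. The item names, figures, data layout, and evaluate helper are all hypothetical and are not the Layerz format or API. The sketch assumes formulas are recomputed in dependency order using a topological sort.

```python
from graphlib import TopologicalSorter

# Hypothetical input items and figures; not the Layerz format or API.
INPUTS = {"units": 1000, "price": 50, "unit_cost": 30, "fixed_costs": 12000}

# Each derived item lists the items it depends on and the formula that combines them.
FORMULAS = {
    "revenue": (("units", "price"), lambda u, p: u * p),
    "variable_costs": (("units", "unit_cost"), lambda u, c: u * c),
    "profit": (
        ("revenue", "variable_costs", "fixed_costs"),
        lambda r, v, f: r - v - f,
    ),
}


def evaluate(overrides=None):
    """Hypothetical helper: compute every item, applying a scenario's input overrides."""
    values = {**INPUTS, **(overrides or {})}
    graph = {name: deps for name, (deps, _) in FORMULAS.items()}
    # static_order() yields each item after everything it depends on.
    for name in TopologicalSorter(graph).static_order():
        if name in FORMULAS:
            deps, formula = FORMULAS[name]
            values[name] = formula(*(values[d] for d in deps))
    return values


base = evaluate()
downside = evaluate({"units": 700})  # the scenario overrides one input
print(base["profit"], downside["profit"])  # 8000 2000
```

In this sketch a scenario stores only the inputs it changes, so every scenario shares the same formulas.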

Other plugins

Frontend Design

Frontend design skill for implementing UI/UX.

Superpowers

Core skills library for Claude Code: test-driven development (TDD), debugging, collaboration patterns, and proven techniques.

Code Review

Automated code review for pull requests, using multiple specialized agents with confidence-based scoring.
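
One way confidence-based scoring could filter findings from several agents, as a rough sketch. The plugin scores each finding on a 0 to 100 scale and posts only high-confidence issues, with a default threshold of 80. The Finding and select_findings names and the short agent labels are this sketch's own.

```python
from dataclasses import dataclass


@dataclass(frozen=True)
class Finding:
    """Hypothetical record of one issue reported by one agent."""
    agent: str
    path: str
    line: int
    confidence: int  # scale: 0 to 100


def select_findings(findings, threshold=80):
    """Drop findings below threshold."""
    kept = [f for f in findings if f.confidence >= threshold]
    return sorted(kept, key=lambda f: f.confidence, reverse=True)


# Hypothetical files and scores.
reported = select_findings([
    Finding("bugs", "app.py", 10, 92),
    Finding("claude-md", "app.py", 10, 60),
    Finding("claude-md", "util.py", 4, 45),
    Finding("git-history", "auth.py", 7, 85),
])
print([(f.agent, f.path) for f in reported])
# [('bugs', 'app.py'), ('git-history', 'auth.py')]
```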

Context7

Upstash Context7 MCP server for up-to-date documentation lookup. Connects to Context7's hosted remote MCP server (https://mcp.context7.com/mcp) to pull version-specific documentation and code examples directly from source repositories into your LLM context. No local Node.js or npx is required. Authenticate with Context7 when prompted.
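
A small sketch of what a client entry for a hosted server might look like: it points at a URL instead of launching a local command. Only the URL comes from this listing. The mcpServers, type, and url keys and the context7 entry name are assumptions about the client's config format, so check them against your client's documentation.

```python
import json

# Assumed config shape; only the URL is taken from the listing.
config = {
    "mcpServers": {
        "context7": {  # hypothetical entry name
            "type": "http",  # remote transport, so no local process is started
            "url": "https://mcp.context7.com/mcp",
        }
    }
}

config_json = json.dumps(config, indent=2)
print(config_json)
```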

Code Simplifier

Agent that simplifies and refines code for clarity, consistency, and maintainability while preserving its functionality.

Playwright

Browser automation and end-to-end testing MCP server by Microsoft. Lets Claude interact with web pages, take screenshots, fill in forms, click elements, and run automated browser tests.