Lead Follow-Up for GoHighLevel

See which GoHighLevel leads are waiting for an answer, get a ready-to-send SMS or email for each one, and send only what you approve. The plugin also finds leads that went quiet, sets reminders and shows who replied. You get all MakeBox tools for GoHighLevel, not only lead follow-up: more than 700 actions for contacts, conversations, calendars, deals, workflows, invoices, emails, social posts and more. One MakeBox plan covers all the tools and all MakeBox plugins for GoHighLevel.

What’s included

  • Makebox Ghl: Connects to mcp.makebox.ai

  • check-follow-up-results: Show which GoHighLevel follow-up messages were delivered, which failed and who wrote back. Use when someone asks "did they reply", "was my SMS delivered", or "how did the follow-ups go".
  • find-waiting-leads: Find GoHighLevel leads who are waiting for an answer, with their last message and how long they have waited. Use when someone asks who is waiting, who they forgot to answer, about unanswered messages,…
  • more-gohighlevel-tools: Read or change any part of GoHighLevel other than lead follow-up, and show everything MakeBox can do there. Use when no other installed skill fits, always before the first tool call, also for a short…
  • revive-quiet-leads: Find GoHighLevel leads who stopped answering and write one short message to bring each of them back, sent only after approval. Use when someone asks about cold, dead, old or ghosted leads, re-engageme…
  • set-follow-up-reminders: Add follow-up reminders as tasks on GoHighLevel contacts, with a clear title, date and time. Use when someone wants to plan the next follow-up with one or more leads, or wants to make sure no lead is forgotten.
  • write-follow-ups: Write one or many replies or follow-ups to leads or customers as SMS or email, show them for approval, then send them from GoHighLevel and check delivery. Use when someone asks to follow up with leads,…
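
The difference between a waiting lead (find-waiting-leads) and a quiet lead (revive-quiet-leads) can be pictured with a minimal sketch. It assumes a lead is waiting when the last message came from them, and quiet when your last message has gone unanswered for a while. The Lead record, its fields, the split_leads helper, the 7-day threshold and the sample leads are all hypothetical; this is not MakeBox's implementation or the GoHighLevel API.

```python
from dataclasses import dataclass
from datetime import datetime, timedelta


# Hypothetical record, not a GoHighLevel or MakeBox data type.
@dataclass(frozen=True)
class Lead:
    name: str
    last_text: str
    last_direction: str  # "inbound" (from the lead) or "outbound" (from you)
    last_at: datetime


# Hypothetical helper; the 7-day default is an assumption.
def split_leads(leads, now, quiet_after=timedelta(days=7)):
    """Return (waiting, quiet) lists of (lead, age) pairs, oldest first."""
    waiting, quiet = [], []
    for lead in leads:
        age = now - lead.last_at
        if lead.last_direction == "inbound":
            # The lead wrote last, so they are waiting for your answer.
            waiting.append((lead, age))
        elif age >= quiet_after:
            # You wrote last and the threshold has passed without a reply.
            quiet.append((lead, age))
    waiting.sort(key=lambda pair: pair[1], reverse=True)
    quiet.sort(key=lambda pair: pair[1], reverse=True)
    return waiting, quiet


# Made-up sample leads, for illustration only.
now = datetime(2025, 1, 15, 12, 0)
leads = [
    Lead("Ana", "Is Friday free?", "inbound", datetime(2025, 1, 15, 9, 0)),
    Lead("Ben", "What does it cost?", "inbound", datetime(2025, 1, 14, 12, 0)),
    Lead("Cara", "Here is the quote.", "outbound", datetime(2025, 1, 1, 12, 0)),
    Lead("Dev", "Thanks for calling.", "outbound", datetime(2025, 1, 14, 12, 0)),
]

waiting, quiet = split_leads(leads, now)
print([lead.name for lead, _ in waiting])  # ['Ben', 'Ana']
print([lead.name for lead, _ in quiet])    # ['Cara']
```

Under these assumptions, a lead you messaged recently (Dev) lands in neither list, because it is still too early to call them quiet.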

HubSpot

Auto-connect

CRM context for every answer, insight, and action

Small Business

Pre-built workflows to help you run and grow your small business. Supports most of the tools you already use. You approve every step that touches money or customers. Install it, then ask Claude to help you get onboarded.

ClickUp

Auto-connect

Project management & collaboration for teams & agents

monday.com

Auto-connect

monday.com project management & CRM for projects, tasks, portfolios, boards, workflows, milestones, dependencies, forms, dashboards, cross-project portfolio status, and critical paths.

Gmail

Draft replies, summarize threads, and search your inbox

Microsoft 365

Access SharePoint, OneDrive, Outlook, and Teams directly in Claude
