Leadfeeder

Turn website visitor signals into pipeline. Six Leadfeeder-powered skills (Getting Started, Daily Visitor Brief, Visitor Company Brief, Outreach Companion, Find My Buyer, and Add to Pipeline) let you identify high-intent accounts, research buyers, find the right contacts, personalise outreach, and add companies to your lists, all from within Claude. New here? Type "Set up my Leadfeeder brief" to run a 30-second readiness check first.

The Leadfeeder plugin lets you turn the companies visiting your website into pipeline without leaving Claude. Leadfeeder shows you which companies are on your site and how well they fit your ideal customer profile. With the plugin, you can ask Claude to identify high-intent accounts, research buyers, find the right contacts, personalise outreach, and add companies to your lists.

Six skills cover the work from first signal to saved account. Getting Started runs a 30-second readiness check. Daily Visitor Brief surfaces the high-intent accounts on your site. Visitor Company Brief researches a company that visited. Find My Buyer finds the right contacts there. Outreach Companion helps you personalise your outreach. Add to Pipeline adds companies to your Leadfeeder lists. The plugin also includes the Leadfeeder connector, which gives Claude access to your Leadfeeder data.

How to use:
Install the plugin and sign in with your own Leadfeeder account. New here? Type “Set up my Leadfeeder brief” to run the readiness check first. Then describe what you want and Claude picks the right skill, whether that’s a brief on today’s visitors, research on a company that visited, the right contacts to reach, or a draft of personalised outreach.

What’s included

  • a-getting-startedOne-time setup and readiness check for the Leadfeeder plugin — confirms the account is configured, checks that ICPs exist, verifies website visitors are actually being tracked, and then runs a sample…
  • add-to-pipelineTag a company and/or add it to a list in Leadfeeder. Use this skill when the user wants to action a company — "tag Acme as Hot Lead", "add Acme to my DACH-Enterprise list", "mark Acme as Tier-1", "put…
  • daily-visitor-briefBuild a prioritised daily brief of website visitor companies from Leadfeeder, ranked by ICP fit and engagement signal. Use this skill when the user asks "what should I work on today", "show me today's…
  • find-my-buyerIdentify the best 1–5 contacts to reach out to at a named company, ranked by Buyer Persona fit and visit identification, plus a buying-committee coverage read showing which departments are covered and…
  • outreach-companionPull visit context and recent signals for a named contact or company and return structured talking points for outreach. Use this skill when the user wants to prepare a personalised message — "draft ou…
  • visitor-company-briefProduce a deep, structured company brief on a single named company from Leadfeeder — firmographics, engagement history, contacts on file, recent intent signals, and a recommended next move. Use this s…

Other plugins

HubSpot

CRM context for every answer, insight, and action

Shopify

Build, manage, and analyze your Shopify store

Firecrawl

Search and extract web data

monday.com

monday.com project management & CRM for projects, tasks, portfolios, boards, workflows, milestones, dependencies, forms, dashboards, cross-project portfolio status, and critical paths.

Playwright

Browser automation and end-to-end testing MCP server by Microsoft. Enables Claude to interact with web pages, take screenshots, fill forms, click elements, and perform automated browser testing workflows.

Small Business

Pre-built small business workflows to help you run and grow your business. Supports a majority of the tools you already use. You approve every step that touches money or customers. Install and then ask Claude to help you get onboarded.
