Leadfeeder

Find, enrich, and act on the companies on your site

Leadfeeder shows you which companies are visiting your website and how well they fit your ideal customer profile. Connect Leadfeeder to Claude and ask in plain language: find the right-fit companies showing interest this week, see what they viewed, enrich them with the right contacts, build and tag lists, and check your usage. Start from the demand your website already creates, not a cold database. You sign in with your own Leadfeeder account and stay in control of what the assistant can do.

Leadfeeder provides business contact data from its B2B database, built from publicly available sources. The legal basis for processing this personal data is Leadfeeder's legitimate interests (Art. 6(1)(f) GDPR) in providing and marketing our services to our users and clients. Individuals can request removal, object to processing, or opt out at https://privacycockpit.leadfeeder.com/ or by contacting privacy@leadfeeder.com. More information is available in our Privacy Center: https://www.leadfeeder.com/privacy/privacy-center/

Tools

  • add_company_to_lists
  • add_contact_to_lists
  • assign_tags_to_company
  • create_company_enrichment_job
  • create_custom_field
  • create_find_contact_data_job
  • create_list
  • create_tag
  • create_web_visits_custom_feed
  • delete_custom_field
  • delete_list
  • delete_tag
  • delete_web_visits_custom_feed
  • enrich_ip
  • estimate_company_enrichment_job
  • estimate_find_contact_data_job
  • get_account_info
  • get_buyer_persona
  • get_buyer_personas
  • get_campaign
  • get_campaign_stats
  • get_campaigns
  • get_companies_by_ids
  • get_company
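The tool names above follow a verb-first pattern, which can help when deciding which calls to approve. The following is a minimal sketch that sorts the listed tools by that leading verb and pairs each create_..._job tool with the estimate_..._job tool of the same name. Only the tool names come from the list. The categories, the helper names (classify, estimate_for), and the idea that a prefix reflects what a tool does are assumptions, not documented Leadfeeder behavior.

```python
from collections import defaultdict

# Tool names copied from the list above.
TOOLS = [
    "add_company_to_lists", "add_contact_to_lists", "assign_tags_to_company",
    "create_company_enrichment_job", "create_custom_field",
    "create_find_contact_data_job", "create_list", "create_tag",
    "create_web_visits_custom_feed", "delete_custom_field", "delete_list",
    "delete_tag", "delete_web_visits_custom_feed", "enrich_ip",
    "estimate_company_enrichment_job", "estimate_find_contact_data_job",
    "get_account_info", "get_buyer_persona", "get_buyer_personas",
    "get_campaign", "get_campaign_stats", "get_campaigns",
    "get_companies_by_ids", "get_company",
]

# Assumption: the leading verb hints at the tool's effect.
# These categories are hypothetical, not defined by Leadfeeder.
CATEGORY_BY_VERB = {
    "get": "read",
    "estimate": "read",
    "add": "write",
    "assign": "write",
    "create": "write",
    "delete": "destructive",
}


def classify(tool):
    """Hypothetical helper: map a tool to a category; unmapped verbs get 'review'."""
    verb = tool.split("_", 1)[0]
    return CATEGORY_BY_VERB.get(verb, "review")


def estimate_for(tool):
    """Hypothetical helper: return the matching estimate_* tool, or None."""
    if tool.startswith("create_") and tool.endswith("_job"):
        candidate = "estimate_" + tool[len("create_"):]
        if candidate in TOOLS:
            return candidate
    return None


# Group every listed tool by its assumed category.
groups = defaultdict(list)
for name in TOOLS:
    groups[classify(name)].append(name)

for category in sorted(groups):
    print(category, len(groups[category]))
# destructive 4
# read 10
# review 1
# write 9
```

Unmapped verbs fall back to "review" rather than "read", so a name like enrich_ip, whose effect is not clear from its prefix, is flagged for a closer look instead of being assumed harmless.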

Only use plugins from developers you trust. Anthropic does not control which tools developers make available and cannot verify that they will work as intended or that they won’t change.

Other plugins

HubSpot

Auto-connect

CRM context for every answer, insight, and action

By HubSpot

Shopify

Build, manage, and analyze your Shopify store

By Shopify

monday.com

Auto-connect

monday.com project management & CRM for projects, tasks, portfolios, boards, workflows, milestones, dependencies, forms, dashboards, cross-project portfolio status, and critical paths.

By monday.com

Small Business

Pre-built small business workflows to help you run and grow your business. Supports most of the tools you already use. You approve every step that touches money or customers. Install it, then ask Claude to help you get onboarded.

Skills · anthropics/knowledge-work-plugins

[Retiring] Intuit QuickBooks

Retiring January 2027. Send QuickBooks invoices, estimates, and payment links; get reports, bills, customers, leads, payroll, benchmarks, and loans. Move to Intuit QuickBooks to keep working in Claude.

By Intuit QuickBooks

Apollo.io

Auto-connect

Find leads by hiring and funding signals, enrich contacts, and manage outreach sequences

By Apollo.io
