LeanData MCP

Connect Claude to LeanData to administer pools, manage meetings, and audit routing.

Run LeanData conversationally. The LeanData MCP (Model Context Protocol) integration connects Claude to LeanData Orchestration and Scheduling: Claude does the reasoning, and LeanData enforces your rules and permissions throughout.

What admins can do:

- Manage who gets work: add or remove pool members, take a rep out of rotation, give a rep their turn back, and change a rep’s share, count, or place in the rotation

- Set up and change pools: create, copy, or delete pools, and edit their settings, distribution, capping, membership rules, and pool managers

- Find out what happened to a record: explain how it was routed, trace its history, and confirm that a notification was sent or a meeting took place

- Run scheduling operations: check live availability, route and book meetings, reassign meetings, approve credit requests, find broken calendar connections, and pull meeting metrics

- Manage BookIt users: invite reps, change their product access, and offboard them from every pool

What reps can do:

- Get their booking links, check their availability, and look up their meetings

- Reschedule or cancel a meeting, or request a credit for a no-show
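
As described earlier, Claude does the reasoning, and LeanData enforces your rules and permissions throughout. A minimal sketch of a permission check follows, using a simple role-to-action table. The action names, the role table, and handle_request are hypothetical and are not LeanData's actual tool names or permission model.

```python
# Hypothetical action names, loosely based on the lists above.
ALLOWED_ACTIONS = {
    "admin": {"remove_pool_member", "copy_pool", "approve_credit"},
    "rep": {"get_booking_link", "reschedule_meeting", "request_credit"},
}


def handle_request(role: str, action: str) -> str:
    """Hypothetical server-side gate: the check runs whatever the model asked for."""
    # Unknown roles get an empty set, so they are denied by default.
    if action not in ALLOWED_ACTIONS.get(role, set()):
        raise PermissionError(f"{role} may not {action}")
    # A real service would perform the action here; this sketch only confirms it.
    return f"ok: {action}"


print(handle_request("rep", "request_credit"))  # ok: request_credit

try:
    handle_request("rep", "approve_credit")
except PermissionError as err:
    print(err)  # rep may not approve_credit
```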

Example prompts:

- “Take Jordan out of rotation while she’s on PTO next week.”

- “Why did the jane.doe@acme.com lead go to Alex?”

- “Copy West SMB as West Mid-Market and turn on weighting.”

- “Remove Sam from every round robin pool he’s in.”

- “List users with a broken calendar connection.”

- “Give me my booking link for the 30-minute intro meeting.”
