Learn with Coursera

Turn any learning intent into a personalized Coursera experience. The plugin asks three quick questions (topic, familiarity, preferred format), searches Coursera's catalog, and delivers the right next step: a course, hands-on project, short video, or live roleplay. It then maps a path forward. Requires the Coursera connector for catalog tools.

  • Installs: 292

Turn any learning goal into a personalized Coursera experience. This plugin acts as an AI learning advisor. It asks three quick diagnostic questions about your topic, current skill level, and preferred way to learn, then searches Coursera's catalog and delivers a matching resource: a structured course, hands-on project, short video, or live roleplay session. After delivering that content, it maps a personalized learning path based on your professional context and goals.

The plugin works in three steps. First, it diagnoses your needs by asking about your topic and how it applies to your role, your familiarity level (from "brand new" to "solid, want more"), and your preferred learning format. Second, it searches Coursera's catalog in real time and delivers matching content. Finally, a Path Finder step reviews course curricula, checks their fit for your role, and recommends a concrete next step, including the course's ratings, its key topics, and the reason it fits your situation.

How to use: State what you want to learn in your own words. Try prompts like:

  • "Teach me SQL for product management"
  • "I want to get better at negotiation"
  • "Help me prepare for a cloud certification"
  • "I need a real foundation in Python. I keep using AI but don't understand what's happening."

The plugin activates automatically when it detects a learning goal. The Coursera connector must be enabled for catalog search and content delivery.

Other plugins

Frontend Design

Frontend design skill for UI/UX implementation

Superpowers

Core skills library for Claude Code: TDD, debugging, collaboration patterns, and proven techniques

Code Review

Automated code review for pull requests using multiple specialized agents with confidence-based scoring

Context7

Upstash Context7 MCP server for up-to-date documentation lookup. Connects to Context7's hosted remote MCP server (https://mcp.context7.com/mcp) to pull version-specific documentation and code examples directly from source repositories into your LLM context. No local Node.js or npx is required. Authenticate with Context7 when prompted.

Code Simplifier

Agent that simplifies and refines code for clarity, consistency, and maintainability while preserving functionality

Playwright

Browser automation and end-to-end testing MCP server by Microsoft. Enables Claude to interact with web pages, take screenshots, fill forms, click elements, and perform automated browser testing workflows.