Learning Commons

K-12 standards, skills, and learning progressions

Connect Learning Commons to Claude to align your content with the academic standards of all 50 states, break those standards into granular learning components, and trace learning progressions. Generate more precise, standards-aligned instructional content that supports coherent learning and reflects educational best practices and learning science.
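
One way to picture how standards, components, and progressions relate is as a small graph. This is a minimal sketch, assuming each standard lists its components and the earlier standards it builds on. The `Standard` class, its fields, `trace_progression`, and the sample records are all hypothetical and do not reflect the actual Learning Commons schema or any real standard.

```python
from dataclasses import dataclass, field


@dataclass
class Standard:
    """Hypothetical record: field names are assumptions, not the real schema."""
    code: str
    statement: str
    components: list[str] = field(default_factory=list)  # granular skills
    builds_on: list[str] = field(default_factory=list)   # codes of prior standards


def trace_progression(standards: dict[str, Standard], code: str) -> list[str]:
    """Hypothetical helper: list prior standards first, ending with `code`."""
    order: list[str] = []
    seen: set[str] = set()

    def visit(current: str) -> None:
        if current in seen:
            return
        seen.add(current)
        # Depth-first post-order: emit prerequisites before the standard itself.
        for prior in standards[current].builds_on:
            visit(prior)
        order.append(current)

    visit(code)
    return order


# Placeholder data, invented for illustration only.
standards = {
    "STD-A": Standard("STD-A", "Count objects", ["say numbers in order"]),
    "STD-B": Standard("STD-B", "Add small numbers", ["combine two groups"], ["STD-A"]),
    "STD-C": Standard("STD-C", "Solve word problems", ["choose an operation"],
                      ["STD-A", "STD-B"]),
}

progression = trace_progression(standards, "STD-C")
skills = [skill for code in progression for skill in standards[code].components]
print(progression)  # ['STD-A', 'STD-B', 'STD-C']
```

As long as the links contain no cycles, every standard appears after the ones it builds on, so `skills` can be read as a candidate teaching order.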

Tools

  • find_learning_components_from_standard
  • find_standards_progression_from_standard
  • find_standard_statement
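
The three tools can be used together for a single standard: look up its statement, break it into components, then trace its progression. This is a minimal sketch, assuming the tools are exposed over the Model Context Protocol (MCP), where a client invokes a tool with a JSON-RPC `tools/call` request. The standard is looked up first, because the later calls need its `caseIdentifierUUID`. The `build_tool_call` helper is hypothetical.

```python
import json

# Tool names are from the listing; the standard is looked up first.
TOOLS = (
    "find_standard_statement",
    "find_learning_components_from_standard",
    "find_standards_progression_from_standard",
)


def build_tool_call(request_id: int, name: str, arguments: dict) -> dict:
    """Hypothetical helper: wrap a tool name in an MCP-style JSON-RPC request."""
    if name not in TOOLS:
        raise ValueError(f"unknown tool: {name}")
    return {
        "jsonrpc": "2.0",
        "id": request_id,
        "method": "tools/call",
        "params": {"name": name, "arguments": arguments},
    }


# Arguments are left empty here; fill them in from each tool's input schema.
calls = [
    build_tool_call(i, name, {})
    for i, name in enumerate(TOOLS, start=1)
]

# The requests are only printed here; nothing is sent over the network.
for call in calls:
    print(json.dumps(call))
```

The argument names come from the input schema each tool publishes, which an MCP client can fetch with a `tools/list` request.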

Only use plugins from developers you trust. Anthropic does not control which tools developers make available and cannot verify that they will work as intended or that they won’t change.

Other plugins

Vercel

Auto-connect

Analyze, debug, and manage projects and deployments

By Vercel

Context7

Up-to-date docs for LLMs and AI code editors

By Context7

Stripe

Payment processing and financial infrastructure tools

By Stripe

Microsoft Learn

Search trusted Microsoft docs to power your development

By Microsoft

Exa

Auto-connect

Web search and code documentation search

By Exa

Jotform

Create forms, surveys, and quizzes, and analyze submissions

By Jotform
