Learning Output Style

Interactive learning mode that requests meaningful code contributions at decision points (mimics the unshipped Learning output style)

  • Installs: 42,241

Turn your Claude Code sessions into interactive learning experiences. This plugin activates a learning mode in which Claude pauses at meaningful decision points and asks you to write 5-10 lines of code instead of handing you a complete solution. You'll build hands-on skills by implementing business logic and error-handling strategies, and by making architectural decisions yourself.

The plugin distinguishes between code worth writing yourself (algorithm choices, design patterns, data structures) and boilerplate that Claude should handle directly (configuration, CRUD operations, obvious implementations). Before requesting your contribution, Claude sets up the file context with function signatures and explains the trade-offs involved.
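
To make that division of labor concrete, here is a minimal sketch of what a file might look like after one such exchange. The scenario (a retry policy for failed HTTP requests) and every name in it (FailedRequest, should_retry, max_attempts) are hypothetical, not actual plugin output. Claude would supply the data class, the signature, and the trade-off note; you would write the short decision logic.

```python
from dataclasses import dataclass


# Scaffolding Claude might write. All names here are hypothetical.
@dataclass
class FailedRequest:
    status: int   # HTTP status code of the failed response
    attempt: int  # 1 for the first try, 2 for the first retry, and so on


def should_retry(req: FailedRequest, max_attempts: int = 3) -> bool:
    """Decide whether a failed request should be retried.

    Trade-off: retrying more often hides transient failures from users,
    but it adds latency and load on a server that may already be struggling.
    """
    # Your contribution starts here: one possible policy among several.
    if req.attempt >= max_attempts:
        return False                 # retry budget is used up
    if req.status == 429:
        return True                  # rate limited, may succeed later
    if 500 <= req.status < 600:
        return req.status != 501     # server errors, except Not Implemented
    return False                     # other statuses are treated as permanent
```

The body has more than one defensible answer (you might also retry on 408, for instance), which is what makes it a good candidate for writing yourself.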

The plugin also provides educational insights during coding sessions: brief explanations of codebase patterns, design decisions, and implementation approaches, set apart in distinct insight blocks.

How to use: Once installed, the plugin activates automatically at session start. Work on your coding tasks as usual, and Claude will pause at key decision points to request your input. No slash commands or special invocations are required; just start coding and learn by doing.
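
A script that runs at session start can print extra instructions for Claude to pick up as context. The sketch below is a Claude Code SessionStart hook that prints JSON with hookSpecificOutput, hookEventName, and additionalContext fields to standard output. It is not a description of this plugin's source, and the instruction text and the names LEARNING_INSTRUCTIONS and session_start_payload are hypothetical.

```python
import json

# Hypothetical instruction text, not the plugin's actual prompt.
LEARNING_INSTRUCTIONS = (
    "At meaningful decision points, set up the function signature, explain "
    "the trade-offs, and ask the user to write 5-10 lines of code. "
    "Write boilerplate directly."
)


def session_start_payload(instructions: str) -> str:
    """Serialize the instructions as JSON for a session-start hook.

    Claude Code reads these field names from the hook's stdout.
    """
    return json.dumps({
        "hookSpecificOutput": {
            "hookEventName": "SessionStart",
            "additionalContext": instructions,
        }
    })


if __name__ == "__main__":
    # Print the payload so the host process can read it from stdout.
    print(session_start_payload(LEARNING_INSTRUCTIONS))
```

Under this design Claude Code adds the instructions to Claude's context at session start.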

Other plugins

Frontend Design

Frontend design skill for UI/UX implementation

Superpowers

Core skills library for Claude Code: TDD, debugging, collaboration patterns, and proven techniques

Code Review

Automated code review for pull requests using multiple specialized agents with confidence-based scoring

Context7

Upstash Context7 MCP server for up-to-date documentation lookup. Connects to Context7's hosted remote MCP server (https://mcp.context7.com/mcp) to pull version-specific documentation and code examples directly from source repositories into your LLM context. No local Node.js or npx is required. Authenticate with Context7 when prompted.

Code Simplifier

Agent that simplifies and refines code for clarity, consistency, and maintainability while preserving functionality

Playwright

Browser automation and end-to-end testing MCP server by Microsoft. Enables Claude to interact with web pages, take screenshots, fill forms, click elements, and perform automated browser testing workflows.