dot.

Get feedback on anything you build in Claude.

Build something in Claude. Get feedback in seconds. Say "add dot. feedback to my artifact" and Claude creates a shareable review link. Anyone with the link can click anywhere on the page to leave pinned comments. No deployment, no signup for reviewers, no switching tabs. It works with Claude artifacts, Vercel previews, Lovable, v0, or any other URL. You can also ask Claude to check your feedback or list your projects without leaving the conversation.

Tools

  • create_review_link
  • list_projects
  • get_feedback

Only use plugins from developers you trust. Anthropic does not control which tools developers make available and cannot verify that they will work as intended or that they won’t change.

Shopify

Build, manage, and analyze your Shopify store

By Shopify

HubSpot

Auto-connect

CRM context for every answer, insight, and action

By HubSpot

Firecrawl

Search and extract web data

By Firecrawl

Netlify

Create, deploy, manage, and secure websites on Netlify

By Netlify

Lovable

Auto-connect

Build, iterate, inspect, and deploy Lovable apps

By Lovable

Gamma

Create presentations, docs, socials, and sites with AI

By Gamma
