Leeward Product Management Toolkit

Product management (PM) skills, commands, and agents covering the full PM workflow: market research, competitive analysis, strategy, pricing, launch planning, PRDs, sprint planning, OKRs, stakeholder updates, and adversarial review.

Other plugins

Frontend Design

Frontend design skill for UI/UX implementation.

Superpowers

Core skills library for Claude Code: test-driven development (TDD), debugging, collaboration patterns, and proven techniques.

Code Review

Automated code review for pull requests, using multiple specialized agents with confidence-based scoring.
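
The listing does not say how scores are combined, so here is a minimal sketch of one way confidence-based scoring across several agents could work. The Finding fields, the select_findings helper, and the agent names are all hypothetical and are not taken from the plugin. The 0 to 100 scale and the default cutoff of 80 are the plugin's own.

```python
from dataclasses import dataclass


@dataclass(frozen=True)
class Finding:
    """Hypothetical record of one issue raised by one review agent."""
    agent: str
    location: str
    message: str
    confidence: int  # scale: 0 to 100


def select_findings(findings, threshold=80):
    """Hypothetical helper: merge duplicates, then drop low-confidence issues."""
    best = {}
    for finding in findings:
        # Assumption: same location and message means the same issue.
        key = (finding.location, finding.message)
        if key not in best or finding.confidence > best[key].confidence:
            best[key] = finding
    # Keep issues at or above the cutoff, most confident first.
    kept = [f for f in best.values() if f.confidence >= threshold]
    return sorted(kept, key=lambda f: f.confidence, reverse=True)


# Illustrative input only; agent names and scores are made up.
sample = [
    Finding("bugs", "app.py:10", "possible None dereference", 70),
    Finding("history", "app.py:10", "possible None dereference", 90),
    Finding("style", "app.py:22", "unclear variable name", 40),
    Finding("bugs", "db.py:5", "connection is never closed", 85),
]
selected = select_findings(sample)
for item in selected:
    print(item.confidence, item.location, item.message)
```

A cutoff like this trades recall for fewer false positives: raising it hides more speculative comments but can also hide real issues.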

Context7

Upstash Context7 MCP server for up-to-date documentation lookup. Connects to Context7's hosted remote MCP server (https://mcp.context7.com/mcp) to pull version-specific documentation and code examples directly from source repositories into your LLM context. No local Node.js or npx is required. Authenticate with Context7 when prompted.
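
To show why no local runtime is needed, this minimal sketch builds a client configuration entry that points at the hosted server by URL. Only the URL comes from the listing. The mcpServers, type, and url keys assume an MCP client that accepts this JSON layout, and the remote_mcp_config helper and the server name "context7" are hypothetical.

```python
import json


def remote_mcp_config(name, url):
    """Hypothetical helper: describe a remote MCP server reached over HTTP."""
    # Assumed layout; check your MCP client's documentation for exact keys.
    return {"mcpServers": {name: {"type": "http", "url": url}}}


# The entry holds a URL rather than a local command to launch.
config = remote_mcp_config("context7", "https://mcp.context7.com/mcp")
config_json = json.dumps(config, indent=2)
print(config_json)
```

The sketch stores no credentials, on the assumption that authentication happens interactively when Context7 prompts for it.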

Code Simplifier

Agent that simplifies and refines code for clarity, consistency, and maintainability while preserving its functionality.

Playwright

Browser automation and end-to-end testing MCP server by Microsoft. Enables Claude to interact with web pages, take screenshots, fill forms, click elements, and perform automated browser testing workflows.