Legal

Speed up contract review, NDA triage, and compliance workflows for in-house legal teams. Draft legal briefs, organize precedent research, and manage institutional knowledge.

The Legal plugin automates contract review, NDA triage, compliance workflows, legal briefings, and templated responses, all configurable to your organization's playbook and risk tolerances. It is built for commercial counsel, product counsel, privacy/compliance, and litigation support teams.

Use /review-contract to review contracts clause by clause against your configured negotiation playbook, with GREEN/YELLOW/RED flags and specific redline suggestions. Use /triage-nda to pre-screen incoming NDAs quickly and route each one to standard approval, counsel review, or full review.

Use /vendor-check to check the status of vendor agreements, /brief to generate contextual briefings (daily briefs, topic research, or incident response), and /respond to create templated responses to common inquiries such as data subject requests and discovery holds.
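
A templated reply generally pairs a fill-in template with a check for inquiries that should be escalated instead. The sketch below shows one way that could look, using a simple keyword match as the escalation check. The template wording, keyword list, and draft_response helper are hypothetical and are not taken from the plugin.

```python
from string import Template

# Hypothetical templates; real wording would come from your configuration.
TEMPLATES = {
    "data_subject_request": Template(
        "Dear $name, we received your request on $date and are reviewing it."
    ),
    "discovery_hold": Template(
        "$name, please preserve all records related to $matter."
    ),
}

# Assumption: any of these words means a template should not be used.
ESCALATION_KEYWORDS = ("regulator", "subpoena")


def draft_response(kind: str, inquiry: str, **fields: str) -> tuple[str, str]:
    """Return ("escalate", reason) or ("draft", filled-in template)."""
    text = inquiry.lower()
    for keyword in ESCALATION_KEYWORDS:
        if keyword in text:
            return "escalate", f"inquiry mentions '{keyword}'"
    # substitute() raises KeyError if a placeholder has no matching field.
    return "draft", TEMPLATES[kind].substitute(fields)


status, body = draft_response(
    "data_subject_request", "Please send me my data.", name="A. Doe", date="May 1"
)
print(status, body)
```

Running the escalation check first ensures no draft is produced for an inquiry that needs individual attention.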

Configure your playbook in a local settings file to define standard positions, acceptable ranges, and escalation triggers. Connect your document management, chat, and project tracking tools via the Model Context Protocol (MCP) for richer context. All outputs should be reviewed by licensed attorneys.
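
The settings file is a Markdown file named `legal.local.md`, and the following is a sketch of how standard positions, acceptable ranges, and escalation triggers are expressed in it and might be sanity-checked. The helper function is for illustration only.

```python
import re

# Excerpt of a legal.local.md playbook.
PLAYBOOK_MD = """
### Limitation of Liability
- Standard position: Mutual cap at 12 months of fees paid/payable
- Acceptable range: 6-24 months of fees
- Escalation trigger: Uncapped liability, consequential damages inclusion
"""


def load_playbook(text: str) -> dict:
    """Parse the playbook and reject internally inconsistent rules."""
    playbook = {}
    for section in text.split("### ")[1:]:
        clause, *lines = section.strip().splitlines()
        rule = dict(line[2:].split(": ", 1) for line in lines if line.startswith("- "))
        if "Acceptable range" in rule:
            low, high = map(int, re.search(r"(\d+)-(\d+)", rule["Acceptable range"]).groups())
            standard = int(re.search(r"\d+", rule["Standard position"]).group())
            if not low <= standard <= high:
                raise ValueError(f"{clause}: standard position is outside its range")
        playbook[clause] = rule
    return playbook


playbook = load_playbook(PLAYBOOK_MD)
print(playbook["Limitation of Liability"]["Escalation trigger"])
# Uncapped liability, consequential damages inclusion
```

Validating on load catches a mistyped range before it can affect a review.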

What’s included

  • brief: Generate contextual briefings for legal work (daily summary, topic research, or incident response). Use when you are starting your day and need a scan of legal-relevant items across email, calendar, and contr…
  • compliance-check: Run a compliance check on a proposed action, product feature, or business initiative, surfacing applicable regulations, required approvals, and risk areas. Use when launching a feature that touches pe…
  • legal-response: Generate a response to a common legal inquiry using configured templates, with built-in escalation checks for situations that shouldn't use a templated reply. Use when responding to data subject reque…
  • legal-risk-assessment: Assess and classify legal risks using a severity-by-likelihood framework with escalation criteria. Use when evaluating contract risk, assessing deal exposure, classifying issues by severity, or determ…
  • meeting-briefing: Prepare structured briefings for meetings with legal relevance and track resulting action items. Use when preparing for contract negotiations, board meetings, compliance reviews, or any meeting where…
  • review-contract: Review a contract against your organization's negotiation playbook to flag deviations, generate redlines, and provide business impact analysis. Use when reviewing vendor or customer agreements, when you ne…
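
The severity-by-likelihood framework mentioned for legal-risk-assessment can be sketched as a simple scoring matrix. The 1 to 5 scales, the multiplication, the cutoffs, and the risk levels follow the skill's risk score table; the assess_risk helper is for illustration.

```python
def assess_risk(severity: int, likelihood: int) -> tuple[int, str]:
    """Return (score, risk level) for ratings from 1 to 5."""
    if not (1 <= severity <= 5 and 1 <= likelihood <= 5):
        raise ValueError("ratings must be between 1 and 5")

    score = severity * likelihood  # Risk Score = Severity x Likelihood
    # Score ranges: 1-4 Low, 5-9 Medium, 10-15 High, 16-25 Critical.
    if score >= 16:
        return score, "Critical Risk"
    if score >= 10:
        return score, "High Risk"
    if score >= 5:
        return score, "Medium Risk"
    return score, "Low Risk"


print(assess_risk(2, 3))  # (6, 'Medium Risk')
print(assess_risk(5, 1))  # (5, 'Medium Risk')
```
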

Google Drive

Search, read, and upload files instantly

Microsoft 365

Access SharePoint, OneDrive, Outlook, and Teams directly in Claude

Slack

Auto-connect

Send messages, create canvases, and fetch Slack data

Notion

Auto-connect

Connect your Notion workspace to search, update, and power workflows across tools

Atlassian

Auto-connect

Search, read, and update Jira, Confluence, Bitbucket, Loom, and other Atlassian apps with your existing Atlassian permissions

Vercel

Auto-connect

Analyze, debug, and manage projects and deployments
