Legal Brain Agent

A legal-specialized AI agent built on one of Japan's largest legal databases

The Legal Brain Agent MCP server gives lawyers and corporate legal professionals direct access from Claude to one of Japan's leading legal databases. Developed by Bengo4.com, Japan's leading legal platform, it is an AI agent specialized for legal work: it searches across a vast range of sources, including statutes, case law, books, and guidelines, and carries out complex research and tasks autonomously.

Every output from Legal Brain Agent cites its sources and is grounded in highly reliable material, so the answers are substantiated and ready to use in day-to-day legal practice.

Based on those answers, users can also draft documents directly within Claude, such as legal documents, reports for executives, negotiation materials, and internal company regulations.

Note: A paid Legal Brain Agent contract is required to use this server.

Tools

  • ask_legalbrain

Only use plugins from developers you trust. Anthropic does not control which tools developers make available and cannot verify that they will work as intended or that they won’t change.

Other plugins

Vercel

Analyze, debug, and manage projects and deployments

Context7

Up-to-date docs for LLMs and AI code editors

Stripe

Payment processing and financial infrastructure tools

CoCounsel Legal

Thomson Reuters CoCounsel Legal, in Claude

Litigation Legal

Manages the litigation portfolio (matters, deadlines, holds, demands, outside counsel) and does the work: patent and civil claim charts, chronologies, deposition prep, privilege logs, and brief drafting. Adapts to how you handle litigation: in-house, at a firm, or solo.

Midpage Legal Research

Research US case law, statutes, and regulations, plus live dockets from federal and state courts.
