Legal Builder Hub

Finds, evaluates, and installs community legal skills, with a security review gate before anything lands in your environment.

What’s included

  • auto-updater: Check installed community skills for updates. Shows a diff and requires explicit approval before applying. Use when the user says "check for updates", "update my skills", "anything new for my installe…
  • cold-start-interview: Practice-profile interview that recommends and installs a starter pack of community legal skills. This IS the cold start for the whole ecosystem: it asks what kind of lawyer you are and recommends wh…
  • customize: Guided customization of your Legal Builder Hub profile. Change one thing without re-running the whole cold-start interview. Adjust practice profile, installed starter pack, watched registries, update…
  • disable: Disable a community skill installed through the hub without removing its files. Use when the user wants to temporarily quiet a community skill ("disable [skill]"), stop its hooks from firing while kee…
  • registry-browser: Search watched registries for community legal skills, showing matches with descriptions and offering to show the full SKILL.md before install. Use when the user says "browse", "search skills", "find a…
  • related-skills-surfacer: Suggest community skills based on recent activity in other plugins. Checks whether the community has built something relevant to a task and mentions it once, non-intrusively. Use when the user says "i…

  • registry-sync: Periodic check of watched registries for new and updated skills. Posts notifications per update preferences. Trigger: "sync registries", "anything new", or on schedule.
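
The registry-sync and auto-updater entries above describe a check-then-approve flow: find new and updated skills, show a diff, and change nothing without explicit approval. Here is a minimal sketch of that flow, not the plugin's actual implementation. It assumes each skill is just the text of its SKILL.md keyed by name, and that "new" means listed in a registry but not installed locally. The functions sync_registry and apply_updates, the approve callback, and the sample skill names are all hypothetical.

```python
import difflib
from typing import Callable

# Assumption: a skill is modeled as {name: SKILL.md text}.
Skills = dict[str, str]


def sync_registry(installed: Skills, registry: Skills) -> dict[str, list[str]]:
    """Hypothetical helper: report new and updated skills without changing anything."""
    # Assumption: "new" means present in the registry but not installed.
    new = sorted(name for name in registry if name not in installed)
    # "Updated" means installed, but the registry text differs from the local copy.
    updated = sorted(
        name
        for name in registry
        if name in installed and registry[name] != installed[name]
    )
    return {"new": new, "updated": updated}


def apply_updates(
    installed: Skills,
    registry: Skills,
    approve: Callable[[str, str], bool],
) -> list[str]:
    """Hypothetical helper: apply only the updates that `approve` accepts."""
    applied = []
    for name in sync_registry(installed, registry)["updated"]:
        # Build a unified diff from the installed text to the registry text.
        diff = "\n".join(
            difflib.unified_diff(
                installed[name].splitlines(),
                registry[name].splitlines(),
                fromfile=f"installed/{name}",
                tofile=f"registry/{name}",
                lineterm="",
            )
        )
        # The local copy is overwritten only on an explicit yes.
        if approve(name, diff):
            installed[name] = registry[name]
            applied.append(name)
    return applied


# Hypothetical sample skills, for illustration only.
installed = {
    "nda-review": "Check term length.\n",
    "cite-check": "Verify citations.\n",
}
registry = {
    "nda-review": "Check term length.\nCheck governing law.\n",
    "cite-check": "Verify citations.\n",
    "lease-review": "Check renewal options.\n",
}

print(sync_registry(installed, registry))
# {'new': ['lease-review'], 'updated': ['nda-review']}
print(apply_updates(installed, registry, lambda name, diff: False))  # []
print(apply_updates(installed, registry, lambda name, diff: True))  # ['nda-review']
```

In this sketch the check is read-only, so it could safely run on a schedule, while every write goes through the approve callback, which is where a user would see the diff and answer yes or no.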

Other plugins

Figma

Auto-connect

Generate diagrams and better code from Figma context

Superpowers

Core skills library for Claude Code: TDD, debugging, collaboration patterns, and proven techniques

Supabase

Auto-connect

Manage databases, authentication, and storage

Cloudflare

Build websites and applications, and manage your Cloudflare account

Design

Accelerate design workflows from exploration to pixel-perfect specs: critique, design system management, UX writing, accessibility audits, research synthesis, and dev handoff.

Playwright

Browser automation and end-to-end testing MCP server by Microsoft. Enables Claude to interact with web pages, take screenshots, fill forms, click elements, and perform automated browser testing workflows.
