Legal Clinic

Sets up the clinic, onboards students, runs structured intake, tracks deadlines with malpractice-aware caution, and hands off cases at semester end. Built within the bounds of ABA Formal Op. 512.

What’s included

  • build-guide: Help a clinic supervisor author a practice-area guide that configures how student-facing skills behave, including intake questions, pedagogy posture (assist / guide / teach), review gates, cross-plugin checks,…
  • client-comms-log: Log a client communication (call, email, text, letter, in-person, voicemail). Append-only per-case record with dated entries, direction, medium, summary, and action items. Works alongside /client-letter a…
  • client-intake: Structured intake with practice-area templates, cross-area issue spotting, conflict flags, and triage classification. Produces a formatted case summary that the student analyzes and the professor reviews. Doe…
  • client-letter: Routine client correspondence from templates (appointment confirmations, document requests, brief "we filed it" updates). Plain language, required elements, supervision routing. NOT substantive advice…
  • cold-start-interview: Professor's one-time clinic setup, covering practice areas, jurisdiction, supervision style (formal review queue / configurable flags / lighter-touch), and handbook/rules upload. Writes CLAUDE.md so every oth…
  • customize: Guided customization of your legal clinic profile. Change one thing without re-running the whole cold-start interview. Adjust clinic profile, jurisdiction, supervision style, practice-area templates,…
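
The append-only record that client-comms-log describes can be pictured with a minimal in-memory sketch. The fields (date, direction, medium, summary, action items) and the list of media come from the skill description. The class names, method names, inbound/outbound direction values, case ID, and sample entry are hypothetical, and this is not the plugin's actual storage format.

```python
from dataclasses import dataclass
from datetime import date
from enum import Enum


class Medium(Enum):
    # Media listed in the client-comms-log description.
    CALL = "call"
    EMAIL = "email"
    TEXT = "text"
    LETTER = "letter"
    IN_PERSON = "in-person"
    VOICEMAIL = "voicemail"


class Direction(Enum):
    # Assumption: direction means inbound or outbound.
    INBOUND = "inbound"
    OUTBOUND = "outbound"


@dataclass(frozen=True)  # frozen: fields cannot be reassigned after creation
class CommEntry:
    """Hypothetical shape of one dated log entry."""
    on: date
    direction: Direction
    medium: Medium
    summary: str
    action_items: tuple[str, ...] = ()


class CaseCommsLog:
    """Hypothetical per-case log with no public update or delete method."""

    def __init__(self, case_id: str) -> None:
        self.case_id = case_id
        self._entries: list[CommEntry] = []

    def append(self, entry: CommEntry) -> None:
        self._entries.append(entry)

    def entries(self) -> tuple[CommEntry, ...]:
        # Return an immutable snapshot so callers cannot alter the history.
        return tuple(self._entries)


# Hypothetical usage with a made-up case ID and entry.
log = CaseCommsLog("example-case")
log.append(CommEntry(
    on=date(2025, 1, 15),
    direction=Direction.INBOUND,
    medium=Medium.VOICEMAIL,
    summary="Client asked to reschedule the appointment.",
    action_items=("Return call",),
))
```

In a log shaped like this, a correction is recorded as a new entry rather than an edit, so the earlier history stays intact for the supervising professor or the next student on the case.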

Notion

Auto-connect

Connect your Notion workspace to search, update, and power workflows across tools

Atlassian

Auto-connect

Search, read and update Jira, Confluence, Bitbucket, Loom and other Atlassian apps with your existing Atlassian permissions.

Linear

Auto-connect

Manage issues, projects & team workflows in Linear

ClickUp

Auto-connect

Project management & collaboration for teams & agents

Zoom for Claude

Auto-connect

Search, recap, and act on your Zoom meetings

monday.com

Auto-connect

monday.com project management & CRM for projects, tasks, portfolios, boards, workflows, milestones, dependencies, forms, dashboards, cross-project portfolio status, and critical paths.
