Legal Data Hunter

Search 23M+ legal docs in 160+ jurisdictions.

Legal Data Hunter aims to build the world's first omni-jurisdictional legal database, giving Claude access to 23M+ documents from 160+ jurisdictions through a single MCP server. We ingest directly from official registries (Légifrance, EUR-Lex, BOE, RIS, the Bundesgerichtshof, the European Court of Human Rights, and 180+ more), covering consolidated EU law, supreme and constitutional court case law, and official doctrine. Resolve loose citations (ECLI, CELEX, case numbers), run hybrid semantic + keyword searches with filters, and fetch full document text. Authoritative primary sources only, no scraped web copies.
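
The listing does not say how semantic and keyword results are combined. As a rough illustration of what hybrid search with filters can mean in general, here is a minimal sketch using reciprocal rank fusion, a common technique. The function name, the document IDs, and the `allowed` filter are the example's own, and `k = 60` is the value typically used for this formula.

```python
from collections import defaultdict


def reciprocal_rank_fusion(rankings, allowed=None, k=60):
    """Merge ranked lists of document IDs into one list, best first."""
    scores = defaultdict(float)
    for ranking in rankings:
        # Apply the filter (e.g. IDs from one jurisdiction) before assigning ranks.
        kept = [d for d in ranking if allowed is None or d in allowed]
        for rank, doc_id in enumerate(kept, start=1):
            # Earlier positions contribute more; k dampens the gap between ranks.
            scores[doc_id] += 1.0 / (k + rank)
    # Highest fused score first; ties are broken by ID for a stable order.
    return sorted(scores, key=lambda d: (-scores[d], d))


# Sample result lists from the two retrievers.
semantic = ["doc-a", "doc-b", "doc-c"]
keyword = ["doc-b", "doc-d", "doc-a"]

fused = reciprocal_rank_fusion([semantic, keyword])
print(fused)  # ['doc-b', 'doc-a', 'doc-d', 'doc-c']
```

Fusing ranks instead of raw scores avoids having to calibrate embedding similarities against keyword scores, and documents found by both retrievers rise to the top.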

Tools

  • search
  • resolve_reference
  • get_document
  • discover_countries
  • discover_sources
  • get_filters
  • report_source_issue

Only use plugins from developers you trust. Anthropic does not control which tools developers make available and cannot verify that they will work as intended or that they won’t change.

Other plugins

Vercel

Auto-connect

Analyze, debug, and manage projects and deployments

By Vercel

Context7

Up-to-date docs for LLMs and AI code editors

By Context7

Stripe

Payment processing and financial infrastructure tools

By Stripe

Microsoft Learn

Search trusted Microsoft docs to power your development

By Microsoft

CourtListener

Legal research across millions of court records

By Free Law Project

Lawstronaut

52+ million verified legal records, sourced directly from official authorities.

By Lawstronaut
