LegalZoom

LegalZoom Plugin - AI-powered business legal assistance with contract review and attorney consultation

  • Installs: 4,371

AI-powered legal assistance for business and personal needs. The LegalZoom plugin reviews contracts with automated risk assessment, rates critical clauses and potential issues on a RED/YELLOW/GREEN risk framework, and connects you to LegalZoom's network of licensed attorneys when you need professional expertise. Every AI-generated analysis includes confidence scores and a clear disclaimer that it does not constitute legal advice.
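
To make the risk framework concrete, here is a minimal sketch of how such a report could be structured. Only the three color labels, the confidence scores, and the presence of a disclaimer come from this listing. The names Risk, Finding, and render_report, the sample confidence values, and the disclaimer wording belong to this sketch, not the plugin's actual code.

```python
from dataclasses import dataclass
from enum import IntEnum

# Placeholder wording for this sketch.
DISCLAIMER = "AI-generated analysis; not legal advice."


class Risk(IntEnum):
    """A larger value means higher risk."""
    GREEN = 0
    YELLOW = 1
    RED = 2


@dataclass(frozen=True)
class Finding:
    """Sample record for one reviewed clause."""
    clause: str
    risk: Risk
    confidence: float


def render_report(findings):
    """Return a text report with the riskiest clauses first."""
    lines = []
    for f in sorted(findings, key=lambda item: item.risk, reverse=True):
        lines.append(f"[{f.risk.name}] {f.clause} (confidence {f.confidence:.0%})")
    # The disclaimer is always the last line, even with no findings.
    lines.append(DISCLAIMER)
    return "\n".join(lines)


print(render_report([
    Finding("Payment terms", Risk.GREEN, 0.9),
    Finding("Liability", Risk.RED, 0.75),
]))
```

Keeping risk and confidence as separate fields lets a reader tell a confident RED rating from an uncertain one.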

The /review-contract command analyzes contracts supplied as PDF, DOCX, or pasted text. It classifies the agreement type, extracts the governing jurisdiction, and evaluates key provisions such as liability, IP, confidentiality, and payment terms. It then flags clauses that need negotiation and recommends attorney review when warranted.
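
The classify, extract, and evaluate steps can be sketched as a small pipeline over pasted text. This sketch swaps in simple keyword and regular-expression matching where the plugin uses AI analysis, so it only shows the shape of the workflow. The function review_contract, the keyword lists, and the red-flag patterns belong to this sketch, not the plugin.

```python
import re

# Sample keywords standing in for AI classification.
TYPE_KEYWORDS = {
    "NDA": ("non-disclosure", "confidential information"),
    "Services agreement": ("statement of work", "services"),
}

# Sample patterns standing in for AI evaluation of each provision.
RED_FLAGS = {
    "liability": r"unlimited liability",
    "IP": r"assigns? all (?:right|intellectual property)",
    "confidentiality": r"in perpetuity",
    "payment terms": r"net\s*(?:90|120)",
}

# Captures capitalized words after a common governing-law phrase.
JURISDICTION = re.compile(
    r"governed by the laws of (?:the State of )?([A-Z][a-z]+(?: [A-Z][a-z]+)*)"
)


def review_contract(text):
    """Return a rough summary of a contract given as plain text."""
    lowered = text.lower()
    # Step 1: the first agreement type with a matching keyword wins.
    kind = next(
        (name for name, words in TYPE_KEYWORDS.items()
         if any(word in lowered for word in words)),
        "Unknown",
    )
    # Step 2: extract the jurisdiction, or None if the phrase is absent.
    match = JURISDICTION.search(text)
    # Step 3: list provisions whose red-flag pattern appears.
    flagged = [name for name, pattern in RED_FLAGS.items()
               if re.search(pattern, lowered)]
    return {
        "type": kind,
        "jurisdiction": match.group(1) if match else None,
        "flagged": flagged,
    }


SAMPLE = (
    "This Non-Disclosure Agreement is governed by the laws of the State of "
    "New York. Recipient accepts unlimited liability."
)
print(review_contract(SAMPLE))
```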

The attorney-assist skill connects you directly to a LegalZoom attorney and passes along the full conversation context. It verifies your plan entitlements, matches you with the right legal specialty, compiles relevant documentation, and shows real-time availability with named attorneys and specific time slots. The skill requires a LegalZoom Business Attorney Plan.
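
As a rough sketch, the handoff checks the plan first and then bundles the conversation, the documents, and matching time slots. The Slot type, the build_handoff function, its parameters, and the sample attorney names are hypothetical and do not reflect a real LegalZoom API. A fixed list stands in for live availability, and the specialty is passed in rather than inferred.

```python
from dataclasses import dataclass
from datetime import datetime

REQUIRED_PLAN = "Business Attorney Plan"


@dataclass(frozen=True)
class Slot:
    """Hypothetical record for one bookable consultation."""
    attorney: str
    specialty: str
    start: datetime


def build_handoff(plans, specialty, conversation, documents, slots, now):
    """Check entitlement, then bundle context with matching future slots."""
    if REQUIRED_PLAN not in plans:
        raise PermissionError(f"{REQUIRED_PLAN} required")
    # Keep future slots in the requested specialty, earliest first.
    matching = sorted(
        (s for s in slots if s.specialty == specialty and s.start > now),
        key=lambda s: s.start,
    )
    return {
        "conversation": conversation,
        "documents": list(documents),
        "slots": matching,
    }


# Hypothetical sample data standing in for live availability.
SLOTS = [
    Slot("Attorney B", "contracts", datetime(2030, 1, 3, 14)),
    Slot("Attorney A", "contracts", datetime(2030, 1, 2, 9)),
    Slot("Attorney C", "IP", datetime(2030, 1, 2, 10)),
]
handoff = build_handoff(
    {REQUIRED_PLAN}, "contracts", "Review flagged a liability clause.",
    ["nda.pdf"], SLOTS, now=datetime(2030, 1, 1),
)
for slot in handoff["slots"]:
    print(slot.attorney, slot.start.isoformat())
```

Checking the plan before anything else means no documents are bundled for an account that cannot book a consultation.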

How to use: Paste or attach a contract and type /review-contract to get an AI-driven risk assessment. After reviewing the analysis, use the attorney-assist skill to schedule a consultation with a licensed attorney for any flagged issues. You can also ask questions like "Review this NDA for red flags" or "What are the liability risks in this agreement?"

Other plugins

Frontend Design

Frontend design skill for UI/UX implementation

Superpowers

Core skills library for Claude Code: TDD, debugging, collaboration patterns, and proven techniques

Code Review

Automated code review for pull requests using multiple specialized agents with confidence-based scoring

Context7

Upstash Context7 MCP server for up-to-date documentation lookup. Connects to Context7's hosted remote MCP server (https://mcp.context7.com/mcp) to pull version-specific documentation and code examples directly from source repositories into your LLM context. No local Node.js or npx is required. Authenticate with Context7 when prompted.

Code Simplifier

Agent that simplifies and refines code for clarity, consistency, and maintainability while preserving functionality

Playwright

Browser automation and end-to-end testing MCP server by Microsoft. Enables Claude to interact with web pages, take screenshots, fill forms, click elements, and run automated browser testing workflows.