LegalZoom

Attorney guidance and tools for business and personal needs

AI-powered document review meets attorney guidance. Connect to LegalZoom to scan legal documents in real time for critical risks and important clauses, get advice on when to engage an attorney, and share notes in advance, all within one workflow. When a matter requires professional expertise, users are routed directly to LegalZoom's network of vetted attorneys for timely, jurisdiction-specific guidance. From contract questions to small business matters, LegalZoom helps users get the right support quickly and securely.

Tools

  • check-attorney-consultation-entitlements
  • get_consultation_topics
  • get_valid_locations
  • get_attorney_availability
  • request_attorney_review
  • attach_document_to_attorney_review
  • prepare_document_upload
  • add-bap-to-cart

Only use plugins from developers you trust. Anthropic does not control which tools developers make available and cannot verify that they will work as intended or that they won’t change.

Other plugins

Google Drive

Search, read, and upload files instantly

Microsoft 365

Access SharePoint, OneDrive, Outlook, and Teams directly in Claude

Slack

Auto-connect

Send messages, create canvases, and fetch Slack data

Notion

Auto-connect

Connect your Notion workspace to search, update, and power workflows across tools

Atlassian

Auto-connect

Search, read, and update Jira, Confluence, Bitbucket, Loom, and other Atlassian apps with your existing Atlassian permissions

Linear

Auto-connect

Manage issues, projects, and team workflows in Linear
