Legistry

Company formation, bookkeeping, and annual financial statements for GmbH and UG companies: look up bookkeeping entries and receipts, write invoices, and prepare filings for the tax office (Finanzamt) and the trade office (Gewerbeamt).

Legistry handles formation, bookkeeping, and taxes for corporations (Kapitalgesellschaften) in Germany. With this connector, Claude works with the data of your GmbH or UG in Legistry, using your permissions and only for the companies you have access to.

What Claude can do:

- Bookkeeping: view accounts, account ledgers (Kontoblätter), item lists (Postenlisten), open items, bank accounts, and payments, and record payments from bank statements.

- Invoices and payment reminders: issue invoices and credit notes, view outstanding invoices, and create payment reminders (Mahnungen).

- Documents: search, read, and name receipts, contracts, and official notices (Bescheide), and draft employment contracts, loan agreements, management contracts, and shareholder resolutions.

- Trade notifications: fill in trade registrations, changes of registration, and deregistrations (Gewerbeanmeldung, -ummeldung, -abmeldung) and send them out for signature.

- Taxes: fill in the tax registration questionnaire (Fragebogen zur steuerlichen Erfassung), view ELSTER cases, and prepare messages to the tax office.

- Formation: prepare notary matters, opening balance sheets, and entries in the transparency register (Transparenzregister).

- Research: search the commercial register (Handelsregister), tax offices, notaries, banks, countries, and domains.

Claude calls read-only tools without asking. Before any change, such as issuing an invoice or sending a signature link, Claude asks for your permission. Legistry does not execute bank transfers; payments are only recorded as bookkeeping entries from bank statements.

You need a Legistry account with at least one company.

Tools

  • calculate
  • check_domain_availability
  • create_arbeitsvertrag
  • create_bankkonto
  • create_darlehensvertrag
  • create_eroeffnungsbilanz
  • create_gesellschafterbeschluss
  • create_gewerbeabmeldung
  • create_gewerbeanmeldung
  • create_gewerbeanmeldung_unterzeichnung_link
  • create_gewerbeummeldung
  • create_mahnung
  • create_managementvertrag
  • create_mandant
  • create_notar_vorgang
  • create_rechnung
  • create_sonstige_nachricht
  • create_steuerliche_erfassung
  • create_transparenzregistereintrag
  • create_zahlung
  • finalize_arbeitsvertrag
  • finalize_darlehensvertrag
  • finalize_gesellschafterbeschluss
  • finalize_managementvertrag

Only use plugins from developers you trust. Anthropic does not control which tools developers make available and cannot verify that they will work as intended or that they won’t change.
