Legora

Ask legal questions and get grounded answers with citations.

Bring Legora’s legal intelligence into Claude. The Legora MCP server answers legal questions and supports jurisdiction-scoped research, drawing on Legora’s legal research capabilities where they are available. Claude can ask Legora a question and receive a grounded text answer, with links back to Legora for citations, source review, and auditability.

Tools

  • ask_legora

Only use plugins from developers you trust. Anthropic does not control which tools developers make available and cannot verify that they will work as intended or that they won’t change.

Other plugins

Arca FDA, Trials & PubMed

Free biomedical research and regulatory intelligence: FDA guidance, warning letters, drug labels, device approvals, and scientific literature, with original-source citations. No account needed.

By Arca

Clio

Research the law, analyze dockets, and develop case strategy with Clio Library and Clio Docket, with citations back to the sources.

By Themis Solutions Inc. (DBA Clio)

DocSend

Manage data rooms, track engagement, and move deals forward with Dropbox DocSend in Claude.

By Dropbox DocSend

Airwallex

Manage global finances.

By Airwallex

Zoho Sign

The Zoho Sign MCP Server lets AI assistants manage document-signing workflows using natural language.

By Zoho Corporation

SpotDraft

Search, review, and manage contracts from your SpotDraft workspace, right inside Claude.

By SpotDraft
