lemlist

AI agents find signals, enrich leads, and enable outreach

Manage lemlist campaigns, search leads, and analyze performance, all through natural conversation.

Tools

  • create_campaign_with_sequence
  • get_campaign_details
  • get_campaign_sequences
  • get_inbox_conversations
  • get_lemleads_filters
  • get_settings
  • lemleads_search
  • load_skill
  • push_leads_to_contacts
  • search_help_center

Only use plugins from developers you trust. Anthropic does not control which tools developers make available and cannot verify that they will work as intended or that they won’t change.

HubSpot

Auto-connect

CRM context for every answer, insight, and action

By HubSpot

Apollo.io

Auto-connect

Find leads by hiring and funding signals, enrich contacts, and manage outreach sequences

By Apollo.io

Gmail

Draft replies, summarize threads, and search your inbox

By Google

Microsoft 365

Access SharePoint, OneDrive, Outlook, and Teams directly in Claude

By Anthropic

Slack

Auto-connect

Send messages, create canvases, and fetch Slack data

By Slack

Shopify

Build, manage, and analyze your Shopify store

By Shopify
