Lens Studio

An agentic AI system that helps you build, debug, and generate Lenses for Snapchat and Spectacles

**Important: Launch Lens Studio 5.15 or later before installing this extension. The extension requires an active Lens Studio session to connect properly.**

---

The Lens Studio AI extension brings AR development assistance directly into your workflow. This agentic AI system lets you build, debug, and generate Lenses using natural language.

**Key Features:**

- Build complete Lenses from text descriptions

- Manipulate scene objects, components, and assets conversationally

- Generate 3D models, textures, and face masks with GenAI

- Debug and analyze your Lens with AI-powered insights

- Search for and install packages, music, and assets from libraries

- Query Lens Studio's knowledge base for help and best practices

Learn more about [how the system works](https://developers.snap.com/lens-studio/features/lens-studio-ai/overview).

**Setup and Usage:** Make sure you have Lens Studio open. When you first use the extension, accept the authentication permission prompt. You won't need to do this again in subsequent sessions.

**Tools:**

- Set Lens Studio Property

- Install Lens Studio Package

- Generate Texture

Only use plugins from developers you trust. Anthropic does not control which tools developers make available and cannot verify that they will work as intended or that they won’t change.
