LetMeWatch

Give Claude eyes for video. LetMeWatch extracts key frames using scene detection so Claude can analyze screen recordings, bug reports, tutorials, and any other video content.
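
To make "scene detection" concrete, here is a minimal sketch of one common approach: compare each frame with the one before it and keep a frame when the change is large. The listing does not say which method the plugin uses, so the frame-difference metric, the function names, the 0.3 threshold, and the toy grayscale frames are all assumptions for illustration.

```python
from typing import List, Sequence

# Assumption: a frame is a flat sequence of 8-bit grayscale pixels (0-255).
Frame = Sequence[int]


def frame_difference(a: Frame, b: Frame) -> float:
    """Hypothetical helper: mean absolute pixel difference, scaled to 0..1."""
    if len(a) != len(b) or len(a) == 0:
        raise ValueError("frames must be non-empty and the same size")
    return sum(abs(x - y) for x, y in zip(a, b)) / (255 * len(a))


def key_frame_indices(frames: Sequence[Frame], threshold: float = 0.3) -> List[int]:
    """Hypothetical helper: return the first frame plus each likely scene change."""
    if not frames:
        return []
    keys = [0]  # Always keep the opening frame for context.
    for i in range(1, len(frames)):
        # A large jump from the previous frame is treated as a new scene.
        if frame_difference(frames[i - 1], frames[i]) > threshold:
            keys.append(i)
    return keys


# Toy clip of 4-pixel frames: dark, dark, bright, bright, dark.
frames = [[10] * 4, [12] * 4, [240] * 4, [238] * 4, [20] * 4]
print(key_frame_indices(frames))  # [0, 2, 4]
```

A lower threshold keeps more frames, which can help with screen recordings where only a small part of the screen changes; a higher one keeps only hard cuts.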

What’s included

  • letmewatch: Analyze video files by extracting key frames with scene detection. Use when the user wants you to watch, review, or analyze a video file (screen recordings, bug reports, tutorials, demos).

  • /video
  • /video-dir
  • /video-last
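
The extraction step the skill describes (video file in, still images out) could be sketched with FFmpeg's select filter and its scene score. Using FFmpeg is an assumption, not something the listing confirms, and the helper names, file names, output pattern, and 0.3 threshold are hypothetical.

```python
import subprocess
from pathlib import Path
from typing import List


def build_ffmpeg_command(video: Path, out_dir: Path, threshold: float = 0.3) -> List[str]:
    """Hypothetical helper: build an FFmpeg call that saves scene-change frames."""
    # Keep frame 0, plus any frame whose scene score (0..1) exceeds the threshold.
    expr = f"select='eq(n,0)+gt(scene,{threshold})'"
    return [
        "ffmpeg",
        "-i", str(video),
        "-vf", expr,
        # Variable frame rate output, so gaps are not filled with duplicates.
        # Assumption: FFmpeg 5.1 or newer; older builds use "-vsync vfr".
        "-fps_mode", "vfr",
        str(out_dir / "frame_%04d.png"),
    ]


def extract_key_frames(video: Path, out_dir: Path, threshold: float = 0.3) -> List[Path]:
    """Hypothetical helper: run FFmpeg and return the frame images in order."""
    out_dir.mkdir(parents=True, exist_ok=True)
    subprocess.run(build_ffmpeg_command(video, out_dir, threshold), check=True)
    return sorted(out_dir.glob("frame_*.png"))


# Build (but do not run) the command for a hypothetical input file.
command = build_ffmpeg_command(Path("bug_report.mp4"), Path("frames"))
```

Calling extract_key_frames with the same paths requires ffmpeg on the PATH and returns the saved images, which a model can then read one at a time.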

Canva

Auto-connect

Search, create, autofill, and export Canva designs

Atlassian

Auto-connect

Search, read, and update Jira, Confluence, Bitbucket, Loom, and other Atlassian apps with your existing Atlassian permissions

Figma

Auto-connect

Generate diagrams and better code from Figma context

Superpowers

Core skills library for Claude Code: TDD, debugging, collaboration patterns, and proven techniques

Supabase

Auto-connect

Manage databases, authentication, and storage

Frontend Design

Frontend design skill for UI/UX implementation
