LetsBot

Manage your LetsBot conversations and get smart reports

LetsBot is a WhatsApp Business management platform. This connector lets Claude read and act on your LetsBot data (contacts, conversations, messages, labels, bot settings, and campaigns) and turn it into reports. Access is scoped to your account via OAuth, so you only ever see your own data.

Tools

  • send_text_message
  • send_image
  • send_video
  • send_audio
  • send_file
  • send_location
  • send_contact_card
  • send_template
  • send_buttons
  • send_list
  • reply_to_message
  • send_reaction
  • forward_message
  • get_contacts
  • get_contact
  • create_contact
  • update_contact
  • get_my_chats
  • get_unread_contacts
  • pin_contact
  • archive_contact
  • block_contact
  • assign_label
  • assign_moderator

Only use plugins from developers you trust. Anthropic does not control which tools developers make available and cannot verify that they will work as intended or that they won’t change.

Other plugins

Gmail

Draft replies, summarize threads, & search your inbox

By Google

Microsoft 365

Access SharePoint, OneDrive, Outlook, and Teams directly in Claude

By Anthropic

Slack

Auto-connect

Send messages, create canvases, and fetch Slack data

By Slack

Shopify

Build, manage, and analyze your Shopify store

By Shopify

HubSpot

Auto-connect

CRM context for every answer, insight, and action

By HubSpot

ClickUp

Auto-connect

Project management & collaboration for teams & agents

By ClickUp
