LetsFG | Book the best flights or hotels

Don't book before checking here: the same hotels often 20% cheaper, every airline in the world, and the real cost of the trip. Then we book it for you.

The cheapest ticket is not always the cheapest trip, and the same hotel room is not the same price everywhere. LetsFG checks before you pay, then books your flight or your hotel for you.

Hotels: the same room, for less. In our last check of 15 well-known hotels in Paris and New York against a major booking site (same dates, same guests, taxes included), LetsFG was cheaper on all 15, typically by 20%. You see photos, reviews, breakfast, free cancellation and the total you pay.

Flights: ask Claude in plain words. LetsFG then:

1. Searches every airline in the world, low-cost carriers included, plus the major booking sites and travel agencies.

2. Widens the search: every airport in both cities, plus split tickets when two one-ways cost less than a return.

3. Prices the whole trip: bags, airport transfers and an Uber into the city, so a cheap flight to the wrong airport does not fool you.

4. Checks the flight's history: its on-time record over its last 14 departures and how often it is cancelled.

5. Hands you three picks instead of three hundred: best overall, most convenient, cheapest, each with the reason.
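
The idea behind steps 2 to 5 can be sketched in a few lines of Python. This is a minimal illustration, not LetsFG's ranking method: the names (`Option`, `split_ticket`, `three_picks`), the weights `HOUR_VALUE` and `LATE_PENALTY`, the scoring formula and every price are assumptions made up for the example, and cancellation history is left out for brevity.

```python
from dataclasses import dataclass

# Hypothetical weights, in the same currency units as the prices.
HOUR_VALUE = 15    # assumed cost of one extra hour door to door
LATE_PENALTY = 5   # assumed cost of each late departure among the last 14


@dataclass(frozen=True)
class Option:
    """A hypothetical travel option; all fields are illustrative."""
    name: str
    fare: int
    bags: int
    transfer: int   # getting between the airport and the city
    hours: float    # door-to-door travel time
    on_time: int    # on-time departures out of the last 14

    @property
    def trip_cost(self) -> int:
        # The whole trip, not just the ticket.
        return self.fare + self.bags + self.transfer


def split_ticket(name: str, out: Option, back: Option) -> Option:
    """Combine two one-ways into one option, keeping the weaker on-time record."""
    return Option(
        name,
        out.fare + back.fare,
        out.bags + back.bags,
        out.transfer + back.transfer,
        out.hours + back.hours,
        min(out.on_time, back.on_time),
    )


def score(option: Option) -> float:
    """Assumed 'best overall' score: cost plus time and delay penalties. Lower is better."""
    late = 14 - option.on_time
    return option.trip_cost + HOUR_VALUE * option.hours + LATE_PENALTY * late


def three_picks(options: list[Option]) -> dict[str, Option]:
    return {
        "best overall": min(options, key=score),
        "most convenient": min(options, key=lambda o: o.hours),
        "cheapest": min(options, key=lambda o: o.trip_cost),
    }


# Made-up sample data.
options = [
    Option("return, main airport", 210, 0, 20, 7, 13),
    Option("return, remote airport", 120, 60, 70, 11, 9),
    Option("return, direct", 320, 0, 20, 6, 13),
    split_ticket(
        "split ticket",
        Option("outbound", 70, 30, 10, 4.5, 12),
        Option("inbound", 65, 30, 10, 4.5, 11),
    ),
]

picks = three_picks(options)
for label, option in picks.items():
    print(f"{label}: {option.name} ({option.trip_cost})")
```

With these made-up numbers, the lowest fare (120, to the remote airport) wins none of the three picks: bags and the transfer bring it to 250, above both the split ticket (215) and the main-airport return (230).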

Booking: you press Approve in one e-mail, and a LetsFG booking agent buys the ticket or room in your name and sends the confirmation. Flights and hotels are separate bookings, not a package: after you book one, you can book the other 24 hours later. LetsFG tracks delays and cancellations, sends rebooking options and checks whether you are owed compensation.

Use it for cheap flights, plane tickets, airfare, hotel deals, business class, refundable fares, flexible dates, direct flights, last-minute trips and city breaks.

Your money:

- The price shown is the total you pay.

- Nothing is booked without your Approve click in an e-mail from LetsFG.

- Your card is charged only once the booking is confirmed. If a price changes, LetsFG asks first.

- Payment runs on letsfg.co, outside the chat. Neither Claude nor LetsFG sees your card details.
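
These rules fix the order of events: approve first, ask again if the price moves, charge last. A minimal sketch of that order, together with the 24-hour gap between a flight and a hotel booking, might look as follows. The names (`Action`, `next_action`, `can_book_other`) and the use of whole cents for prices are assumptions for illustration, not LetsFG's actual code or tools.

```python
from datetime import datetime, timedelta
from enum import Enum
from typing import Optional


class Action(Enum):
    """Hypothetical steps in a single booking."""
    WAIT_FOR_APPROVAL = "wait for the Approve click"
    ASK_AGAIN = "price changed, ask the traveller first"
    BOOK = "buy the ticket or room"
    CHARGE = "charge the card"


def next_action(approved_cents: Optional[int], current_cents: int, confirmed: bool) -> Action:
    """Return the next step. approved_cents is None until the traveller approves a price."""
    if approved_cents is None:
        return Action.WAIT_FOR_APPROVAL
    if current_cents != approved_cents:
        return Action.ASK_AGAIN
    # The card is only charged after the booking is confirmed.
    return Action.CHARGE if confirmed else Action.BOOK


def can_book_other(first_booked_at: datetime, now: datetime) -> bool:
    """True once 24 hours have passed since the flight or hotel was booked."""
    return now - first_booked_at >= timedelta(hours=24)


# Made-up example: the traveller approved 215.00, but the price is now 229.00.
print(next_action(21500, 22900, confirmed=False).value)
```

The approval and price checks come before the confirmation check, so in this sketch no path reaches a charge at a price the traveller has not approved.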

Works in 15 languages. Ask for "cheap flights" in Polish (tanie loty), Spanish (vuelos baratos), German (günstige Flüge) or French (vols pas chers).

Tools

  • add_preference
  • answer_booking_question
  • book_flight
  • book_hotel
  • cancel_hotel_booking
  • change_payment_method
  • edit_my_details
  • explore_destinations
  • find_airports
  • get_flight_booking
  • get_flight_details
  • get_flight_results
  • get_hotel_booking
  • get_hotel_details
  • get_hotel_results
  • get_preferences
  • get_traveller_profile
  • present_destinations
  • present_flight_options
  • present_hotel_options
  • remove_preference
  • resolve_hotel_city
  • search_flights
  • search_flights_flexible_dates

Only use plugins from developers you trust. Anthropic does not control which tools developers make available and cannot verify that they will work as intended or that they won’t change.
