Levels

Use your Levels glucose, meal and lab data in Claude, and log new entries from the chat.

Levels connects your continuous glucose monitor, food logs and lab results so you can see how your choices affect your metabolic health. The Levels connector brings that data into Claude, so you can ask about it in plain language and log from the chat.

See your data: daily stats, glucose readings and spikes, Zones, long-range trends (up to 12 months), meals and other Logs, check-ins, lab results and biological age, health document summaries, your program and habits, app insights, and coach message threads (which are read-only).

Log and edit: describe a meal and Levels identifies its foods and macros, or log a past meal again, item for item. Log exercise, sleep, weight, water, mindful time, basal body temperature, menstrual flow and notes. Edit or delete any Log, answer check-ins, manage saved foods and recipes, and add lab results.

Grounded answers: explanations of your data draw on Levels' own blog and biomarker guides.

For Coaches: read data for Clients who have consented. Coaches can never change a Client's data.
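
The Coach rule combines two conditions, sketched here as a minimal access check. The names Client, has_consented and coach_may are hypothetical. It models the stated rule and is not Levels' own access-control code.

```python
from dataclasses import dataclass


@dataclass
class Client:
    """Hypothetical Client record."""
    name: str
    has_consented: bool = False


def coach_may(action: str, client: Client) -> bool:
    """Hypothetical check: return True only for a consented read."""
    # Anything other than a read is refused, regardless of consent.
    if action != "read":
        return False
    # A read is allowed only if the Client has consented.
    return client.has_consented


consented = Client("client-a", True)
not_consented = Client("client-b")
print(coach_may("read", consented))      # True
print(coach_may("read", not_consented))  # False: no consent
print(coach_may("delete", consented))    # False: Coaches never write
```

Because the action is checked first, consent can only unlock reading and never editing.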

Tools

  • create_custom_food
  • create_food_log
  • create_log
  • create_recipe
  • delete_check_in_answer
  • delete_log
  • delete_manual_lab_results
  • delete_saved_food
  • get_check_ins
  • get_day_stats
  • get_glucose_readings
  • get_glucose_spikes
  • get_glucose_summary
  • get_insights
  • get_lab_results
  • get_lab_upload_link
  • get_log
  • get_message_thread
  • get_profile
  • get_program
  • get_trends
  • get_zones
  • list_clients
  • list_health_documents

Only use plugins from developers you trust. Anthropic does not control which tools developers make available and cannot verify that they will work as intended or that they won’t change.
