Lifesight

Lifesight is an agentic marketing measurement platform that combines Marketing Mix Modeling (MMM) and Causal Attribution to measure incremental ROI, forecast outcomes and optimize budgets.

By pairing Marketing Mix Modeling (MMM) with Causal Attribution, Lifesight helps teams understand the incremental ROI of their marketing and base budget decisions on it.
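
To make "incremental" concrete, here is a minimal sketch that assumes one common definition: the revenue that would not have occurred without the marketing, divided by spend. The function name, parameters and figures are hypothetical, and Lifesight may define the metric differently.

```python
def incremental_roi(observed_revenue, counterfactual_revenue, spend):
    """Incremental revenue per unit of spend (assumed definition, not Lifesight's).

    counterfactual_revenue is the estimated revenue had the spend not happened.
    """
    if spend <= 0:
        raise ValueError("spend must be positive")
    return (observed_revenue - counterfactual_revenue) / spend


# Hypothetical figures for illustration only.
observed, counterfactual, spend = 120_000, 90_000, 20_000

print(observed / spend)  # 6.0: credits all revenue to the spend
print(incremental_roi(observed, counterfactual, spend))  # 1.5: credits only the lift
```

The arithmetic is simple; the hard part is estimating the counterfactual, since it cannot be observed directly. Some teams also subtract spend from the numerator, so check which convention a reported figure uses.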

The Lifesight connector links Claude to your workspace so you can ask natural-language questions about channel contributions, saturation, causal attribution, geo experiments, creative and tactic spend, data-source health, spend anomalies and saved plans.
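
Saturation means that each additional unit of spend in a channel eventually returns less than the one before. The sketch below illustrates this with a Hill curve, a shape often used in marketing mix models. The choice of curve, the function and parameter names, and the numbers are all assumptions; the listing does not say which curve Lifesight fits.

```python
def hill_response(spend, max_response, half_sat, shape=1.0):
    """Assumed Hill curve: reaches half of max_response when spend == half_sat."""
    return max_response * spend**shape / (half_sat**shape + spend**shape)


def marginal_response(spend, max_response, half_sat, shape=1.0):
    """Derivative of hill_response with respect to spend (for spend > 0)."""
    numerator = max_response * shape * half_sat**shape * spend ** (shape - 1)
    return numerator / (half_sat**shape + spend**shape) ** 2


# Hypothetical channel: response caps at 100,000, half-saturated at 20,000 spend.
for spend in (20_000, 80_000):
    total = hill_response(spend, 100_000, 20_000)
    marginal = marginal_response(spend, 100_000, 20_000)
    print(f"spend={spend}: response={total:.0f}, marginal={marginal:.2f}")
# spend=20000: response=50000, marginal=1.25
# spend=80000: response=80000, marginal=0.20
```

In this example, quadrupling spend raises the total response by only 60%, and the return on the next unit falls from 1.25 to 0.20. That marginal figure is usually the one to compare across channels when deciding where extra budget should go.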

You can also ask Claude to compare budget scenarios, forecast outcomes, create scratch optimizations and save named plans. Making a plan the workspace default requires separate human approval inside Lifesight. None of these actions transfers money, makes payments or changes spending on advertising platforms.
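
The approval rule can be sketched as a small state model in which saving a plan and requesting its promotion never change the default on their own. The class, methods, status strings and plan data are hypothetical and are not the connector's actual interface.

```python
from dataclasses import dataclass, field
from typing import Optional


@dataclass
class Workspace:
    """Hypothetical model of the plan approval rule, not Lifesight's API."""

    plans: dict = field(default_factory=dict)
    pending: set = field(default_factory=set)
    default_plan: Optional[str] = None

    def save_plan(self, name, allocation):
        # Assistant-side step: stores a copy of the plan, default unchanged.
        self.plans[name] = dict(allocation)

    def request_promotion(self, name):
        # Assistant-side step: queues the plan for review, default unchanged.
        if name not in self.plans:
            raise KeyError(f"no saved plan named {name!r}")
        self.pending.add(name)

    def approval_status(self, name):
        if name in self.pending:
            return "pending"
        return "approved" if name == self.default_plan else "not requested"

    def human_approve(self, name):
        # Human-side step: the only method that changes the default.
        self.pending.remove(name)  # raises KeyError if nothing was requested
        self.default_plan = name


ws = Workspace()
ws.save_plan("q3-draft", {"search": 60_000, "social": 40_000})
ws.request_promotion("q3-draft")
print(ws.approval_status("q3-draft"), ws.default_plan)  # pending None
ws.human_approve("q3-draft")
print(ws.approval_status("q3-draft"), ws.default_plan)  # approved q3-draft
```

Keeping the final step separate means an assistant can propose a plan but cannot adopt it for the workspace.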

The connector provides 22 tools for marketing measurement and budget planning, and the setup guide includes example questions to help you get started. Results include units and provenance, and they clearly identify unavailable data and limitations. Access follows your Lifesight account’s workspace membership and permissions.

You need an existing Lifesight account and access to a workspace that already contains data. The insights available depend on your models, experiments and connected data sources. Authentication uses OAuth, and you can revoke the connection in Lifesight. The optional Claude Code plugin is distributed separately.

Tools

  • check_figures
  • compare_budget_scenarios
  • compare_channel_measurements
  • detect_spend_anomalies
  • get_approval_status
  • get_attribution_report
  • get_budget_optimisation
  • get_channel_saturation_curves
  • get_creative_performance
  • get_cue_cards
  • get_current_budget_allocation
  • get_data_source_health
  • get_geo_experiments
  • get_mmm_report
  • get_saved_plans
  • get_workspace_context
  • list_mmm_models
  • request_plan_promotion
  • save_budget_plan
  • send_feedback
  • start_budget_optimisation
  • switch_workspace

Only use plugins from developers you trust. Anthropic does not control which tools developers make available and cannot verify that they will work as intended or that they won’t change.

Other plugins

Notion

Auto-connect

Connect your Notion workspace to search, update, and power workflows across tools

Supabase

Auto-connect

Manage databases, authentication, and storage

Small Business

Pre-built workflows to help you run and grow your small business. Supports most of the tools you already use. You approve every step that touches money or customers. Install it, then ask Claude to help you get onboarded.

Cloudflare

Build websites and applications, and manage your Cloudflare account

Airtable

Bring your structured data to Claude

Lovable

Auto-connect

Build, iterate, inspect, and deploy Lovable apps
