Light

Work with your Light finance data in Claude

Light is the finance platform for your company's spend, bills, cards, and accounting. This connector lets Claude work with your Light data on your behalf, scoped to your account and your permissions.

Once connected, you can ask Claude to:

- Search bills and vendors, and manage payables

- Look up cards and card transactions, and edit draft transactions

- Draft expenses and submit them for reimbursement

- Search the chart of accounts and tax codes

- Find team members and see pending approvals

- Answer questions using your company policy and Light help articles

- Run and edit financial reports scoped to your company

Tools

  • approve_task
  • attach_card_transaction_receipt
  • attach_files
  • create_support_ticket
  • delete_system_skill
  • delete_user_skill
  • get_batch_operation_status
  • get_bill_details
  • get_card_details
  • get_card_transaction_details
  • get_draft_expenses
  • get_help_articles
  • get_reimbursement_profile
  • get_reimbursement_status
  • get_user_details
  • google_search
  • list_documents
  • load_skill
  • modify_draft_card_transactions
  • query_policy
  • read_documents
  • read_help_article
  • search_accounts
  • search_bills

Only use plugins from developers you trust. Anthropic does not control which tools developers make available and cannot verify that they will work as intended or that they won’t change.

Other plugins

Stripe

Payment processing and financial infrastructure tools

[Retiring] Intuit QuickBooks

Retiring January 2027. Send QuickBooks invoices, estimates, and payment links; get reports, bills, customers, leads, payroll, benchmarks, and loans. Move to Intuit QuickBooks to keep working in Claude.

Small Business

Pre-built small business workflows to help you run and grow your business. Supports most of the tools you already use. You approve every step that touches money or customers. Install it, then ask Claude to help you get onboarded.

Xero

Access your Xero financials from any conversation

NetSuite

Connect Claude to NetSuite data for analysis & insights

freee

Draft data, register it automatically, and analyze registered data across freee products
