Lightbringer

Patent and invention management for your AI assistant: search your portfolio; draft, validate, and submit inventions; and collaborate on patent reviews without leaving the chat.

Lightbringer brings patent and invention management into Claude. Connect your Lightbringer organisation and work with your IP directly in the chat.

With Lightbringer connected, you can:

- Search and read your portfolio: inventions, patent applications, strategies, and reports.

- Draft new invention disclosures against the Lightbringer authoring template, validate them against the schema, and update or submit them for review.

- Run Lightbringer's patent-analysis suite on a disclosure to get structured feedback on clarity, problem framing, and completeness.

- Collaborate on patent reviews: list reviews, read the document and its comment threads, respond to the review, and add or reply to comments anchored to specific passages.

Because Claude can use all of your connected tools in one conversation, it can pull in the engineering work you've already done (code, design docs, tickets, and chat) and help you capture the inventive parts directly in Lightbringer.

Access is scoped to your authenticated Lightbringer organisation via OAuth, with separate read and write consent.

Tools

- add_comment
- check_task_status
- create_invention
- fetch
- get_invention
- get_invention_feedback
- get_invention_template
- get_review
- list_inventions
- list_reviews
- reply_to_comment
- respond_to_review
- search
- submit_invention
- update_invention
- validate_invention
- whoami

Only use plugins from developers you trust. Anthropic does not control which tools developers make available and cannot verify that they will work as intended or that they won’t change.
