Lightfield

CRM that remembers everything and works for you.

Access and manage your CRM directly from Claude. Use natural language to search, create, and update accounts, contacts, opportunities, notes, tasks, and lists. Look up records, filter by any field, track deals through your pipeline, and manage your workspace without leaving the conversation.

Tools

  • get_current_user
  • get_lightfield_api_details
  • read_from_lightfield
  • search_lightfield_api_docs
  • write_to_lightfield

Only use plugins from developers you trust. Anthropic does not control which tools developers make available and cannot verify that they will work as intended or that they won’t change.

Other plugins

HubSpot

Auto-connect

CRM context for every answer, insight, and action.

By HubSpot

monday.com

Auto-connect

monday.com project management and CRM for projects, tasks, portfolios, boards, workflows, milestones, dependencies, forms, dashboards, cross-project portfolio status, and critical paths.

By monday.com

Wispr Flow

Auto-connect

Your meetings, notes, and tasks from Wispr Flow, now available as native context for Claude.

By Wispr Flow

Apollo.io

Auto-connect

Find leads by hiring and funding signals, enrich contacts, and manage outreach sequences.

By Apollo.io

Notion

Auto-connect

Connect your Notion workspace to search it, update it, and power workflows across tools.

By Notion

Atlassian

Auto-connect

Search, read, and update Jira, Confluence, Bitbucket, Loom, and other Atlassian apps with your existing Atlassian permissions.

By Atlassian
