LILT

High-quality translation with human verification

Integrate high-quality, guaranteed translation directly into your Claude instance and bring your brand's unique context to where you already work. With a simple prompt, submit content for brand-aligned translation, either through customized AI or with human verification, to get the highest quality while you keep full control.

Tools

  • translate_text
  • translate_files_with_verification
  • get_credit_balance_information
  • check_job_status
  • download_job

Only use plugins from developers you trust. Anthropic does not control which tools developers make available and cannot verify that they will work as intended or that they won’t change.

Google Drive

Search, read, and upload files instantly

Microsoft 365

Access SharePoint, OneDrive, Outlook, and Teams directly in Claude

Slack

Auto-connect

Send messages, create canvases, and fetch Slack data

Notion

Auto-connect

Connect your Notion workspace to search, update, and power workflows across tools

Atlassian

Auto-connect

Search, read, and update Jira, Confluence, Bitbucket, Loom, and other Atlassian apps with your existing Atlassian permissions

Linear

Auto-connect

Manage issues, projects, and team workflows in Linear
