Lindo AI

Create websites, pages, and blog posts with AI. Manage clients and credits.

Lindo AI is a website builder platform for agencies. This extension lets you use AI to create websites, pages, and blog posts directly from Claude. You can also manage clients, assign websites, generate magic login links, and allocate credits, all without leaving the conversation.

Tools

  • create_website
  • create_page
  • create_blog
  • publish_blog
  • list_websites
  • create_client
  • list_clients
  • assign_website
  • generate_magic_link
  • allocate_credits

Only use plugins from developers you trust. Anthropic does not control which tools developers make available and cannot verify that they will work as intended or that they won’t change.

Other plugins

Google Drive

Search, read, and upload files instantly

Gmail

Draft replies, summarize threads, and search your inbox

Google Calendar

Manage your schedule and coordinate meetings effortlessly

Microsoft 365

Access SharePoint, OneDrive, Outlook, and Teams directly in Claude

Canva

Auto-connect

Search, create, autofill, and export Canva designs

Slack

Auto-connect

Send messages, create canvases, and fetch Slack data
