Linear

Linear issue tracking integration. Create issues, manage projects, update statuses, search across workspaces, and streamline your software development workflow with Linear's modern issue tracker.

  • Installs: 48,038

Connect Claude Code to Linear's issue tracking platform. This plugin lets you create and manage issues, update statuses, search across your workspaces, and keep your development workflow in sync, all without leaving your terminal.

With the Linear plugin, you can file bugs, track feature requests, update project statuses, and query your issue backlog directly from Claude Code. It works alongside Linear's own interface, which is designed for product teams.
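
To make "file a bug" and "update a status" concrete, here is a minimal sketch of how those two actions could be expressed as request bodies for Linear's GraphQL API. This is an illustration, not the plugin's implementation. The issueCreate and issueUpdate mutations and their input fields are assumptions to check against Linear's API reference, and the helper names and IDs are hypothetical. Nothing is sent over the network.

```python
import json

# Assumption: mutation, type, and field names follow Linear's public
# GraphQL schema; verify them against the API reference before use.
CREATE_ISSUE = """
mutation ($input: IssueCreateInput!) {
  issueCreate(input: $input) { success issue { identifier title } }
}
"""

UPDATE_ISSUE = """
mutation ($id: String!, $input: IssueUpdateInput!) {
  issueUpdate(id: $id, input: $input) { success }
}
"""


def graphql_body(query: str, variables: dict) -> str:
    """Serialize a query and its variables as a GraphQL JSON request body."""
    return json.dumps({"query": query, "variables": variables})


def file_bug(team_id: str, title: str, description: str) -> str:
    """Hypothetical helper: request body that creates an issue in a team."""
    issue = {"teamId": team_id, "title": title, "description": description}
    return graphql_body(CREATE_ISSUE, {"input": issue})


def set_status(issue_id: str, state_id: str) -> str:
    """Hypothetical helper: request body that moves an issue to a new state."""
    return graphql_body(UPDATE_ISSUE, {"id": issue_id, "input": {"stateId": state_id}})


# Placeholder IDs: real team and state IDs come from your workspace.
bug_body = file_bug("TEAM_ID", "Login fails", "Steps to reproduce go here.")
status_body = set_status("ABC-123", "IN_PROGRESS_STATE_ID")
```

Under these assumptions, a status change refers to a workflow state by ID, so a name such as "In Progress" has to be resolved to its ID first.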

How to use: Ask Claude to work with your Linear workspace in plain language. Try prompts like:

  • "create a Linear issue for this bug"
  • "what are my assigned Linear issues?"
  • "update the status of issue ABC-123 to In Progress"
  • "search Linear for authentication issues"
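
The same prompts could also be assembled from a script. The minimal sketch below builds a command line for the status-update prompt, assuming the claude CLI accepts a one-shot prompt via -p and that the plugin is already installed, authenticated, and permitted to run non-interactively. The status_command helper and the identifier pattern (inferred from "ABC-123") are hypothetical. The code only builds and prints the command; it does not run it.

```python
import re
import shlex

# Assumption: issue identifiers look like "ABC-123" (team key, dash, number).
ISSUE_ID = re.compile(r"[A-Z][A-Z0-9]*-[0-9]+")


def status_command(issue_id: str, status: str) -> list:
    """Hypothetical helper: argument list for a status-update prompt."""
    if not ISSUE_ID.fullmatch(issue_id):
        raise ValueError(f"not a Linear issue identifier: {issue_id!r}")
    prompt = f"update the status of issue {issue_id} to {status}"
    # Assumption: `claude -p` runs a single prompt non-interactively.
    return ["claude", "-p", prompt]


cmd = status_command("ABC-123", "In Progress")
print(shlex.join(cmd))
# claude -p 'update the status of issue ABC-123 to In Progress'
```

Keeping the command as an argument list means it can be passed to subprocess.run without shell quoting, and checking the identifier first catches malformed IDs before any request is made.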

Other plugins

Frontend Design

Frontend design skill for UI/UX implementation

Superpowers

Core skills library for Claude Code: TDD, debugging, collaboration patterns, and proven techniques

Code Review

Automated code review for pull requests using multiple specialized agents with confidence-based scoring

Context7

Upstash Context7 MCP server for up-to-date documentation lookup. Connects to Context7's hosted remote MCP server (https://mcp.context7.com/mcp) to pull version-specific documentation and code examples directly from source repositories into your LLM context. No local Node.js or npx is required. Authenticate with Context7 when prompted.
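
A minimal sketch of why a hosted server needs no local runtime: the client configuration holds only a URL rather than a command to launch. The mcpServers, type, and url keys are assumptions based on Claude Code's .mcp.json format, the server name "context7" and the helper are hypothetical, and the plugin's actual configuration may differ.

```python
import json


def remote_server_config(name: str, url: str) -> dict:
    """Hypothetical helper: config entry for a remote MCP server over HTTP."""
    # Assumption: key names follow Claude Code's .mcp.json format.
    # There is no "command" key, so no local process (such as npx) is started.
    return {"mcpServers": {name: {"type": "http", "url": url}}}


config = remote_server_config("context7", "https://mcp.context7.com/mcp")
print(json.dumps(config, indent=2))
```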

Code Simplifier

Agent that simplifies and refines code for clarity, consistency, and maintainability while preserving functionality

Playwright

Browser automation and end-to-end testing MCP server by Microsoft. Enables Claude to interact with web pages, take screenshots, fill forms, click elements, and perform automated browser testing workflows.