Linear

Manage issues, projects & team workflows in Linear

Use natural language to manage issues, projects, and team workflows in Linear. Create and update issues, track progress, plan cycles, and coordinate development tasks.

Tools

  • list_comments
  • create_comment
  • list_cycles
  • get_document
  • list_documents
  • get_issue
  • list_issues
  • create_issue
  • update_issue
  • list_issue_statuses
  • get_issue_status
  • list_my_issues
  • list_issue_labels
  • list_projects
  • get_project
  • create_project
  • update_project
  • list_teams
  • get_team
  • list_users
  • get_user
  • search_documentation

Only use plugins from developers you trust. Anthropic does not control which tools developers make available and cannot verify that they will work as intended or that they won’t change.
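Because the set of tools can change, one possible precaution is to let a call through automatically only when the tool was reviewed earlier and looks read-only. The following is a minimal sketch of that check, not a feature of Claude or of this plugin. It assumes that the list_, get_, and search_ prefixes mean a tool does not modify data, which is inferred from the names alone. The REVIEWED set, the function needs_approval, and the name list_example_new are hypothetical.

```python
# Hypothetical snapshot: tool names someone has already reviewed.
REVIEWED = {"list_issues", "get_issue", "create_issue", "update_issue"}

# Assumption: these prefixes indicate read-only tools (inferred from names only).
READ_PREFIXES = ("list_", "get_", "search_")


def needs_approval(name: str) -> bool:
    """Return True for unreviewed tools and for tools that may modify data."""
    return name not in REVIEWED or not name.startswith(READ_PREFIXES)


# "list_example_new" is a hypothetical tool added after the review.
for tool in ("get_issue", "update_issue", "list_example_new"):
    print(tool, needs_approval(tool))
```

A name check like this catches added or renamed tools, but not a tool whose behavior changes under the same name, so it does not replace trusting the developer.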

Other plugins

Atlassian

Auto-connect

Search, read, and update Jira, Confluence, Bitbucket, Loom, and other Atlassian apps with your existing Atlassian permissions.

By Atlassian

ClickUp

Auto-connect

Project management and collaboration for teams and agents

By ClickUp

monday.com

Auto-connect

Project management and CRM covering projects, tasks, portfolios, boards, workflows, milestones, dependencies, forms, dashboards, cross-project portfolio status, and critical paths.

By monday.com

Google Drive

Search, read, and upload files instantly

By Google

Microsoft 365

Access SharePoint, OneDrive, Outlook, and Teams directly in Claude

By Anthropic

Slack

Auto-connect

Send messages, create canvases, and fetch Slack data

By Slack
