LinkedIn Ads by Markifact

Create, manage, and report on LinkedIn Ads in Claude. Markifact's LinkedIn Ads MCP server builds campaigns, lead gen forms, and image, video, and document ads; manages budgets, bids, and targeting; and reports by job title and company. Every change waits for your approval.

Other plugins

Frontend Design

Frontend design skill for UI/UX implementation.

Superpowers

Core skills library for Claude Code: TDD, debugging, collaboration patterns, and proven techniques.

Code Review

Automated code review for pull requests using multiple specialized agents with confidence-based scoring

Context7

Upstash Context7 MCP server for up-to-date documentation lookup. Connects to Context7's hosted remote MCP server (https://mcp.context7.com/mcp) to pull version-specific documentation and code examples directly from source repositories into your LLM context. No local Node.js or npx is required. Authenticate with Context7 when prompted.
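
To show why a hosted server needs no local runtime, here is a minimal sketch that builds a client config entry for it. Only the URL comes from the listing; the "mcpServers" layout, the "type": "http" field, the entry name, and the remote_mcp_config helper are assumptions, so check your MCP client's documentation for the exact schema.

```python
import json

CONTEXT7_URL = "https://mcp.context7.com/mcp"  # URL from the listing


def remote_mcp_config(name, url):
    """Hypothetical helper: describe a remote MCP server by URL only."""
    # Assumed schema: a remote entry carries a URL rather than a local
    # command to launch, so nothing like npx runs on this machine.
    return {"mcpServers": {name: {"type": "http", "url": url}}}


config = remote_mcp_config("context7", CONTEXT7_URL)  # entry name is assumed
print(json.dumps(config, indent=2))
```

The sketch stores no credentials, on the assumption that authentication happens when the client prompts for it.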

Code Simplifier

Agent that simplifies and refines code for clarity, consistency, and maintainability while preserving functionality.

Playwright

Browser automation and end-to-end testing MCP server by Microsoft. Enables Claude to interact with web pages, take screenshots, fill forms, click elements, and perform automated browser testing workflows.