LinkedIn Ads Optimizer – Automations.app

Audit LinkedIn Ads in Campaign Manager across B2B pipeline, Lead Gen Forms, targeting, creative, objectives, Insight Tag, Conversions API, attribution, budgets and experiments. Includes 12 evidence-first, read-only skills. No account writes, uploads or spend.

  • Developer tier: Verified (verified plugins come from developers whose identity Anthropic has verified)
  • Made by: Automations.app
  • Categories: Marketing, APIs, Finances

What’s included

  • linkedin-ads-action-plan: Translate a LinkedIn Ads audit into an evidence-ranked, read-only action plan with practical tests, owners and expected checks.
  • linkedin-ads-attribution: Reconcile LinkedIn Campaign Manager with web analytics and CRM, covering click/view windows, campaign categories, conversion deduplication and maturity.
  • linkedin-ads-audit: Audit LinkedIn Advertising in Campaign Manager for B2B campaigns, lead generation, targeting, creative, conversion measurement and qualified pipeline.
  • linkedin-ads-budget-bidding: Review LinkedIn Ads budgets, pacing, bid strategy, frequency and cost tradeoffs without changing spend or forecasting unsupported outcomes.
  • linkedin-ads-creative: Audit LinkedIn B2B ad creative, formats, copy, landing pages and offer-message match from approved screenshots or existing assets.
  • linkedin-ads-experiments: Design LinkedIn Ads tests for audience, offer, creative, Lead Gen Forms, bidding or measurement, with qualified-pipeline guardrails.
