LinkedIn Ads Skills by PaidSync.ai

LinkedIn Ads skills for Campaign Manager: account audit; wasted spend by job title, seniority and company; Insight Tag and conversion tracking check; Lead Gen Forms review and build; campaign build; and results recap. Work from your Campaign Manager exports, or work live through the bundled PaidSync connector. The skills ask for your approval before making any change.

What’s included

  • Paidsync: Connects to mcp.paidsync.ai

  • linkedin-account-audit: Audits a LinkedIn Campaign Manager account end to end: conversion tracking first, campaign groups and objectives, targeting and audience size, Audience Network and Audience Expansion, bid strategy and…
  • linkedin-campaign-build: Plans a complete LinkedIn campaign from a short brief: campaign group, objective, targeting by job title, function, seniority, company and industry with exclusions and audience size, Audience Network…
  • linkedin-conversion-tracking-check: Checks that LinkedIn conversion tracking counts what the business counts: Insight Tag and Conversions API set up, each conversion enabled, typed, valued and attached to the right campaigns, duplicate…
  • linkedin-lead-gen-forms: Reviews and builds LinkedIn Lead Gen Forms for lead quality, not just volume: cost per lead against cost per qualified lead from the CRM, form opens and completion rate, fields and custom questions, t…
  • linkedin-results-recap: Writes a plain-words recap of LinkedIn ads results for a period: spend, leads and website conversions against target and the period before, what moved them, which campaigns, ads and audiences did it,…
  • linkedin-wasted-spend: Finds where a LinkedIn ad account spends without return: campaigns and ads with cost but no leads or conversions, spend on job titles, seniorities and companies outside the ideal buyer, Audience Expan…
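
Two of the checks above come down to simple arithmetic: cost per lead against cost per qualified lead, and campaigns with cost but no leads or conversions. Here is a minimal sketch of both, assuming one row per campaign. The Campaign type, its field names, the helper functions and all figures are hypothetical; they are not Campaign Manager export columns or the skills' own logic.

```python
from dataclasses import dataclass
from typing import List, Optional


@dataclass
class Campaign:
    # Hypothetical fields, not real export column names.
    name: str
    spend: float
    leads: int
    conversions: int
    qualified_leads: int  # assumed to be joined in from the CRM


def cost_per(spend: float, count: int) -> Optional[float]:
    """Hypothetical helper: spend divided by count, or None when count is zero."""
    return spend / count if count else None


def find_wasted(campaigns: List[Campaign]) -> List[Campaign]:
    """Hypothetical helper: campaigns with cost but no leads or conversions, highest spend first."""
    hits = [c for c in campaigns if c.spend > 0 and c.leads == 0 and c.conversions == 0]
    return sorted(hits, key=lambda c: c.spend, reverse=True)


# Made-up figures, for illustration only.
campaigns = [
    Campaign("A", spend=1200.0, leads=40, conversions=0, qualified_leads=4),
    Campaign("B", spend=900.0, leads=15, conversions=2, qualified_leads=9),
    Campaign("C", spend=300.0, leads=0, conversions=0, qualified_leads=0),
]

# Name, cost per lead, cost per qualified lead.
for c in campaigns:
    print(c.name, cost_per(c.spend, c.leads), cost_per(c.spend, c.qualified_leads))
# A 30.0 300.0
# B 60.0 100.0
# C None None

print([c.name for c in find_wasted(campaigns)])  # ['C']
```

With these made-up figures, A looks cheaper per lead (30 against 60), but B is cheaper per qualified lead (100 against 300), which is why lead quality matters alongside volume.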

Small Business

Pre-built small business workflows to help you run and grow your business. Supports most of the tools you already use. You approve every step that touches money or customers. Install it, then ask Claude to help you get onboarded.

[Retiring] Intuit QuickBooks

Retiring January 2027. Send QuickBooks invoices, estimates and payment links; get reports, bills, customers, leads, payroll, benchmarks and loans. Move to Intuit QuickBooks to keep working in Claude.

Shopify

Build, manage, and analyze your Shopify store

HubSpot

CRM context for every answer, insight, and action

Metricool Social Media Management

Schedule posts, analyze, and manage social media with AI

monday.com

monday.com project management & CRM for projects, tasks, portfolios, boards, workflows, milestones, dependencies, forms, dashboards, cross-project portfolio status, and critical paths.
