LinkedIn Hiring Pro

Draft, review, and post one free LinkedIn job from Claude.

LinkedIn Hiring Pro helps eligible LinkedIn members draft and post one free job from Claude. You share or confirm the job title, company, location, workplace type, employment type, responsibilities, and skills. Claude drafts a clear job description, then LinkedIn opens an interactive review showing the complete job and the applicable Jobs Terms. Nothing is posted until you select "Agree and post."

The connector can resolve ambiguous company and location matches, complete work-email verification when required, and show whether the job is live or under review. It does not create paid or promoted jobs, edit or close existing jobs, or manage applicants.
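
The draft, review, and post sequence can be pictured as a small state machine in which posting is gated on your explicit agreement. This is a minimal sketch, not the connector's actual code or LinkedIn's API: every class and method name is hypothetical, as is every status name other than "live" and "under review", and the job values are made up.

```python
from dataclasses import dataclass
from enum import Enum


class Status(Enum):
    # Hypothetical status names; only "live" and "under review" come from the listing.
    DRAFT = "draft"
    AWAITING_AGREEMENT = "awaiting agreement"
    UNDER_REVIEW = "under review"
    LIVE = "live"


@dataclass
class JobPost:
    """Hypothetical model of one free job post (not a LinkedIn API object)."""
    title: str
    company: str
    location: str
    workplace_type: str
    employment_type: str
    responsibilities: list
    skills: list
    status: Status = Status.DRAFT

    def open_review(self):
        # Move a draft to the review step; nothing is posted yet.
        if self.status is not Status.DRAFT:
            raise ValueError("only a draft can be opened for review")
        self.status = Status.AWAITING_AGREEMENT

    def agree_and_post(self, held_for_review=False):
        # The only transition that posts the job.
        if self.status is not Status.AWAITING_AGREEMENT:
            raise ValueError("open the review before posting")
        # held_for_review is a stand-in that picks between the two statuses.
        self.status = Status.UNDER_REVIEW if held_for_review else Status.LIVE


# Illustrative values only.
job = JobPost("Data Analyst", "Example Co", "Austin, TX", "Hybrid",
              "Full-time", ["Build reports"], ["SQL"])
job.open_review()
print(job.status.value)  # awaiting agreement
job.agree_and_post()
print(job.status.value)  # live
```

The sketch has no methods for editing, closing, or promoting a job, which mirrors the connector's stated limits.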

Wispr Flow

Auto-connect

Your meetings, notes, and tasks from Wispr Flow, now available as native context for Claude.

By Wispr Flow

Notion

Auto-connect

Connect your Notion workspace to search it, update it, and power workflows across tools.

By Notion

Atlassian

Auto-connect

Search, read, and update Jira, Confluence, Bitbucket, Loom, and other Atlassian apps with your existing Atlassian permissions.

By Atlassian

HubSpot

Auto-connect

CRM context for every answer, insight, and action.

By HubSpot

Linear

Auto-connect

Manage issues, projects, and team workflows in Linear.

By Linear (Linear Orbit, Inc.)

Granola

Auto-connect

The AI notepad for meetings, now in Claude. Ask about your notes, transcripts, and meeting context.

By Granola
