LinkedIn Posts Skills - Automations.app

12 skills for organic LinkedIn posts, covering editorial planning, thought leadership, tutorials, case studies, launches, carousels, media, polls and analytics. The skills are instruction-only, with no built-in network client or telemetry. Your AI host may process inputs remotely, and optional tools you authorize may send queries or report parameters to their providers.

What’s included

  • linkedin-document-carousel-outline: Prepare a slide-by-slide LinkedIn document-post or PDF carousel outline that conveys one useful professional concept with accessible text and evidence.
  • linkedin-educational-howto-post: Draft a practical LinkedIn educational post that teaches one professional task with accurate steps and a reproducible example.
  • linkedin-evidence-case-study-post: Draft a truthful LinkedIn case study or results post from permission-cleared evidence, with a baseline, denominator and bounded conclusion.
  • linkedin-founder-point-of-view: Draft an evidence-led LinkedIn personal-profile thought-leadership post from the author's real experiences or clearly attributed opinion.
  • linkedin-link-commentary-post: Draft LinkedIn commentary on a real article, resource or news item, distinguishing source facts from the author's analysis and verifying the destination.
  • linkedin-neutral-poll-post: Design a neutral LinkedIn organic poll and accompanying text to explore a professional question without treating a convenience sample as representative research.

Small Business

Pre-built workflows to help you run and grow your small business. Supports most of the tools you already use. You approve every step that touches money or customers. Install it, then ask Claude to help you get onboarded.

Gmail

Draft replies, summarize threads, and search your inbox

Microsoft 365

Access SharePoint, OneDrive, Outlook, and Teams directly in Claude

Canva

Auto-connect

Search, create, autofill, and export Canva designs

Slack

Auto-connect

Send messages, create canvases, and fetch Slack data

Figma

Auto-connect

Generate diagrams and better code from Figma context
