Linkly
Create branded short links, track click analytics, and keep the links in your docs healthy using the official Linkly MCP connector.
What’s included
- link-hygiene: Audit, shorten, and track the links in a document, README, or campaign. Bulk-shorten with consistent UTM tags, check click performance, and find dead or underperforming links using Linkly analytics…
- /shorten: Shorten one or more URLs with Linkly, optionally naming the link
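
To illustrate what "consistent UTM tags" can mean in practice, here is a minimal sketch that collects the links in a README and gives each one the same tags before shortening. It is not Linkly's implementation and does not call Linkly. The helper names (`extract_links`, `apply_utm`), the tag values, and the example.com URLs are hypothetical, and replacing any existing `utm_` parameters is an assumed policy.

```python
import re
from urllib.parse import parse_qsl, urlencode, urlsplit, urlunsplit

# Assumption: hypothetical campaign values, not Linkly defaults.
UTM_TAGS = {"utm_source": "readme", "utm_medium": "docs", "utm_campaign": "launch"}

# Simplified pattern: a URL ends at whitespace, brackets, or parentheses.
URL_PATTERN = re.compile(r"https?://[^\s<>()\[\]]+")


def extract_links(text):
    """Hypothetical helper: return unique URLs in first-seen order."""
    found = (m.group(0).rstrip(".,;:!?") for m in URL_PATTERN.finditer(text))
    return list(dict.fromkeys(found))


def apply_utm(url, tags):
    """Hypothetical helper: replace any utm_ parameters with the shared tags."""
    parts = urlsplit(url)
    # Keep unrelated query parameters; drop old UTM tags (assumed policy).
    kept = [
        (key, value)
        for key, value in parse_qsl(parts.query, keep_blank_values=True)
        if not key.startswith("utm_")
    ]
    # Sorting the tags gives every link the same tag order.
    query = urlencode(kept + sorted(tags.items()))
    return urlunsplit(parts._replace(query=query))


readme = (
    "See [docs](https://example.com/docs?page=2&utm_source=old#setup) "
    "or https://example.com/pricing."
)
tagged = [apply_utm(url, UTM_TAGS) for url in extract_links(readme)]
for url in tagged:
    print(url)
```

Tagging before shortening means each short link's destination already carries the same campaign values, while unrelated parameters such as `page=2` and fragments such as `#setup` are preserved.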
