Linkly

Create and manage short links, track click analytics, and automate URL management.

Linkly is a link-management and analytics platform. Connect it to Claude to create branded short links, look up and search your links, read click analytics (time series, breakdowns by country, device, and referrer, and raw exports), manage custom domains, and configure click webhooks, all within your authenticated Linkly workspace.

Sign in with Linkly via OAuth; there are no API keys to copy or paste.

Tools

  • batchDeleteLinks
  • create_domain
  • create_link
  • delete_domain
  • delete_link
  • export_clicks
  • get_analytics
  • get_analytics_by
  • get_clicks
  • get_link
  • list_domains
  • list_link_webhooks
  • list_links
  • list_webhooks
  • list_workspaces
  • ping
  • search_links
  • subscribe_link_webhook
  • subscribe_webhook
  • test_authentication
  • unsubscribe_link_webhook
  • unsubscribe_webhook
  • update_domain_favicon
  • update_link

Only use plugins from developers you trust. Anthropic does not control which tools developers make available and cannot verify that they will work as intended or that they won’t change.

Other plugins

Metricool Social Media Management

Schedule posts, analyze performance, and manage social media with AI.

By Metricool

Windsor.ai

Report on Instagram, Meta Ads, Google Ads, Google Analytics, Google Search Console, Google Business Profile, YouTube, TikTok, LinkedIn, and 350+ sources, and manage ads and posts.

By Windsor.ai

Windsor.ai for Social Media

Analyze and post organic social content across Instagram, Facebook, TikTok, YouTube, LinkedIn, Threads and Google Business Profile. Reply to comments and reviews, update videos and listings.

By Windsor.ai

Marketing

Create content, plan campaigns, and analyze performance across marketing channels. Maintain brand voice consistency, track competitors, and report on what's working.

Skills · anthropics/knowledge-work-plugins

Supermetrics Marketing Analytics

Analyze and manage ad campaigns and social media, with PPC, SEO, ecommerce, and social media analytics from Google Ads, Meta Ads, Facebook Ads, TikTok Ads, LinkedIn Ads, Instagram, Google Analytics, Search Console, and more.

By Supermetrics

Buffer

Plan, schedule, and analyze your social media posts.

By Buffer