LinkSquares

Automate legal intake and contract intelligence: create agreements, manage legal requests, and search your contract data directly from Claude.

LinkSquares brings contract lifecycle management and contract intelligence into Claude. Create agreements, manage legal requests, search your contract repository, and act on legal work without switching applications. Built for legal and business teams, LinkSquares helps you move work forward faster with trusted contract data and AI-powered workflows.

Tools

  • create_agreement
  • download_agreement
  • get_full_document_text
  • legal_request_action
  • legal_request_comment
  • list_contract_templates
  • list_legal_requests
  • list_uploaded_files
  • render_file_upload_widget
  • search_documents_public
  • search_results_public
  • show_legal_request
  • start_contract_template
  • update_form_field

Only use plugins from developers you trust. Anthropic does not control which tools developers make available and cannot verify that they will work as intended or that they won’t change.

Other plugins

Arca FDA, Trials & PubMed

Free biomedical research and regulatory intelligence: FDA guidance, warning letters, drug labels, device approvals, and scientific literature, with citations to the original sources. No account needed.

Clio

Research the law, analyze dockets, and develop case strategy with Clio Library and Clio Docket, with citations back to the sources.

DocSend

Manage data rooms, track engagement, and move deals forward with Dropbox DocSend in Claude.

Airwallex

Manage global finances.

Zoho Sign

Digital signature workflows for businesses.

SpotDraft

Search, review, and manage contracts from your SpotDraft workspace, right inside Claude.
