Liquid LSP

Language Server Protocol (LSP) integration for Shopify Liquid templates via the Shopify CLI theme language server.

  • Made by Shopify
  • Installs: 1,847
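
A minimal sketch of what an LSP integration like this involves: the client starts the language server, then exchanges JSON-RPC messages framed with a Content-Length header. It assumes the server is launched with `shopify theme language-server` and communicates over stdin/stdout. The helper names (`encode_message`, `read_message`, `initialize_request`, `fetch_capabilities`) are hypothetical, and this is not the plugin's own code.

```python
import json
import os
import subprocess
from pathlib import Path
from typing import BinaryIO

# Assumption: this command starts the theme language server on stdin/stdout.
SERVER_COMMAND = ["shopify", "theme", "language-server"]


def encode_message(payload: dict) -> bytes:
    """Hypothetical helper: frame a JSON-RPC payload with an LSP header."""
    body = json.dumps(payload).encode("utf-8")
    # Content-Length counts the bytes of the encoded body.
    return f"Content-Length: {len(body)}\r\n\r\n".encode("ascii") + body


def read_message(stream: BinaryIO) -> dict:
    """Hypothetical helper: read one framed message from a binary stream."""
    length = None
    while True:
        line = stream.readline()
        if not line:
            raise EOFError("server closed the stream")
        line = line.strip()
        if not line:
            break  # A blank line ends the header section.
        name, _, value = line.decode("ascii").partition(":")
        if name.lower() == "content-length":
            length = int(value)
    if length is None:
        raise ValueError("missing Content-Length header")
    return json.loads(stream.read(length))


def initialize_request(theme_dir: str) -> dict:
    """Hypothetical helper: build the first request an LSP client sends."""
    return {
        "jsonrpc": "2.0",
        "id": 1,
        "method": "initialize",
        "params": {
            "processId": os.getpid(),
            "rootUri": Path(theme_dir).resolve().as_uri(),
            "capabilities": {},  # This sketch advertises no client features.
        },
    }


def fetch_capabilities(theme_dir: str) -> dict:
    """Hypothetical helper: start the server and return its capabilities."""
    server = subprocess.Popen(
        SERVER_COMMAND, stdin=subprocess.PIPE, stdout=subprocess.PIPE
    )
    try:
        server.stdin.write(encode_message(initialize_request(theme_dir)))
        server.stdin.flush()
        while True:
            message = read_message(server.stdout)
            # Skip server notifications and requests; wait for our response.
            if message.get("id") == 1 and "method" not in message:
                if "error" in message:
                    raise RuntimeError(message["error"])
                return message["result"]["capabilities"]
    finally:
        # Shortcut: terminate instead of the LSP shutdown/exit sequence.
        server.terminate()
        server.wait()
```

With the Shopify CLI installed, calling `fetch_capabilities` on a theme directory should return the features the server advertises. A full client would go on to send the `initialized` notification, open the Liquid files, and end the session with `shutdown` and `exit`.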
