Liquid Skills

Liquid language fundamentals, CSS/JS/HTML coding standards, and WCAG accessibility patterns for Shopify themes

  • Installs: 4,475

Other plugins

Frontend Design

Frontend design skill for UI/UX implementation

Superpowers

Core skills library for Claude Code: TDD, debugging, collaboration patterns, and proven techniques

Code Review

Automated code review for pull requests using multiple specialized agents with confidence-based scoring
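
One way confidence-based scoring across several agents could work is sketched here: merge duplicate findings, then report only those at or above a cutoff. This is a minimal illustration, not the plugin's own implementation. The Finding type, the report function, the agent names, and the sample findings are all hypothetical. The 0 to 100 scale and the default threshold of 80 are the ones the Code Review plugin uses.

```python
from dataclasses import dataclass


# Hypothetical record: one issue raised by one review agent.
@dataclass(frozen=True)
class Finding:
    agent: str
    location: str
    message: str
    confidence: int  # scale: 0 to 100


def report(findings, threshold=80):  # 80 is the plugin's default threshold
    """Deduplicate findings and keep only the high-confidence ones."""
    best = {}
    for f in findings:
        key = (f.location, f.message)
        # When agents raise the same issue, keep the highest-confidence copy.
        if key not in best or f.confidence > best[key].confidence:
            best[key] = f
    kept = [f for f in best.values() if f.confidence >= threshold]
    # List the most confident findings first.
    return sorted(kept, key=lambda f: f.confidence, reverse=True)


# Made-up sample input for illustration only.
findings = [
    Finding("bugs", "cart.js:12", "unchecked null", 90),
    Finding("style", "cart.js:12", "unchecked null", 70),
    Finding("style", "cart.js:40", "long function", 55),
    Finding("security", "form.js:8", "unescaped input", 85),
]

result = report(findings)
for f in result:
    print(f.confidence, f.location, f.message)
```

Raising the threshold produces fewer review comments, at the risk of dropping real issues that scored low.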

Context7

Upstash Context7 MCP server for up-to-date documentation lookup. Connects to Context7's hosted remote MCP server (https://mcp.context7.com/mcp) to pull version-specific documentation and code examples directly from source repositories into your LLM context. No local Node.js or npx is required. Authenticate with Context7 when prompted.
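
A minimal sketch of what a client entry for the hosted server might look like, generated as JSON. Only the URL comes from the description. The "mcpServers", "type", and "url" keys and the entry name "context7" are assumptions about the client's configuration format, so check them against your MCP client's documentation.

```python
import json

# Assumed layout: the key names and the "context7" label are illustrative.
config = {
    "mcpServers": {
        "context7": {
            "type": "http",  # assumed name for a remote HTTP transport
            "url": "https://mcp.context7.com/mcp",
        }
    }
}

# Serialize the entry as indented JSON for an MCP client config file.
config_text = json.dumps(config, indent=2)
print(config_text)
```

The entry points at a URL rather than a local command to launch, which is why no Node.js or npx install is involved. It holds no credentials, since authentication happens when prompted.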

Code Simplifier

Agent that simplifies and refines code for clarity, consistency, and maintainability while preserving functionality

Playwright

Browser automation and end-to-end testing MCP server by Microsoft. Enables Claude to interact with web pages, take screenshots, fill forms, click elements, and run automated browser testing workflows.