Listen Labs

Analyze user insights from Listen Labs

Browse your Listen Labs studies, pull response data, review study designs, and surface analysis insights directly from Claude. Make Listen Labs a native part of your research workflow and get an AI-powered research assistant that helps you synthesize qualitative findings faster and with deeper insight.

Tools

  • list_studies
  • get_study_responses
  • get_response
  • get_study_analysis
  • search_across_studies

Only use plugins from developers you trust. Anthropic does not control which tools developers make available and cannot verify that they will work as intended or that they won’t change.

Other plugins

Wispr Flow

Auto-connect

Your meetings, notes, and tasks from Wispr Flow, now available as native context for Claude.

By Wispr Flow

Notion

Auto-connect

Connect your Notion workspace to search, update, and power workflows across tools.

By Notion

Atlassian

Auto-connect

Search, read, and update Jira, Confluence, Bitbucket, Loom, and other Atlassian apps using your existing Atlassian permissions.

By Atlassian

HubSpot

Auto-connect

CRM context for every answer, insight, and action.

By HubSpot

Linear

Auto-connect

Manage issues, projects, and team workflows in Linear.

By Linear (Linear Orbit, Inc.)

Granola

Auto-connect

The AI notepad for meetings, now in Claude. Ask about your notes, transcripts, and meeting context.

By Granola
