Litera

Compare documents with a legal-grade redline and search your firm’s clients, matters, relationships, finances, and experience, all inside Claude.

Litera brings legal-grade document comparison and your firm’s own knowledge into Claude, so lawyers can negotiate from an exact redline and answer client, matter, and financial questions without switching tools.

Compare documents with confidence

Upload two or more versions of a document and ask Claude to compare them. Litera’s rules-based comparison engine, refined over 30 years of legal use, detects every change in text, tables, headers, footnotes, and more. You get a redline and a link to review it in the Litera viewer.
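
To show what a redline records, here is a minimal sketch that marks deletions and insertions between two versions of a clause. It swaps in Python’s standard difflib sequence matcher, which is not Litera’s rules-based engine, and it handles plain text only. The redline function, the [-deleted-] and {+inserted+} markers, and the sample clause are all hypothetical.

```python
import difflib


def redline(old: str, new: str) -> str:
    """Hypothetical word-level redline using difflib (not Litera's engine)."""
    old_words, new_words = old.split(), new.split()
    # autojunk=False keeps frequent words such as "the" eligible for matching.
    matcher = difflib.SequenceMatcher(a=old_words, b=new_words, autojunk=False)
    parts = []
    for op, i1, i2, j1, j2 in matcher.get_opcodes():
        if op == "equal":
            parts.append(" ".join(old_words[i1:i2]))
            continue
        # A "replace" is shown as a deletion followed by an insertion.
        # The marker syntax below is an assumption made for illustration.
        if op in ("delete", "replace"):
            parts.append("[-" + " ".join(old_words[i1:i2]) + "-]")
        if op in ("insert", "replace"):
            parts.append("{+" + " ".join(new_words[j1:j2]) + "+}")
    return " ".join(parts)


# Hypothetical clause in two versions.
v1 = "Payment is due within 30 days of invoice."
v2 = "Payment is due within 45 business days of invoice."
print(redline(v1, v2))
# Payment is due within [-30-] {+45 business+} days of invoice.
```

A sketch like this sees only a flat run of words, so it cannot report changes to tables, headers, or footnotes as such.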

Find the experience behind the next matter

Firm AI Search, powered by Litera Foundation, answers plain-language questions about clients, matters, people, packets, and content across the firm, with results in a table you can review.

Work with matter, finance, and scoping data

- Foundation 365: list clients, search matters, and understand relationships

- Foundation Finance: ask about collections, billing, and other financial data

- Foundation Scoping: find budgets; review budget summaries, details, categories, and spend against budget; and look up clients, matters, and scoping codes

Built for firm governance

Results are limited to what the signed-in user is authorized to see. Your tenant administrator decides who can use the connector and which capabilities are enabled.

Requirements

The connector is for current Litera customers. You need a Litera Platform account and completed onboarding, and your tenant administrator must have enabled the connector and granted you entitlements. Comparisons require a Practice of Law Pro or Advanced license. Firm AI Search and the Foundation tools require the matching Litera Foundation products.
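
One way to read these requirements is as a baseline check followed by a per-capability check. The sketch below models that reading only; it is not how Litera enforces access. The Account fields are hypothetical.

```python
from dataclasses import dataclass, field

# Comparisons need a Pro or Advanced license; the rest need the matching product.
REQUIRED = {
    "Comparison": {"Practice of Law Pro", "Practice of Law Advanced"},
    "Firm AI Search": {"Litera Foundation"},
    "Foundation 365": {"Foundation 365"},
    "Foundation Finance": {"Foundation Finance"},
    "Foundation Scoping": {"Foundation Scoping"},
}


@dataclass
class Account:
    """Hypothetical view of one user's setup."""
    has_platform_account: bool
    onboarding_complete: bool
    connector_enabled: bool  # decided by the tenant administrator
    entitlements_granted: bool  # granted by the tenant administrator
    enabled_capabilities: set = field(default_factory=set)  # decided by the tenant administrator
    products: set = field(default_factory=set)  # licenses and products held


def available_capabilities(account: Account) -> list:
    # Baseline: all four conditions must hold before anything is usable.
    if not (account.has_platform_account
            and account.onboarding_complete
            and account.connector_enabled
            and account.entitlements_granted):
        return []
    # A capability needs to be enabled and to have a matching product.
    return sorted(
        name for name, accepted in REQUIRED.items()
        if name in account.enabled_capabilities and accepted & account.products
    )


user = Account(
    has_platform_account=True,
    onboarding_complete=True,
    connector_enabled=True,
    entitlements_granted=True,
    enabled_capabilities={"Comparison", "Foundation Finance"},
    products={"Practice of Law Pro", "Foundation Scoping"},
)
print(available_capabilities(user))  # ['Comparison']
```

In this example Foundation Finance is enabled but the product is missing, and Foundation Scoping is held but not enabled, so neither is available.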

Tools

  • compare__compare_documents
  • compare__perform_redline_summarization
  • foundation365__list_clients
  • foundation365__search_matters
  • foundation__get_client_by_id
  • foundation__get_matter_by_id
  • foundation__get_packet_by_id
  • foundation__get_person_by_id
  • foundation__get_table
  • foundation__nl_search
  • foundation_finance__search_foundation_finance
  • foundation_scoping__budget_get_categories
  • foundation_scoping__budget_get_details
  • foundation_scoping__budget_get_progress
  • foundation_scoping__budget_get_summary
  • foundation_scoping__budget_get_total_realised_value
  • foundation_scoping__budget_get_warnings
  • foundation_scoping__budget_search
  • foundation_scoping__client_search
  • foundation_scoping__get_nomenclatures
  • foundation_scoping__matter_search
  • litera__upload_document
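
The tool names appear to follow a prefix__action pattern, with the prefix naming a product area. A minimal sketch, assuming that pattern holds, groups a sample of the names by prefix, which can help when reviewing which tools belong to which product. The group_by_prefix helper is hypothetical; the tool names are taken from the list.

```python
from collections import defaultdict


def group_by_prefix(tool_names):
    """Hypothetical helper; assumes names look like 'prefix__action'."""
    groups = defaultdict(list)
    for name in tool_names:
        # Split on the first double underscore only, so single underscores
        # in prefixes such as "foundation_scoping" are preserved.
        prefix, _, action = name.partition("__")
        groups[prefix].append(action)
    return dict(groups)


sample = [
    "compare__compare_documents",
    "compare__perform_redline_summarization",
    "foundation__nl_search",
    "foundation_scoping__budget_search",
    "litera__upload_document",
]
grouped = group_by_prefix(sample)
print(grouped["compare"])
# ['compare_documents', 'perform_redline_summarization']
```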

Only use plugins from developers you trust. Anthropic does not control which tools developers make available and cannot verify that they will work as intended or that they won’t change.
