Litigation Legal

Manages the litigation portfolio (matters, deadlines, holds, demands, outside counsel) and does the work: claim charts (patent and civil), chronologies, depo prep, privilege logs, and brief drafting. Adapts to how you practice litigation: in-house, at a firm, or solo.

What’s included

  • brief-section-drafter: Draft a brief section in house style, consistent with the case theory, with every fact cited, every case checked, and every argument tied to the theory. Use when the user says "draft the [section]", "write th…
  • chronology: Build or update a chronology from declared document sources and uploads, with dated events extracted, de-duped, and tagged by significance per the matter theory. Use when the user asks to build a chronolo…
  • claim-chart: Build or review an element chart, either a patent claim chart (infringement, invalidity, or review) or a civil element chart for any cause of action or defense, with every cell pin-cited and gap detection…
  • cold-start-interview: House cold-start for the litigation plugin. Branches by role (in-house, firm associate, solo) and side (plaintiff, defense, both), captures risk calibration, landscape, and house style, and writes th…
  • customize: Guided customization of your litigation practice profile, so you can change one thing without re-running the whole cold-start interview. Adjust practice role, side (plaintiff / defense / mixed), risk calibratio…
  • demand-draft: Draft a demand letter from a completed intake, gated on a privilege / FRE 408 / waiver / admission checklist, with a .docx output, a post-send checklist, and an offer to create a matter. Use when the us…

  • docket-watcher: Scheduled agent that watches court dockets for matters in the active portfolio. Pulls new filings, computes candidate deadlines, cross-references against each matter's history and deliverables, and wr…
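
The chronology entry above (de-dupe dated events, then tag them by significance) can be pictured with a minimal sketch, assuming the dated events have already been extracted. It is not the plugin's implementation: Event, build_chronology, theory_terms, the "key" and "background" labels, and the sample records are all hypothetical, and exact-text matching and keyword tagging are simple stand-ins for whatever the plugin actually does.

```python
from dataclasses import dataclass, field
from datetime import date


@dataclass
class Event:
    """Hypothetical chronology row: one dated event plus every source citing it."""
    when: date
    summary: str
    sources: list = field(default_factory=list)
    significance: str = "background"  # assumed default label


def build_chronology(raw, theory_terms):
    """Hypothetical helper. raw holds (date, summary, source) tuples."""
    merged = {}
    for when, summary, source in raw:
        # Assumption: same date and same text (ignoring case and spacing) is a duplicate.
        key = (when, " ".join(summary.lower().split()))
        event = merged.setdefault(key, Event(when, summary))
        # Keep every distinct source so merging does not lose a citation.
        if source not in event.sources:
            event.sources.append(source)
    for event in merged.values():
        # Assumption: mentioning a term from the matter theory makes an event "key".
        text = event.summary.lower()
        if any(term.lower() in text for term in theory_terms):
            event.significance = "key"
    return sorted(merged.values(), key=lambda e: e.when)


# Made-up sample records, for illustration only.
sample = [
    (date(2023, 5, 2), "Notice of breach sent", "DOC-B"),
    (date(2023, 1, 9), "Kickoff meeting held", "DOC-A"),
    (date(2023, 5, 2), "notice of  breach sent", "DOC-C"),
]
timeline = build_chronology(sample, ["breach"])
for row in timeline:
    print(row.when.isoformat(), row.significance, row.summary, row.sources)
```

Merging duplicates while accumulating their sources, rather than discarding them, keeps each entry traceable to every document that supports it.
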

Atlassian

Auto-connect

Search, read and update Jira, Confluence, Bitbucket, Loom and other Atlassian apps with your existing Atlassian permissions.

Linear

Auto-connect

Manage issues, projects, and team workflows in Linear.

ClickUp

Auto-connect

Project management and collaboration for teams and agents.

monday.com

Auto-connect

monday.com project management & CRM for projects, tasks, portfolios, boards, workflows, milestones, dependencies, forms, dashboards, cross-project portfolio status, and critical paths.

Small Business

Pre-built workflows to help you run and grow your small business. Supports most of the tools you already use. You approve every step that touches money or customers. Install it, then ask Claude to help you get onboarded.

Google Drive

Search, read, and upload files instantly.
