Litmus MCP

Connect Claude to Litmus Edge industrial devices through your Litmus MCP Server.

Gives Claude access to your Litmus Edge deployment: browse DeviceHub devices and tags, read real-time and historical process data, manage Digital Twins, inspect system health, and reach the full Litmus SDK surface.

This extension bridges Claude Desktop to a Litmus MCP Server that you run on your own network (see https://github.com/litmusautomation/litmus-mcp-server). Your credentials are stored in the operating system keychain and are sent only to that server.

Other plugins

Google Drive

Search, read, and upload files instantly

By Google

Gmail

Draft replies, summarize threads, and search your inbox

By Google

Google Calendar

Manage your schedule and coordinate meetings effortlessly

By Google

Microsoft 365

Access SharePoint, OneDrive, Outlook, and Teams directly in Claude

By Anthropic

Canva

Auto-connect

Search, create, autofill, and export Canva designs

By Canva

Slack

Auto-connect

Send messages, create canvases, and fetch Slack data

By Slack
