Livestorm

Manage and analyze your webinars from Claude

Manage your Livestorm events, sessions, and attendees directly from Claude. Create and update events, register and segment participants, and monitor engagement. Pull attendance, chat, and contact data from past sessions to measure event impact, then feed the results into your workflows. Claude cross-references registration, attendance, and session activity in a single conversation, turning raw event data into next steps for marketing and sales.

Event & Session Management:

"Create a product demo event for next Wednesday with a morning and afternoon session"

Attendee Registration:

"Register these 50 signups for Thursday's product webinar"

Engagement & Lead Scoring:

"Show me which registrants attended more than 30 minutes of yesterday's webinar and rank them by engagement"
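
This request has two steps: keep the registrants who stayed longer than 30 minutes, then sort them by an engagement score. Here is a minimal sketch of that logic. The prompt does not define "engagement", so the score (minutes attended plus a weighted chat message count) is an assumption. The Attendee fields, the rank_by_engagement function, the chat_weight value, and the sample records are all hypothetical and do not reflect Livestorm's data format or how Claude scores attendees.

```python
from dataclasses import dataclass


@dataclass
class Attendee:
    # Hypothetical record: field names are assumptions, not Livestorm's schema.
    email: str
    minutes_attended: float
    chat_messages: int


def rank_by_engagement(attendees, min_minutes=30, chat_weight=5.0):
    """Return attendees above min_minutes, highest engagement score first."""
    # "More than 30 minutes" is a strict comparison, so exactly 30 is excluded.
    qualified = [a for a in attendees if a.minutes_attended > min_minutes]

    def score(a):
        # Assumed score: each chat message counts as chat_weight extra minutes.
        return a.minutes_attended + chat_weight * a.chat_messages

    return sorted(qualified, key=score, reverse=True)


# Made-up sample data for illustration only.
sample = [
    Attendee("ana@example.com", 45, 0),   # score 45
    Attendee("ben@example.com", 35, 4),   # score 55
    Attendee("cy@example.com", 30, 10),   # filtered out: not more than 30 minutes
]
ranked = [a.email for a in rank_by_engagement(sample)]
print(ranked)  # ['ben@example.com', 'ana@example.com']
```

The weight changes the order: with chat_weight=0 the ranking depends on watch time alone and Ana comes first. If a particular definition of engagement matters to you, it may help to state it in the prompt.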

Event Impact Analysis:

"Pull attendance and registration numbers for last month's events so I can calculate the show-up rate"
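
Once you have those numbers, the calculation is short. This sketch assumes the show-up rate is attendees divided by registrants, and computes it per event and pooled across the month. The function names, the (registered, attended) input shape, and the sample counts are hypothetical, not Livestorm output.

```python
def show_up_rate(registered, attended):
    """Return attended / registered, or None when nobody registered."""
    # Assumed definition: share of registrants who attended.
    if registered == 0:
        return None
    return attended / registered


def pooled_show_up_rate(events):
    """Sum the counts across events first, then divide once."""
    total_registered = sum(reg for reg, _ in events.values())
    total_attended = sum(att for _, att in events.values())
    return show_up_rate(total_registered, total_attended)


# Made-up counts for illustration: event name -> (registered, attended).
events = {
    "Product webinar": (200, 80),
    "Product demo": (50, 40),
}

per_event = {name: show_up_rate(reg, att) for name, (reg, att) in events.items()}
pooled = pooled_show_up_rate(events)

print(per_event)        # {'Product webinar': 0.4, 'Product demo': 0.8}
print(f"{pooled:.0%}")  # 48%
```

Pooling weights each event by its number of registrants. Averaging the two per-event rates instead gives 60%, because the small demo then counts as much as the large webinar.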

Team Management:

"List all team members with admin role across our Livestorm organization"

Tools

  • livestorm_assign_tag
  • livestorm_bulk_register_people
  • livestorm_create_event
  • livestorm_create_event_session
  • livestorm_create_user
  • livestorm_create_webhook
  • livestorm_delete_event
  • livestorm_delete_session
  • livestorm_delete_user
  • livestorm_delete_webhook
  • livestorm_get_current_user
  • livestorm_get_event
  • livestorm_get_event_person
  • livestorm_get_job
  • livestorm_get_organization
  • livestorm_get_person
  • livestorm_get_session
  • livestorm_get_session_person
  • livestorm_list_chat_messages
  • livestorm_list_event_people
  • livestorm_list_event_sessions
  • livestorm_list_events
  • livestorm_list_job_tasks
  • livestorm_list_people

Only use plugins from developers you trust. Anthropic does not control which tools developers make available and cannot verify that they will work as intended or that they won’t change.
