Living World Kit Lite for RPG Maker by oasis-b

Claude finds bugs in your RPG Maker MV or MZ project and shows how to fix them, using the editor's own terms. It covers events, switches, items, maps, the database and plugins. Free and read-only.

What’s included

  • Living World Lite: Runs on your computer

  • rpg-maker-project: Use when the user works on an RPG Maker MV or MZ game, asks how something in their project works, why an event, door, quest or switch does not do what they expect, wants bugs found, or wants a map, ev…

  • /bug-hunt: Find bugs in the RPG Maker project and explain how to fix each one in the editor
  • /explain-map: Walk through one map of the RPG Maker project, with its events, exits and what happens where
  • /plugin-audit: Check the plugin list of the RPG Maker project for order problems and conflicts, and summarize what each plugin does
  • /trace: Trace a switch, variable, item or quest through the whole RPG Maker game and find why something does not happen
  • /world-map: Draw every map of the RPG Maker game and how they connect, as a diagram
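
To give a feel for the kind of read-only analysis that /trace and /world-map describe, here is a minimal sketch. It is not the plugin's own code. It assumes the usual MV/MZ map JSON layout (events, pages, conditions, list) and event command codes 111, 121 and 201. The function names, the sample maps and the choice of Graphviz DOT as the diagram format are all hypothetical.

```python
# Assumption: these codes and parameter layouts follow MV/MZ map data files.
CONDITIONAL_BRANCH = 111  # parameters: [0 = switch test, switch_id, ...]
CONTROL_SWITCHES = 121    # parameters: [first_id, last_id, 0 = ON, 1 = OFF]
TRANSFER_PLAYER = 201     # parameters: [0 = direct, map_id, x, y, ...]


def iter_pages(maps):
    """Hypothetical helper: yield every event page of every map."""
    for map_id, data in sorted(maps.items()):
        for event in data["events"]:
            if event is None:  # unused event slots are stored as null
                continue
            for number, page in enumerate(event["pages"], start=1):
                yield map_id, event["name"], number, page


def trace_switch(maps, switch_id):
    """Hypothetical helper: list where one switch is read or written."""
    hits = []
    for map_id, name, number, page in iter_pages(maps):
        cond = page["conditions"]
        # A page can require up to two switches before it becomes active.
        for slot in ("switch1", "switch2"):
            if cond.get(slot + "Valid") and cond.get(slot + "Id") == switch_id:
                hits.append((map_id, name, number, "page condition"))
        for cmd in page["list"]:
            p = cmd["parameters"]
            if cmd["code"] == CONTROL_SWITCHES and p[0] <= switch_id <= p[1]:
                action = "set ON" if p[2] == 0 else "set OFF"
                hits.append((map_id, name, number, action))
            elif (cmd["code"] == CONDITIONAL_BRANCH
                  and p[0] == 0 and p[1] == switch_id):
                hits.append((map_id, name, number, "branch test"))
    return hits


def world_map_dot(maps):
    """Hypothetical helper: render direct transfers as a DOT graph."""
    edges = {
        (map_id, cmd["parameters"][1])
        for map_id, _, _, page in iter_pages(maps)
        for cmd in page["list"]
        # Transfers whose target comes from variables are skipped.
        if cmd["code"] == TRANSFER_PLAYER and cmd["parameters"][0] == 0
    }
    body = [f"  map{a} -> map{b};" for a, b in sorted(edges)]
    return "\n".join(["digraph world {", *body, "}"])


# Hypothetical sample: the door needs switch 5, but the lever sets switch 6.
maps = {
    1: {"events": [
        None,
        {"name": "Door", "pages": [{
            "conditions": {"switch1Valid": True, "switch1Id": 5},
            "list": [{"code": 201, "parameters": [0, 2, 4, 7, 0, 0]}],
        }]},
        {"name": "Lever", "pages": [{
            "conditions": {},
            "list": [{"code": 121, "parameters": [6, 6, 0]}],
        }]},
    ]},
    2: {"events": [None]},
}

print(trace_switch(maps, 5))  # [(1, 'Door', 1, 'page condition')]
print(world_map_dot(maps))
```

In the sample, switch 5 is read by the door but never set, which is one common reason an event never fires. The sketch looks only at map events; a full trace would also need common events, troop events and plugin commands.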

Atlassian

Auto-connect

Search, read and update Jira, Confluence, Bitbucket, Loom and other Atlassian apps with your existing Atlassian permissions.

Superpowers

Core skills library for Claude Code: TDD, debugging, collaboration patterns, and proven techniques

Supabase

Auto-connect

Manage databases, authentication, and storage

Linear

Auto-connect

Manage issues, projects & team workflows in Linear

Cloudflare

Build websites and applications, and manage your Cloudflare account

Playwright

Browser automation and end-to-end testing MCP server by Microsoft. Enables Claude to interact with web pages, take screenshots, fill forms, click elements, and perform automated browser testing workflows.
