LlamaParse

Turn your documents into agent-ready context for Claude

Connect Claude to LlamaParse to read, search, and pull structured data from your documents. LlamaParse helps you reach the Pareto frontier of cost and accuracy, reading documents at 4x lower token cost and with up to 5x higher accuracy.
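
An option is on the Pareto frontier when no other option is at least as cheap and at least as accurate while being strictly better on one of the two. A minimal sketch of that test follows; the `Option` type, the function names, and every cost and accuracy value are hypothetical placeholders, not LlamaParse measurements.

```python
from dataclasses import dataclass


@dataclass(frozen=True)
class Option:
    """Hypothetical parsing setup: lower cost and higher accuracy are better."""
    name: str
    cost: float
    accuracy: float


def dominates(a: Option, b: Option) -> bool:
    """True if a is no worse than b on both axes and strictly better on one."""
    no_worse = a.cost <= b.cost and a.accuracy >= b.accuracy
    strictly_better = a.cost < b.cost or a.accuracy > b.accuracy
    return no_worse and strictly_better


def pareto_frontier(options: list[Option]) -> list[Option]:
    """Keep the options that nothing else dominates, cheapest first."""
    kept = [o for o in options if not any(dominates(p, o) for p in options)]
    return sorted(kept, key=lambda o: o.cost)


# Assumption: placeholder numbers chosen only to illustrate dominance.
candidates = [
    Option("a", cost=1.0, accuracy=0.6),
    Option("b", cost=2.0, accuracy=0.8),
    Option("c", cost=3.0, accuracy=0.7),  # costlier and less accurate than "b"
    Option("d", cost=5.0, accuracy=0.9),
]
frontier = [o.name for o in pareto_frontier(candidates)]
print(frontier)  # prints ['a', 'b', 'd']
```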

LlamaParse is especially helpful for documents that include:

- Complex page layouts with multiple columns or nested sections that need dedicated layout parsing, not just text extraction

- Embedded visuals such as charts, images, and tables that require structured visual parsing to extract numbers accurately

- Low-quality scans or handwriting that need specialized document processing beyond what general-purpose models provide

LlamaParse provides several state-of-the-art (SOTA) capabilities for document understanding, including the ability to:

- Parse entire documents into structured markdown, JSON, or HTML, ready for downstream agentic reasoning

- Extract information that matches a defined schema from long documents, pulling out only what's relevant

- Index documents and search across them with filesystem-style tools: locate relevant files, grep for pattern matches, read a file in full, or run hybrid retrieval

- Classify documents into known types

- Split a document's pages into individual predefined sections
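
The filesystem-style search in the list above (locate, grep, read, hybrid retrieval) can be sketched with a small in-memory index. This is a toy model under stated assumptions, not LlamaParse's API: `ToyIndex`, its methods, and the sample files are hypothetical, reciprocal rank fusion is swapped in as one common way to combine keyword and semantic results, and the semantic ranking is passed in by hand instead of coming from an embedding model.

```python
import fnmatch
import re
from collections import defaultdict


class ToyIndex:
    """Hypothetical index mapping file paths to already-parsed text."""

    def __init__(self, files: dict[str, str]):
        self.files = files

    def find(self, pattern: str) -> list[str]:
        """Locate files whose path matches a glob pattern."""
        return sorted(p for p in self.files if fnmatch.fnmatchcase(p, pattern))

    def grep(self, path: str, regex: str) -> list[tuple[int, str]]:
        """Return (line number, line) pairs that match a regular expression."""
        lines = self.files[path].splitlines()
        return [(n, ln) for n, ln in enumerate(lines, 1) if re.search(regex, ln)]

    def read(self, path: str) -> str:
        """Return a file's full text."""
        return self.files[path]

    def keyword_rank(self, query: str) -> list[str]:
        """Rank files by how often the query terms occur; drop zero scores."""
        terms = query.lower().split()
        scores = {p: sum(text.lower().count(t) for t in terms)
                  for p, text in self.files.items()}
        return sorted((p for p in scores if scores[p] > 0),
                      key=lambda p: (-scores[p], p))

    def hybrid(self, query: str, semantic_rank: list[str], k: int = 60) -> list[str]:
        """Assumption: merge both rankings with reciprocal rank fusion."""
        fused: defaultdict[str, float] = defaultdict(float)
        for ranking in (self.keyword_rank(query), semantic_rank):
            for rank, path in enumerate(ranking, 1):
                fused[path] += 1.0 / (k + rank)
        return sorted(fused, key=lambda p: (-fused[p], p))


# Hypothetical sample documents.
index = ToyIndex({
    "invoices/march.md": "# Invoice\nTotal: 120 USD",
    "invoices/april.md": "# Invoice\nTotal: 95 USD\nLate fee applied",
    "notes/policy.md": "Overdue payments incur a penalty.",
})

print(index.find("invoices/*"))
print(index.grep("invoices/march.md", r"Total: \d+"))
# Assumption: a stand-in for what a semantic retriever might return.
print(index.hybrid("late fee", ["notes/policy.md", "invoices/april.md"]))
```

In this sketch the policy note never uses the words "late fee", so keyword search alone misses it, while the fused ranking still returns it behind the file that both rankings agree on.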

We also offer LiteParse, our open-source parser, which works well for text-heavy PDFs with straightforward single-column layouts and no tables, charts, or scanned pages to interpret.
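
Those conditions amount to a simple routing rule. A minimal sketch, assuming the document's traits are already known: `DocProfile`, its fields, and `choose_parser` are hypothetical.

```python
from dataclasses import dataclass


@dataclass(frozen=True)
class DocProfile:
    """Hypothetical summary of a document's layout."""
    is_pdf: bool
    text_heavy: bool
    columns: int
    has_tables: bool = False
    has_charts: bool = False
    has_scanned_pages: bool = False


def choose_parser(doc: DocProfile) -> str:
    """Pick LiteParse only when every 'simple document' condition holds."""
    simple = (
        doc.is_pdf
        and doc.text_heavy
        and doc.columns == 1
        and not (doc.has_tables or doc.has_charts or doc.has_scanned_pages)
    )
    return "LiteParse" if simple else "LlamaParse"


memo = DocProfile(is_pdf=True, text_heavy=True, columns=1)
report = DocProfile(is_pdf=True, text_heavy=True, columns=2, has_charts=True)
print(choose_parser(memo))    # prints LiteParse
print(choose_parser(report))  # prints LlamaParse
```

The rule errs toward the full parser: a single table, chart, or scanned page is enough to skip LiteParse.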

Requires a LlamaParse account.

Tools

  • addFilesToDirectory
  • classifyFile
  • createDirectory
  • createIndex
  • estimateFileComplexity
  • extractFile
  • findFilesInIndex
  • generateExtractionConfig
  • getIndexStatus
  • getUploadUrl
  • getUserProjects
  • grepFileFromIndex
  • listDirectories
  • listDirectory
  • listIndexes
  • parseFile
  • parseWithLiteParse
  • readFileFromIndex
  • retrieveFromIndex
  • splitFile
  • syncIndex
  • uploadFileByUrl
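
LlamaParse supports schema-based extraction: define the fields you want, then pull out only what's relevant. The sketch below illustrates that idea only. `SCHEMA`, `extract`, and the sample text are hypothetical, and regular expressions are swapped in for whatever method the real tools use.

```python
import re
from typing import Any, Callable

# Hypothetical schema: field name -> (pattern with one capture group, converter).
SCHEMA: dict[str, tuple[str, Callable[[str], Any]]] = {
    "invoice_number": (r"Invoice\s*#\s*(\S+)", str),
    "total": (r"Total:\s*(\d+(?:\.\d+)?)", float),
    "due_date": (r"Due:\s*(\d{4}-\d{2}-\d{2})", str),
}


def extract(text: str, schema: dict[str, tuple[str, Callable[[str], Any]]]) -> dict[str, Any]:
    """Return one typed value per schema field, or None when it is absent."""
    record: dict[str, Any] = {}
    for field, (pattern, convert) in schema.items():
        match = re.search(pattern, text)  # the first match wins
        record[field] = convert(match.group(1)) if match else None
    return record


# Hypothetical parsed text; the middle line is outside the schema and is ignored.
document = "Invoice # A-17\nThank you for your order.\nTotal: 120.50"
result = extract(document, SCHEMA)
print(result)  # prints {'invoice_number': 'A-17', 'total': 120.5, 'due_date': None}
```

Returning `None` for a missing field keeps every record the same shape, which makes gaps easy to spot downstream.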

Only use plugins from developers you trust. Anthropic does not control which tools developers make available and cannot verify that they will work as intended or that they won’t change.
