Lloyd by The L Suite

In-house counsel insights for members of The L Suite

Connect with the collective knowledge of 5,000+ in-house counsel in The L Suite community, cited and sourced, including 2,000+ annual discussion threads, 300+ playbooks, 3,000 shared documents and artifacts, 2,000+ hours of video content, and 10,000 unbiased pieces of feedback on outside counsel and vendors. Members only.

Tools

  • get_peer_insights
  • find_vendors

Only use plugins from developers you trust. Anthropic does not control which tools developers make available and cannot verify that they will work as intended or that they won’t change.

Docusign

Intelligent, secure contract management by Docusign

By Docusign

Legal Data Hunter

Search 23M+ legal documents in 160+ jurisdictions

By GoodLegal

CourtListener

Legal research across millions of court records

By Free Law Project

iManage Work

Governed knowledge. AI-ready.

By iManage LLC

Ironclad Contracts

Use plain-language search to get faster contract answers and manage your contractual obligations

By Ironclad, Inc.

CoCounsel Legal

Thomson Reuters CoCounsel Legal, in Claude

By Thomson Reuters
