Local Falcon

AI visibility and local search intelligence platform

Local Falcon gives Claude access to real-time local search data across Google Maps, Apple Maps, and AI search platforms. Its 37 tools cover geo-grid rank tracking, competitor intelligence, campaign management, Google Business Profile monitoring, and AI search visibility tracking, letting Claude act as a full-service local search and AI visibility analyst.

Tools (24 of 37 listed)

  • listLocalFalconScanReports
  • getLocalFalconReport
  • runLocalFalconScan
  • listLocalFalconCampaignReports
  • getLocalFalconCampaignReport
  • createLocalFalconCampaign
  • runLocalFalconCampaign
  • pauseLocalFalconCampaign
  • resumeLocalFalconCampaign
  • reactivateLocalFalconCampaign
  • listLocalFalconTrendReports
  • getLocalFalconTrendReport
  • listLocalFalconLocationReports
  • getLocalFalconLocationReport
  • listLocalFalconKeywordReports
  • getLocalFalconKeywordReport
  • getLocalFalconCompetitorReports
  • getLocalFalconCompetitorReport
  • listLocalFalconGuardReports
  • getLocalFalconGuardReport
  • addLocationsToFalconGuard
  • pauseFalconGuardProtection
  • resumeFalconGuardProtection
  • removeFalconGuardProtection

Only use plugins from developers you trust. Anthropic does not control which tools developers make available and cannot verify that they will work as intended or that they won’t change.

Other plugins

Metricool Social Media Management

Schedule posts, and analyze and manage social media, with AI

By Metricool

Windsor.ai

Report on Instagram, Meta Ads, Google Ads, Google Analytics, Google Search Console, Google Business Profile, YouTube, TikTok, LinkedIn, and 350+ sources, and manage ads and posts.

By Windsor.ai

Windsor.ai for Social Media

Analyze and post organic social content across Instagram, Facebook, TikTok, YouTube, LinkedIn, Threads, and Google Business Profile. Reply to comments and reviews, and update videos and listings.

By Windsor.ai

Supermetrics Marketing Analytics

Analyze and manage ad campaigns and social media, with PPC, SEO, ecommerce, and social media analytics for Google Ads, Meta Ads, Facebook Ads, TikTok Ads, LinkedIn Ads, Instagram, Google Analytics, Search Console, and more.

By Supermetrics

Buffer

Plan, schedule, and analyze your social media posts

By Buffer

Klaviyo

Report, strategize, and create with real-time Klaviyo data

By Klaviyo
