Local Falcon

Monitor and improve visibility on AI search platforms (ChatGPT, Gemini, Grok, Google AI Overviews, and Google AI Mode) and in local search (Google Maps and Apple Maps). Its 37 tools cover AI visibility tracking, geo-grid rank analysis, competitor intelligence, campaign management, and Google Business Profile monitoring.

This is a Model Context Protocol (MCP) server for Local Falcon, an AI visibility and local SEO platform. Connect Claude to your Local Falcon account to track how businesses appear in AI search results and on traditional map platforms.

Capabilities include:

  • Running geo-grid scans that check visibility from dozens of surrounding coordinates simultaneously
  • Retrieving scan reports with AI-powered analysis
  • Tracking visibility trends over time
  • Managing scheduled campaigns across multiple locations and keywords
  • Monitoring Google Business Profiles for unwanted changes with Falcon Guard
  • Analyzing reviews with sentiment and topic breakdowns
  • Researching competitors to identify strategic opportunities
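
To make the geo-grid idea concrete, here is a minimal sketch of one way to lay out the coordinates such a scan would check around a business. It assumes a square grid with an odd number of points per side and a flat-Earth approximation that holds over a few kilometers away from the poles. The function name, its parameters, and the sample location are hypothetical; this is not Local Falcon's own implementation.

```python
import math

EARTH_RADIUS_KM = 6371.0  # mean Earth radius


def geo_grid(center_lat, center_lng, size, spacing_km):
    """Hypothetical helper: return size x size (lat, lng) points around a center."""
    if size < 1 or size % 2 == 0:
        raise ValueError("size must be a positive odd number")

    # Degrees of latitude covered by one grid step.
    lat_step = math.degrees(spacing_km / EARTH_RADIUS_KM)
    # Meridians converge toward the poles, so one step spans more degrees of longitude.
    # Assumption: the grid is small enough to reuse the center latitude for every row.
    lng_step = lat_step / math.cos(math.radians(center_lat))

    half = size // 2
    # Rows run north to south, columns run west to east.
    return [
        (center_lat + row * lat_step, center_lng + col * lng_step)
        for row in range(half, -half - 1, -1)
        for col in range(-half, half + 1)
    ]


# Hypothetical business location, 7 x 7 grid, points 1 km apart.
points = geo_grid(40.0, -75.0, size=7, spacing_km=1.0)
print(len(points))  # 49
```

An odd grid size keeps one point exactly on the business, so results at the surrounding points can be compared against the result at the business itself.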

Supported platforms: Google Maps, Apple Maps, Google AI Overviews, Google AI Mode, ChatGPT, Gemini, and Grok.

Tools (24 of the 37 are listed here)

  • listLocalFalconScanReports
  • getLocalFalconReport
  • listAllLocalFalconLocations
  • getLocalFalconGoogleBusinessLocations
  • runLocalFalconScan
  • listLocalFalconCampaignReports
  • getLocalFalconCampaignReport
  • createLocalFalconCampaign
  • updateLocalFalconCampaign
  • runLocalFalconCampaign
  • pauseLocalFalconCampaign
  • resumeLocalFalconCampaign
  • reactivateLocalFalconCampaign
  • listLocalFalconReviewsAnalysisReports
  • getLocalFalconReviewsAnalysisReport
  • listLocalFalconGuardReports
  • getLocalFalconGuardReport
  • addLocationsToFalconGuard
  • pauseFalconGuardProtection
  • resumeFalconGuardProtection
  • removeFalconGuardProtection
  • listLocalFalconTrendReports
  • getLocalFalconTrendReport
  • listLocalFalconAutoScans
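
Claude invokes these tools for you, but the message format shows what the names are used for. MCP clients call a tool by sending a JSON-RPC 2.0 request with the method tools/call. The sketch here only builds such a request and sends nothing. The tool name comes from the list; the helper function is hypothetical, and the arguments are left empty, since this listing does not give the tools' input schemas.

```python
import json


def build_tool_call(request_id, name, arguments):
    """Hypothetical helper: serialize an MCP tools/call request as JSON-RPC 2.0."""
    return json.dumps(
        {
            "jsonrpc": "2.0",
            "id": request_id,  # echoed in the response so the client can match it
            "method": "tools/call",
            "params": {"name": name, "arguments": arguments},
        }
    )


# Arguments are left empty here; fill them in from the tool's inputSchema.
scan_request = build_tool_call(
    1,
    "runLocalFalconScan",
    {},
)
print(scan_request)
```

A client finds the real argument names by sending a tools/list request first, which returns each tool's name and inputSchema.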

Only use plugins from developers you trust. Anthropic does not control which tools developers make available and cannot verify that they will work as intended or that they won’t change.
