Logfire

  • Made by Pydantic
  • Installs: 1,199

Add Logfire observability to Python applications with auto-instrumentation for FastAPI, httpx, asyncpg, SQLAlchemy, and more
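
Auto-instrumentation generally means that a library's calls are wrapped once at startup, so each call records a timed span with no change to the calling code. Here is a minimal, standard-library-only sketch of that idea using method patching. It is not Logfire's implementation: `HttpClient`, `instrument`, the `spans` list, and the URL are all hypothetical names chosen for illustration.

```python
import functools
import time

# Hypothetical in-memory sink; a real tool would export spans to a backend.
spans = []


class HttpClient:
    """Hypothetical stand-in for a library client; it makes no network calls."""

    def get(self, url):
        return f"response from {url}"


def instrument(cls, method_name):
    """Hypothetical helper: patch cls.method_name so each call records a span."""
    original = getattr(cls, method_name)

    @functools.wraps(original)
    def wrapper(self, *args, **kwargs):
        start = time.perf_counter()
        try:
            return original(self, *args, **kwargs)
        finally:
            # Runs on success and on exception, so failed calls are recorded too.
            spans.append({
                "name": f"{cls.__name__}.{method_name}",
                "args": args,
                "seconds": time.perf_counter() - start,
            })

    setattr(cls, method_name, wrapper)


# Patch once at startup; the call site itself stays unchanged.
instrument(HttpClient, "get")
body = HttpClient().get("https://example.com")
print(spans[0]["name"])  # prints "HttpClient.get"
```

Because the patch is applied to the class, every instance is covered. With Logfire itself, the setup is typically `logfire.configure()` followed by per-library calls such as `logfire.instrument_fastapi(app)` and `logfire.instrument_httpx()`.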

Google Drive

Search, read, and upload files instantly

Gmail

Draft replies, summarize threads, and search your inbox

Google Calendar

Manage your schedule and coordinate meetings effortlessly

Microsoft 365

Access SharePoint, OneDrive, Outlook, and Teams directly in Claude

Canva

Auto-connect

Search, create, autofill, and export Canva designs

Slack

Auto-connect

Send messages, create canvases, and fetch Slack data
