LogMeIn Resolve

Remote monitoring and management (RMM) and unified endpoint management (UEM) for IT teams and MSPs. Manage devices, tickets, and alerts, start remote support sessions, and connect Resolve with your other tools, right from Claude.

LogMeIn Resolve is a unified endpoint management (UEM) and remote monitoring and management (RMM) platform for internal IT teams and managed service providers (MSPs). This connector brings your Resolve environment into Claude, so you can ask about your fleet in plain language and act on the answer in the same place.

What IT teams use it for:

- See the whole fleet at once: review device health, alerts, and inventory across every account and tenant you manage instead of clicking through them one by one

- Cut alert noise: review what's firing, spot the pattern, and acknowledge alerts in bulk

- Automate the busywork: run scripts and Remote Execution jobs across the fleet, then check their status without opening a separate console

- Move tickets forward: read the queue, draft updates, and open tickets with the right service and priority already set

- Answer hardware and software inventory questions on the spot: see what's deployed, where, and on which version, across every device you manage

- Capture what you learn: turn a resolved issue into a Knowledge Base article while the details are still fresh

- Start remote support faster: set up a session and send the invitation without leaving the conversation

- Connect Resolve to your other tools: for example, “Check this device's alert history in Resolve, then post a summary to our incident channel in Slack.”
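
The alert-noise workflow in the list above (spot the pattern, then acknowledge in bulk) can be sketched as a simple grouping step. This is a minimal sketch, not Resolve's own logic: the Alert fields, the find_noisy_groups helper, the threshold, and the sample data are all hypothetical.

```python
from collections import defaultdict
from dataclasses import dataclass


@dataclass(frozen=True)
class Alert:
    # Hypothetical fields; the real Resolve alert schema may differ.
    alert_id: str
    tenant: str
    device: str
    kind: str


def find_noisy_groups(alerts, min_count=3):
    """Hypothetical helper: return alert IDs for each repeating (tenant, kind) pair."""
    groups = defaultdict(list)
    for alert in alerts:
        # The same alert type within one tenant counts as one pattern.
        groups[(alert.tenant, alert.kind)].append(alert.alert_id)
    # Keep only patterns that reach the (assumed) threshold.
    return {key: ids for key, ids in groups.items() if len(ids) >= min_count}


# Hypothetical sample data.
alerts = [
    Alert("a1", "acme", "pc-01", "disk_low"),
    Alert("a2", "acme", "pc-02", "disk_low"),
    Alert("a3", "acme", "pc-03", "disk_low"),
    Alert("a4", "acme", "srv-01", "offline"),
    Alert("a5", "globex", "pc-09", "disk_low"),
]

noisy = find_noisy_groups(alerts)
print(noisy)  # {('acme', 'disk_low'): ['a1', 'a2', 'a3']}
```

Grouping by tenant as well as alert type keeps one client's noise from hiding another client's isolated alert. Each group of IDs would be a candidate for acknowledge_alerts once a technician has reviewed it.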

The connector is most valuable where endpoint data meets everything around it: correlating an alert with the ticket it produced, or turning device and ticket history into a report a client can read.
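
One way to picture that correlation is a time-window match: pair each alert with the earliest ticket opened for the same device shortly afterward. This is a sketch under stated assumptions; the record fields, the match_tickets helper, the one-hour window, and the sample data are hypothetical and not part of Resolve's API.

```python
from dataclasses import dataclass
from datetime import datetime, timedelta


@dataclass(frozen=True)
class Alert:
    # Hypothetical fields; the real alert schema may differ.
    alert_id: str
    device: str
    raised_at: datetime


@dataclass(frozen=True)
class Ticket:
    # Hypothetical fields; the real ticket schema may differ.
    ticket_id: str
    device: str
    opened_at: datetime


def match_tickets(alerts, tickets, window=timedelta(hours=1)):
    """Hypothetical helper: map each alert ID to a likely ticket ID, or None."""
    matches = {}
    for alert in alerts:
        # Candidates share the device and open within the window after the alert.
        candidates = [
            ticket
            for ticket in tickets
            if ticket.device == alert.device
            and timedelta(0) <= ticket.opened_at - alert.raised_at <= window
        ]
        earliest = min(candidates, key=lambda t: t.opened_at, default=None)
        matches[alert.alert_id] = earliest.ticket_id if earliest is not None else None
    return matches


# Hypothetical sample data.
start = datetime(2025, 1, 6, 9, 0)
alerts = [Alert("a1", "srv-01", start), Alert("a2", "pc-07", start)]
tickets = [
    Ticket("t1", "srv-01", start + timedelta(minutes=40)),
    Ticket("t2", "srv-01", start + timedelta(minutes=10)),
    Ticket("t3", "pc-07", start + timedelta(hours=3)),
]

matches = match_tickets(alerts, tickets)
print(matches)  # {'a1': 't2', 'a2': None}
```

A time-window match is only a heuristic, so an explicit alert-to-ticket link should take precedence if the connector exposes one.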

The connector acts on behalf of the signed-in technician and stays within that user's existing Resolve permissions. Read actions never change data; create, update, and session actions require your approval.
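
That read-versus-write split can be sketched as an approval gate. The tool names come from the Tools list in this listing, but the get_ prefix check, the dispatch helper, and its callbacks are hypothetical rather than the connector's actual implementation.

```python
def requires_approval(tool_name):
    # This sketch lets only tools prefixed with "get_" run without asking.
    return not tool_name.startswith("get_")


def dispatch(tool_name, args, call_tool, approve):
    """Hypothetical gate: run reads directly, ask before anything else."""
    if requires_approval(tool_name) and not approve(tool_name, args):
        return {"status": "declined", "tool": tool_name}
    return call_tool(tool_name, args)


executed = []


def fake_call_tool(tool_name, args):
    # Hypothetical stand-in that records the call instead of contacting Resolve.
    executed.append(tool_name)
    return {"status": "ok", "tool": tool_name}


def deny_all(tool_name, args):
    # Hypothetical technician who declines every request.
    return False


read_result = dispatch("get_device", {}, fake_call_tool, deny_all)
write_result = dispatch("delete_asset", {}, fake_call_tool, deny_all)
print(executed)  # ['get_device']
```

Allow-listing reads, rather than block-listing writes, means a tool with an unfamiliar name defaults to asking first.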

Requires a LogMeIn Resolve account. Learn more at logmein.com/products/resolve.

Tools

  • acknowledge_alerts
  • add_helpdesk_ticket_comment
  • close_remote_support_session
  • create_asset
  • create_asset_common_model
  • create_asset_label
  • create_asset_location
  • create_asset_location_details
  • create_asset_manufacturer
  • create_helpdesk_ticket
  • create_kb_document
  • create_kb_draft
  • create_kb_folder
  • create_software
  • delete_asset
  • delete_kb_document
  • delete_kb_draft
  • delete_kb_folder
  • delete_software
  • get_asset
  • get_device
  • get_helpdesk_services
  • get_helpdesk_ticket
  • get_helpdesk_ticket_history

Only use plugins from developers you trust. Anthropic does not control which tools developers make available and cannot verify that they will work as intended or that they won’t change.
