Logo Generator

Brand mark studio: draw a vector symbol and wordmark from your brand name and palette, and save them in your MegaScenes library. Brand marks are drawn without a generative media model.

What’s included

  • Logo Generator Megascenes: Connects to megascenes.com

  • brand-mark-drawing-megascenes: Use when the person wants a finished vector brand mark: create the finished file with MegaScenes and give them its file link.

Adobe

Design, combine, and edit with Adobe pro tools

Canva

Auto-connect

Search, create, autofill, and export Canva designs

Figma

Auto-connect

Generate diagrams and better code from Figma context

Frontend Design

Frontend design skill for UI/UX implementation

Design

Accelerate design workflows: critique, design system management, UX writing, accessibility audits, research synthesis, and dev handoff. From exploration to pixel-perfect specs.

Small Business

Pre-built workflows to help you run and grow your small business. Supports most of the tools you already use. You approve every step that touches money or customers. Install it, then ask Claude to help you get onboarded.
