LogRocket

Connect Claude Code to LogRocket to query session replays, metrics, issues, and user behavior using natural language.

  • Installs: 199

Investigate user-reported bugs by searching and watching session replays, analyze feature usage patterns, identify regressions after deployments, and surface high-impact issues, all without leaving your terminal.

The plugin provides six tools:

  • list_organizations and list_projects: discover your LogRocket resources
  • use_logrocket: run broad natural language queries
  • find_sessions: filter sessions by user, URL, timeframe, or events
  • watch_sessions: examine specific session details and user behavior
  • build_metric: query analytics data directly

How to use: Ask Claude about your LogRocket data in plain language. Try prompts like:

  • "Find sessions where users hit errors on the checkout page in the last 24 hours"
  • "What are the top issues affecting users this week?"
  • "Watch the session for user jane@example.com and tell me what went wrong"
  • "Build a metric showing page load times for /dashboard over the past month"
  • "Show me sessions with rage clicks on the signup form"

For open-ended investigation, describe what you want in natural language and the plugin will route the request to the right tool. For targeted debugging, specify URLs, user identifiers, time ranges, and custom events to get more precise results. You can also combine LogRocket data with your backend observability tools to debug an issue end to end.
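
One way to keep targeted prompts specific is to template them, so the URL, user, time range, and custom event are included whenever they are known. This is a small sketch, not part of the plugin: build_prompt, its parameters, the phrasing, and the event name checkout_submitted are hypothetical, since the plugin accepts free-form text.

```python
def build_prompt(symptom, url=None, user=None, event=None, window=None):
    """Hypothetical helper: compose a session-search prompt for Claude.

    Only the details that are provided end up in the prompt.
    """
    parts = [f"Find sessions with {symptom}"]
    if url:
        parts.append(f"on {url}")
    if user:
        parts.append(f"for user {user}")
    if event:
        parts.append(f'that fired the custom event "{event}"')
    if window:
        parts.append(f"in the last {window}")
    return " ".join(parts)


# Open-ended: only the symptom is known.
broad = build_prompt("errors")

# Targeted: every known detail narrows the search.
# "checkout_submitted" is a made-up custom event name.
targeted = build_prompt(
    "errors",
    url="/checkout",
    user="jane@example.com",
    event="checkout_submitted",
    window="24 hours",
)

print(broad)  # Find sessions with errors
print(targeted)
```

Either string can be pasted into Claude Code as-is; the targeted one gives the plugin a value for each of the four filters to match on.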

Other plugins

Frontend Design

Frontend design skill for UI/UX implementation

Superpowers

Core skills library for Claude Code: TDD, debugging, collaboration patterns, and proven techniques

Code Review

Automated code review for pull requests using multiple specialized agents with confidence-based scoring

Context7

Upstash Context7 MCP server for up-to-date documentation lookup. Connects to Context7's hosted remote MCP server (https://mcp.context7.com/mcp) to pull version-specific documentation and code examples directly from source repositories into your LLM context. No local Node.js or npx required. Authenticate with Context7 when prompted.

Code Simplifier

Agent that simplifies and refines code for clarity, consistency, and maintainability while preserving functionality

Playwright

Browser automation and end-to-end testing MCP server by Microsoft. Enables Claude to interact with web pages, take screenshots, fill forms, click elements, and perform automated browser testing workflows.