LOIS

Ask questions about your Filevine matter documents and get answers grounded in them.

LOIS is Filevine's legal AI assistant. This connector lets you ask about the documents in a single Filevine matter from inside Claude and get an answer drawn from those documents, without opening the LOIS console. It is read-only and cannot change anything in Filevine. Everything runs as the signed-in user, so the connector reaches only the matters and documents that user can already access in Filevine. It requires a Filevine account with the LOIS product.
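
The scoping rule above can be pictured as two filters applied together: a document is reachable only if it belongs to the matter being asked about and the signed-in user can already access it. The following is a minimal sketch of that rule, not Filevine's implementation or API. The Document type, its fields, the reachable_documents function, the per-document reader list, and the sample data are all hypothetical.

```python
from dataclasses import dataclass


# Hypothetical model for illustration only; not Filevine's data model or API.
# frozen=True blocks field reassignment, echoing the read-only behavior.
@dataclass(frozen=True)
class Document:
    doc_id: str
    matter_id: str
    readers: frozenset  # assumption: access is a set of user names per document


def reachable_documents(user, matter_id, documents):
    """Hypothetical helper: documents in one matter that `user` can already access."""
    return [
        doc
        for doc in documents
        if doc.matter_id == matter_id and user in doc.readers
    ]


# Hypothetical sample data.
documents = [
    Document("complaint", "matter-a", frozenset({"alice", "bob"})),
    Document("settlement-memo", "matter-a", frozenset({"alice"})),
    Document("lease", "matter-b", frozenset({"bob"})),
]

# Bob sees neither the memo (no access) nor the lease (different matter).
print([doc.doc_id for doc in reachable_documents("bob", "matter-a", documents)])
# prints ['complaint']
```

Under these assumptions, two users asking about the same matter can get answers drawn from different sets of documents, because each is limited to what they can already access.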

Tools

  • ask_lois
  • handshake

Only use plugins from developers you trust. Anthropic does not control which tools developers make available and cannot verify that they will work as intended or that they won’t change.

Other plugins

Arca FDA, Trials & PubMed

Free biomedical research and regulatory intelligence: FDA guidance, warning letters, drug labels, device approvals & scientific literature, with original-source citations. No account needed.

Clio

Research the law, analyze dockets and develop case strategy with Clio Library and Clio Docket, with citations back to the sources.

DocSend

Manage data rooms, track engagement, and move deals forward with Dropbox DocSend in Claude.

Airwallex

Manage global finances.

Zoho Sign

Digital signature workflows for businesses.

SpotDraft

Search, review, and manage contracts from your SpotDraft workspace, right inside Claude.
