LSEG

Access best-in-class data and analytics across a broad spectrum of asset classes.

The LSEG Connector provides real-time access to LSEG's financial market data across asset classes and domains. It brings institutional-grade market data, analytics, and valuation tools directly into conversational AI workflows, so users can retrieve market insights, perform complex calculations, and analyze financial instruments in natural language.
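
As a rough picture of how a natural language question could reach one of the connector's tools, here is a minimal sketch, assuming the connector is exposed over the Model Context Protocol (MCP), where a tool invocation is a JSON-RPC 2.0 tools/call request. The tool name fx_spot_price comes from this listing. The build_tool_call helper is hypothetical, and the argument name is left as a placeholder, since the listing does not document the tools' input schemas.

```python
import json


def build_tool_call(tool_name: str, arguments: dict, request_id: int = 1) -> str:
    """Hypothetical helper: serialize an MCP-style JSON-RPC 2.0 tools/call request."""
    request = {
        "jsonrpc": "2.0",
        "id": request_id,  # lets the client match the response to this request
        "method": "tools/call",  # assumption: the connector speaks MCP
        "params": {"name": tool_name, "arguments": arguments},
    }
    return json.dumps(request)


# A question such as "What is EUR/USD trading at?" might map to this call.
# Replace the placeholder key with the argument name that tools/list returns.
message = build_tool_call("fx_spot_price", {"<argument name from tools/list>": "EURUSD"})
print(message)
```

In an MCP setup, the client discovers each tool's real argument names through a tools/list request rather than hard-coding them.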

Tools

  • fx_spot_price
  • fx_forward_price
  • bond_price
  • bond_future_price
  • option_value
  • ir_swap
  • interest_rate_curve
  • credit_curve
  • inflation_curve
  • fx_forward_curve
  • qa_ibes_consensus
  • qa_macroeconomic
  • qa_company_fundamentals
  • fx_vol_surface
  • equity_vol_surface
  • insight_headlines
  • tscc_historical_pricing_summaries
  • fixed_income_bond_reference
  • fixed_income_risk_analytics
  • yieldbook_scenario_calculation
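
Judging by their names, several of these tools return related quantities. As one illustration, a spot rate from fx_spot_price and two rates from interest_rate_curve could be used to sanity-check a quote from fx_forward_price. The sketch uses textbook covered interest parity with simple interest and an assumed ACT/360 day count for both currencies; it is not LSEG's pricing method. The implied_forward helper is hypothetical and all input values are made-up placeholders, not market data.

```python
def implied_forward(spot: float, base_rate: float, quote_rate: float, days: int) -> float:
    """Hypothetical helper: forward FX rate implied by covered interest parity.

    spot is quoted as units of quote currency per unit of base currency.
    Rates are annualized simple rates; ACT/360 is an assumed day count.
    """
    year_fraction = days / 360
    return spot * (1 + quote_rate * year_fraction) / (1 + base_rate * year_fraction)


# Placeholder inputs standing in for tool results (not real market data).
spot = 1.10
base_rate = 0.02
quote_rate = 0.04

forward = implied_forward(spot, base_rate, quote_rate, days=180)
# Assumes a pair whose pip is 0.0001.
forward_points = (forward - spot) * 10_000

print(f"{forward:.4f}")         # 1.1109
print(f"{forward_points:.1f}")  # 108.9
```

A quoted market forward can differ from this figure because of factors such as the cross-currency basis, bid/ask spreads, and currency-specific day count conventions.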

Only use plugins from developers you trust. Anthropic does not control which tools developers make available and cannot verify that they will work as intended or that they won’t change.

Intuit QuickBooks

Categorize bank transactions, reconcile accounts, send invoices, and run reports with QuickBooks in Claude.

Intuit Accountant Suite

Beta

Categorize, reconcile, close, and report on QuickBooks client books. Built for accounting and bookkeeping firms.

Bigdata.com

Financial news, SEC filings, earnings call transcripts, fundamentals, sentiment, market data and stock research for AI, with every answer cited. The sources that move markets.

Intuit QuickBooks

Do your QuickBooks Online bookkeeping in Claude. New to QuickBooks? Create your company right in Claude and connect your bank to get started. Categorize and match transactions, reconcile accounts, and run reports such as P&L, balance sheet, cash flow, and A/R and A/P aging. Create and send invoices, estimates, and payment links, and record bills, expenses, and payments, always with a preview and your confirmation first. Switch between companies in one conversation.

PitchBook Premium

PitchBook data, embedded in the way you work.

Pennylane

Ask Claude about your Pennylane data with read-only access: invoices, bank transactions, ledger, financial statements, and VAT.
