Long Session

Tells Claude to write a handoff document when the context passes a token threshold (once per 50k-token band, and again before running a plan that was approved late in the session). It also checks CLAUDE.md and skill files against size budgets, and adds a board of measured git and handoff status at session start. Runs as local Python with no network access.

What’s included

  • budget: Check CLAUDE.md, rules, skills and other configured files against their size budgets and suggest how to trim the ones that are over.
  • handoff: Write or update a handoff document so a fresh Claude Code session can continue the current work without this conversation. Use when the long-session hook says context is large, before executing a plan…

  • PostToolUse: Runs after a tool call
  • SessionStart: Runs when a session starts
  • UserPromptSubmit: Runs when a prompt is submitted

Atlassian

Auto-connect

Search, read and update Jira, Confluence, Bitbucket, Loom and other Atlassian apps with your existing Atlassian permissions.

Linear

Auto-connect

Manage issues, projects & team workflows in Linear

Google Drive

Search, read, and upload files instantly

Microsoft 365

Access SharePoint, OneDrive, Outlook, and Teams directly in Claude

Slack

Auto-connect

Send messages, create canvases, and fetch Slack data

Notion

Auto-connect

Connect your Notion workspace to search, update, and power workflows across tools
