Looker
Anthropic verified
Connect to Looker and interact with your data using LookML.
- Installs: 365
Other plugins
Frontend Design
Anthropic verified
Frontend design skill for UI/UX implementation.
Superpowers
Anthropic verified
Core skills library for Claude Code: TDD, debugging, collaboration patterns, and proven techniques.
Code Review
Anthropic verified
Automated code review for pull requests using multiple specialized agents with confidence-based scoring.
Context7
Anthropic verified
Upstash Context7 MCP server for up-to-date documentation lookup. Connects to Context7's hosted remote MCP server (https://mcp.context7.com/mcp) to pull version-specific documentation and code examples directly from source repositories into your LLM context. No local Node.js or npx is required. Authenticate with Context7 when prompted.
Code Simplifier
Anthropic verified
Agent that simplifies and refines code for clarity, consistency, and maintainability while preserving functionality.
Playwright
Anthropic verified
Browser automation and end-to-end testing MCP server by Microsoft. Enables Claude to interact with web pages, take screenshots, fill forms, click elements, and perform automated browser testing workflows.
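The Context7 entry notes that its server is hosted remotely, so no local Node.js or npx is needed. As a minimal sketch of what that can mean in practice, the snippet below builds a client configuration that holds only a URL and no command to launch. Only the URL comes from the listing. The `mcpServers`, `type`, and `url` keys, the `context7` label, and the `remote_mcp_entry` helper are assumptions for illustration, not the plugin's actual configuration.

```python
import json


def remote_mcp_entry(url: str) -> dict:
    """Hypothetical helper: describe an MCP server reached over HTTP."""
    # Assumption: the client accepts "type" and "url" keys for remote servers.
    # There is no "command" key, because nothing is started locally.
    return {"type": "http", "url": url}


# Assumption: servers are grouped under "mcpServers" and keyed by a label.
config = {
    "mcpServers": {
        "context7": remote_mcp_entry("https://mcp.context7.com/mcp"),
    }
}

# Serialize to JSON text that could be saved as a client config file.
config_text = json.dumps(config, indent=2)
print(config_text)
```

The sketch stores no credentials, since the listing says to authenticate with Context7 when prompted.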