Loomi Connect

Bloomreach's layer for exposing its commerce intelligence, marketing, analytics, and search capabilities to Claude.

Loomi Connect lets Claude work with your Bloomreach Marketing and Search accounts after you sign in with Bloomreach SSO. Access follows your existing IAM permissions: Claude can see and change only what your user is already allowed to see and change.

Read access covers Marketing and analytics objects (projects, customers and events, segmentations, campaigns, scenarios, reports, catalogs, and related configuration) plus Search merchandising, catalogs, categories, and performance data.

Write tools can create and update Marketing campaigns and scenarios as drafts; nothing goes live until it is activated in the Bloomreach UI. They can also manage related Marketing objects, such as filters and catalog items, where your permissions allow, and create or update Search ranking rules and A/B experiments. Unlike Marketing drafts, Search merchandising writes take effect immediately and change the live search configuration that site visitors see.
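
The split between draft writes and live writes can be sketched as a simple review rule. This is a minimal illustration, not part of Loomi Connect: the target labels, `Effect`, `WRITE_EFFECTS`, and `needs_confirmation` are hypothetical names.

```python
from enum import Enum


class Effect(Enum):
    DRAFT = "draft"      # inert until activated in the Bloomreach UI
    LIVE = "live"        # changes what site visitors see immediately
    UNKNOWN = "unknown"  # effect not stated for this target


# Hypothetical labels for write targets; these are not Bloomreach identifiers.
WRITE_EFFECTS = {
    "marketing_campaign": Effect.DRAFT,
    "marketing_scenario": Effect.DRAFT,
    "search_ranking_rule": Effect.LIVE,
}


def needs_confirmation(target: str) -> bool:
    """Return True unless the write is known to produce only a draft."""
    return WRITE_EFFECTS.get(target, Effect.UNKNOWN) is not Effect.DRAFT


print(needs_confirmation("marketing_campaign"))   # False
print(needs_confirmation("search_ranking_rule"))  # True
print(needs_confirmation("catalog_item"))         # True (effect unknown)
```

Unlisted targets such as filters and catalog items default to needing confirmation, since draft behavior is stated only for campaigns and scenarios.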

Requires a Bloomreach account with Loomi Connect enabled. You sign in via Bloomreach SSO; Claude needs no separate API keys.

Tools

  • calculate_report
  • call_tool
  • create_discovery_experiment
  • create_email_campaign
  • create_scenario
  • create_sms_campaign
  • estimate_eql_cost
  • execute_analytics_eql
  • get_autosuggest_results
  • get_campaign_calendar
  • get_catalog_usages
  • get_cloud_organization_details
  • get_customer_prediction_score
  • get_customer_properties
  • get_customer_property_schema
  • get_customer_recommendations
  • get_customer_schema
  • get_discovery_api_requests
  • get_discovery_brand_performance
  • get_discovery_category_performance
  • get_discovery_category_performance_table
  • get_discovery_experiment_report
  • get_discovery_media_rule
  • get_discovery_multi_slot_customizations

Only use plugins from developers you trust. Anthropic does not control which tools developers make available and cannot verify that they will work as intended or that they won’t change.
