Loopio

Search approved response content, answer entire RFPs, and manage projects effortlessly.

Connect Claude to Loopio, the AI-powered RFP and proposal response platform. Securely access and manage your content Library, and coordinate and respond to Projects, all from within Claude.

- **Effortless Evaluations:** Put your Library's knowledge in your team's hands. Easily find approved answers in content your team already trusts.

- **Faster Responses:** Respond to entire RFPs, security questionnaires, and DDQs faster using approved content. Track progress and review results, with visibility into the content sources each answer draws from.

- **SME Collaboration:** Work as a team by browsing your Loopio projects, reviewing questions and entries, and coordinating workloads.

- **Respond Easily:** Meet your experts where they are. Refine answers and save them to project entries directly from Claude.

Make Loopio a native part of your AI tech stack and give your sales and response workflows a governed backbone.

An active Loopio subscription is required.

Tools

- `create_library_entry`
- `create_project`
- `create_project_entry`
- `get_generate_answer_result`
- `get_generate_answer_status`
- `list_generate_answer_sources`
- `list_project_entries`
- `list_projects`
- `search_library_entries`
- `start_generate_answer`
- `update_library_entry`
- `update_project_entry`

Only use plugins from developers you trust. Anthropic does not control which tools developers make available and cannot verify that they will work as intended or that they won’t change.
