Loops

Run Loops with Claude

Use Loops without leaving Claude. Manage contacts and mailing lists, send transactional emails, work with events, and access everything else available through the Loops API. Just tell Claude what you want to do.

Tools

  • describe
  • execute
  • search
  • teams

Only use plugins from developers you trust. Anthropic does not control which tools developers make available and cannot verify that those tools will work as intended or that they won’t change.

Other plugins

Gmail

Draft replies, summarize threads, and search your inbox

By Google

Microsoft 365

Access SharePoint, OneDrive, Outlook, and Teams directly in Claude

By Anthropic

Slack

Auto-connect

Send messages, create canvases, and fetch Slack data

By Slack

Shopify

Build, manage, and analyze your Shopify store

By Shopify

HubSpot

Auto-connect

CRM context for every answer, insight, and action

By HubSpot

ClickUp

Auto-connect

Project management and collaboration for teams and agents

By ClickUp
