Lorikeet

A universal concierge for complex businesses

Lorikeet is a platform that complex and regulated businesses use to give their customers a universal concierge. It does this with AI agents that work across voice, chat, and email. The agents are built on a unique architecture designed for flexibility and for taking action to solve customers' problems (not just telling them to self-serve), even in the most challenging circumstances. Our customers include global FinTechs, HealthTechs, crypto marketplaces, and other complex businesses.

Tools

  • whoami
  • get_brand
  • list_workflows
  • get_workflow
  • get_workflow_context
  • get_natural_language_workflow_guidelines
  • list_tools
  • list_integrations
  • list_integration_endpoints
  • list_integration_instances
  • list_apis
  • get_api
  • list_auth_configs
  • get_auth_config
  • list_articles
  • get_article
  • list_scrapers
  • get_scraper
  • list_guardrails
  • list_message_checks
  • list_agent_guardrails
  • get_guardrail
  • list_phone_numbers
  • search_available_phone_numbers

Only use plugins from developers you trust. Anthropic does not control which tools developers make available and cannot verify that they will work as intended or that they won’t change.

Other plugins

ElevenLabs

Manage your ElevenAgents voice agents in your chat

By ElevenLabs

monday.com

monday.com project management & CRM for projects, tasks, portfolios, boards, workflows, milestones, dependencies, forms, dashboards, cross-project portfolio status, and critical paths.

By monday.com

Intercom

Access to Intercom data for better customer insights

By Intercom

Hugging Face

Access the Hugging Face Hub and thousands of Gradio Apps

By Hugging Face

Speko

Make phone calls, transcribe audio, and narrate text.

By Speko

Zoho Desk

Zoho Desk MCP for Customer Support Automation

By Zoho
