Lovable

Build, run, and grow real apps from Claude with Lovable. Bundles the official Lovable MCP server (remote, OAuth 2.1) with 13 skills covering launch pages, a CRM filled with lookalike customers, research and hiring trackers, plain-language answers from an app's live database, a workspace security review, root-cause fixes shipped live, and turning an idea, a spreadsheet, or a Claude Design into a working app. Every skill asks before spending credits and before publishing.

  • Installs: 1,057

Build, iterate on, deploy, and manage full-stack Lovable apps without leaving Claude Code. This plugin bundles the official Lovable MCP server (remote, authenticated with OAuth 2.1, so there are no API keys to configure) and adds commands for the most common workflows: creating new apps, sending change requests, managing Cloud Postgres databases, and publishing to live URLs.
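
To show why an OAuth 2.1 sign-in needs no stored API key, here is a minimal sketch of PKCE (RFC 7636), which OAuth 2.1 uses for its authorization code flow: the client makes a fresh secret for each sign-in and sends only its hash up front. The helper names are hypothetical, and the MCP client normally handles this step for you.

```python
import base64
import hashlib
import secrets


def b64url(raw: bytes) -> str:
    """Base64url-encode bytes without padding, as RFC 7636 specifies."""
    return base64.urlsafe_b64encode(raw).rstrip(b"=").decode("ascii")


def make_verifier() -> str:
    """Hypothetical helper: 32 random bytes encode to a 43-character verifier."""
    return b64url(secrets.token_bytes(32))


def s256_challenge(verifier: str) -> str:
    """Hypothetical helper: the S256 method that RFC 7636 defines."""
    return b64url(hashlib.sha256(verifier.encode("ascii")).digest())


verifier = make_verifier()            # kept locally until the token exchange
challenge = s256_challenge(verifier)  # sent with the authorization request
```

At the token exchange the client reveals the verifier, and the server checks that it hashes to the challenge, so an intercepted authorization code is not enough on its own.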

The plugin connects to Lovable's AI-powered app builder through three commands:

  • /lovable:build creates a new project from a description, monitors the build, and optionally deploys it to a public URL.
  • /lovable:iterate sends change requests to an existing project, shows unified diffs for review, and lets you keep refining or publish.
  • /lovable:db manages your project's Cloud Postgres database: it checks status, provisions new databases, runs SQL queries, and retrieves connection info.
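
For a sense of what /lovable:iterate asks you to review, the sketch below produces a unified diff with Python's standard difflib module. The file path, its contents, and the helper name are hypothetical, and difflib stands in for however Lovable actually generates its diffs.

```python
import difflib


def render_diff(path: str, before: str, after: str) -> str:
    """Hypothetical helper: return a unified diff between two file versions."""
    lines = difflib.unified_diff(
        before.splitlines(),
        after.splitlines(),
        fromfile=f"a/{path}",
        tofile=f"b/{path}",
        lineterm="",  # input lines have no trailing newline, so headers get none either
    )
    return "\n".join(lines)


# Hypothetical file contents before and after a change request.
before = "const theme = 'light';\nexport default theme;\n"
after = "const theme = 'dark';\nexport default theme;\n"

diff = render_diff("src/theme.ts", before, after)
print(diff)
# --- a/src/theme.ts
# +++ b/src/theme.ts
# @@ -1,2 +1,2 @@
# -const theme = 'light';
# +const theme = 'dark';
#  export default theme;
```

Lines starting with "-" are removed, lines starting with "+" are added, and lines starting with a space are unchanged context.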

Safety prompts are built in: you'll be asked to confirm before spending build credits, before publishing to a public URL, and before executing any SQL that writes data or alters the schema. Beyond the three main commands, the plugin exposes the full Lovable MCP toolset, including project inspection, edit history, analytics, file uploads, and integrations with Linear, Notion, and Slack.
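
The SQL confirmation rule can be sketched as a gate that lets plain reads through and asks about everything else. This is a keyword heuristic written for illustration, not the plugin's actual check; the keyword lists, function names, and callbacks are all hypothetical.

```python
import re
from typing import Any, Callable, Optional

# Assumption: these keyword lists are illustrative, not the plugin's own.
READ_START = re.compile(r"\s*(select|show|with)\b", re.IGNORECASE)
WRITE_WORD = re.compile(
    r"\b(insert|update|delete|merge|into|create|alter|drop|truncate|grant|revoke)\b",
    re.IGNORECASE,
)


def needs_confirmation(sql: str) -> bool:
    """Return True unless the SQL looks like a single read-only statement."""
    body = sql.strip().rstrip(";")
    if ";" in body:  # possibly several statements: ask
        return True
    if not READ_START.match(body):  # not an obvious read: ask
        return True
    # Catches data-modifying CTEs (WITH ... DELETE) and SELECT ... INTO.
    return WRITE_WORD.search(body) is not None


def run_sql(
    sql: str,
    execute: Callable[[str], Any],   # hypothetical database call
    confirm: Callable[[str], bool],  # hypothetical user prompt
) -> Optional[Any]:
    """Execute the SQL, or return None if the user declines the prompt."""
    if needs_confirmation(sql) and not confirm(sql):
        return None
    return execute(sql)


executed = []
run_sql("SELECT * FROM users;", executed.append, confirm=lambda _: False)
run_sql("DROP TABLE users;", executed.append, confirm=lambda _: False)
print(executed)  # ['SELECT * FROM users;']
```

The heuristic errs toward prompting, but it still misses a SELECT that calls a function with side effects. Running unconfirmed queries inside a Postgres READ ONLY transaction would be a stronger guard.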

How to use:

  • Run /lovable:build to create a new app (e.g., "build me a project tracker with a Kanban board").
  • Use /lovable:iterate to request changes to an existing project (e.g., "add dark mode to my project").
  • Use /lovable:db to manage your project's database (e.g., "show me all users in my app's database").

You can also ask in natural language ("deploy my Lovable project" or "check the database status for my app") and the plugin's tools will handle it.
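
The two ways of invoking the plugin can be sketched as a small router, assuming the request is typed on the same line after the slash command. The function and the "natural-language" label are hypothetical; Claude Code does its own command handling.

```python
COMMANDS = {"/lovable:build", "/lovable:iterate", "/lovable:db"}


def route(message: str) -> tuple[str, str]:
    """Hypothetical helper: split a message into (handler, request)."""
    text = message.strip()
    # Assumption: the request follows the command on the same line.
    head, _, rest = text.partition(" ")
    if head in COMMANDS:
        return head, rest.strip()
    # No slash command: the whole message is treated as a plain request.
    return "natural-language", text


print(route("/lovable:iterate add dark mode to my project"))
# ('/lovable:iterate', 'add dark mode to my project')
print(route("deploy my Lovable project"))
# ('natural-language', 'deploy my Lovable project')
```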

Other plugins

Frontend Design

Frontend design skill for UI/UX implementation

Superpowers

Core skills library for Claude Code: TDD, debugging, collaboration patterns, and proven techniques

Code Review

Automated code review for pull requests using multiple specialized agents with confidence-based scoring

Context7

Upstash Context7 MCP server for up-to-date documentation lookup. Connects to Context7's hosted remote MCP server (https://mcp.context7.com/mcp), with no local Node.js or npx required, to pull version-specific documentation and code examples directly from source repositories into your LLM context. Authenticate with Context7 when prompted.

Code Simplifier

Agent that simplifies and refines code for clarity, consistency, and maintainability while preserving functionality

Playwright

Microsoft's MCP server for browser automation and end-to-end testing. Lets Claude interact with web pages, take screenshots, fill forms, click elements, and run automated browser tests.