Lovable

Build, iterate, inspect, and deploy Lovable apps

The Lovable MCP Server lets you create, iterate on, inspect, and deploy Lovable projects.

Tools

  • get_me
  • list_workspaces
  • get_workspace
  • list_projects
  • get_project
  • create_project
  • deploy_project
  • remix_project
  • set_project_visibility
  • set_folder_visibility
  • list_template_projects
  • list_library_projects
  • send_message
  • get_message
  • get_diff
  • list_files
  • read_file
  • list_edits
  • get_workspace_knowledge
  • set_workspace_knowledge
  • get_project_knowledge
  • set_project_knowledge
  • get_database_status
  • enable_database
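
The tools above are exposed over the Model Context Protocol (MCP), where a client discovers tools with a `tools/list` request and invokes one with `tools/call`, both as JSON-RPC 2.0 messages. The following is a minimal sketch that only builds those messages; the connection, initialization handshake, and authentication are left out. The helpers `rpc_request` and `call_tool` are hypothetical.

```python
import itertools
import json

# Each request gets a unique id so its response can be matched to it.
_ids = itertools.count(1)


def rpc_request(method, params=None):
    """Hypothetical helper: serialize a JSON-RPC 2.0 request to a string."""
    message = {"jsonrpc": "2.0", "id": next(_ids), "method": method}
    if params is not None:
        message["params"] = params
    return json.dumps(message)


def call_tool(name, arguments):
    """Hypothetical helper: build an MCP tools/call request for one tool."""
    return rpc_request("tools/call", {"name": name, "arguments": arguments})


# Ask the server which tools it offers and what input each one accepts.
list_request = rpc_request("tools/list")

print(list_request)  # {"jsonrpc": "2.0", "id": 1, "method": "tools/list"}
```

The real argument names for each tool should be read from the `inputSchema` field in the `tools/list` response rather than guessed.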

Only use plugins from developers you trust. Anthropic does not control which tools developers make available and cannot verify that they will work as intended or that they won’t change.
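
Because a plugin's tools can change, one possible safeguard is to save the tool definitions you reviewed and compare them with what the server reports later. This is a minimal sketch, assuming each definition is a dictionary with a unique `name` key. The helper `diff_tools` is hypothetical, and both snapshots, including their descriptions, are invented for illustration; only the tool names come from this page.

```python
def diff_tools(approved, current):
    """Hypothetical helper: report added, removed, and changed tool names."""
    old = {tool["name"]: tool for tool in approved}
    new = {tool["name"]: tool for tool in current}
    return {
        "added": sorted(new.keys() - old.keys()),
        "removed": sorted(old.keys() - new.keys()),
        # A tool counts as changed if any field of its definition differs.
        "changed": sorted(n for n in old.keys() & new.keys() if old[n] != new[n]),
    }


# Invented snapshots: these descriptions are placeholders, not Lovable's text.
approved = [
    {"name": "get_me", "description": "placeholder"},
    {"name": "deploy_project", "description": "placeholder v1"},
]
current = [
    {"name": "get_me", "description": "placeholder"},
    {"name": "deploy_project", "description": "placeholder v2"},
    {"name": "enable_database", "description": "placeholder"},
]

report = diff_tools(approved, current)
print(report)
# {'added': ['enable_database'], 'removed': [], 'changed': ['deploy_project']}
```

This check only catches changes to the advertised definitions; a tool's server-side behavior can still change while its definition stays the same.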

Other plugins

Supabase

Auto-connect

Manage databases, authentication, and storage

By Supabase

Cloudflare

Build websites and applications, and manage your Cloudflare account

By Cloudflare

Netlify

Create, deploy, manage, and secure websites on Netlify

By Netlify

Notion

Auto-connect

Connect your Notion workspace to search, update, and power workflows across tools

By Notion

Figma

Auto-connect

Generate diagrams and better code from Figma context

By Figma

Shopify

Build, manage, and analyze your Shopify store

By Shopify
