LSEG

Price bonds, analyze yield curves, evaluate FX carry trades, value options, and build macro dashboards using LSEG financial data and analytics.

The LSEG plugin gives financial professionals direct access to LSEG's market data and analytics from within Claude. Build DCF models with live yield curves, draft morning notes with real-time news, rebalance portfolios with current cross-asset pricing, and analyze deals with actual financing economics. Claude handles the orchestration; LSEG provides the institutional-grade content. The plugin is designed for analysts, portfolio managers, traders, and strategists with active LSEG data entitlements.

Fixed Income & Rates

Bond Relative Value:
Price a bond, decompose its spread into G-spread, credit spread, and residual components, then stress test it across rate scenarios to determine whether it is rich or cheap.
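
To make the decomposition concrete, here is a minimal sketch of one common reading: the G-spread is the bond's yield over the matched-maturity government yield, and the residual is whatever remains after subtracting the peer credit spread. It assumes a semiannual bullet bond priced on a coupon date. All inputs and function names are hypothetical and are not the plugin's or LSEG's API.

```python
# Hypothetical sketch: inputs and names are illustrative, not LSEG data or API.
def price_from_yield(coupon, ytm, years, freq=2, face=100.0):
    """Price a bullet bond on a coupon date (assumes no accrued interest)."""
    n, c, r = years * freq, face * coupon / freq, ytm / freq
    return sum(c / (1 + r) ** k for k in range(1, n + 1)) + face / (1 + r) ** n


def yield_from_price(price, coupon, years):
    """Solve for yield by bisection; price falls as yield rises."""
    lo, hi = 0.0, 1.0
    for _ in range(100):
        mid = (lo + hi) / 2
        if price_from_yield(coupon, mid, years) > price:
            lo = mid
        else:
            hi = mid
    return (lo + hi) / 2


coupon, years, market_price = 0.05, 5, 98.0  # assumed bond terms
govt_yield = 0.04                            # assumed 5y government yield
credit_spread_bp = 120.0                     # assumed peer credit curve spread

ytm = yield_from_price(market_price, coupon, years)
g_spread_bp = (ytm - govt_yield) * 1e4
residual_bp = g_spread_bp - credit_spread_bp
verdict = "cheap" if residual_bp > 0 else "rich"  # extra spread means cheap

# Stress test: price change under parallel yield shifts, in basis points.
scenarios = {
    bp: price_from_yield(coupon, ytm + bp / 1e4, years) - market_price
    for bp in (-100, -50, 50, 100)
}
print(round(g_spread_bp, 1), round(residual_bp, 1), verdict, scenarios)
```

A positive residual can also reflect a liquidity premium rather than mispricing, so it is a starting signal rather than a conclusion.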

Swap Curve Strategy:
Build a full swap curve with government and inflation overlays, compute curve metrics such as the 2s10s slope and butterflies, and get DV01-neutral trade recommendations.
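
The curve metrics and DV01-neutral sizing can be sketched as follows, assuming annual-pay par swaps, single-curve discounting, linear interpolation of par rates, and the fixed-leg annuity as an approximation of DV01. The rates, notional, and names are hypothetical and do not come from LSEG.

```python
# Hypothetical par swap rates by tenor in years (not market data).
par = {1: 0.0420, 2: 0.0390, 5: 0.0380, 10: 0.0400}


def interp(curve, t):
    """Linearly interpolate a rate between the quoted tenors."""
    tenors = sorted(curve)
    for lo, hi in zip(tenors, tenors[1:]):
        if lo <= t <= hi:
            w = (t - lo) / (hi - lo)
            return curve[lo] + w * (curve[hi] - curve[lo])
    raise ValueError("tenor outside curve")


# Bootstrap discount factors from the par condition s * annuity + df = 1.
df, annuity, running = {}, {}, 0.0
for t in range(1, 11):
    s = interp(par, t)
    df[t] = (1 - s * running) / (1 + s)
    running += df[t]
    annuity[t] = running

slope_2s10s_bp = (par[10] - par[2]) * 1e4
fly_2s5s10s_bp = (2 * par[5] - par[2] - par[10]) * 1e4

# Steepener: pay fixed 10y, receive fixed 2y, sized so the DV01s offset.
notional_10y = 10_000_000  # assumed trade size
dv01_10y = notional_10y * annuity[10] * 1e-4
notional_2y = dv01_10y / (annuity[2] * 1e-4)
print(slope_2s10s_bp, fly_2s5s10s_bp, round(notional_2y))
```

Matching DV01 on both legs largely removes exposure to small parallel moves, leaving the position sensitive mainly to the slope.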

Bond Futures Basis:
Identify the cheapest-to-deliver bond, compute gross and net basis, compare implied repo with market repo, and assess basis trade opportunities.
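
A minimal sketch of the basis arithmetic, assuming no coupon is paid before delivery, coupon accrual on an actual/365 basis, and repo on an actual/360 basis. It picks the cheapest-to-deliver as the bond with the highest implied repo rate. The basket, conversion factors, and names are hypothetical.

```python
# Hypothetical contract and basket (prices per 100 face, not market data).
futures_price, days, market_repo = 110.0, 60, 0.043
basket = {
    "A": {"clean": 99.20, "cf": 0.9000, "coupon": 4.00, "accrued": 0.50},
    "B": {"clean": 104.60, "cf": 0.9500, "coupon": 4.75, "accrued": 1.00},
}


def basis(clean, cf, coupon, accrued):
    """Return gross basis, net basis, and implied repo for one bond."""
    dirty = clean + accrued
    income = coupon * days / 365                  # coupon accrued to delivery
    financing = dirty * market_repo * days / 360  # cost of funding the bond
    gross = clean - futures_price * cf
    net = gross - (income - financing)            # gross basis minus carry
    invoice = futures_price * cf + accrued + income
    implied_repo = (invoice / dirty - 1) * 360 / days
    return {"gross": gross, "net": net, "implied_repo": implied_repo}


results = {name: basis(**bond) for name, bond in basket.items()}
ctd = max(results, key=lambda name: results[name]["implied_repo"])
repo_gap_bp = (results[ctd]["implied_repo"] - market_repo) * 1e4
print(ctd, results[ctd], round(repo_gap_bp, 1))
```

Under these assumptions, net basis is positive exactly when implied repo is below market repo; the shortfall is usually read as the price of the short's delivery options.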

Portfolio Review:
Price an entire bond portfolio, aggregate risk metrics, project cash flows, and run scenario analysis in one step.
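
One way these four tasks fit together is sketched here, assuming annual-pay bullet bonds valued at their own yields on a coupon date and parallel yield shifts for scenarios. The Position class and the holdings are hypothetical and are not part of the plugin.

```python
from collections import defaultdict
from dataclasses import dataclass


@dataclass
class Position:  # hypothetical holding, not an LSEG type
    name: str
    face: float
    coupon: float
    years: int
    ytm: float

    def cash_flows(self):
        """Yield (year, amount) pairs, with principal repaid at maturity."""
        for t in range(1, self.years + 1):
            principal = self.face if t == self.years else 0.0
            yield t, self.face * self.coupon + principal

    def value(self, shift_bp=0.0):
        """Present value at the bond's yield plus a parallel shift."""
        y = self.ytm + shift_bp / 1e4
        return sum(cf / (1 + y) ** t for t, cf in self.cash_flows())


portfolio = [  # assumed holdings
    Position("A", 1_000_000, 0.04, 2, 0.040),
    Position("B", 2_000_000, 0.05, 5, 0.045),
]

market_value = sum(p.value() for p in portfolio)
# DV01 by central difference; it adds up across positions.
dv01 = sum((p.value(-1) - p.value(1)) / 2 for p in portfolio)

ladder = defaultdict(float)  # projected cash flows by year
for p in portfolio:
    for year, amount in p.cash_flows():
        ladder[year] += amount

pnl = {bp: sum(p.value(bp) for p in portfolio) - market_value
       for bp in (-100, 100)}
print(round(market_value), round(dv01), dict(ladder), pnl)
```

Full repricing in each scenario captures convexity, which scaling DV01 alone would miss.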

FX & Macro

FX Carry Trade:
Evaluate carry opportunities using spot rates and forward curves, map carry-to-vol ratios across tenors, and assess vol skew for risk signals.
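
The carry-to-vol mapping can be sketched as follows, assuming a long position in the base currency bought forward, carry measured as the simple annualized return if spot is unchanged at expiry, and the 25-delta risk reversal as the skew measure. The currency pair, quotes, and names are hypothetical.

```python
# Hypothetical quotes in units of quote currency per unit of base currency.
spot = 150.0
tenors = {
    "1M": {"t": 1 / 12, "fwd": 149.50, "atm": 0.100, "call25": 0.094, "put25": 0.110},
    "3M": {"t": 0.25, "fwd": 148.60, "atm": 0.105, "call25": 0.098, "put25": 0.116},
    "1Y": {"t": 1.0, "fwd": 144.80, "atm": 0.102, "call25": 0.096, "put25": 0.114},
}


def carry_metrics(t, fwd, atm, call25, put25):
    """Annualized carry, carry-to-vol ratio, and risk reversal for one tenor."""
    carry = (spot / fwd - 1) / t  # buy at the forward, sell at unchanged spot
    return {
        "carry": carry,
        "carry_to_vol": carry / atm,
        "risk_reversal": call25 - put25,  # negative: downside protection is bid
    }


table = {name: carry_metrics(**quote) for name, quote in tenors.items()}
best = max(table, key=lambda name: table[name]["carry_to_vol"])
print(best, table[best])
```

A strongly negative risk reversal suggests the market is paying up to hedge a fall in the base currency, which is the move that unwinds the carry.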

Macro & Rates Dashboard:
Monitor economic indicators, yield curve shapes, real rate decomposition, and financial conditions for any major economy.
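
As a minimal sketch of the curve shape and real rate pieces, the example below uses the standard approximation that a nominal yield equals a real yield plus breakeven inflation. The yields, the 10 bp threshold for a flat curve, and the names are hypothetical.

```python
# Hypothetical yields in percent (not market data).
previous = {"nominal_2y": 4.30, "nominal_10y": 4.00, "real_10y": 1.70}
current = {"nominal_2y": 3.90, "nominal_10y": 4.25, "real_10y": 1.90}


def curve_shape(snapshot, flat_band_bp=10.0):
    """Label the curve from its 2s10s slope; the band is an assumption."""
    slope_bp = (snapshot["nominal_10y"] - snapshot["nominal_2y"]) * 100
    if slope_bp > flat_band_bp:
        return "upward sloping"
    if slope_bp < -flat_band_bp:
        return "inverted"
    return "flat"


def breakeven(snapshot):
    """Breakeven inflation as nominal yield minus real yield."""
    return snapshot["nominal_10y"] - snapshot["real_10y"]


# Attribute the 10y nominal move to its real and breakeven components.
move_bp = {
    "nominal": (current["nominal_10y"] - previous["nominal_10y"]) * 100,
    "real": (current["real_10y"] - previous["real_10y"]) * 100,
    "breakeven": (breakeven(current) - breakeven(previous)) * 100,
}
print(curve_shape(previous), curve_shape(current), move_bp)
```

Breakevens also embed inflation risk and liquidity premia, so they only approximate expected inflation.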

Equities & Derivatives

Equity Research:
Generate a research snapshot that combines IBES consensus estimates, historical fundamentals, price performance, and macro context into an investment thesis.
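
A small sketch of how the four input types might feed one snapshot, with one metric drawn from each. The choice of metrics, the figures, and the parameter names are assumptions for illustration and are not IBES fields or plugin output.

```python
def snapshot(price, price_1y_ago, trailing_eps, consensus_eps, govt_10y):
    """Combine estimates, fundamentals, price, and macro inputs (hypothetical)."""
    earnings_yield = consensus_eps / price
    return {
        "forward_pe": price / consensus_eps,              # consensus estimates
        "eps_growth": consensus_eps / trailing_eps - 1,   # versus fundamentals
        "price_return_1y": price / price_1y_ago - 1,      # excludes dividends
        "yield_gap_bp": (earnings_yield - govt_10y) * 1e4,  # macro context
    }


# Assumed figures for an unnamed company.
view = snapshot(price=120.0, price_1y_ago=100.0,
                trailing_eps=5.5, consensus_eps=6.0, govt_10y=0.04)
print(view)
```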

Option Volatility:
Analyze the vol surface, price specific options with full Greeks, and compare implied with realized volatility to identify trading opportunities.
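
The pricing and volatility comparison can be illustrated with a minimal sketch that assumes the Black-Scholes model for a European call on a non-dividend-paying stock; the plugin's own pricing model is not specified here. The option quote, closing prices, and function names are hypothetical.

```python
from math import exp, log, sqrt
from statistics import NormalDist, stdev

N = NormalDist()  # standard normal distribution


def bs_call(s, k, t, r, vol):
    """Black-Scholes call price and Greeks (per unit of vol, year, and rate)."""
    d1 = (log(s / k) + (r + vol * vol / 2) * t) / (vol * sqrt(t))
    d2 = d1 - vol * sqrt(t)
    pv_strike = k * exp(-r * t)
    return {
        "price": s * N.cdf(d1) - pv_strike * N.cdf(d2),
        "delta": N.cdf(d1),
        "gamma": N.pdf(d1) / (s * vol * sqrt(t)),
        "vega": s * N.pdf(d1) * sqrt(t),
        "theta": -s * N.pdf(d1) * vol / (2 * sqrt(t)) - r * pv_strike * N.cdf(d2),
        "rho": t * pv_strike * N.cdf(d2),
    }


def implied_vol(price, s, k, t, r):
    """Solve for volatility by bisection; call price rises with volatility."""
    lo, hi = 1e-4, 5.0
    for _ in range(100):
        mid = (lo + hi) / 2
        if bs_call(s, k, t, r, mid)["price"] < price:
            lo = mid
        else:
            hi = mid
    return (lo + hi) / 2


def realized_vol(closes):
    """Annualize daily log-return volatility, assuming 252 trading days."""
    returns = [log(b / a) for a, b in zip(closes, closes[1:])]
    return stdev(returns) * sqrt(252)


iv = implied_vol(5.0, s=100, k=100, t=0.25, r=0.04)       # assumed quote
rv = realized_vol([100, 101, 99.5, 100.5, 101.2, 100])    # assumed closes
greeks = bs_call(100, 100, 0.25, 0.04, iv)
print(round(iv, 4), round(rv, 4), round(iv - rv, 4), greeks)
```

Solving for implied volatility across strikes and expiries gives the vol surface; a real comparison would use a realized window matched to the option's tenor.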
