Lua LSP

Lua language server for code intelligence

  • Installs: 15,595

Lua LSP integrates the Lua Language Server with Claude Code to provide code intelligence for Lua development. It supports Lua 5.1 through 5.5 and LuaJIT, with features such as go-to-definition, code completion, type checking, diagnostics, and hover documentation.

The plugin gives Claude the language server's full view of your Lua codebase, including finding references, renaming symbols, formatting code, and validating syntax. The server also supports over 20 annotations for documenting your code.
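
To give a feel for what these annotations look like, here is a minimal sketch using a few common ones (@class, @field, @param, @return, @type). The names Point, distance, origin, and target are hypothetical and exist only for illustration.

```lua
-- Hypothetical names throughout: Point, distance, origin, target.

---@class Point
---@field x number
---@field y number

---Returns the straight-line distance between two points.
---@param a Point
---@param b Point
---@return number
local function distance(a, b)
  local dx, dy = a.x - b.x, a.y - b.y
  return math.sqrt(dx * dx + dy * dy)
end

---@type Point
local origin = { x = 0, y = 0 }

---@type Point
local target = { x = 3, y = 4 }

print(distance(origin, target))
```

Annotations are ordinary comments, so the Lua interpreter ignores them; the language server reads them to inform type checking, completion, and hover text.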

How to use: Once the plugin is installed, the language server activates automatically when you work with .lua files. Ask Claude for help with Lua code and it will use the language server for accurate completions, error detection, and navigation. For example: "Find all references to this function" or "What's wrong with this Lua code?"
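
As a rough illustration, here is a small file you might ask either question about. The names double, ok, and suspicious are hypothetical, and the type mismatch is deliberate. The file runs without error because Lua coerces numeric strings in arithmetic, but the second call contradicts the @param annotation, which a type-checking language server would typically report (the exact message depends on your settings).

```lua
-- Hypothetical names throughout: double, ok, suspicious.

---Returns twice the given number.
---@param n number
---@return number
local function double(n)
  return n * 2
end

-- Matches the annotation: a number is passed.
local ok = double(21)

-- Deliberate mismatch: a string is passed where a number is declared.
-- It still runs because Lua converts "21" to a number for the multiplication.
local suspicious = double("21")

print(ok, suspicious)
```

Asking for references to double should locate both call sites, while asking what's wrong should point at the string argument, a problem that running the file would not reveal.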

Other plugins

Frontend Design

Frontend design skill for UI/UX implementation

Superpowers

Core skills library for Claude Code: TDD, debugging, collaboration patterns, and proven techniques

Code Review

Automated code review for pull requests using multiple specialized agents with confidence-based scoring

Context7

Upstash Context7 MCP server for up-to-date documentation lookup. Connects to Context7's hosted remote MCP server (https://mcp.context7.com/mcp) to pull version-specific documentation and code examples directly from source repositories into your LLM context. No local Node.js or npx is required. Authenticate with Context7 when prompted.

Code Simplifier

Agent that simplifies and refines code for clarity, consistency, and maintainability while preserving functionality

Playwright

Browser automation and end-to-end testing MCP server by Microsoft. Lets Claude interact with web pages, take screenshots, fill in forms, click elements, and run automated browser tests.