Lucid

Create diagrams, flowcharts, process maps, and whiteboards your team can edit in Lucidchart and Lucidspark

What’s included

  • creating-lucid-skills: Creates or improves a reusable workflow skill for Lucidchart or Lucidspark from a task description, example board, or existing instructions. Use when someone asks to write a Lucid skill, standardize a…
  • find-and-use-lucid-templates: A guide for creating new documents. How and when to use template documents to ensure new documents align with company standards, user preferences, best practices, and stable formatting. Load this skil…
  • lucid: Use when working with Lucidchart or Lucidspark tasks: search/list documents, fetch or summarize content, create or edit diagrams, export, share, comment, or work with Lucid IDs/URLs through the Lucid…
  • lucid-audit-artifacts: Create evidence-based Lucid diagrams and supporting views for an audit or compliance documentation request: scope boundaries, protected-data flows, network topology, controls, ownership, or remediatio…
  • lucid-create-flowchart: Create or edit Lucid flowcharts and process maps, including ownership swimlanes, inserting steps, and reorganizing branches. Use when the requested view shows process steps and decisions; use editable…
  • lucid-diagram-bpmn: Create and edit Lucid BPMN 2.0 process, collaboration, choreography, and conversation diagrams from descriptions or existing models. Use when the user explicitly requests BPMN or invokes this skill; g…

Adobe

Design, combine, and edit with Adobe pro tools

Small Business

Pre-built small business workflows to help you run and grow your business. Supports most of the tools you already use. You approve every step that touches money or customers. Install it, then ask Claude to help you get onboarded.

Miro

Access existing content and create new content on Miro boards

Google Drive

Search, read, and upload files instantly

Microsoft 365

Access SharePoint, OneDrive, Outlook, and Teams directly in Claude

Canva

Search, create, autofill, and export Canva designs
