Lucid

Ideate, diagram, and align teams

Use Claude to generate starter Lucidchart diagrams directly from your conversation. The integration also lets you search, retrieve, share, and summarize your existing Lucid documents without leaving Claude. Whether you are starting a new process map or extracting insights from a complex board, you can skip the context-switching and give Claude the visual context it needs to speed up your work.

Tools

  • fetch
  • get_mcp_resource
  • import-claude-board-from-url
  • list_document_thread_comments
  • list_document_threads
  • lucid_convert_svg_to_diagram
  • lucid_copy_document_style
  • lucid_create_blank_document
  • lucid_create_diagram_from_mermaid
  • lucid_create_diagram_from_specification
  • lucid_create_document_from_template
  • lucid_create_document_share_link
  • lucid_create_erd
  • lucid_create_folder
  • lucid_create_mind_map
  • lucid_create_org_chart
  • lucid_create_sequence_diagram
  • lucid_export_document_as_PNG
  • lucid_fetch_item_image
  • lucid_get_document_metadata
  • lucid_get_script_catalog
  • lucid_import_integration_cards
  • lucid_list_folder_contents
  • lucid_list_integrations

Only use plugins from developers you trust. Anthropic does not control which tools developers make available and cannot verify that they will work as intended or that they won’t change.
