Lukka Prediction Markets Data MCP

Prediction market intelligence across several venues, including Kalshi and Polymarket: market discovery, classification, pricing, open interest and volume.

Lukka Prediction Markets Data MCP gives Claude prediction market intelligence normalized across several venues, including Kalshi and Polymarket.

Ask for markets on a topic, a specific event, or a price history, and get back structured data: events with their outcomes; current and latest pricing with bid/ask quotes; open interest; traded volume and trade counts over 1-hour and 24-hour windows; and OHLC (open, high, low, close) price history per outcome. Because all venues are normalized behind one interface, you can compare the same question side by side when it is listed on two platforms.
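
As a rough illustration of a cross-venue comparison, here is a minimal sketch that reads each venue's bid/ask midpoint as an implied probability. It assumes a binary outcome whose price is scaled to the range 0 to 1. The Quote class, its field names, the compare helper, the venue names and the numbers are all hypothetical, not the connector's actual response format.

```python
from dataclasses import dataclass


@dataclass(frozen=True)
class Quote:
    """Hypothetical normalized quote; the field names are assumptions."""
    venue: str
    bid: float  # assumed to be scaled to the range 0..1
    ask: float

    @property
    def midpoint(self) -> float:
        # The bid/ask midpoint, read here as an implied probability.
        return (self.bid + self.ask) / 2


def compare(first: Quote, second: Quote) -> dict:
    """Hypothetical helper: midpoint gap, and whether the bid/ask ranges overlap."""
    gap = first.midpoint - second.midpoint
    # The ranges overlap when the higher bid does not exceed the lower ask.
    overlap = max(first.bid, second.bid) <= min(first.ask, second.ask)
    return {"gap": gap, "ranges_overlap": overlap}


# Made-up quotes for the same question on two venues.
venue_a = Quote("venue_a", bid=0.61, ask=0.63)
venue_b = Quote("venue_b", bid=0.57, ask=0.60)
result = compare(venue_a, venue_b)
print(f"gap={result['gap']:.3f} overlap={result['ranges_overlap']}")
```

The overlap check matters because a midpoint gap that sits inside both spreads says little about whether the venues really disagree.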

Events are classified under the Prediction Market Classification System (PMCS), a five-level hierarchy running from category through supersector, macrosector and midsector down to subsector, so you can navigate by subject matter rather than by venue-specific tags. Embedding-based similarity surfaces related markets on the same underlying question, and each venue carries its Lukka VASP (virtual asset service provider) identifier, classification, jurisdiction and quality grade.
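
The sketch below shows one way these two ideas could fit together: narrow markets by a prefix of the five-level path, then rank them by embedding similarity. Only the level names come from PMCS. Cosine similarity is an assumed measure (Lukka's actual method is not described here), and the Market class, helper functions, labels, titles and vectors are hypothetical.

```python
import math
from dataclasses import dataclass

# The five PMCS levels, from broadest to narrowest.
LEVELS = ("category", "supersector", "macrosector", "midsector", "subsector")


@dataclass(frozen=True)
class Market:
    """Hypothetical record; the field names are assumptions."""
    title: str
    path: tuple       # one label per entry in LEVELS
    embedding: tuple  # assumed to be a non-zero vector


def under(markets, prefix):
    """Keep markets whose path starts with the given labels."""
    return [m for m in markets if m.path[:len(prefix)] == prefix]


def cosine(u, v):
    """Cosine similarity (an assumed measure, not necessarily Lukka's)."""
    dot = sum(a * b for a, b in zip(u, v))
    norm_u = math.sqrt(sum(a * a for a in u))
    norm_v = math.sqrt(sum(b * b for b in v))
    return dot / (norm_u * norm_v)


def rank_similar(query, candidates):
    """Order candidates by similarity to the query, excluding the query itself."""
    others = [m for m in candidates if m is not query]
    return sorted(others, key=lambda m: cosine(query.embedding, m.embedding),
                  reverse=True)


# Made-up labels and vectors; these are not real PMCS values.
markets = [
    Market("Rate cut in March?",
           ("economics", "macro", "rates", "policy", "decision"), (1.0, 0.0, 0.2)),
    Market("Rate cut by spring?",
           ("economics", "macro", "rates", "policy", "decision"), (0.9, 0.1, 0.3)),
    Market("Inflation above target?",
           ("economics", "macro", "prices", "cpi", "annual"), (0.2, 0.9, 0.1)),
    Market("Team A wins the final?",
           ("sports", "team", "league", "cup", "final"), (0.0, 0.1, 1.0)),
]

economics = under(markets, ("economics",))
ranked = rank_similar(markets[0], economics)
print([m.title for m in ranked])
```

A longer prefix narrows the search to a deeper level of the hierarchy before any similarity is computed.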

Typical uses include finding which markets exist on a given topic, comparing implied probabilities across venues, tracking how a market's pricing has moved, measuring open interest and volume trends, and using market-implied odds as a signal alongside other research.
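
For the price, open interest and volume cases, a minimal sketch of the arithmetic might look like this. It assumes OHLC bars ordered oldest first and non-zero baselines; the Bar type, the helper functions, the choice of metrics and all numbers are hypothetical rather than anything the connector computes for you.

```python
from typing import NamedTuple


class Bar(NamedTuple):
    """Hypothetical OHLC bar for one outcome."""
    open: float
    high: float
    low: float
    close: float


def price_move(bars):
    """Net move and total range over bars assumed to be ordered oldest first."""
    net = bars[-1].close - bars[0].open
    total_range = max(b.high for b in bars) - min(b.low for b in bars)
    return net, total_range


def relative_change(previous, current):
    """Fractional change, e.g. in open interest; previous is assumed non-zero."""
    return (current - previous) / previous


def volume_pace(volume_1h, volume_24h):
    """Last hour's volume as a multiple of the 24-hour hourly average."""
    return volume_1h / (volume_24h / 24)


# Made-up values for illustration only.
bars = [
    Bar(0.40, 0.45, 0.38, 0.44),
    Bar(0.44, 0.52, 0.43, 0.50),
    Bar(0.50, 0.51, 0.46, 0.48),
]
net, total_range = price_move(bars)
oi_change = relative_change(10_000, 12_000)
pace = volume_pace(600, 4_800)
print(f"net={net:.2f} range={total_range:.2f} oi={oi_change:.0%} pace={pace:.1f}x")
```

A pace above 1 means the last hour traded faster than the trailing 24-hour average.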

Lukka is a digital-asset data company serving institutional clients, and this connector exposes the same prediction market data behind its commercial products. Access is read-only.

Tools

  • prediction-markets___GetExchanges
  • prediction-markets___GetMarketNews
  • prediction-markets___GetMarketOverview
  • prediction-markets___GetMarketRecap
  • prediction-markets___GetOpenInterest
  • prediction-markets___GetPMCSstats
  • prediction-markets___GetPredictionMarketTotalVolume
  • prediction-markets___GetPredictionMarkets
  • prediction-markets___GetPredictionMarketsTaxonomy
  • prediction-markets___GetPriceHistory
  • prediction-markets___GetSimilarMarkets
  • x_amz_bedrock_agentcore_search
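
Claude invokes these tools on your behalf, but it can help to see the shape of such a call. This is a minimal sketch of the JSON-RPC 2.0 messages that the Model Context Protocol uses to list and call tools. The tool name comes from the list above; the build_request helper is hypothetical, and transport, authentication and session setup are left out.

```python
import json


def build_request(request_id, method, params=None):
    """Hypothetical helper that builds a JSON-RPC 2.0 request object."""
    request = {"jsonrpc": "2.0", "id": request_id, "method": method}
    if params is not None:
        request["params"] = params
    return request


# Ask the server which tools it offers and what inputs each one accepts.
list_request = build_request(1, "tools/list")

# Call one tool. The arguments are left empty here;
# the real argument names come from the tool's input schema.
call_request = build_request(2, "tools/call", {
    "name": "prediction-markets___GetPriceHistory",
    "arguments": {},
})

print(json.dumps(list_request))
print(json.dumps(call_request, indent=2))
```

The response to tools/list carries each tool's input schema, which is the place to check for the arguments a tool actually expects.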

Only use plugins from developers you trust. Anthropic does not control which tools developers make available and cannot verify that they will work as intended or that they won’t change.
