Lumen

  • Made by Ory Corp
  • Installs: 651

Precise local semantic code search via MCP. Lumen indexes your codebase with Go AST parsing, generates embeddings with Ollama or LM Studio, and exposes vector search to Claude through an MCP server. No cloud service or npm required.
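
The parse, embed, and search pipeline can be pictured with a minimal sketch. It is not Lumen's code, and it swaps in two stand-ins so that it runs offline: Python's `ast` module replaces Go AST parsing, and a normalized word-count vector replaces the Ollama or LM Studio embedding model. Chunking by function, ranking by cosine similarity, all function names, and the sample source are assumptions made for illustration; the MCP layer is left out.

```python
import ast
import math
import re
from collections import Counter


def chunk_functions(source):
    """Return one (name, text) chunk per function definition.

    Hypothetical helper; function-level chunking is an assumption.
    """
    tree = ast.parse(source)
    return [
        (node.name, ast.get_source_segment(source, node))
        for node in ast.walk(tree)
        if isinstance(node, (ast.FunctionDef, ast.AsyncFunctionDef))
    ]


def embed(text):
    """Stand-in for a real embedding model: unit-length word counts."""
    counts = Counter(re.findall(r"[a-z]+", text.lower()))
    norm = math.sqrt(sum(c * c for c in counts.values())) or 1.0
    return {word: c / norm for word, c in counts.items()}


def build_index(source):
    """Embed every chunk once, ahead of any query (hypothetical helper)."""
    return [(name, embed(text)) for name, text in chunk_functions(source)]


def search(index, query, top_k=1):
    """Return the names of the top_k chunks closest to the query.

    Cosine similarity is assumed; on unit vectors it is the dot product.
    """
    q = embed(query)
    scored = [
        (sum(weight * vec.get(word, 0.0) for word, weight in q.items()), name)
        for name, vec in index
    ]
    scored.sort(key=lambda pair: pair[0], reverse=True)
    return [name for _, name in scored[:top_k]]


# Hypothetical source file to index.
SAMPLE = '''
def read_config(path):
    """Load settings from a file."""
    return open(path).read()

def add_numbers(a, b):
    """Return the sum of two numbers."""
    return a + b
'''

index = build_index(SAMPLE)
print(search(index, "load settings file"))  # ['read_config']
```

Splitting on AST nodes keeps each chunk a complete unit of code rather than an arbitrary run of lines. The word-count stand-in only matches shared words; a real embedding model is what lets a query match code that expresses the same idea in different words.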

Other plugins

Frontend Design

Frontend design skill for UI/UX implementation

Superpowers

Core skills library for Claude Code: TDD, debugging, collaboration patterns, and proven techniques

Code Review

Automated code review for pull requests using multiple specialized agents with confidence-based scoring

Context7

Upstash Context7 MCP server for up-to-date documentation lookup. Connects to Context7's hosted remote MCP server (https://mcp.context7.com/mcp) to pull version-specific documentation and code examples directly from source repositories into your LLM context. No local Node.js or npx is required. Authenticate with Context7 when prompted.
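
A rough sketch of why a hosted server needs no local runtime: the client entry holds a URL to connect to rather than a command to launch. Only the URL comes from the listing; the `mcpServers`, `type`, and `url` keys, the `http` value, the `context7` entry name, and the helper function are assumptions, so check your MCP client's configuration format before using them.

```python
import json


def remote_server_config(name, url):
    """Build a client entry for a hosted MCP server (hypothetical helper)."""
    # Assumed key names; the entry has no local command to execute.
    return {"mcpServers": {name: {"type": "http", "url": url}}}


# "context7" is an assumed entry name; the URL is the hosted endpoint.
config = remote_server_config("context7", "https://mcp.context7.com/mcp")
print(json.dumps(config, indent=2))
```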

Code Simplifier

Agent that simplifies and refines code for clarity, consistency, and maintainability while preserving functionality

Playwright

Browser automation and end-to-end testing MCP server by Microsoft. Enables Claude to interact with web pages, take screenshots, fill forms, click elements, and perform automated browser testing workflows.