Lumin

Contracts, templates, e-signatures and PDFs, all handled in Lumin from your Claude chat.

Connect Lumin to Claude to create agreements, send them for signature, and track them through to completion. Claude can draft contracts, generate documents from your Lumin templates, send signature requests with a signing order and due date, check who has and hasn't signed, send reminders, and download signed copies with their Certificate of Completion. Use it to get contracts signed faster, track agreements still waiting on signatures, reuse your standard templates instead of starting from scratch, and keep signed records organized.

Tools

  • get_lumin_user_information
  • get_workspace_info
  • upload_file_to_lumin
  • lumin_markdown2pdf
  • lumin_get_templates
  • lumin_get_template_details
  • lumin_generate_document_from_template
  • send_signature_request_on_lumin
  • lumin_send_signature_request_from_template
  • get_signature_request_on_lumin_by_id
  • remind_signature_request_signers
  • cancel_signature_request_on_lumin_by_id
  • lumin_get_signature_request_file
  • lumin_post_agreement
  • lumin_get_agreement_file
  • search_lumin_documents

Only use plugins from developers you trust. Anthropic does not control which tools developers make available and cannot verify that they will work as intended or that they won’t change.

Google Drive

Search, read, and upload files instantly

By Google

Microsoft 365

Access SharePoint, OneDrive, Outlook, and Teams directly in Claude

By Anthropic

Slack

Auto-connect

Send messages, create canvases, and fetch Slack data

By Slack

Notion

Auto-connect

Connect your Notion workspace to search, update, and power workflows across tools

By Notion

Atlassian

Auto-connect

Search, read and update Jira, Confluence, Bitbucket, Loom and other Atlassian apps with your existing Atlassian permissions.

By Atlassian

Linear

Auto-connect

Manage issues, projects & team workflows in Linear

By Linear (Linear Orbit, Inc.)
