Lumin

Smarter Workflows for Files and Signatures

This extension lets developers automate document workflows. Access user profiles, browse workspaces, and manage signature requests from start to finish: send, retrieve, or cancel them. Upload documents on demand and convert Markdown into high-quality PDFs in seconds. These tools bring file handling, signatures, and collaboration to any system that supports the Model Context Protocol (MCP).

Tools

  • get_lumin_user_information
  • get_signature_request_on_lumin_by_id
  • cancel_signature_request_on_lumin_by_id
  • send_signature_request_on_lumin
  • get_workspace_list_of_user_on_lumin
  • upload_file_to_lumin
  • lumin_markdown2pdf
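
As a rough illustration of how a client invokes these tools, here is a minimal sketch that builds Model Context Protocol "tools/call" messages (JSON-RPC 2.0) for the names listed above. The helper build_tool_call is the example's own. This listing does not document each tool's parameters, so the argument names should come from the inputSchema the server returns for "tools/list". Transport and authentication are left out.

```python
import json
from itertools import count

# Tool names copied from the listing.
LUMIN_TOOLS = frozenset({
    "get_lumin_user_information",
    "get_signature_request_on_lumin_by_id",
    "cancel_signature_request_on_lumin_by_id",
    "send_signature_request_on_lumin",
    "get_workspace_list_of_user_on_lumin",
    "upload_file_to_lumin",
    "lumin_markdown2pdf",
})

# Each request needs its own id so a response can be matched to it.
_request_ids = count(1)


def build_tool_call(name, arguments=None):
    """Example helper: serialize one tools/call request as JSON."""
    if name not in LUMIN_TOOLS:
        raise ValueError(f"unknown tool: {name}")
    return json.dumps({
        "jsonrpc": "2.0",
        "id": next(_request_ids),
        "method": "tools/call",
        "params": {"name": name, "arguments": arguments or {}},
    })


# Replace the placeholders with the arguments from each tool's inputSchema.
messages = [
    build_tool_call("lumin_markdown2pdf", {"<argument name>": "<value>"}),
    build_tool_call(
        "get_signature_request_on_lumin_by_id",
        {"<argument name>": "<value>"},
    ),
]

for message in messages:
    print(message)
```

Checking the name locally catches a mistyped tool name before anything is sent to the server.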

Only use plugins from developers you trust. Anthropic does not control which tools developers make available and cannot verify that they will work as intended or that they won’t change.
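
Because a plugin's tools can change, one possible safeguard is to record a hash of each tool definition at review time and compare it with what the server reports later. The sketch below assumes the tool definitions are the dictionaries from a Model Context Protocol "tools/list" result. The helpers fingerprint and diff_tools and the sample descriptions are hypothetical; they are not part of Lumin or Claude.

```python
import hashlib
import json


def fingerprint(tools):
    """Hypothetical helper: map each tool name to a hash of its definition."""
    return {
        # sort_keys makes the hash independent of JSON key order.
        tool["name"]: hashlib.sha256(
            json.dumps(tool, sort_keys=True).encode("utf-8")
        ).hexdigest()
        for tool in tools
    }


def diff_tools(approved, current):
    """Hypothetical helper: compare two name-to-hash mappings."""
    shared = approved.keys() & current.keys()
    return {
        "added": sorted(current.keys() - approved.keys()),
        "removed": sorted(approved.keys() - current.keys()),
        "changed": sorted(n for n in shared if approved[n] != current[n]),
    }


# Assumption: these descriptions are made-up sample data, not Lumin's text.
reviewed = [
    {"name": "get_lumin_user_information", "description": "sample A"},
    {"name": "upload_file_to_lumin", "description": "sample B"},
]
reported = [
    {"name": "get_lumin_user_information", "description": "sample A"},
    {"name": "upload_file_to_lumin", "description": "sample B, edited"},
    {"name": "lumin_markdown2pdf", "description": "sample C"},
]

report = diff_tools(fingerprint(reviewed), fingerprint(reported))
print(report)
# {'added': ['lumin_markdown2pdf'], 'removed': [], 'changed': ['upload_file_to_lumin']}
```

This check only detects changes to the advertised definitions. A server can still change what a tool does while reporting the same name, description, and schema.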
