Lumnia

Draft legal requests, shortlist law firms and compare proposals in Claude. Send invitations through Lumnia or, with your approval, through your connected mail tool, such as Outlook. Confirm the engagement in Lumnia.

What’s included

  • Lumnia: Connects to mcp.lumnia.com

  • lumnia-requests: Use when the user wants outside legal help or asks about their Lumnia requests (RFPs) - drafting a request for law firms, answering Lumnia's questions, reviewing and editing the request, approving it,…

monday.com

Auto-connect

monday.com project management & CRM for projects, tasks, portfolios, boards, workflows, milestones, dependencies, forms, dashboards, cross-project portfolio status, and critical paths.

Small Business

Pre-built small-business workflows to help you run and grow your business. Supports most of the tools you already use. You approve every step that touches money or customers. Install it, then ask Claude to help you get onboarded.

Atlassian

Auto-connect

Search, read and update Jira, Confluence, Bitbucket, Loom and other Atlassian apps with your existing Atlassian permissions.

HubSpot

Auto-connect

CRM context for every answer, insight, and action.

Linear

Auto-connect

Manage issues, projects & team workflows in Linear.

ClickUp

Auto-connect

Project management & collaboration for teams & agents.
