Lumonic

Analyze portfolio data and reporting in Claude

Lumonic connects Claude to permission-aware portfolio monitoring and reporting data. Use it to discover entities, fields, dimensions, and metrics; build portfolio tables; summarize reporting status; identify missing submissions; validate LX expressions; generate refreshable Excel formulas; and inspect source context or traceback links. Claude can access only the Lumonic workspaces and data that are available to the authenticated user.
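As a rough illustration of how permission scoping interacts with finding missing submissions, here is a minimal sketch that filters entities to the user's workspaces before checking who has not reported. The Entity record, the function, and all sample values are hypothetical and do not describe Lumonic's actual data model or implementation.

```python
from dataclasses import dataclass


# Hypothetical record type, not Lumonic's schema.
@dataclass(frozen=True)
class Entity:
    name: str
    workspace: str


def missing_submissions(entities, submitted, allowed_workspaces):
    """Hypothetical helper: names of visible entities that have not submitted."""
    # Apply the permission scope first, so other workspaces never reach the result.
    visible = [e for e in entities if e.workspace in allowed_workspaces]
    # A visible entity counts as missing if its name is absent from the submitted set.
    return sorted(e.name for e in visible if e.name not in submitted)


# Placeholder data for a single reporting period.
entities = [
    Entity("entity-a", "ws-1"),
    Entity("entity-b", "ws-1"),
    Entity("entity-c", "ws-2"),
]
submitted = {"entity-a"}

missing = missing_submissions(entities, submitted, {"ws-1"})
print(missing)  # ['entity-b']
```

In this sketch, entity-c has not submitted either, but it is left out because its workspace is outside the user's access. Two users with different permissions could therefore see different answers to the same question.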

Tools

  • namespaces_list
  • namespaces_list_relationships
  • entities_list
  • entities_list_related
  • dimensions_list
  • schema_groups_list
  • schema_list_properties
  • discovery_search_properties
  • resources_list
  • resources_read
  • lx_validate
  • lx_resolve
  • lx_traceback_url
  • views_table_query_guide
  • views_render_table
  • excel_functions_list
  • excel_formulas_validate
  • users_list_cluster_team
  • users_list_entity_team
  • reporting_entity_status
  • reporting_period_summary
  • reporting_reminder_targets
  • skills_list
  • skills_read

Only use plugins from developers you trust. Anthropic does not control which tools developers make available and cannot verify that they will work as intended or that they won’t change.

Other plugins

Stripe

Payment processing and financial infrastructure tools

By Stripe

[Retiring] Intuit QuickBooks

Retiring January 2027. Send QuickBooks invoices, estimates, and payment links; get reports, bills, customers, leads, payroll, benchmarks, and loans. Move to Intuit QuickBooks to keep working in Claude.

By Intuit QuickBooks

Bigdata.com

Financial news, SEC filings, earnings call transcripts, fundamentals, sentiment, market data and stock research for AI, with every answer cited. The sources that move markets.

By RavenPack

PitchBook Premium

PitchBook data, embedded in the way you work.

By PitchBook

Financial Datasets

Access stock market data

By Financial Datasets, Inc.

Quartr

Financial data and AI infrastructure for company research.

By Quartr
