LunarCrush

Add real-time social media data to your searches

Access social analytics and market intelligence for companies, brands, stocks, and cryptocurrencies through LunarCrush's AI data platform. Stream real-time social metrics, sentiment analysis, trending topics, and market data directly into your AI workflows.

Tools

  • List
  • Cryptocurrencies
  • Stocks
  • Topic
  • Creator
  • Post
  • Topic_Time_Series
  • Topic_Posts
  • Search
  • Fetch
  • Authentication

Only use plugins from developers you trust. Anthropic does not control which tools developers make available and cannot verify that those tools will work as intended or that they won’t change.

Google Cloud BigQuery

BigQuery: Advanced analytical insights for agents

By Google

Notion

Auto-connect

Connect your Notion workspace to search it, update it, and power workflows across tools

By Notion

Supabase

Auto-connect

Manage databases, authentication, and storage

By Supabase

Airtable

Bring your structured data to Claude

By Airtable

Cloudflare

Build websites and applications, and manage your Cloudflare account

By Cloudflare

Lovable

Auto-connect

Build, iterate, inspect, and deploy Lovable apps

By Lovable
