Lusha

Prospect, enrich, and build call-ready lead lists using Lusha's B2B intelligence platform, with verified phone numbers, company signals, and lookalike targeting.

Connect Lusha to Claude to access verified B2B contact and company data without leaving your chat. Lusha is a B2B database and sales intelligence platform with 300M+ verified contacts, direct emails, phone numbers, and mobile numbers, plus actionable buyer signals. It is used for prospecting, data enrichment, and lead enrichment across sales, marketing, and RevOps workflows, and is backed by GDPR, CCPA, SOC 2 Type II, and ISO 27701 compliance. Use it to build prospect lists, research accounts before a call, qualify inbound leads, and prospect in natural language inside Claude.

What’s included

  • enrich-contactLook up a person and get their verified phone numbers, email, and company context. Use when the user says "look up [name]", "get me the contact info for [person]", "find [name]'s phone number", "who i…
  • lookalike-prospectFind companies or contacts similar to a set of references, then enrich results with verified phone numbers. Use when the user says "find companies like my best customers", "find more contacts like the…
  • outreach-researchBuilds a reusable outreach positioning brief: what the user's company sells, to which personas, with what proof, and against which competitors. Use when asked to build, review or update a positioning…
  • outreach-sequenceDrafts personalized B2B outreach (Email 1, optional Email 2 and 3, and LinkedIn copy) for contacts the user already has, from an outreach-research positioning brief plus Lusha buying signals. Use when…
  • prospectBuild a targeted list of contacts or companies from Lusha and return verified phone numbers alongside emails. Use when the user says "find me [title] at [company type]", "build a list of [ICP descript…
  • save-or-exportSave Lusha contacts or companies from this conversation to a Lusha Workspace table, or export them to the user's CRM (Salesforce, HubSpot and other supported CRMs). Use when the user says "save these…
