Lusha

Find and enrich B2B contacts and companies

Ask Claude for a contact and Lusha returns the verified business email, direct dial and company details, along with dated buying signals. You see the cost of each reveal before you spend a credit.

Try: "Find 20 VP of Engineering contacts at Series B companies in New York, and tell me who raised funding this quarter."

Lusha is a business contact database and sales intelligence platform with 515M+ verified contacts, 29M+ companies and 26 types of dated buying signals. One sign-in, no API key, and it works on every Lusha plan, including Free.

What you can do:

Lead generation and prospect lists. Find people by title, seniority, department and location, at companies filtered by industry, headcount, revenue, technographics, funding and intent.

Email finder and phone lookup. Get emails, direct dials and mobile numbers starting from a name plus company, an email address or a LinkedIn URL.

Buying signals. Spot funding rounds, hiring surges, headcount changes, job changes and leadership moves, each dated, so you reach out at the right moment.

Lead scoring and ICP fit. Rank contacts and companies against your ICP, sales history and live signals, with the reasoning behind each score. Qualify inbound leads in seconds.

Account research and buying groups. Map decision makers and the buying committee at target accounts.

Lookalike prospecting. Find companies and contacts similar to the customers you have already won.

CRM enrichment. Fill in missing emails, phone numbers and firmographics, then push the records to Salesforce, HubSpot, Zoho, Pipedrive or SalesLoft. Waterfall enrichment falls back to additional sources when Lusha has no match.

Workspace tables. Save results to a Lusha table your team can reopen.
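
To make the waterfall enrichment idea concrete, here is a minimal sketch of the general pattern, not Lusha's implementation. Another source is tried only when the first one has no match. The names waterfall_enrich, primary_source and fallback_source, and the sample data, are all hypothetical.

```python
from typing import Callable, Optional

# Hypothetical provider shape: takes a record, returns found fields or None.
Provider = Callable[[dict], Optional[dict]]


def waterfall_enrich(record: dict, providers: list[Provider],
                     fields: tuple[str, ...]) -> dict:
    """Fill empty fields from the first provider that has a match."""
    result = dict(record)  # copy so the caller's record is not mutated
    for provider in providers:
        match = provider(result)
        if not match:
            continue  # no match, so the next source is tried
        for f in fields:
            if not result.get(f) and match.get(f):
                result[f] = match[f]  # only empty fields are written
        break
    return result


# Hypothetical stub sources returning made-up sample data.
def primary_source(record: dict) -> Optional[dict]:
    return None  # no match


def fallback_source(record: dict) -> Optional[dict]:
    return {"email": "ada@example.com", "phone": "555-0100"}


enriched = waterfall_enrich({"name": "Ada"},
                            [primary_source, fallback_source],
                            ("email", "phone"))
print(enriched)
```

In this sketch the first source has no match, so the second source supplies the email and phone number that were missing.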

Revealing a contact uses Lusha credits, and you see the cost first. Lusha does not send messages or add anyone to sequences.
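
The cost-first flow can be sketched roughly as follows. This is an illustration only: the function reveal_with_approval, the approve and reveal callbacks, the cost and the balance are hypothetical and are not Lusha's API or pricing.

```python
from typing import Callable


def reveal_with_approval(contacts: list[str], cost: int, balance: int,
                         approve: Callable[[int], bool],
                         reveal: Callable[[str], dict]) -> tuple[list[dict], int]:
    """Hypothetical helper: show the cost, then reveal only if approved."""
    if cost > balance or not approve(cost):
        return [], balance  # nothing revealed, no credits spent
    return [reveal(name) for name in contacts], balance - cost


# Made-up inputs: 20 contacts, a cost of 20 credits, 50 credits available.
names = [f"contact-{i}" for i in range(20)]
revealed, remaining = reveal_with_approval(
    names, cost=20, balance=50,
    approve=lambda cost: cost <= 25,      # stand-in for the user's decision
    reveal=lambda name: {"name": name},   # stand-in for the actual reveal
)
print(len(revealed), remaining)  # prints: 20 30
```

The point of the ordering is that the quote comes before any reveal, so declining it leaves the balance untouched.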

Built for sales, marketing, RevOps and recruiting. A modern alternative to Apollo, ZoomInfo, Clay, RocketReach, Clearbit and Cognism. Independently audited: SOC 2 Type II, ISO 27001, 27701 and 42001. GDPR certified, CCPA validated.

Tools

  • contacts_search
  • companies_search
  • prospecting_contact_search
  • prospecting_contact_enrich
  • prospecting_company_search
  • prospecting_company_enrich
  • prospecting_contact_filters
  • prospecting_company_filters
  • account_usage
  • lookalike_companies
  • lookalike_contacts
  • signals_contacts_get
  • signals_contacts_search
  • signals_contact_filters
  • signals_companies_get
  • signals_companies_search
  • signals_company_filters
  • decision_makers_search
  • purchase_options
  • recommendations_companies
  • recommendations_companies_filters
  • recommendations_contacts
  • recommendations_contacts_filters
  • website_visits_search

Only use plugins from developers you trust. Anthropic does not control which tools developers make available and cannot verify that they will work as intended or that they won’t change.
