Lusha Talent Sourcing

A Claude plugin to find best-fit talent, get verified contact details, and see who may be open to a move.

What’s included

  • Lusha Talent Sourcing: Connects to mcp-hr.lusha.com

  • keep-a-list-live: Report what changed on a saved candidate list, and work the list. Use when the user asks what has changed, asks to refresh or update a list, asks whether anyone has moved or been promoted, returns to…
  • leadership-change-sourcing: Find people whose position changed because a senior leader above them left or was replaced. Use when the user asks who is in play after a leadership change, asks about executive departures or new exec…
  • source-movable-talent: Source talent for an open position. Use when the user describes a position they are hiring for, pastes a job description, asks who is out there or available for a role, or asks to source, find or shor…

HubSpot

Auto-connect

CRM context for every answer, insight, and action

Shopify

Build, manage, and analyze your Shopify store

monday.com

Auto-connect

monday.com project management & CRM for projects, tasks, portfolios, boards, workflows, milestones, dependencies, forms, dashboards, cross-project portfolio status, and critical paths.

Small Business

Pre-built small business workflows to help you run and grow your business. Supports most of the tools you already use. You approve every step that touches money or customers. Install it, then ask Claude to help you get onboarded.

Apollo.io

Auto-connect

Find leads by hiring and funding signals, enrich contacts, and manage outreach sequences

Salesforce - Beta

Sell, serve, and operate at scale with Salesforce.
