Lyrenth

Read any web page as a clean, token-efficient AIDocument.

Lyrenth turns any public URL into an AIDocument: clean Markdown plus the page's title, description, and structure, with navigation and boilerplate stripped. Each read carries a provenance header showing the AIDocument's token count and how much smaller it is than the raw page.

**read_url** reads one page. **read_urls** batches up to 20 in a single call, with per-URL error isolation so one failure does not block the rest. **check_usage** reports your plan tier, credits used, credits remaining, and the reset date.
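
Per-URL error isolation means each URL gets its own success or failure result instead of one error aborting the whole call. Here is a minimal sketch of that pattern with the 20-URL cap; `read_batch`, `fake_read`, the example URLs, and the result fields are hypothetical stand-ins, not Lyrenth's API or response schema.

```python
from typing import Callable

MAX_BATCH = 20  # read_urls accepts up to 20 URLs per call


def read_batch(urls: list[str], read_one: Callable[[str], str]) -> list[dict]:
    """Hypothetical batch reader: returns one result per URL, in input order."""
    if len(urls) > MAX_BATCH:
        raise ValueError(f"at most {MAX_BATCH} URLs per batch")
    results = []
    for url in urls:
        try:
            # Assumed result shape for a successful read.
            results.append({"url": url, "ok": True, "document": read_one(url)})
        except Exception as exc:
            # Record the failure for this URL and keep going with the rest.
            results.append({"url": url, "ok": False, "error": str(exc)})
    return results


def fake_read(url: str) -> str:
    """Hypothetical single-page reader that fails for one URL."""
    if url.endswith("/missing"):
        raise LookupError("page not found")
    return f"# Contents of {url}"


batch = read_batch(
    ["https://example.com/a", "https://example.com/missing", "https://example.com/b"],
    fake_read,
)
print([r["ok"] for r in batch])  # [True, False, True]
```

With results shaped this way, a caller can retry only the entries that failed and keep the ones that succeeded.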

Reads resolve through Lyrenth's shared cache, so a page that many agents request is served without flooding the origin server with repeat fetches. The service is backed by Lyrenth's independently built web index, which holds over 1.9 billion pages and grows by about 50 million a day.
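
One common way a shared cache shields an origin server is a read-through cache with a lock per URL, so concurrent requests for the same page trigger a single fetch. The sketch below shows that general technique in one process; `SharedCache`, `fetch_origin`, the example URL, and the locking scheme are assumptions for illustration, not a description of Lyrenth's internals.

```python
import threading
from collections import defaultdict
from concurrent.futures import ThreadPoolExecutor
from typing import Callable


class SharedCache:
    """Hypothetical read-through cache: each URL is fetched successfully at most once."""

    def __init__(self, fetch: Callable[[str], str]) -> None:
        self._fetch = fetch
        self._pages: dict[str, str] = {}
        self._locks = defaultdict(threading.Lock)  # one lock per URL
        self._guard = threading.Lock()  # protects creation of per-URL locks

    def read(self, url: str) -> str:
        with self._guard:
            lock = self._locks[url]
        # Readers of the same URL wait here while the first one fetches.
        with lock:
            if url not in self._pages:
                self._pages[url] = self._fetch(url)
            return self._pages[url]


origin_hits: list[str] = []


def fetch_origin(url: str) -> str:
    """Hypothetical origin fetch that records every request it receives."""
    origin_hits.append(url)
    return f"# Contents of {url}"


cache = SharedCache(fetch_origin)
with ThreadPoolExecutor(max_workers=8) as pool:
    # Fifty simulated agents ask for the same page.
    pages = list(pool.map(cache.read, ["https://example.com/popular"] * 50))

print(len(pages), len(origin_hits))  # 50 1
```

The sketch never expires entries; a real cache would also need a freshness policy so updated pages get refetched.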

Getting a free API key takes about a minute at https://lyrenth.com/signup.

Tools

  • read_url
  • read_urls
  • check_usage

Only use plugins from developers you trust. Anthropic does not control which tools developers make available and cannot verify that they will work as intended or that they won’t change.
