LZ Virtual Mail

Manage your physical mail from anywhere

LegalZoom Virtual Mail digitizes your business and personal postal mail, and you can now find, understand, and manage it directly in Claude.

Ask about new or unread mail, search for specific items, and read or summarize scanned documents. You can also organize mail with folders and tags, review mailbox status and alerts, and check the progress of mail-handling requests.

What you can do:

• Find mail by sender, recipient, date, status, tag, or content

• Read and summarize scanned mail

• Request that eligible items be opened and scanned

• Archive, organize, or securely shred eligible mail

• Track shipments and available check-forwarding activity
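To show how the search criteria above (sender, recipient, date, status, tag, content) can combine, here is a minimal sketch that filters an in-memory list. MailItem, find_mail, the field names, the status values, and the sample mail are all hypothetical, and the matching rules are assumptions; this is not LegalZoom's data model or API.

```python
from dataclasses import dataclass, field
from datetime import date


# Hypothetical record: field names and status values are assumptions.
@dataclass
class MailItem:
    sender: str
    recipient: str
    received: date
    status: str                      # e.g. "unread" or "read" (assumed values)
    tags: set = field(default_factory=set)
    text: str = ""                   # assumed empty until the item is scanned


def find_mail(items, sender=None, recipient=None, since=None,
              status=None, tag=None, content=None):
    """Hypothetical helper: return items matching every criterion given."""
    def contains(haystack, needle):
        # An omitted criterion matches; otherwise case-insensitive substring.
        return needle is None or needle.lower() in haystack.lower()

    return [
        item for item in items
        if contains(item.sender, sender)
        and contains(item.recipient, recipient)
        and contains(item.text, content)
        and (since is None or item.received >= since)
        and (status is None or item.status == status)
        and (tag is None or tag in item.tags)
    ]


# Made-up sample mail for illustration only.
inbox = [
    MailItem("City Utilities", "Example LLC", date(2024, 3, 1), "read",
             {"bills"}, "Your invoice is enclosed."),
    MailItem("State Tax Office", "Example LLC", date(2024, 3, 9), "unread",
             {"tax"}),
]

unread_tax = find_mail(inbox, status="unread", tag="tax")
print([item.sender for item in unread_tax])  # ['State Tax Office']
```

In this sketch, a content search only matches items that already have scanned text, while the other criteria work on any item.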

A LegalZoom Virtual Mail account is required. Some features depend on your account, plan, verification status, and the actions available for each mail item. Physical mail requests may require processing time.

Tools

  • apply_mail_items_tags
  • cancel_mail_items_scan
  • cancel_mail_items_shred
  • create_mail_item_tag
  • delete_mail_item_tags
  • get_check_deposit_by_mail_item
  • get_current_user
  • get_field_reference
  • get_inbox_overview
  • get_mail_item
  • get_mail_item_envelope_image_url
  • get_mail_item_history
  • get_mail_item_pdf_url
  • get_mail_item_text
  • get_shipment_by_mail_item
  • list_folders
  • list_inboxes
  • list_mail_items
  • list_recipients
  • list_tags
  • mark_mail_items_read
  • mark_mail_items_unread
  • move_mail_items
  • ping

Only use plugins from developers you trust. Anthropic does not control which tools developers make available and cannot verify that they will work as intended or that they won’t change.
