M2Immo

Search and compare new-build homes and land plots in France from M2's partner developers: filter listings, check availability, and request a callback.

What’s included

  • M2immoneuf: Connects to app-promoters.m2agent.co

  • comparer-programmes-et-lieux: Compare several new-build residences from the M2Immoneuf catalog and locate them on a map, with distances to reference places (work, train station, school) and PDF floor plans.
  • consulter-le-catalogue: Search, compare, and check new-build homes and land plots in France in the M2Immoneuf catalog, all the way through to putting the client in touch.

monday.com

Auto-connect

monday.com project management and CRM, covering projects, tasks, portfolios, boards, workflows, milestones, dependencies, forms, dashboards, cross-project portfolio status, and critical paths.

Small Business

Pre-built workflows to help you run and grow your small business. Supports most of the tools you already use. You approve every step that touches money or customers. Install it, then ask Claude to help you get onboarded.

Google Drive

Search, read, and upload files instantly

Microsoft 365

Access SharePoint, OneDrive, Outlook, and Teams directly in Claude

Slack

Auto-connect

Send messages, create canvases, and fetch Slack data

Notion

Auto-connect

Connect your Notion workspace to search, update, and power workflows across tools
