mabl

Author, run, edit, and analyze end-to-end tests

This is the MCP server for mabl, the test automation harness that closes the loop between an application change and verified behavior. It lets you and your coding agents author, coordinate, execute, and maintain automated end-to-end test suites, analyze failures, and generate custom reports, with all evidence retained for auditability. Teams can move at the speed of agentic development without giving up the quality, compliance, and control that business-critical applications require.

Tools

  • analyze_mabl_failure
  • analyze_mabl_results
  • analyze_test_impact
  • assign_xray_to_mabl_plan
  • assign_xray_to_mabl_test
  • check_release_readiness
  • compare_mabl_flow_versions
  • compare_mabl_test_versions
  • create_mabl_application
  • create_mabl_branch
  • create_mabl_credentials
  • create_mabl_data_table
  • create_mabl_environment
  • create_mabl_flow
  • create_mabl_plan
  • create_mabl_test
  • edit_mabl_data_table
  • edit_mabl_environment
  • edit_mabl_flow_steps
  • edit_mabl_plan
  • edit_mabl_test_metadata
  • edit_mabl_test_steps
  • export_mabl_test_playwright
  • get_current_user
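
MCP clients discover and invoke tools like these through JSON-RPC 2.0 requests: tools/list returns each tool's name and input schema, and tools/call runs a tool by name. Here is a minimal sketch of those two messages, with your_tool and your_argument as placeholders. The helpers build_request and build_tool_call are hypothetical, and the sketch leaves out transport, authentication, and session initialization.

```python
import json
from itertools import count

# Request ids must be unique within a session, so draw them from a counter.
_request_ids = count(1)


def build_request(method, params=None):
    """Hypothetical helper: build a JSON-RPC 2.0 request as a dict."""
    request = {"jsonrpc": "2.0", "id": next(_request_ids), "method": method}
    if params is not None:
        request["params"] = params
    return request


def build_tool_call(name, arguments=None):
    """Hypothetical helper: build an MCP tools/call request for one tool."""
    return build_request("tools/call", {"name": name, "arguments": arguments or {}})


# Ask the server which tools it offers and what input each one expects.
list_request = build_request("tools/list")

# Placeholders: use a tool name and arguments from the tools/list response.
call_request = build_tool_call("your_tool", {"your_argument": "value"})

# Serialize the messages; this sketch prints them instead of sending them.
for message in (list_request, call_request):
    print(json.dumps(message))
```

For a tool such as create_mabl_test, the arguments would come from the input schema in the tools/list response rather than from guessed field names.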

Only use plugins from developers you trust. Anthropic does not control which tools developers make available and cannot verify that they will work as intended or that they won’t change.

Atlassian

Auto-connect

Search, read and update Jira, Confluence, Bitbucket, Loom and other Atlassian apps with your existing Atlassian permissions.

By Atlassian

Supabase

Auto-connect

Manage databases, authentication, and storage

By Supabase

Vercel

Auto-connect

Analyze, debug, and manage projects and deployments

By Vercel

Linear

Auto-connect

Manage issues, projects & team workflows in Linear

By Linear (Linear Orbit, Inc.)

Context7

Up-to-date docs for LLMs and AI code editors

By Context7

Cloudflare

Build websites and applications, and manage your Cloudflare account

By Cloudflare
