Mac Disk Cleaner

Free up disk space on your Mac by clearing caches, finding large files, and getting smart storage recommendations. Works in any language.

What’s included

  • disk-explorer
  • mac-cleanup

Google Drive

Search, read, and upload files instantly

Microsoft 365

Access SharePoint, OneDrive, Outlook, and Teams directly in Claude

Slack

Auto-connect

Send messages, create canvases, and fetch Slack data

Notion

Auto-connect

Connect your Notion workspace to search and update its content and power workflows across tools

Atlassian

Auto-connect

Search, read, and update Jira, Confluence, Bitbucket, Loom, and other Atlassian apps with your existing Atlassian permissions

Supabase

Auto-connect

Manage databases, authentication, and storage
