Macaly Cloud

Build and publish websites and web apps, store data, and add user accounts directly from Claude.

Macaly Cloud connects Claude to the hosting, databases, and tools needed to build and run websites and web apps. Describe what you need, and Claude can create it, save its data in a database, and publish it at a URL you can share.

Create business websites, landing pages, portfolios, and blogs. Build custom applications such as CRMs, customer portals, dashboards, booking systems, and internal tools. Turn a spreadsheet or business process into a web app your team can use together.

Store and manage data such as customer records, form submissions, bookings, and inventory in a persistent database. Add user accounts and sign-in, let people submit and update information, and keep that data available across visits.
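
As a rough illustration of what accounts plus persistent storage involve, here is a minimal sketch in which a user signs up, saves a booking, and finds it again on a later visit. It is not Macaly's implementation: SQLite stands in for the hosted database, PBKDF2 stands in for whatever sign-in mechanism a generated app uses, and the table, column, and function names are all hypothetical.

```python
import hashlib
import hmac
import os
import sqlite3
import tempfile

# Assumption: this schema is hypothetical, and SQLite is only a stand-in database.
SCHEMA = """
CREATE TABLE IF NOT EXISTS users (
    email TEXT PRIMARY KEY,
    salt BLOB NOT NULL,
    pw_hash BLOB NOT NULL
);
CREATE TABLE IF NOT EXISTS bookings (
    id INTEGER PRIMARY KEY,
    email TEXT NOT NULL REFERENCES users(email),
    slot TEXT NOT NULL
);
"""


def open_db(path):
    """Open the database file and create the tables if they are missing."""
    conn = sqlite3.connect(path)
    conn.execute("PRAGMA foreign_keys = ON")  # bookings must reference a real user
    conn.executescript(SCHEMA)
    return conn


def hash_password(password, salt):
    # Assumption: PBKDF2-HMAC-SHA256 with an illustrative iteration count.
    return hashlib.pbkdf2_hmac("sha256", password.encode(), salt, 600_000)


def sign_up(conn, email, password):
    """Store a salted hash of the password, never the password itself."""
    salt = os.urandom(16)
    with conn:  # commits on success, rolls back on error
        conn.execute(
            "INSERT INTO users VALUES (?, ?, ?)",
            (email, salt, hash_password(password, salt)),
        )


def sign_in(conn, email, password):
    """Return True only if the account exists and the password matches."""
    row = conn.execute(
        "SELECT salt, pw_hash FROM users WHERE email = ?", (email,)
    ).fetchone()
    if row is None:
        return False
    salt, stored = row
    return hmac.compare_digest(stored, hash_password(password, salt))


def save_booking(conn, email, slot):
    with conn:
        conn.execute(
            "INSERT INTO bookings (email, slot) VALUES (?, ?)", (email, slot)
        )


def list_bookings(conn, email):
    rows = conn.execute(
        "SELECT slot FROM bookings WHERE email = ? ORDER BY id", (email,)
    )
    return [slot for (slot,) in rows]


db_path = os.path.join(tempfile.mkdtemp(), "app.db")

# First visit: create an account and submit a booking.
first = open_db(db_path)
sign_up(first, "ada@example.com", "correct horse")
save_booking(first, "ada@example.com", "Mon 10:00")
first.close()

# Second visit: a new connection reads the data saved earlier.
second = open_db(db_path)
signed_in = sign_in(second, "ada@example.com", "correct horse")
bookings = list_bookings(second, "ada@example.com") if signed_in else []
second.close()
print(bookings)  # ['Mon 10:00']
```

The booking survives between visits because it is committed to the database rather than held in the page's memory.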

You can ask Claude to:

- “Build a website for my business and publish it.”

- “Create a landing page with a signup form that saves leads.”

- “Turn this spreadsheet into a shared app for my team.”

- “Build a customer portal where clients can sign in.”

- “Create a dashboard to track orders and inventory.”

- “Add a database to my app so it remembers what users enter.”

Preview your work as you build, publish it online, and connect your own domain. Come back to update an existing project through Claude or continue in Macaly’s visual editor.

Macaly provides the cloud development environment, database, and production hosting, so you can build and run your project without setting up your own servers.

Tools

- connect_domain
- create_app
- delete_file
- duplicate_app
- get_deployment
- get_logs
- get_project
- get_messages
- list_files
- list_media
- list_projects
- list_teams
- preview_app
- publish_app
- read_file
- run_project_command
- skill_info
- upload_file
- write_file
- edit_file

Only use plugins from developers you trust. Anthropic does not control which tools developers make available and cannot verify that they will work as intended or that they won’t change.

Other plugins

Supabase

Auto-connect

Manage databases, authentication, and storage

By Supabase

Lovable

Auto-connect

Build, iterate, inspect, and deploy Lovable apps

By Lovable

Vercel

Auto-connect

Analyze, debug, and manage projects and deployments

By Vercel

Cloudflare

Build websites and applications, and manage your Cloudflare account

By Cloudflare

Netlify

Create, deploy, manage, and secure websites on Netlify

By Netlify

Datadog

Auto-connect

Debug and resolve issues using Datadog telemetry

By Datadog
