MacOS-MCP

Lightweight MCP Server for macOS desktop interaction

MacOS-MCP is a lightweight, open-source Model Context Protocol (MCP) server that connects AI agents to macOS. It lets LLM agents launch apps, manage windows, interact with UI elements, automate the browser, capture desktop state, and run shell commands through native macOS accessibility and automation APIs.

**KEY FEATURES**

- **Native macOS Integration**: Interact with applications, windows, and UI elements through the macOS Accessibility API and Quartz event system.

- **Bring Your Own LLM/VLM**: Works with any language model and can optionally provide visual snapshots.

- **Rich Toolset for Desktop Automation**: Pre-built tools for application control, mouse and keyboard input, scrolling, shell commands, and desktop state capture.

- **Lightweight and Open Source**: A focused, MIT-licensed Python package that needs minimal setup.

**MINIMUM REQUIREMENTS**

- Python 3.11 or higher

- macOS 12 or higher

- Accessibility permissions granted to the terminal or application running the MCP server

- uv package manager

This MCP server uses uv to run the package in a managed Python environment.

To install uv:

`curl -LsSf https://astral.sh/uv/install.sh | sh`

For detailed installation instructions, [see the uv documentation](https://docs.astral.sh/uv/).
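
The version requirements above can be checked from a terminal before starting the server. This is a minimal sketch, assuming the interpreter is on `PATH` as `python3`; the helpers `version_ge` and `check` are hypothetical names introduced for illustration and are not part of MacOS-MCP.

```shell
# Hypothetical helper: succeeds when version $1 >= version $2.
# Only the major and minor components are compared.
version_ge() {
  a="$1.0"; b="$2.0"  # pad so that "12" parses as "12.0"
  a_major=${a%%.*}; a_rest=${a#*.}; a_minor=${a_rest%%.*}
  b_major=${b%%.*}; b_rest=${b#*.}; b_minor=${b_rest%%.*}
  [ "$a_major" -gt "$b_major" ] ||
    { [ "$a_major" -eq "$b_major" ] && [ "$a_minor" -ge "$b_minor" ]; }
}

# Hypothetical helper: check NAME FOUND_VERSION REQUIRED_VERSION
check() {
  if [ -n "$2" ] && version_ge "$2" "$3"; then
    echo "ok: $1 $2"
  else
    echo "missing: $1 >= $3 (found: ${2:-none})"
  fi
}

check macOS "$(sw_vers -productVersion 2>/dev/null)" 12

# Assumption: the Python interpreter is available as `python3`.
check Python "$(python3 -c 'import platform; print(platform.python_version())' 2>/dev/null)" 3.11

# No minimum uv version is listed, so only its presence is checked.
if command -v uv >/dev/null 2>&1; then
  echo "ok: $(uv --version)"
else
  echo "missing: uv"
fi
```

The components are compared as integers because a plain string comparison would rank 3.9 above 3.11. The script does not check Accessibility permissions; on macOS 13 and later, those are granted under System Settings > Privacy & Security > Accessibility.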

**TOOLS**

- App
- Shell
- Snapshot
- Click
- Type
- Scroll
- Move
- Shortcut
- Wait
- Scrape
- Notification
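
An MCP client discovers these tools and their input schemas with the protocol's `tools/list` request. The following is a minimal sketch of that exchange as it looks over the MCP stdio transport (newline-delimited JSON-RPC). The function name `mcp_list_tools`, the client name, and `<server-command>` are placeholders for illustration.

```shell
# Hypothetical helper: prints the JSON-RPC messages a client sends to list tools.
# $1 is the number of seconds to pause for the server to reply (default: 2).
mcp_list_tools() {
  delay="${1:-2}"

  # Open the session. The client name is a placeholder.
  printf '%s\n' '{"jsonrpc":"2.0","id":1,"method":"initialize","params":{"protocolVersion":"2025-11-25","capabilities":{},"clientInfo":{"name":"demo-client","version":"0.1.0"}}}'
  sleep "$delay"

  # Confirm initialization; notifications carry no id and get no reply.
  printf '%s\n' '{"jsonrpc":"2.0","method":"notifications/initialized"}'

  # Request the tool list, then keep the pipe open while the server answers.
  printf '%s\n' '{"jsonrpc":"2.0","id":2,"method":"tools/list"}'
  sleep "$delay"
}

# Replace <server-command> with the command that starts the server.
# mcp_list_tools 5 | <server-command>
```

The fixed pauses stand in for what a full client does, which is to read the `initialize` response before sending further requests.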

Only use plugins from developers you trust. Anthropic does not control which tools developers make available and cannot verify that they will work as intended or that they won’t change.
