Macrobond Assist

Spend your time on the analysis, not on finding the data

Macrobond Assist connects Claude to more than 290 million licensed macroeconomic time series, so you can discover, retrieve and analyze trusted data directly from AI workflows.

Describe what you want to investigate in plain language. Macrobond Assist finds the relevant data, shows you where it comes from, and charts it so you can check it is the right data before you use it.

Private by design.

Grounded in trusted macro intelligence.

Ready for institutional AI deployments.

Tools

  • fetch_all_vintages
  • fetch_entities
  • fetch_nth_release
  • fetch_observation_history
  • fetch_series
  • fetch_vintage_series
  • get_attribute_information
  • get_instructions
  • get_revision_info
  • list_attribute_values
  • search_entities
  • suggest_search_phrase
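
The minimal sketch below shows how three views of a revised series can differ. It does not call Macrobond Assist. The data layout, the values, the helper functions and the zero-based release numbering are made up for illustration.

```python
from datetime import date

# Toy values, not real Macrobond data.
# Layout: publication date -> {observation period: value as published then}.
VINTAGES = {
    date(2024, 4, 30): {"2024Q1": 1.0},
    date(2024, 7, 31): {"2024Q1": 1.2, "2024Q2": 0.5},
    date(2024, 10, 31): {"2024Q1": 1.3, "2024Q2": 0.7, "2024Q3": 0.9},
}


def vintage_as_of(vintages, as_of):
    """Hypothetical helper: the series as it was known on a given date."""
    known = [published for published in vintages if published <= as_of]
    return dict(vintages[max(known)]) if known else {}


def observation_history(vintages, period):
    """Hypothetical helper: each change to one observation, oldest first."""
    history = []
    for published in sorted(vintages):
        value = vintages[published].get(period)
        # Record the first publication and any later revision to the value.
        if value is not None and (not history or history[-1][1] != value):
            history.append((published, value))
    return history


def nth_release(vintages, n):
    """Hypothetical helper: release n per period (0 = first release)."""
    periods = sorted({p for snapshot in vintages.values() for p in snapshot})
    result = {}
    for period in periods:
        history = observation_history(vintages, period)
        # Skip periods that have not yet been revised n times.
        if n < len(history):
            result[period] = history[n][1]
    return result


print(vintage_as_of(VINTAGES, date(2024, 8, 15)))  # {'2024Q1': 1.2, '2024Q2': 0.5}
print(nth_release(VINTAGES, 0))  # {'2024Q1': 1.0, '2024Q2': 0.5, '2024Q3': 0.9}
```

In this toy model, a vintage fixes the date and shows what was known then, an observation history fixes the period and shows how it was revised, and an nth release fixes the revision count across all periods.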

Only use plugins from developers you trust. Anthropic does not control which tools developers make available and cannot verify that they will work as intended or that they won’t change.

Other plugins

  • Supabase (by Supabase, auto-connect): Manage databases, authentication, and storage
  • Cloudflare (by Cloudflare): Build websites and applications, and manage your Cloudflare account
  • Google Cloud BigQuery (by Google): Advanced analytical insights for agents
  • Notion (by Notion, auto-connect): Connect your Notion workspace to search, update, and power workflows across tools
  • Atlassian (by Atlassian, auto-connect): Search, read and update Jira, Confluence, Bitbucket, Loom and other Atlassian apps with your existing Atlassian permissions
  • Vercel (by Vercel, auto-connect): Analyze, debug, and manage projects and deployments