Magic Patterns

Discuss and iterate on Magic Patterns designs

Discuss and iterate on Magic Patterns designs directly from Claude. Magic Patterns is an AI agent that specializes in frontend design.

Tools

  • get_design
  • read_files
  • update_design

Only use plugins from developers you trust. Anthropic does not control which tools developers make available and cannot verify that they will work as intended or that they won’t change.

Other plugins

Canva

Auto-connect

Search, create, autofill, and export Canva designs

By Canva

Figma

Auto-connect

Generate diagrams and better code from Figma context

By Figma

Adobe

Design, combine, and edit with Adobe pro tools

By Adobe Inc.

vidIQ

Research and create content for YouTube, Instagram, and TikTok

By vidIQ

Miro

Access Miro boards and create new content on them

By Miro

HyperFrames by HeyGen

Edit videos and build motion effects, hooks, and captions with Claude

By HeyGen Technologies
