MagicSchool AI

Save teaching materials directly to your MagicSchool Resource Library

The MagicSchool Connector lets educators save teaching content directly to their MagicSchool Resource Library. Once your organization has enabled the connector, you can import classroom-ready materials such as lesson plans, activities, planning notes, and reusable instructional resources, then open and edit them later in MagicSchool.

The connector is import-only by design. It can save new content that you choose to send to MagicSchool, but it cannot read, search, retrieve, or export your existing MagicSchool documents, Resource Library items, chat history, student data, classroom data, connected school systems, or district knowledge. It also does not use Raina, MagicSchool tools, or MagicSchool AI providers to generate content.

Imported content is stored in your MagicSchool Resource Library under MagicSchool’s normal retention and privacy policies, just as if you had saved it manually in MagicSchool. Your organization controls whether this connector is available.

Example prompts

  • Save teaching content to MagicSchool: “Save this lesson plan to my MagicSchool Resource Library.”
  • Create reusable classroom resources: “Turn this activity into a MagicSchool resource I can edit and use later.”
  • Import planning materials: “Save these unit planning notes to MagicSchool so I can reuse them with my class.”

Tools

  • import_document_to_resource_library

Only use plugins from developers you trust. Anthropic does not control which tools developers make available and cannot verify that they will work as intended or that they won’t change.

Other plugins

Brisk Teaching

Turn your ideas into interactive student activities, standards-aligned materials, and teaching resources

Diffit

Quality, classroom-ready resources for anything

Oak National Academy

Free, national curriculum-aligned Oak teaching resources

Jotform

Create forms, surveys, and quizzes, and analyze submissions

OpenAlex

Search 250M+ research papers, citations and authors

Claude Academy

Search, read, and work through Claude Academy courses and tutorials
