MAIA

The geospatial research engine: get answers from the physical world, built as map and table datasets.

MAIA is the geospatial research engine for questions about places in the United States, in any field. Ask in plain language, and MAIA's agent researches your question and builds the answer as a project with a map and a table. A project can show:

  • which places or properties match your criteria
  • who owns them
  • what is near them
  • how many there are in an area
  • a list of them, with contacts or other details MAIA researches for each row

Data can include parcels, owners, zoning, buildings, contacts, businesses and points of interest, schools, roads, and land use. MAIA's agent can also find and add suitable public map layers.

Through this connector you can:

  • start a project for a county
  • send follow-up requests
  • answer MAIA's questions and approve larger steps during a run
  • check progress
  • review your projects' layers and views
  • save notes and reusable skills that MAIA uses in later projects

Each answer links to the full map and table in MAIA.

Tools

  • add_county_of_choice
  • approve_step
  • create_project
  • find_county
  • get_import
  • get_project
  • get_run
  • get_upload_link
  • import_rows
  • list_projects
  • list_skills
  • maia_guide
  • project_schema
  • query_project
  • respond
  • save_skill
  • save_to_maia_memory
  • search_docs
  • send_message
  • stop_run

Only use plugins from developers you trust. Anthropic does not control which tools developers make available and cannot verify that they will work as intended or that they won’t change.
