Mailchimp Skills – Automations.app

12 Mailchimp skills covering audience and consent, segmentation, email campaigns, automation flows, ecommerce, experiments, reporting, deliverability, and read-only Marketing API planning.

What’s included

  • mailchimp-ab-testing: Design a Mailchimp A/B or multivariate email experiment and interpret the result without overreacting to noisy opens or small samples.
  • mailchimp-account-audit: Audit a Mailchimp account from sanitized reports or user-provided settings and prioritize audience, campaign, deliverability, and automation fixes.
  • mailchimp-audience-architecture: Design Mailchimp audiences, tags, groups, and merge fields for a new setup or consolidation. Choose this for durable contact organization rather than a one-off target list.
  • mailchimp-automation-flows: Plan Mailchimp Marketing Automation Flows for welcome, onboarding, re-engagement, and lifecycle messages with clear timing, branches, and exit rules.
  • mailchimp-campaign-drafts: Draft Mailchimp newsletters, launches, or promotional emails with a subject line, preview text, body, and a send-ready review checklist. Does not send.
  • mailchimp-contact-import-qa: Prepare a Mailchimp contact import or cleanup from a sanitized CSV and validate field mappings, consent provenance, suppression records, duplicates, and safe defaults.
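
One way to picture what mailchimp-ab-testing means by not overreacting to small samples is a significance check before naming a winner. This is a minimal sketch, not the skill's own method or Mailchimp's: it assumes a two-sided, pooled two-proportion z-test on unique clicks, and the function name, the 0.05 significance level, the 10-event minimum, and all counts are hypothetical.

```python
from math import sqrt
from statistics import NormalDist


def compare_click_rates(clicks_a, sent_a, clicks_b, sent_b,
                        alpha=0.05, min_events=10):
    """Hypothetical helper: two-sided pooled z-test on two click rates."""
    # Assumption: the normal approximation is trusted only when each variant
    # has at least min_events clickers and min_events non-clickers.
    if min(clicks_a, sent_a - clicks_a, clicks_b, sent_b - clicks_b) < min_events:
        return "too few events"

    rate_a = clicks_a / sent_a
    rate_b = clicks_b / sent_b
    # Pooled click rate under the null hypothesis that both variants are equal.
    pooled = (clicks_a + clicks_b) / (sent_a + sent_b)
    std_err = sqrt(pooled * (1 - pooled) * (1 / sent_a + 1 / sent_b))
    z = (rate_b - rate_a) / std_err
    p_value = 2 * (1 - NormalDist().cdf(abs(z)))

    # Assumption: alpha = 0.05 is an illustrative cutoff, not a Mailchimp rule.
    if p_value >= alpha:
        return "no clear winner"
    return "B" if rate_b > rate_a else "A"


# Hypothetical counts: (clicks A, sent A, clicks B, sent B).
print(compare_click_rates(4, 100, 8, 100))        # too few events
print(compare_click_rates(100, 5000, 110, 5000))  # no clear winner
print(compare_click_rates(100, 5000, 150, 5000))  # B
```

The sketch compares clicks rather than opens because mail clients that prefetch tracking images can inflate open counts. In the first case B doubles A's click rate, yet there are too few clicks to support a decision.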
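
The checks named for mailchimp-contact-import-qa can be sketched as a pre-import pass over a CSV that holds back any doubtful row. This is an illustration under assumptions, not the skill's implementation: the column names email and consent_source, the function name, the reason labels, and the sample rows are all hypothetical, and nothing is sent to Mailchimp.

```python
import csv
import io

# Assumption: hypothetical column names for a sanitized export.
REQUIRED_COLUMNS = {"email", "consent_source"}


def review_import(csv_text, suppressed):
    """Hypothetical helper: split rows into accepted emails and held rows."""
    suppressed = {address.strip().lower() for address in suppressed}
    reader = csv.DictReader(io.StringIO(csv_text))

    # Field mapping check: stop early if a required column is absent.
    missing = REQUIRED_COLUMNS - set(reader.fieldnames or [])
    if missing:
        raise ValueError(f"missing columns: {sorted(missing)}")

    seen, accepted, held = set(), [], []
    for row in reader:
        # Normalize so case and stray spaces do not hide duplicates.
        email = (row["email"] or "").strip().lower()
        if "@" not in email:  # Deliberately loose syntax check.
            held.append((email, "invalid email"))
        elif email in suppressed:
            held.append((email, "suppressed"))
        elif not (row["consent_source"] or "").strip():
            # Safe default: a row without recorded consent is not imported.
            held.append((email, "no consent source"))
        elif email in seen:
            held.append((email, "duplicate"))
        else:
            seen.add(email)
            accepted.append(email)
    return accepted, held


SAMPLE = (
    "email,consent_source\n"
    "ana@example.com,signup form\n"
    "ANA@example.com,signup form\n"
    "bo@example.com,\n"
    "cy@example.com,checkout\n"
)
accepted, held = review_import(SAMPLE, suppressed=["cy@example.com"])
print(accepted)  # ['ana@example.com']
```

Held rows keep a reason instead of being dropped silently, so a person can review each one before the import.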

Small Business

Pre-built workflows to help you run and grow your small business. Supports most of the tools you already use. You approve every step that touches money or customers. Install it, then ask Claude to help you get onboarded.

Gmail

Draft replies, summarize threads, and search your inbox

Microsoft 365

Access SharePoint, OneDrive, Outlook, and Teams directly in Claude

Slack

Auto-connect

Send messages, create canvases, and fetch Slack data

Notion

Auto-connect

Connect your Notion workspace to search, update, and power workflows across tools

Supabase

Auto-connect

Manage databases, authentication, and storage
