MailerLite

Turn Claude into your email marketing assistant

Connect Claude to MailerLite to create your own email assistant. Use it to build emails, analyze campaign performance, manage subscribers, and more, all with natural language prompts.

Tools

  • add_subscriber
  • get_subscriber
  • update_subscriber
  • list_subscribers
  • get_subscriber_activity
  • get_subscriber_count
  • delete_subscriber
  • forget_subscriber
  • get_single_import
  • create_campaign
  • get_campaign
  • list_campaigns
  • update_campaign
  • delete_campaign
  • schedule_campaign
  • cancel_campaign
  • get_campaign_subscribers
  • list_groups
  • create_group
  • update_group
  • delete_group
  • get_group_subscribers
  • assign_subscriber_to_group
  • unassign_subscriber_from_group

Only use plugins from developers you trust. Anthropic does not control which tools developers make available and cannot verify that they will work as intended or that they won’t change.
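
Because tools can change, one way to notice is to fingerprint the definitions you reviewed and compare them against what is offered later. This is a rough sketch, assuming each tool definition is available as a JSON-serializable dictionary. The fingerprint and diff_tools helpers and the description text are hypothetical; only the tool names come from this page.

```python
import hashlib
import json


def fingerprint(definition):
    """Hypothetical helper: hash a definition, ignoring key order."""
    canonical = json.dumps(definition, sort_keys=True)
    return hashlib.sha256(canonical.encode("utf-8")).hexdigest()


def diff_tools(reviewed, current):
    """Hypothetical helper: compare two {tool name: definition} mappings."""
    shared = reviewed.keys() & current.keys()
    return {
        "added": sorted(current.keys() - reviewed.keys()),
        "removed": sorted(reviewed.keys() - current.keys()),
        "changed": sorted(
            name
            for name in shared
            if fingerprint(reviewed[name]) != fingerprint(current[name])
        ),
    }


# Assumption: these descriptions are made up for illustration.
reviewed = {
    "get_subscriber": {"description": "Fetch one subscriber"},
    "list_groups": {"description": "List groups"},
}
current = {
    "get_subscriber": {"description": "Fetch one subscriber and their groups"},
    "list_groups": {"description": "List groups"},
    "delete_group": {"description": "Delete a group"},
}

report = diff_tools(reviewed, current)
print(report)
```

A check like this only catches changes to the published definitions, not changes in what a tool does behind an unchanged definition.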
