Mailopoly

Mailopoly connects all your email accounts at once (Gmail, Outlook, Yahoo, iCloud and any IMAP mailbox) and gives your AI assistant access to every one of them through a single connection. If you add business channels to your plan, that connection also covers your Slack, Teams, WhatsApp, Instagram, Messenger, TikTok and X messages. It is also where your agents meet: through the Mailopoly Switchboard, an assistant can message you in your inbox and on your phone, ask a question and wait for the answer, and hand

What’s included

  • Mailopoly: Connects to fastapi.prod.aws.mailopoly.com

  • connect-mailopoly: Sign in to Mailopoly so its email tools work. Use when the user asks to connect, sign in to, log in to or set up Mailopoly, or asks about their email, inbox, tasks, bills or messages and no Mailopoly…

ClickUp

Auto-connect

Project management and collaboration for teams and agents

Small Business

Pre-built small business workflows to help you run and grow your business. Supports a majority of the tools you already use. You approve every step that touches money or customers. Install and then ask Claude to help you get onboarded.

Gmail

Draft replies, summarize threads, and search your inbox

Microsoft 365

Access SharePoint, OneDrive, Outlook, and Teams directly in Claude

Slack

Auto-connect

Send messages, create canvases, and fetch Slack data

Atlassian

Auto-connect

Search, read and update Jira, Confluence, Bitbucket, Loom and other Atlassian apps with your existing Atlassian permissions.
