MailProbe

Verify email addresses in real time from your assistant: check deliverability, flag disposable and role addresses, and fix typos. Nothing is sent to the address. Hosted in the EU.
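
To make the role, disposable, and typo checks concrete, here is a minimal offline sketch. It is not MailProbe's method or API: the function `classify`, its result fields, the three lookup lists, and the 0.8 similarity cutoff are all hypothetical. Deliverability is left out because it cannot be judged from the address text alone.

```python
import difflib

# Hypothetical sample lists; a real service would use much larger ones.
ROLE_LOCAL_PARTS = {"admin", "info", "sales", "support"}
DISPOSABLE_DOMAINS = {"throwaway.example"}
COMMON_DOMAINS = ["gmail.com", "outlook.com", "yahoo.com"]


def classify(address):
    """Hypothetical helper: flag an address using only its text."""
    # Split on the last "@" after trimming and lowercasing.
    local, sep, domain = address.strip().lower().rpartition("@")
    if not sep or not local or "." not in domain:
        return {"well_formed": False}

    # Suggest a fix when the domain closely resembles a common one.
    suggestion = None
    if domain not in COMMON_DOMAINS:
        # Assumed cutoff: 0.8 similarity counts as a likely typo.
        close = difflib.get_close_matches(domain, COMMON_DOMAINS, n=1, cutoff=0.8)
        if close:
            suggestion = f"{local}@{close[0]}"

    return {
        "well_formed": True,
        "role": local in ROLE_LOCAL_PARTS,
        "disposable": domain in DISPOSABLE_DOMAINS,
        "suggestion": suggestion,
    }


print(classify("jane@gmial.com"))
```

The sketch returns a suggestion rather than rewriting the address, since a domain that resembles a common one may still be legitimate.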

What’s included

  • Mailprobe: Connects to api.mailprobe.dev

  • mailprobe: Verify email addresses with the MailProbe tools. Use when the user asks whether an email address exists or can receive mail, wants a mailing list, a file of contacts or sign-up addresses cleaned befor…

Small Business

Pre-built workflows to help you run and grow your small business. Supports most of the tools you already use. You approve every step that touches money or customers. Install it, then ask Claude to help you get onboarded.

Gmail

Draft replies, summarize threads, and search your inbox

Microsoft 365

Access SharePoint, OneDrive, Outlook, and Teams directly in Claude

Slack

Auto-connect

Send messages, create canvases, and fetch Slack data

Shopify

Build, manage, and analyze your Shopify store

HubSpot

Auto-connect

CRM context for every answer, insight, and action
