Mailtrap

Send emails and manage templates using Mailtrap

**[Mailtrap.io](https://mailtrap.io)** is an email platform that helps developers and teams test, debug, and deliver emails safely. It offers two services: a sandbox for email testing and an API for email delivery.

This MCP (Model Context Protocol) server lets AI assistants:

- **Send emails** via Mailtrap's delivery API

- **Test emails** using Mailtrap's sandbox environment

- **Manage email templates** (create, update, delete, list)
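
An assistant uses these abilities by sending MCP `tools/call` requests, which are JSON-RPC 2.0 messages. Here is a minimal sketch of how a client might choose between real delivery (`send-email`) and sandbox testing (`send-sandbox-email`). The helper `build_send_request` is for illustration; the server's `tools/list` response gives the actual input schema.

```python
import json


def build_send_request(request_id: int, arguments: dict, sandbox: bool = True) -> str:
    """Hypothetical helper: serialize an MCP tools/call request as JSON."""
    # Pick the sandbox tool unless real delivery is explicitly requested.
    tool = "send-sandbox-email" if sandbox else "send-email"
    return json.dumps({
        "jsonrpc": "2.0",
        "id": request_id,
        "method": "tools/call",
        "params": {"name": tool, "arguments": arguments},
    })


# Fill in the arguments from the tool's input schema in the tools/list response.
message = {
    "<argument-name>": "<value>",
}

test_request = build_send_request(1, message)
live_request = build_send_request(2, message, sandbox=False)
print(test_request)
print(live_request)
```

Defaulting to the sandbox means a forgotten flag produces a test message rather than a real email.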

Tools

- `send-email`
- `create-template`
- `list-templates`
- `update-template`
- `delete-template`
- `send-sandbox-email`
- `get-sandbox-messages`
- `show-sandbox-email-message`
- `list-sandbox-projects`
- `create-sandbox-project`
- `delete-sandbox-project`
- `create-sandbox-inbox`
- `get-sandbox-inbox`
- `update-sandbox-inbox`
- `delete-sandbox-inbox`
- `clean-sandbox-inbox`
- `get-sending-stats`
- `list-email-logs`
- `get-email-log-message`
- `list-sending-domains`
- `get-sending-domain`
- `create-sending-domain`
- `delete-sending-domain`

Only use plugins from developers you trust. Anthropic does not control which tools developers make available and cannot verify that they will work as intended or that they won’t change.
