Make

Turn recurring work you spot in Claude into Make automations and AI Agents that keep running in the cloud. Build, run, and manage them from Claude Chat, Cowork, or Claude Code, and connect them to the apps and data they need. Everything appears in Make's visual landscape, so you can inspect and change it at any time.

Other plugins

Frontend Design

Frontend design skill for UI/UX implementation.

Superpowers

Core skills library for Claude Code: TDD, debugging, collaboration patterns, and proven techniques.

Code Review

Automated code review for pull requests, using multiple specialized agents and confidence-based scoring.
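
As a rough picture of what confidence-based scoring across several agents could look like, here is a minimal sketch, not the plugin's actual logic. The 0 to 100 scale and the default threshold of 80 are the plugin's own. The Finding type, the rule of keeping one finding per location, and the sample data are all hypothetical.

```python
from dataclasses import dataclass


@dataclass(frozen=True)
class Finding:
    """Hypothetical record of one issue reported by one review agent."""
    agent: str
    file: str
    line: int
    message: str
    confidence: int  # scale: 0 to 100


def filter_findings(findings, threshold=80):
    """Drop low-confidence findings and keep the strongest one per location."""
    best = {}
    for finding in findings:
        if finding.confidence < threshold:  # the plugin's default threshold is 80
            continue
        key = (finding.file, finding.line)
        if key not in best or finding.confidence > best[key].confidence:
            best[key] = finding
    # Report the most confident findings first.
    return sorted(best.values(), key=lambda f: f.confidence, reverse=True)


# Hypothetical sample data from three agents.
findings = [
    Finding("bugs", "app.py", 10, "possible None dereference", 85),
    Finding("security", "app.py", 10, "unvalidated input", 92),
    Finding("style", "util.py", 3, "long function", 40),
]
kept = filter_findings(findings)
for finding in kept:
    print(finding.agent, finding.file, finding.line, finding.confidence)
```

A higher threshold means fewer false alarms but a greater chance of hiding a real issue.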

Context7

Upstash Context7 MCP server for up-to-date documentation lookup. Connects to Context7's hosted remote MCP server (https://mcp.context7.com/mcp) to pull version-specific documentation and code examples directly from source repositories into your LLM context. No local Node.js or npx is required. Authenticate with Context7 when prompted.
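
To show why a hosted server needs no local runtime, this minimal sketch builds a client config entry that holds only a URL and no command to launch. The URL comes from the description; the mcpServers/type/url layout, the server name "context7", and the helper add_remote_server are assumptions, so check them against your MCP client's documentation.

```python
import json


def add_remote_server(config, name, url):
    """Hypothetical helper: return a copy of config with a remote MCP server added."""
    # Assumed layout: {"mcpServers": {name: {"type": "http", "url": ...}}}
    servers = dict(config.get("mcpServers", {}))
    servers[name] = {"type": "http", "url": url}
    return {**config, "mcpServers": servers}


# "context7" is an arbitrary local name chosen for this example.
config = add_remote_server({}, "context7", "https://mcp.context7.com/mcp")
print(json.dumps(config, indent=2))
```

The entry carries no credentials, on the assumption that authentication happens when Context7 prompts for it.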

Code Simplifier

Agent that simplifies and refines code for clarity, consistency, and maintainability while preserving functionality.
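
The kind of behavior-preserving change described here might look like this before-and-after pair. It is a hand-written illustration, not output from the agent; the function names and sample data are hypothetical, and it assumes "active" is always a bool and "name" is always a string.

```python
def active_names_before(users):
    """Hypothetical original: nested conditionals and a manual accumulator."""
    result = []
    for user in users:
        if user["active"] == True:
            if user["name"] != "":
                result.append(user["name"])
    return result


def active_names_after(users):
    """Simplified version; equivalent if "active" is a bool and "name" a str."""
    return [user["name"] for user in users if user["active"] and user["name"]]


# Hypothetical sample data covering each branch.
users = [
    {"name": "Ada", "active": True},
    {"name": "", "active": True},
    {"name": "Linus", "active": False},
]
print(active_names_before(users) == active_names_after(users))  # True
```

Running both versions on the same inputs is a quick way to check that a simplification kept the behavior intact.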

Playwright

Browser automation and end-to-end testing MCP server by Microsoft. Lets Claude interact with web pages, take screenshots, fill forms, click elements, and run automated browser testing workflows.
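
One way an MCP client could be pointed at a browser automation server is to launch it as a local process. This minimal sketch builds such a config entry; the mcpServers/command/args layout, the npx launcher, the package name @playwright/mcp, and the helper local_server are assumptions not stated in the description, so verify them before use.

```python
import json


def local_server(command, *args):
    """Hypothetical helper: describe an MCP server the client starts locally."""
    # Assumed layout: the client runs `command` with `args`.
    return {"command": command, "args": list(args)}


# Assumption: the server is published as @playwright/mcp and run through npx.
config = {
    "mcpServers": {
        "playwright": local_server("npx", "@playwright/mcp@latest"),
    }
}
print(json.dumps(config, indent=2))
```

Under these assumptions the machine needs Node.js, because npx fetches and starts the server. Pinning a version in place of @latest would make test runs more repeatable.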