Make

Build Make automations and AI Agents from Claude

Turn recurring work you spot in Claude into Make automations and AI Agents that keep running in the cloud, connected to the apps and data they need. Build, run, and manage them from Claude Chat, Cowork, or Claude Code without switching tools. Everything you build stays visible in Make's visual landscape, so you can inspect and change it at any time.

Tools

  • scenarios_list
  • scenarios_get
  • scenarios_create
  • scenarios_update
  • scenarios_delete
  • scenarios_activate
  • scenarios_deactivate
  • scenarios_run
  • scenarios_interface
  • scenarios_set_interface
  • connections_list
  • connections_get
  • data-stores_list
  • data-stores_get
  • data-stores_create
  • data-stores_update
  • data-stores_delete
  • data-store-records_list
  • data-store-records_create
  • data-store-records_update
  • data-store-records_replace
  • data-store-records_delete
  • teams_list
  • teams_get
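
The tool names above appear to follow a resource_action pattern, which makes it easier to see what each group of tools can touch. The following is a minimal sketch that groups the names by the text before the first underscore and finds the groups that have only "list" and "get" tools. The helpers group_by_resource and list_get_only_resources are hypothetical and are not part of the plugin.

```python
from collections import defaultdict

# Tool names copied from the listing.
TOOLS = [
    "scenarios_list", "scenarios_get", "scenarios_create",
    "scenarios_update", "scenarios_delete", "scenarios_activate",
    "scenarios_deactivate", "scenarios_run", "scenarios_interface",
    "scenarios_set_interface",
    "connections_list", "connections_get",
    "data-stores_list", "data-stores_get", "data-stores_create",
    "data-stores_update", "data-stores_delete",
    "data-store-records_list", "data-store-records_create",
    "data-store-records_update", "data-store-records_replace",
    "data-store-records_delete",
    "teams_list", "teams_get",
]

LIST_GET_ACTIONS = {"list", "get"}


def group_by_resource(tools: list[str]) -> dict[str, list[str]]:
    """Hypothetical helper: map each resource to its actions."""
    grouped: defaultdict[str, list[str]] = defaultdict(list)
    for name in tools:
        # Split at the first underscore,
        # so "scenarios_set_interface" yields the action "set_interface".
        resource, _, action = name.partition("_")
        grouped[resource].append(action)
    return dict(grouped)


def list_get_only_resources(grouped: dict[str, list[str]]) -> list[str]:
    """Hypothetical helper: resources whose actions are all in LIST_GET_ACTIONS."""
    return [
        resource
        for resource, actions in grouped.items()
        if set(actions) <= LIST_GET_ACTIONS
    ]


grouped = group_by_resource(TOOLS)
print(list_get_only_resources(grouped))  # ['connections', 'teams']
```

In this listing, connections and teams have only list and get tools, while scenarios, data stores, and data store records also have tools named create, update, and delete.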

Only use plugins from developers you trust. Anthropic does not control which tools developers make available and cannot verify that they will work as intended or that they won’t change.

Supabase

Auto-connect

Manage databases, authentication, and storage

By Supabase

Lovable

Auto-connect

Build, iterate, inspect, and deploy Lovable apps

By Lovable

Notion

Auto-connect

Connect your Notion workspace to search, update, and power workflows across tools

By Notion

Vercel

Auto-connect

Analyze, debug, and manage projects and deployments

By Vercel

Small Business

Pre-built workflows to help you run and grow your small business. Supports most of the tools you already use. You approve every step that touches money or customers. Install it, then ask Claude to help you get onboarded.

Skills · anthropics/knowledge-work-plugins

Zapier

Automate workflows across 10k+ apps. Run one-off actions or build automations with triggers and actions for Facebook Lead Ads, Typeform, LinkedIn, Instagram, YouTube, Google Ads, Telegram, and webhooks.

By Zapier
