MakeBox for Etsy

Etsy SEO, listing creation, keyword research, and shop management for Etsy sellers. After installing, sign in to MakeBox once (in Codex: Settings, Plugins, MCPs, makebox, Authenticate). You connect your Etsy shop inside MakeBox itself, never through this plugin.

Other plugins

Frontend Design

Frontend design skill for UI/UX implementation.

Superpowers

Core skills library for Claude Code: test-driven development (TDD), debugging, collaboration patterns, and proven techniques.

Code Review

Automated code review for pull requests, using multiple specialized agents and confidence-based scoring.
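
This is only a minimal sketch of one way confidence-based scoring across several agents could be done: merge duplicate findings, then keep those at or above a cutoff. The 0 to 100 scale and the default threshold of 80 are the plugin's own. The Finding type, the select_findings function, the agent names, and the merging of duplicates are all hypothetical, not the plugin's actual design.

```python
from dataclasses import dataclass


# Hypothetical record for one issue reported by one review agent.
@dataclass(frozen=True)
class Finding:
    agent: str
    location: str
    message: str
    confidence: int  # scale: 0 to 100


def select_findings(findings, threshold=80):
    """Deduplicate findings and keep the confident ones (default threshold: 80)."""
    best = {}
    for finding in findings:
        # Treat the same message at the same location as a single issue.
        key = (finding.location, finding.message)
        if key not in best or finding.confidence > best[key].confidence:
            best[key] = finding
    kept = [f for f in best.values() if f.confidence >= threshold]
    # Highest-confidence issues come first.
    return sorted(kept, key=lambda f: f.confidence, reverse=True)


# Hypothetical output from three agents reviewing the same pull request.
reports = [
    Finding("bugs", "app.py:10", "possible None dereference", 90),
    Finding("style", "app.py:22", "line too long", 40),
    Finding("history", "app.py:10", "possible None dereference", 85),
]

selected = select_findings(reports)
for f in selected:
    print(f.location, f.message, f.confidence)
```

In a scheme like this, raising the threshold trades coverage for fewer false positives in the review.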

Context7

Upstash Context7 MCP server for up-to-date documentation lookup. Connects to Context7's hosted remote MCP server (https://mcp.context7.com/mcp) to pull version-specific documentation and code examples directly from source repositories into your LLM context. No local Node.js or npx is required. Authenticate with Context7 when prompted.
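
To show what a hosted remote server looks like from the client side, here is a minimal sketch that builds a JSON server entry for it. Only the URL comes from the listing; the mcpServers layout, the "type" and "url" keys, and the entry name "context7" are assumptions, and the exact schema may differ between clients.

```python
import json

# Assumed client config layout; check your MCP client's documentation.
config = {
    "mcpServers": {
        # "context7" is an illustrative entry name.
        "context7": {
            "type": "http",  # assumed key and value for a remote transport
            "url": "https://mcp.context7.com/mcp",  # URL from the listing
        }
    }
}

# Serialize the entry so it can be pasted into a config file.
config_json = json.dumps(config, indent=2)
print(config_json)
```

The entry holds a URL and no launch command, which is consistent with needing no local Node.js or npx.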

Code Simplifier

Agent that simplifies and refines code for clarity, consistency, and maintainability while preserving its functionality.

Playwright

Browser automation and end-to-end testing MCP server by Microsoft. Lets Claude interact with web pages, take screenshots, fill forms, click elements, and run automated browser tests.
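
As a rough illustration of how a client might register this server, the sketch builds a JSON entry for a locally launched process. The listing gives no launch details, so the mcpServers layout, the "command" and "args" keys, the entry name "playwright", and the npx package name are all assumptions to verify against the Playwright MCP documentation.

```python
import json

# Assumed client config layout for a server started as a local process.
config = {
    "mcpServers": {
        # "playwright" is an illustrative entry name.
        "playwright": {
            "command": "npx",  # assumption: launched through npx
            "args": ["@playwright/mcp@latest"],  # assumed package name
        }
    }
}

# Serialize the entry so it can be pasted into a config file.
config_json = json.dumps(config, indent=2)
print(config_json)
```

Under these assumptions the client starts the server itself, so Node.js would need to be installed locally.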