MakeBox for GoHighLevel

Connect GoHighLevel CRM to Claude: work with contacts, conversations, SMS, appointments, pipelines and supported workflows through MakeBox MCP.

What’s included

  • Makebox Ghl: Connects to mcp.makebox.ai

  • makebox-ghl: Set up and use the MakeBox GoHighLevel MCP connection; identify the selected location, subscription and relevant CRM task before using live tools.
  • makebox-ghl-agency: Inspect authorized agency-level resources and switch among permitted GoHighLevel locations.
  • makebox-ghl-ai-agents: Inspect available GoHighLevel AI agents and knowledge-base resources in an authorized location.
  • makebox-ghl-api: Find a GoHighLevel capability in the MakeBox MCP catalog and select a registered tool with its current schema and restrictions.
  • makebox-ghl-calendar-sales: Review GoHighLevel calendars, appointments, sales opportunities and pipelines in an authorized location.
  • makebox-ghl-commerce-finance: Review GoHighLevel products, invoices, payments and commerce information in an authorized workspace.

  • makebox-crm-operator: Investigate or operate an authorized GoHighLevel location using MakeBox MCP and the relevant bundled skills.
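
The lookup that makebox-ghl-api describes (find a capability, then check the tool's schema before using it) can be sketched roughly as follows. This is a minimal illustration, not MakeBox's implementation. It assumes catalog entries shaped like MCP tool definitions (name, description, inputSchema) and a simple keyword match. The tool names, parameters and helper functions are all hypothetical.

```python
# Hypothetical catalog: tool names and parameters are invented for illustration
# and are not taken from the real MakeBox MCP catalog.
CATALOG = [
    {
        "name": "list_appointments",
        "description": "List appointments on a calendar",
        "inputSchema": {"type": "object", "required": ["locationId", "calendarId"]},
    },
    {
        "name": "search_contacts",
        "description": "Search contacts in a location",
        "inputSchema": {"type": "object", "required": ["locationId"]},
    },
]


def find_tools(catalog, keyword):
    """Hypothetical helper: return tools whose name or description contains keyword."""
    needle = keyword.lower()
    return [
        tool
        for tool in catalog
        if needle in tool["name"].lower()
        or needle in tool.get("description", "").lower()
    ]


def missing_arguments(tool, arguments):
    """Hypothetical helper: list required schema fields absent from arguments."""
    required = tool["inputSchema"].get("required", [])
    return [field for field in required if field not in arguments]


# Find the capability, then check the planned call against its schema.
matches = find_tools(CATALOG, "appointment")
missing = missing_arguments(matches[0], {"locationId": "example-location"})
print(missing)  # ['calendarId']
```

Reading the required fields from the catalog at lookup time, rather than hard-coding them, keeps the check aligned with the tool's current schema. The sketch only tests for missing fields; it does not validate types or enforce tool restrictions.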

Other plugins

Small Business

Pre-built workflows to help you run and grow your small business. Supports most of the tools you already use. You approve every step that touches money or customers. Install it, then ask Claude to help you get onboarded.

HubSpot

Auto-connect

CRM context for every answer, insight, and action

monday.com

Auto-connect

monday.com project management & CRM for projects, tasks, portfolios, boards, workflows, milestones, dependencies, forms, dashboards, cross-project portfolio status, and critical paths.

Microsoft 365

Access SharePoint, OneDrive, Outlook, and Teams directly in Claude

ClickUp

Auto-connect

Project management & collaboration for teams & agents

Wispr Flow

Auto-connect

Your meetings, notes, and tasks from Wispr Flow, now available as native context for Claude.
