MakeBox for Pinterest

Create, publish and schedule Pinterest Pins from Claude: image, carousel and video Pins with SEO titles, descriptions and alt text; boards and sections; a content calendar; analytics and trends; and a visual workspace in the chat. You approve every Pin.

What’s included

  • Makebox Pinterest: Connects to pin.makebox.ai

  • connect-pinterest: Check the MakeBox for Pinterest account, connect or disconnect Pinterest accounts, and explain plans, monthly Pin allowance and errors.
  • create-pin: Write and publish one Pinterest Pin (image, carousel or video) from the user's facts and media, show it for approval, then publish now or schedule it through MakeBox for Pinterest. Also prepares copy-…
  • manage-boards: Review and organize the user's Pinterest boards, sections and existing Pins with MakeBox for Pinterest - list, create, rename, edit Pin text, move or delete, always with the user's approval for change…
  • pinterest-insights: Read Pinterest analytics, top Pins and trends through MakeBox for Pinterest and explain them plainly, without forecasts or promised results.
  • pinterest-workspace: Open the MakeBox for Pinterest panel beside the chat to create Pins with file upload and review the queue, boards, journal and analytics, when the client supports MCP Apps.
  • plan-pin-schedule: Plan a Pinterest content calendar across days and boards, schedule each approved Pin with MakeBox for Pinterest, and manage the queue (move, cancel, review results).

  • makebox-pinterest-manager: Pinterest content manager for the user's own accounts - writes Pins from real facts, plans calendars, publishes and schedules each approved Pin, organizes boards and reads analytics through MakeBox fo…