MakeBox Telegram Bot MCP

Connect Telegram bots to Claude for safe drafting and publishing. Start at tg.makebox.ai to set up your bot and plan.

  • Developer tier: Verified. Verified plugins come from developers whose identity Anthropic has verified.
  • Made by MakeBox AI

What’s included

  • Makebox Telegram: Connects to tg.makebox.ai

  • telegram-bot-publishing: Set up and manage a Telegram bot through MakeBox: connect the workspace, inspect allowed destinations, prepare drafts, and publish only after owner approval.

  • telegram-publishing-specialist: Assist with authorized Telegram bot content, reviewing drafts and destinations before an owner-approved publication.
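
The publishing flow above (check the destination, prepare a draft, publish only after owner approval) can be sketched as a simple approval gate. This is a minimal in-memory sketch, not MakeBox's implementation or API: the names Draft, Workspace, prepare_draft, approve, and publish, the channel "@example_channel", and the one-approval-per-publish rule are all hypothetical.

```python
from __future__ import annotations

from dataclasses import dataclass, field


@dataclass(frozen=True)
class Draft:
    """Hypothetical draft. Frozen, so changing the text means a new draft."""
    destination: str
    text: str


@dataclass
class Workspace:
    """Hypothetical workspace; not a MakeBox or Telegram type."""
    allowed_destinations: set[str]
    approved: set[Draft] = field(default_factory=set)
    published: list[Draft] = field(default_factory=list)

    def prepare_draft(self, destination: str, text: str) -> Draft:
        # Reject destinations that are not on the allowlist.
        if destination not in self.allowed_destinations:
            raise PermissionError(f"destination not allowed: {destination}")
        return Draft(destination, text)

    def approve(self, draft: Draft) -> None:
        # Stands in for the owner's sign-off on this exact destination and text.
        self.approved.add(draft)

    def publish(self, draft: Draft) -> None:
        # Re-check the allowlist in case it changed after drafting.
        if draft.destination not in self.allowed_destinations:
            raise PermissionError(f"destination not allowed: {draft.destination}")
        if draft not in self.approved:
            raise PermissionError("owner approval required")
        # Assumption: each approval covers a single publish.
        self.approved.remove(draft)
        # Record the draft here instead of sending it to Telegram.
        self.published.append(draft)


workspace = Workspace(allowed_destinations={"@example_channel"})  # hypothetical channel
draft = workspace.prepare_draft("@example_channel", "Launch update")
workspace.approve(draft)
workspace.publish(draft)
```

Because approval is tied to the exact destination and text in this sketch, an edited draft has to be approved again before it can go out.
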

Other plugins

Gmail

Draft replies, summarize threads, and search your inbox

Microsoft 365

Access SharePoint, OneDrive, Outlook, and Teams directly in Claude

Slack

Auto-connect

Send messages, create canvases, and fetch Slack data

ClickUp

Auto-connect

Project management and collaboration for teams and agents

Small Business

Pre-built workflows to help you run and grow your small business. Supports most of the tools you already use. You approve every step that touches money or customers. Install it, then ask Claude to help you get onboarded.

Marketing

Create content, plan campaigns, and analyze performance across marketing channels. Maintain brand voice consistency, track competitors, and report on what's working.
