Malwarebytes

Check links, phone numbers, and emails for scams

Check links, emails, phone numbers, and domains against Malwarebytes threat intelligence directly from Claude. Before you click, call, or reply, get instant scam verdicts, domain ownership details, and risk levels for unknown callers, shortened URLs, and suspicious messages. Report suspicious indicators back to Malwarebytes to help protect others.

Tools

  • reputation-check_link
  • reputation-check_phone
  • reputation-check_email
  • reputation-whois
  • reputation-report
  • reputation-scan_all
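
The tools above appear to split by indicator type. Here is a minimal sketch of how an indicator could be matched to a tool, assuming each tool handles what its name suggests. Only the tool names come from this listing; the pick_tool helper, the patterns, and the mapping are hypothetical and are not how the plugin or Claude is documented to choose a tool. The sketch makes no tool calls, since tool parameters are not listed here.

```python
import re

# ASSUMPTION: deliberately loose, illustrative patterns, not Malwarebytes' rules.
EMAIL = re.compile(r"[^@\s]+@[^@\s]+\.[^@\s]+")
PHONE = re.compile(r"\+?[\d\s().-]{7,}")
DOMAIN = re.compile(r"(?:[a-z0-9-]+\.)+[a-z]{2,}", re.IGNORECASE)


def pick_tool(indicator: str) -> str:
    """Hypothetical helper: guess which listed tool fits an indicator."""
    text = indicator.strip()
    # ASSUMPTION: the mapping below is inferred from the tool names alone.
    if text.lower().startswith(("http://", "https://")):
        return "reputation-check_link"
    if EMAIL.fullmatch(text):
        return "reputation-check_email"
    if PHONE.fullmatch(text):
        return "reputation-check_phone"
    if DOMAIN.fullmatch(text):
        return "reputation-whois"  # bare domain: ownership lookup
    raise ValueError(f"No pattern matches {indicator!r}")


if __name__ == "__main__":
    for sample in ("https://example.com/login", "+1 555-0100", "example.com"):
        print(sample, "->", pick_tool(sample))
```

The sketch leaves out reputation-report because reporting sends an indicator that already looks suspicious back to Malwarebytes.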

Only use plugins from developers you trust. Anthropic does not control which tools developers make available and cannot verify that they will work as intended or that they won’t change.

Google Calendar

Manage your schedule and coordinate meetings effortlessly

By Google

Google Drive

Search, read, and upload files instantly

By Google

Microsoft 365

Access SharePoint, OneDrive, Outlook, and Teams directly in Claude

By Anthropic

monday.com

Project management and CRM covering projects, tasks, portfolios, boards, workflows, milestones, dependencies, forms, dashboards, cross-project portfolio status, and critical paths

By monday.com

Zoom for Claude

Search, recap, and act on your Zoom meetings

By Zoom

ElevenLabs

Manage your ElevenAgents voice agents in your chat

By ElevenLabs
