Manatal

Your AI recruiting assistant, inside Manatal

Bring Manatal into Claude. Search for and add candidates, create and review jobs, and match candidates to open roles, all in plain language. With your recruiting data at hand, you can move faster on the decisions that matter, from shortlisting candidates to preparing for meetings to reviewing your pipeline.

Tools

  • add_candidate_education
  • add_candidate_experience
  • add_candidate_note
  • add_candidate_to_job
  • add_contact_note
  • add_job_note
  • add_organization_note
  • create_candidate
  • create_employer
  • create_job
  • create_organization
  • create_position
  • create_school
  • get_candidate
  • get_job
  • get_match
  • list_candidate_educations
  • list_candidate_experiences
  • list_candidate_notes
  • list_candidate_tags
  • list_contact_notes
  • list_industries
  • list_job_notes
  • list_match_stages

Only use plugins from developers you trust. Anthropic does not control which tools developers make available and cannot verify that they will work as intended or that they won’t change.

Gusto

Query and analyze your Gusto data

By Gusto

Ashby

Search, analyze, and act on your recruiting data

By Ashby

Lattice

Lattice, wherever you work.

By Lattice

BambooHR

Look up employees, check time off, run reports, and manage goals and hiring

By BambooHR LLC

Deel

Manage your global workforce, right in Claude.

By Deel

Metaview

The AI platform for recruiting.

By Metaview
