Mantic

Explore judgemental forecasts

Mantic helps users find forecasting questions, inspect probabilistic forecasts and their reasoning, explore curated dashboards, review historical forecasts, and examine cumulative probability distributions.

Tools

  • add_question_to_dashboard
  • add_scenarios
  • compare_forecast_changes
  • create_question_draft
  • create_question_from_draft
  • draft_questions
  • explain_forecast_change
  • get_forecast
  • get_forecast_cdf
  • get_forecast_history
  • get_forecast_scenarios
  • get_forecast_structure
  • get_question_draft
  • get_question_forecasts
  • get_scenario_cdfs
  • inspect_forecast
  • list_dashboards
  • list_forecasts
  • list_question_drafts
  • propose_scenarios
  • remove_question_from_dashboard
  • replace_question_draft
  • search
  • search_dashboard_questions
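
Judging by their names, get_forecast_cdf and get_scenario_cdfs deal with cumulative probability distributions. This listing does not describe their output format, so the following is only a minimal sketch of how such a distribution can be read. It assumes the CDF is available as sorted (value, cumulative probability) pairs and that linear interpolation between points is acceptable. The functions cdf_at and prob_between and the sample points are hypothetical and are not part of Mantic.

```python
from bisect import bisect_right


def cdf_at(points, x):
    """Estimate P(X <= x) from sorted (value, cumulative probability) pairs.

    Hypothetical helper. The pair format is an assumption, not Mantic's schema.
    """
    xs = [value for value, _ in points]
    # Outside the covered range, clamp to the first or last known probability.
    if x <= xs[0]:
        return points[0][1]
    if x >= xs[-1]:
        return points[-1][1]
    # Find the two points that bracket x and interpolate linearly (assumption).
    i = bisect_right(xs, x)
    (x0, p0), (x1, p1) = points[i - 1], points[i]
    return p0 + (p1 - p0) * (x - x0) / (x1 - x0)


def prob_between(points, low, high):
    """Estimate P(low < X <= high) as the difference of two CDF values."""
    return cdf_at(points, high) - cdf_at(points, low)


# Made-up points for illustration only, not real forecast data.
sample = [(0, 0.0), (10, 0.25), (20, 0.75), (30, 1.0)]
print(cdf_at(sample, 15))           # 0.5
print(prob_between(sample, 5, 25))  # 0.75
```

Under these assumptions, the probability of any range of outcomes is the difference between the CDF values at its two ends.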

Only use plugins from developers you trust. Anthropic does not control which tools developers make available and cannot verify that they will work as intended or that they won’t change.

Wispr Flow

Auto-connect

Your meetings, notes, and tasks from Wispr Flow, now available as native context for Claude.

By Wispr Flow

Notion

Auto-connect

Connect your Notion workspace to search it, update it, and power workflows across tools.

By Notion

Atlassian

Auto-connect

Search, read and update Jira, Confluence, Bitbucket, Loom and other Atlassian apps with your existing Atlassian permissions.

By Atlassian

HubSpot

Auto-connect

CRM context for every answer, insight, and action.

By HubSpot

Linear

Auto-connect

Manage issues, projects, and team workflows in Linear.

By Linear (Linear Orbit, Inc.)

Granola

Auto-connect

The AI notepad for meetings, now in Claude. Ask about your notes, transcripts and meeting context.

By Granola
