Manufact

Deploy and monitor MCP servers

Manufact, the cloud built for MCP, lets you deploy, monitor, and manage MCP servers and MCP Apps.

Tools

  • cancel_org_invitation
  • deploy
  • get_deployment
  • get_deployment_build_logs
  • get_deployment_runtime_logs
  • get_observability_overview
  • get_organization_stats
  • get_server
  • get_server_client_breakdown
  • get_server_domain
  • get_server_tool_breakdown
  • invite_org_member
  • list_deployments
  • list_org_invitations
  • list_organizations
  • list_server_events
  • list_servers
  • stop_deployment
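
An MCP client invokes tools like these with a JSON-RPC 2.0 tools/call request. The minimal sketch below builds such requests without sending them. The tool names come from the list above. The tool_call helper is the example's own, and the arguments of each request are left empty for you to fill in.

```python
import json


def tool_call(request_id, name, arguments=None):
    """Hypothetical helper: build a JSON-RPC 2.0 request for MCP tools/call."""
    return {
        "jsonrpc": "2.0",
        "id": request_id,
        "method": "tools/call",
        "params": {"name": name, "arguments": arguments or {}},
    }


calls = [
    # Arguments are left empty; fill them in from each tool's input schema.
    tool_call(1, "list_servers"),
    tool_call(2, "get_deployment_build_logs"),
]

# Serialize each request as one line of JSON.
for call in calls:
    print(json.dumps(call))
```

The real argument names come from the input schema that the server returns for each tool in response to a tools/list request.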

Only use plugins from developers you trust. Anthropic does not control which tools developers make available and cannot verify that they will work as intended or that they won’t change.

Other plugins

Supabase

Auto-connect

Manage databases, authentication, and storage

By Supabase

Vercel

Auto-connect

Analyze, debug, and manage projects and deployments

By Vercel

Datadog

Auto-connect

Debug and resolve issues using Datadog telemetry

By Datadog

Netlify

Create, deploy, manage, and secure websites on Netlify

By Netlify

Cloudflare

Build websites and applications, and manage your Cloudflare account

By Cloudflare

Sentry

Search, query, and debug errors intelligently

By Sentry.io
