Mapbox

  • Made by Mapbox
  • Installs: 847

Mapbox skills and MCP servers for building location-aware applications with AI. Includes geospatial tools, style management, and patterns for web, iOS, Android, and AI agent frameworks.

Other plugins

Frontend Design

Frontend design skill for UI/UX implementation.

Superpowers

Core skills library for Claude Code: test-driven development (TDD), debugging, collaboration patterns, and proven techniques.

Code Review

Automated code review for pull requests, using multiple specialized agents and confidence-based scoring.
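The Code Review plugin scores each finding on a 0 to 100 confidence scale and posts only high-confidence issues, with a default threshold of 80. This is only a minimal sketch of one way confidence scores could filter findings from several agents. The Finding type, the filter_findings helper, and the sample data are all hypothetical, not the plugin's actual code.

```python
from dataclasses import dataclass


@dataclass(frozen=True)
class Finding:
    """Hypothetical record for one issue reported by a review agent."""
    agent: str
    location: str
    message: str
    confidence: int  # scale: 0 to 100


def filter_findings(findings, threshold=80):
    """Hypothetical helper; 80 is the plugin's default threshold."""
    best = {}
    for finding in findings:
        # Drop anything the agent is not confident enough about.
        if finding.confidence < threshold:
            continue
        # When agents report the same issue, keep the highest-scoring copy.
        key = (finding.location, finding.message)
        if key not in best or finding.confidence > best[key].confidence:
            best[key] = finding
    # Show the most confident findings first.
    return sorted(best.values(), key=lambda f: f.confidence, reverse=True)


# Made-up sample input, for illustration only.
sample = [
    Finding("bugs", "app.py:10", "possible None dereference", 92),
    Finding("style", "app.py:22", "long function", 40),
    Finding("security", "app.py:10", "possible None dereference", 85),
]
kept = filter_findings(sample)
```

A cutoff like this trades some missed issues for fewer false positives in the review.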

Context7

Upstash Context7 MCP server for up-to-date documentation lookup. Connects to Context7's hosted remote MCP server (https://mcp.context7.com/mcp) to pull version-specific documentation and code examples directly from source repositories into your LLM context. No local Node.js or npx is required. Authenticate with Context7 when prompted.
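A minimal sketch of what a client entry for the hosted server might look like. Only the URL comes from the listing; the mcpServers layout, the "type" and "url" keys, the server name, and the context7_config helper are assumptions, so check your MCP client's documentation for the exact schema.

```python
import json

# Hosted endpoint named in the plugin description.
CONTEXT7_URL = "https://mcp.context7.com/mcp"


def context7_config(name="context7"):
    """Hypothetical helper that builds a remote MCP server entry."""
    # Assumed schema: the key names may differ between MCP clients.
    return {
        "mcpServers": {
            name: {
                "type": "http",  # remote transport, so no local command to run
                "url": CONTEXT7_URL,
            }
        }
    }


config_text = json.dumps(context7_config(), indent=2)
print(config_text)
```

The entry points at a URL rather than a local command, which is why no local Node.js process is involved. It holds no credentials, on the assumption that authentication happens when the client prompts for it.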

Code Simplifier

Agent that simplifies and refines code for clarity, consistency, and maintainability while preserving functionality.

Playwright

Browser automation and end-to-end testing MCP server by Microsoft. Enables Claude to interact with web pages, take screenshots, fill forms, click elements, and perform automated browser testing workflows.