Mapbox

Location infrastructure for AI. Build maps, dashboards, and apps with live location data.

Mapbox provides location infrastructure for AI: live maps, place search, routing, and current location data for building agents and apps that understand the physical world.

The Mapbox connector links Claude to this infrastructure. Describe the map, dashboard, or location app you want, and Claude builds it with live Mapbox data, from finding addresses and planning driving routes to calculating travel times and the area reachable within a given time. Explore an idea on an interactive map in Claude, then take it to Claude Code and turn it into something you can run, share, and launch.
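
To see what a reachable area means, here is a minimal sketch that runs Dijkstra's algorithm with a time budget on a toy road network. The graph, the node names, the minute values, and the `reachable_within` helper are all hypothetical; this illustrates the idea and is not how Mapbox is documented to compute it.

```python
import heapq
import math


def reachable_within(graph, origin, budget_min):
    """Hypothetical helper: map each node reachable within budget_min to its earliest arrival time."""
    best = {origin: 0.0}
    heap = [(0.0, origin)]  # min-heap ordered by arrival time
    while heap:
        elapsed, node = heapq.heappop(heap)
        if elapsed > best[node]:
            continue  # stale entry: a faster path was already found
        for neighbor, minutes in graph.get(node, []):
            arrival = elapsed + minutes
            # Keep the neighbor only if it fits the budget and beats the best known time.
            if arrival <= budget_min and arrival < best.get(neighbor, math.inf):
                best[neighbor] = arrival
                heapq.heappush(heap, (arrival, neighbor))
    return best


# Assumption: made-up one-way roads, each edge given as (destination, drive minutes).
roads = {
    "depot": [("a", 4), ("b", 9)],
    "a": [("b", 3), ("c", 8)],
    "b": [("c", 2), ("d", 6)],
}

print(reachable_within(roads, "depot", 10))
# {'depot': 0.0, 'a': 4.0, 'b': 7.0, 'c': 9.0}
```

Node `d` is left out because its fastest path takes 13 minutes. Outlining the reachable points on a map gives the familiar drive-time area, also called an isochrone.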

**What you can build**

- **A dispatch dashboard.** Put your technicians and today's jobs on one map, assign each job to whoever can actually get there fastest by real drive time, and draw every route.

- **A store locator.** Map each location with its 10-minute drive area, and let customers search any address to find the closest one.

- **An immersive 3D map.** Describe a place and a mood, like the Monza circuit at dusk, and get an interactive 3D scene with a camera that orbits the track.

- **Route plans that hold up.** Compare real drive times, plan multi-stop trips, and see how far you can get from any starting point in a given number of minutes.

- **Location answers you can trust.** Addresses, places, coordinates and distances come from live Mapbox data instead of the model's memory.
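
The assignment step of the dispatch dashboard can be sketched in a few lines, assuming you already have a table of drive times from each technician to each job. The names, the minute values, the table layout, and the `assign_fastest` helper are hypothetical stand-ins for live data.

```python
def assign_fastest(technicians, jobs, minutes):
    """Hypothetical helper: give each job to the technician with the shortest drive time.

    Assumption: minutes[i][j] is the drive time from technician i to job j,
    or None when no route exists.
    """
    assignment = {}
    for j, job in enumerate(jobs):
        # Pair each routable drive time with the technician it belongs to.
        options = [
            (row[j], tech)
            for tech, row in zip(technicians, minutes)
            if row[j] is not None
        ]
        # min() compares drive time first; unreachable jobs stay unassigned.
        assignment[job] = min(options)[1] if options else None
    return assignment


technicians = ["tech_a", "tech_b"]
jobs = ["job_1", "job_2", "job_3"]
minutes = [
    [12, 25, None],  # made-up drive times from tech_a
    [18, 9, 30],     # made-up drive times from tech_b
]

print(assign_fastest(technicians, jobs, minutes))
# {'job_1': 'tech_a', 'job_2': 'tech_b', 'job_3': 'tech_b'}
```

Each job is decided independently, so one well-placed technician can collect several jobs; balancing workload would need an extra rule. The same lookup serves a store locator if stores take the place of technicians and the searched address takes the place of a job.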

**Example prompts**

> Using the Mapbox connector, build me a 3D terrain map of the hike from the base of Mount Fuji to the summit. When I click Fly through, take me along the trail from the start to the top of the mountain. When I am not flying through, slowly rotate the map around Mount Fuji.

> Using the Mapbox connector, plan a five-day road trip around the South Island of New Zealand. Start in Christchurch, make a big loop of the island, and end back in Christchurch. Show each day as its own route, turn on 3D terrain so I can explore the map in 3D, and show an elevation profile when I click on a day.

**Tools**

- `area_tool`
- `bbox_tool`
- `bearing_tool`
- `buffer_tool`
- `category_list_tool`
- `category_search_tool`
- `centroid_tool`
- `convex_tool`
- `destination_tool`
- `difference_tool`
- `directions_tool`
- `distance_tool`
- `elevation_tool`
- `feedback_tool`
- `ground_location_tool`
- `intersect_tool`
- `isochrone_tool`
- `length_tool`
- `list_public_tokens_tool`
- `map_matching_tool`
- `matrix_tool`
- `midpoint_tool`
- `nearest_point_on_line_tool`
- `nearest_point_tool`
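
Judging by their names, several of these tools cover geometry on coordinates. As a rough picture of what a distance or bearing calculation involves, here is a sketch using the haversine formula and the initial great-circle bearing on a spherical Earth. The formulas, the function names, and the (longitude, latitude) argument order are assumptions, not the documented behavior of `distance_tool` or `bearing_tool`.

```python
import math

EARTH_RADIUS_KM = 6371.0088  # assumption: spherical Earth with the mean radius


def distance_km(a, b):
    """Hypothetical helper: haversine distance between two (lon, lat) points in degrees."""
    lon1, lat1, lon2, lat2 = map(math.radians, (*a, *b))
    h = (
        math.sin((lat2 - lat1) / 2) ** 2
        + math.cos(lat1) * math.cos(lat2) * math.sin((lon2 - lon1) / 2) ** 2
    )
    # Clamp h so rounding error cannot push asin out of its domain.
    return 2 * EARTH_RADIUS_KM * math.asin(math.sqrt(min(h, 1.0)))


def bearing_deg(a, b):
    """Hypothetical helper: initial bearing from a to b, clockwise from north, 0 to 360."""
    lon1, lat1, lon2, lat2 = map(math.radians, (*a, *b))
    dlon = lon2 - lon1
    east = math.sin(dlon) * math.cos(lat2)
    north = (
        math.cos(lat1) * math.sin(lat2)
        - math.sin(lat1) * math.cos(lat2) * math.cos(dlon)
    )
    return math.degrees(math.atan2(east, north)) % 360


# One degree of longitude along the equator, heading due east.
print(round(distance_km((0, 0), (1, 0)), 1))  # 111.2
print(round(bearing_deg((0, 0), (1, 0)), 1))  # 90.0
```

This is straight-line distance over the globe, which ignores roads and can differ widely from a driving route.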

Only use plugins from developers you trust. Anthropic does not control which tools developers make available and cannot verify that they will work as intended or that they won’t change.
