Markdown to Word

Turn Markdown into a Word document. Paste notes, a README or an answer from the chat, and get a .docx file with real headings, tables, footnotes and equations that you can keep editing in Word. You can also get the same text as an EPUB book.
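
To see what this kind of conversion involves, here is a minimal sketch that runs it locally. It assumes the pandoc command-line tool is installed; the included connector is named "Pagespool for Pandoc", but how the hosted service actually calls Pandoc is not documented on this page, so this is not the plugin's own code or API. The sample text, the file name notes.md and the helper pandoc_command are hypothetical.

```python
import shutil
import subprocess
import tempfile
from pathlib import Path

# Hypothetical input with one of each element: heading, equation, footnote, table.
SAMPLE = r"""---
title: Field notes
---

# Circles

The area of a circle is $A = \pi r^2$.[^1]

| Radius | Area  |
|-------:|------:|
| 1      | 3.14  |
| 2      | 12.57 |

[^1]: Areas in the table are rounded to two decimals.
"""


def pandoc_command(source: Path, fmt: str) -> list:
    """Hypothetical helper: build a pandoc call that writes next to the source file."""
    if fmt not in ("docx", "epub"):
        raise ValueError(f"unsupported format: {fmt}")
    target = source.with_suffix("." + fmt)
    return ["pandoc", str(source), "--from", "markdown",
            "--to", fmt, "--output", str(target)]


if __name__ == "__main__":
    # Write the sample into a fresh temporary directory.
    source = Path(tempfile.mkdtemp()) / "notes.md"
    source.write_text(SAMPLE, encoding="utf-8")
    for fmt in ("docx", "epub"):
        command = pandoc_command(source, fmt)
        print(" ".join(command))
        # Assumption: pandoc is on PATH. If it is missing, only print the command.
        if shutil.which("pandoc"):
            subprocess.run(command, check=True)
```

With Pandoc's docx output, the # line gets a Word heading style, the pipe table becomes a Word table, [^1] becomes a native footnote and the text between dollar signs becomes an editable equation rather than an image. Only the output format changes between the Word file and the EPUB book.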

  • Developer tier: Verified. Verified plugins come from developers whose identity Anthropic has verified.
  • Made by Pagespool

What’s included

  • Pagespool for Pandoc: Connects to api.pagespool.com

  • markdown-to-word: Use when someone wants text as a Word document (.docx) that they can edit, or as an EPUB book for an e-reader such as a Kobo or Kindle. Covers Markdown they already have, such as notes, a README, an O…

Other plugins

Google Drive

Search, read, and upload files instantly

Microsoft 365

Access SharePoint, OneDrive, Outlook, and Teams directly in Claude

Slack

Auto-connect

Send messages, create canvases, and fetch Slack data

Notion

Auto-connect

Connect your Notion workspace to search, update, and power workflows across tools

Atlassian

Auto-connect

Search, read, and update Jira, Confluence, Bitbucket, Loom, and other Atlassian apps with your existing Atlassian permissions

Linear

Auto-connect

Manage issues, projects, and team workflows in Linear
