Market Researcher

Turns a sector or theme into an industry overview, competitive landscape, peer comps, and an ideas shortlist

What’s included

  • competitive-analysis: Framework for building competitive landscape decks (market positioning, competitor deep-dives, comparative analysis, strategic synthesis). Use when the user asks for a competitive landscape, competito…
  • comps-analysis: Build institutional-grade comparable company analyses with operating metrics, valuation multiples, and statistical benchmarking in Excel/spreadsheet format. Perfect for: public company valuation…
  • idea-generation: Systematic stock screening and investment idea sourcing. Combines quantitative screens, thematic research, and pattern recognition to surface new long and short ideas. Use when looking for new ideas,…
  • pptx-author: Produce a .pptx file on disk (headless) instead of driving a live PowerPoint document, for managed-agent sessions with no open Office app.
  • sector-overview: Create comprehensive industry and sector landscape reports covering market dynamics, competitive positioning, key players, and thematic trends. Use for client requests, sector initiations, thematic re…

  • market-researcher: Produces sector or thematic market research (industry overview, competitive landscape, trading-comps spread of the peer set, and a thematic ideas shortlist), packaged as a research note with optional…

Google Drive

Search, read, and upload files instantly

Microsoft 365

Access SharePoint, OneDrive, Outlook, and Teams directly in Claude

Slack

Auto-connect

Send messages, create canvases, and fetch Slack data

Notion

Auto-connect

Connect your Notion workspace to search, update, and power workflows across tools

Atlassian

Auto-connect

Search, read, and update Jira, Confluence, Bitbucket, Loom, and other Atlassian apps with your existing Atlassian permissions

Vercel

Auto-connect

Analyze, debug, and manage projects and deployments
