Marketing

Create content, plan campaigns, and analyze performance across marketing channels. Maintain brand voice consistency, track competitors, and report on what's working.

The Marketing plugin covers content creation, campaign planning, brand voice management, competitive analysis, and performance reporting. Draft blog posts, social media posts, email newsletters, landing pages, press releases, and case studies with /draft-content.

Plan full campaigns with /campaign-plan to get objectives, channel strategy, content calendars, and success metrics. Review any content against your brand voice and style guide with /brand-review, and generate competitive positioning briefs with /competitive-brief.

Build marketing performance reports with /performance-report, run comprehensive SEO audits with /seo-audit, and design multi-email nurture sequences with /email-sequence.

Configure your brand voice and style guide in local settings to enforce brand standards automatically. Connect tools like Slack, Canva, Figma, HubSpot, Amplitude, Ahrefs, and Klaviyo via the Model Context Protocol (MCP) for a richer workflow.

What’s included

  • brand-review: Review content against your brand voice, style guide, and messaging pillars, flagging deviations by severity with specific before/after fixes. Use when checking a draft before it ships, when auditing…
  • campaign-plan: Generate a full campaign brief with objectives, audience, messaging, channel strategy, content calendar, and success metrics. Use when planning a product launch, lead-gen push, or awareness campaign,…
  • competitive-brief: Research competitors and generate a positioning and messaging comparison with content gaps, opportunities, and threats. Use when building sales battlecards, when finding positioning gaps and messaging…
  • content-creation: Draft marketing content across channels (blog posts, social media, email newsletters, landing pages, press releases, and case studies). Use when writing any marketing content, when you need channel-sp…
  • draft-content: Draft blog posts, social media, email newsletters, landing pages, press releases, and case studies with channel-specific formatting and SEO recommendations. Use when writing any marketing content, whe…
  • email-sequence: Design and draft multi-email sequences with full copy, timing, branching logic, exit conditions, and performance benchmarks. Use when building onboarding, lead nurture, re-engagement, win-back, or pro…
  • performance-report: Build a marketing performance report with key metrics, trend analysis, wins and misses, and prioritized optimization recommendations. Use when wrapping a campaign, when preparing weekly, monthly, or q…
  • seo-audit: Run a comprehensive SEO audit (keyword research, on-page analysis, content gaps, technical checks, and competitor comparison). Use when assessing a site's SEO health, when finding keyword opportunitie…

Small Business

Pre-built workflows to help you run and grow your small business. Supports most of the tools you already use. You approve every step that touches money or customers. Install it, then ask Claude to help you get onboarded.

Gmail

Draft replies, summarize threads, and search your inbox

Microsoft 365

Access SharePoint, OneDrive, Outlook, and Teams directly in Claude

Canva

Auto-connect

Search, create, autofill, and export Canva designs

Slack

Auto-connect

Send messages, create canvases, and fetch Slack data

Figma

Auto-connect

Generate diagrams and better code from Figma context
