Marketing Brain - SaaS, eCommerce & Sales

Marketing expertise at your fingertips. Get two AI-simulated founder perspectives inspired by the public work of Tomer Aharon and Gal Dubinski. Explore SEO, content strategy, social media, growth hacks, positioning, lead generation, email automation, eCommerce conversion rate optimization (CRO), SaaS onboarding, retention, live chat, and sales proposals. Leave with one priority, a clear call on what to skip, and a test you can measure. Published by Poptin. The founders themselves don’t participate.

Other plugins

Frontend Design

Frontend design skill for UI/UX implementation

Superpowers

Core skills library for Claude Code: test-driven development (TDD), debugging, collaboration patterns, and proven techniques

Code Review

Automated code review for pull requests using multiple specialized agents with confidence-based scoring

Context7

Upstash Context7 MCP server for up-to-date documentation lookup. Connects to Context7's hosted remote MCP server (https://mcp.context7.com/mcp) to pull version-specific documentation and code examples directly from source repositories into your LLM context. No local Node.js or npx required. Authenticate with Context7 when prompted.

Code Simplifier

Agent that simplifies and refines code for clarity, consistency, and maintainability while preserving functionality

Playwright

Browser automation and end-to-end testing MCP server by Microsoft. Enables Claude to interact with web pages, take screenshots, fill forms, click elements, and run automated browser testing workflows.