Mary

Organise, extract, draft, and verify the facts of your matter

Mary lets you extract, interrogate, and verify the complete fact record of a matter directly from Claude. Every answer comes from your documents, cites its source, and states what was left out and why.

Tools

  • analyze_bank_statements
  • ask_fact_explorer
  • assistant_reply_to_elicitation
  • assistant_wait_for_run
  • create_chronology
  • draft_document
  • export_workspace
  • get_audit_trail
  • get_document_index
  • get_draft_templates
  • get_matter_summary
  • get_workspace
  • query_workspace
  • render_search_results
  • render_workspace
  • search_matters
  • search_workspaces

Only use plugins from developers you trust. Anthropic does not control which tools developers make available and cannot verify that they will work as intended or that they won’t change.

Other plugins

Google Drive

Search, read, and upload files instantly

Microsoft 365

Access SharePoint, OneDrive, Outlook, and Teams directly in Claude

Slack

Auto-connect

Send messages, create canvases, and fetch Slack data

Notion

Auto-connect

Connect your Notion workspace to search, update, and power workflows across tools

Atlassian

Auto-connect

Search, read, and update Jira, Confluence, Bitbucket, Loom, and other Atlassian apps with your existing Atlassian permissions

Linear

Auto-connect

Manage issues, projects, and team workflows in Linear
