Maryland Community Compass

Maryland's neighborhood development data platform.

Maryland Community Compass is the State of Maryland's free neighborhood development platform. It centralizes data insights, funding resources, and support to foster thriving businesses and communities statewide. The Maryland State Innovation Team built it in partnership with Anthropic. Since December 2025, it has served tens of thousands of users and helped guide millions of dollars in state funding.

Its MCP server exposes more than 20 read-only tools that let Claude answer questions about any Maryland address, parcel, or geography. No authentication is required, though requests must come from a US-based network.
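
To illustrate what a tool call looks like on the wire, here is a minimal sketch of the JSON-RPC 2.0 messages an MCP client builds to list tools (`tools/list`) and invoke one (`tools/call`). The tool name `geocode_address` comes from this listing. The helper functions are this sketch's own and `<argument_name>` is a placeholder; the real argument names come from each tool's input schema. Transport and the initialization handshake are omitted.

```python
import json
from itertools import count

_ids = count(1)  # each JSON-RPC request needs its own id


def mcp_request(method, params=None):
    """Hypothetical helper: build a JSON-RPC 2.0 request as a dict."""
    message = {"jsonrpc": "2.0", "id": next(_ids), "method": method}
    if params is not None:
        message["params"] = params
    return message


def call_tool_request(name, arguments):
    """Hypothetical helper: build a tools/call request for one tool."""
    return mcp_request("tools/call", {"name": name, "arguments": arguments})


# Step 1: ask the server which tools exist and what inputs they accept.
list_req = mcp_request("tools/list")

# Step 2: call one tool. Replace <argument_name> with the name from the tool's input schema.
geocode_req = call_tool_request(
    "geocode_address", {"<argument_name>": "100 State Circle, Annapolis, MD"}
)

print(json.dumps(list_req))
print(json.dumps(geocode_req))
```

Claude handles this exchange itself once the server is connected, so the sketch is mainly useful for seeing how a question maps to a tool name and its arguments.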

Find Funding: thousands of federal, state, and philanthropic programs aggregated from more than 100 sources, spanning grants, loans, tax credits, and technical assistance. It is one of the most comprehensive databases of public and private funding in Maryland. Full-text search, filters, and profile-based recommendations help assemble a capital stack for any project.
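
A capital stack is the set of funding sources layered together to cover a project's cost. The sketch below shows the arithmetic with a simple greedy fill, assuming grants are preferred over tax credits and tax credits over loans. The `Source` type, the preference order, the program names, and all dollar amounts are hypothetical; this is not how the platform's recommendations are computed.

```python
from dataclasses import dataclass


@dataclass(frozen=True)
class Source:
    """Hypothetical record for one candidate funding program."""
    name: str
    kind: str        # "grant", "tax_credit", or "loan"
    max_amount: int  # most this source can contribute, in dollars


# Assumed preference order: lower numbers are drawn on first.
PREFERENCE = {"grant": 0, "tax_credit": 1, "loan": 2}


def build_stack(project_cost, sources):
    """Greedily fill the cost; return (stack, remaining funding gap)."""
    remaining = project_cost
    stack = []
    for source in sorted(sources, key=lambda s: PREFERENCE[s.kind]):
        if remaining == 0:
            break  # fully funded, so skip the remaining sources
        amount = min(source.max_amount, remaining)
        stack.append((source.name, amount))
        remaining -= amount
    return stack, remaining


# Invented placeholder programs and amounts.
candidates = [
    Source("Example Loan", "loan", 500_000),
    Source("Example Grant", "grant", 150_000),
    Source("Example Credit", "tax_credit", 200_000),
]
stack, gap = build_stack(1_000_000, candidates)
print(stack)
print(gap)  # 150000
```

Real programs carry eligibility rules, match requirements, and limits on combining sources, none of which this sketch models.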

Site Feasibility: parcel-level evaluation across hundreds of federal, state, and local datasets. Coverage spans property records, Maryland place-based program overlays (Opportunity Zone, Enterprise Zone, Sustainable Community, and more), environmental cleanup sites, historic register listings, conservation easements, green infrastructure, and Baltimore City Vacant Building Notices. It also includes the full zoning ordinance text for all 24 county-level jurisdictions and more than 100 municipalities with independent planning authority.

Community Plans: more than 150 published comprehensive, small-area, and neighborhood plans. Search inside any plan (for example, "What does Baltimore City's comprehensive plan say about affordable housing?") and get citation-ready PDF URLs.

Neighborhood Insights: dozens of census-tract-level metrics (poverty, tenure, cost burden, rental vacancy, permits, and more) with state and county medians for comparison.
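
As a minimal sketch of how the medians support comparison, the code below reports how far a tract sits above or below its county and state medians, in percentage points. The metric keys, the `compare_to_medians` helper, and every number are invented placeholders, not platform data or its response format.

```python
def compare_to_medians(tract, county, state):
    """Hypothetical helper: percentage-point gaps for shared metrics."""
    gaps = {}
    for metric, value in tract.items():
        if metric in county and metric in state:  # skip incomplete metrics
            gaps[metric] = {
                "vs_county": round(value - county[metric], 1),
                "vs_state": round(value - state[metric], 1),
            }
    return gaps


# Invented placeholder values, expressed as percentages.
tract = {"poverty_rate": 18.0, "rental_vacancy_rate": 5.0}
county_median = {"poverty_rate": 12.5, "rental_vacancy_rate": 6.5}
state_median = {"poverty_rate": 10.0, "rental_vacancy_rate": 6.0}

gaps = compare_to_medians(tract, county_median, state_median)
print(gaps["poverty_rate"])  # {'vs_county': 5.5, 'vs_state': 8.0}
```

A positive gap means the tract is above the median; whether that is favorable depends on the metric.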

Tools

  • geocode_address
  • get_program_details
  • get_statistics
  • list_community_plans
  • list_filter_options
  • list_zoning_jurisdictions
  • list_zoning_sections
  • lookup_environmental
  • lookup_historic
  • lookup_natural_resources
  • lookup_neighborhood_indicators
  • lookup_parcel
  • lookup_vacancy_notices
  • lookup_zoning_and_context
  • read_community_plan
  • read_zoning_section
  • recommend_programs
  • search_community_plan_text
  • search_funding
  • search_zoning_text
  • get_data_sources

Only use plugins from developers you trust. Anthropic does not control which tools developers make available and cannot verify that they will work as intended or that they won’t change.
