Masjidbox

Find a masjid (mosque) by name or near a place, then read its prayer times, jumu'ah times, details, or the donation campaign it runs. Times come from the masjid itself; when it publishes none, they are calculated with the masjid's calculation method, and every answer states which source was used. Building on the Masjidbox API? Search its docs from your editor. Read-only, no account needed.
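The rule for choosing a source of times (published times first, calculated times otherwise, always labeled) can be illustrated with a minimal sketch. This is not Masjidbox's code or API: the names `Answer`, `resolve_times`, `calculate` and `fake_calculate`, the method name, the source labels and the sample times are all hypothetical placeholders.

```python
from dataclasses import dataclass
from typing import Callable, Mapping, Optional


@dataclass(frozen=True)
class Answer:
    """Hypothetical result type: the times plus where they came from."""
    times: Mapping[str, str]
    source: str  # assumed labels: "masjid" or "calculated (<method>)"


def resolve_times(
    published: Optional[Mapping[str, str]],
    method: str,
    calculate: Callable[[str], Mapping[str, str]],
) -> Answer:
    """Prefer the masjid's published times, else calculate with its method."""
    if published:  # None or an empty mapping counts as "publishes none"
        return Answer(times=published, source="masjid")
    return Answer(times=calculate(method), source=f"calculated ({method})")


def fake_calculate(method: str) -> Mapping[str, str]:
    """Hypothetical stand-in: ignores the method, returns a dummy time."""
    return {"fajr": "05:10"}


# Dummy inputs for illustration only, not real prayer times.
with_published = resolve_times({"fajr": "05:30"}, "example-method", fake_calculate)
without_published = resolve_times(None, "example-method", fake_calculate)
print(with_published.source)     # masjid
print(without_published.source)  # calculated (example-method)
```

Returning the source together with the times means a caller can always tell published times from calculated ones.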

  • Developer tier: Verified (verified plugins come from developers whose identity Anthropic has verified)
  • Made by: Masjidbox
  • Categories: Faith, Reference docs

What’s included

  • Masjidbox: connects to mcp.masjidbox.com
  • Masjidbox Docs: connects to mcp.masjidbox.com

Other plugins

Vercel

Auto-connect

Analyze, debug, and manage projects and deployments

Context7

Up-to-date docs for LLMs and AI code editors

Stripe

Payment processing and financial infrastructure tools

Microsoft Learn

Search trusted Microsoft docs to power your development

Marketing

Create content, plan campaigns, and analyze performance across marketing channels. Maintain brand voice consistency, track competitors, and report on what's working.

Exa

Auto-connect

Web search and code docs search
