Masnet

Chilean public procurement from Claude: search for and evaluate Mercado Público tenders, cite the tender documents (bases), ask KIM, and look up market prices and purchase orders. With your authorization, leave notes, reminders, and flags that can be undone for 24 hours; prepare emails, decisions, bid lines, and quotes that you confirm in Masnet; and, with Administration access, propose changes to the company's configuration. Includes the Masnet MCP connector and skills that teach each workflow.
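
The description above implies three levels of action: applied directly but undoable for 24 hours, prepared for your confirmation, and proposed only with Administration access. A minimal sketch of that split follows. The action names, status strings, and function are hypothetical and are not Masnet's API.

```python
# Hypothetical action names; Masnet's real identifiers may differ.
DIRECT = {"note", "reminder", "flag"}
NEEDS_CONFIRMATION = {"email", "decision", "bid_line", "quote"}
ADMIN_ONLY = {"config_change"}


def route(action: str, authorized: bool, is_admin: bool = False) -> str:
    """Hypothetical helper: return how a requested action is handled."""
    if not authorized:
        return "rejected"  # nothing happens without the person's authorization
    if action in DIRECT:
        return "applied"  # takes effect now, can be undone for 24 hours
    if action in NEEDS_CONFIRMATION:
        return "awaiting_confirmation"  # the person confirms it in Masnet
    if action in ADMIN_ONLY:
        return "proposed" if is_admin else "rejected"
    raise ValueError(f"unknown action: {action}")
```

In this sketch, only the reversible actions take effect immediately; everything else is left as a draft or proposal, or is rejected.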

What’s included

  • Masnet: Connects to mcp.masnet.com

  • masnet-acciones-y-propuestas: Take actions in Masnet on the person's behalf. Use it when the person asks to note something down, be reminded of something, flag tenders or save them to a folder, save a filter, undo something done by the…
  • masnet-bases-y-kim: Read what a tender's documents, annexes, and forum require, and ask KIM, Masnet's document assistant, which answers with citations. Use it when the person asks what is stated or required by the…
  • masnet-configuracion: Propose changes to the company's configuration in Masnet, only with an Administration connection. Use it when an administrator asks to create, change, or remove something in Configuration (labels, …
  • masnet-licitaciones: Search, review, and evaluate Mercado Público tenders in Masnet. Use it when the person asks about tenders or opportunities (those closing soon, those in a folder, label, filter…
  • masnet-mercado-y-precios: Analyze prices and the market for Chilean public procurement with Masnet. Use it when the person asks what price to bid on a line, whether their price is competitive, how much is paid for a product, …
  • masnet-ordenes-de-compra: Look up Mercado Público purchase orders with Masnet, both those the company receives and those a public agency issues. Use it when the person asks about their purchase orders (how many arrived, from which…
  • masnet-primeros-pasos: Common rules for working with Masnet from the assistant, and first steps for the connection. Use it before the first Masnet query in a conversation, when the person asks what can be done…

Small Business

Pre-built small business workflows to help you run and grow your business. Supports most of the tools you already use. You approve every step that touches money or customers. Install it, then ask Claude to help you get onboarded.

ClickUp

Auto-connect

Project management & collaboration for teams & agents

Microsoft 365

Access SharePoint, OneDrive, Outlook, and Teams directly in Claude

Slack

Auto-connect

Send messages, create canvases, and fetch Slack data

Atlassian

Auto-connect

Search, read and update Jira, Confluence, Bitbucket, Loom and other Atlassian apps with your existing Atlassian permissions.

HubSpot

Auto-connect

CRM context for every answer, insight, and action
