Mastercard Developers

Up-to-date Mastercard APIs, docs, and guides

Connect your AI assistant to Mastercard's developer platform. This server gives AI agents live access to Mastercard's full API catalog, including endpoint specs, request and response details, authentication guides (OAuth 1.0a, OAuth 2.0, and Open Finance), and structured documentation with code samples. Agents can discover services, retrieve integration guides, and generate accurate code without relying on stale training data.

Tools

  • get-services-list
  • get-documentation
  • get-documentation-section-content
  • get-documentation-page
  • get-api-operation-list
  • get-api-operation-details
  • get-oauth10a-integration-guide
  • get-oauth20-integration-guide
  • get-openfinance-integration-guide

Only use plugins from developers you trust. Anthropic does not control which tools developers make available and cannot verify that they will work as intended or that they won’t change.

Vercel

Auto-connect

Analyze, debug, and manage projects and deployments

By Vercel

Context7

Up-to-date docs for LLMs and AI code editors

By Context7

Microsoft Learn

Search trusted Microsoft docs to power your development

By Microsoft

Atlassian

Auto-connect

Search, read, and update Jira, Confluence, Bitbucket, Loom, and other Atlassian apps with your existing Atlassian permissions

By Atlassian

Supabase

Auto-connect

Manage databases, authentication, and storage

By Supabase

Linear

Auto-connect

Manage issues, projects, and team workflows in Linear

By Linear (Linear Orbit, Inc.)
