Mastodon Posts Skills - Automations.app

12 practical Mastodon Agent Skills for organic fediverse posts, threads, instance rules, visibility, content warnings, alt text, hashtags, community calendars, polls, conversations, aggregate performance and moderation planning.

  • Developer tier: Verified (verified plugins come from developers whose identity Anthropic has verified)
  • Made by Automations.app

What’s included

  • mastodon-community-feedback-poll: Prepare neutral Mastodon poll drafts and interpretation plans that respect instance limits, single/multiple choice semantics, participant privacy and self-selection bias.
  • mastodon-community-reply-drafts: Prepare respectful, useful Mastodon reply drafts for user-provided conversations, preserving context, avoiding unsolicited promotion and protecting participant privacy.
  • mastodon-content-warning-review: Draft accurate, respectful Mastodon content warnings and distinguish CW text, sensitive-media treatment, local expectations and true confidentiality boundaries.
  • mastodon-hashtag-discovery-plan: Choose a small, audience-relevant hashtag set and plan ethical organic discovery without scraping accounts, manufacturing trends or overclaiming fediverse reach.
  • mastodon-instance-norms-review: Review whether an organic brand post fits the selected Mastodon server’s local rules, culture and moderation expectations before any human publication.
  • mastodon-media-alt-text: Write accurate image descriptions, accessible chart summaries and media notes for Mastodon drafts while avoiding sensitive details, accessibility omissions and invented visual content.

Other plugins

Gmail

Draft replies, summarize threads, and search your inbox

Microsoft 365

Access SharePoint, OneDrive, Outlook, and Teams directly in Claude

Slack (Auto-connect)

Send messages, create canvases, and fetch Slack data

ClickUp (Auto-connect)

Project management and collaboration for teams and agents

Small Business

Pre-built small business workflows to help you run and grow your business. Supports most of the tools you already use. You approve every step that touches money or customers. Install it, then ask Claude to help you get onboarded.

Marketing

Create content, plan campaigns, and analyze performance across marketing channels. Maintain brand voice consistency, track competitors, and report on what's working.
