Math Olympiad

Solve competition math (IMO, Putnam, USAMO) with adversarial verification that catches what self-verification misses. Fresh-context verifiers attack each proof by probing for specific failure patterns. The plugin favors calibrated abstention over bluffing.

  • Installs: 3,392
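
A minimal sketch of the verify-or-abstain idea, not the plugin's actual code. Every name is hypothetical, the two failure patterns are sample data, and simple keyword checks stand in for the plugin's fresh-context verifiers. "Fresh context" is modeled by giving each verifier only the proof text, never the solver's scratch work.

```python
from dataclasses import dataclass
from typing import Callable, Optional


@dataclass(frozen=True)
class Attempt:
    """Hypothetical container for one solver attempt."""
    proof: str
    scratchpad: str  # solver's private reasoning, hidden from verifiers


# A verifier sees only the proof and returns an objection, or None.
Verifier = Callable[[str], Optional[str]]


def missing_base_case(proof: str) -> Optional[str]:
    # Sample failure pattern; a keyword check stands in for a real verifier.
    text = proof.lower()
    if "induction" in text and "base case" not in text:
        return "induction without a base case"
    return None


def unchecked_division(proof: str) -> Optional[str]:
    # Sample failure pattern; a keyword check stands in for a real verifier.
    text = proof.lower()
    if "divide by" in text and "nonzero" not in text:
        return "division by a possibly zero quantity"
    return None


def adjudicate(attempt: Attempt, verifiers: list[Verifier]) -> tuple[str, list[str]]:
    """Answer only if no verifier objects; otherwise abstain (simplified rule)."""
    # Fresh context: pass the proof alone, never attempt.scratchpad.
    results = [verify(attempt.proof) for verify in verifiers]
    objections = [r for r in results if r is not None]
    return ("abstain" if objections else "answer"), objections


VERIFIERS = [missing_base_case, unchecked_division]
flawed = Attempt("By induction on n, assume P(k).", scratchpad="base case is obvious")
print(adjudicate(flawed, VERIFIERS))
```

The flawed attempt mentions the base case only in its scratchpad, so the verifier still objects and the sketch abstains. The sketch abstains on any objection; the plugin's defaults use a vote instead (for Sonnet, 5 verifiers, needing 4 to confirm or 2 to refute) and abstain after 3 consecutive revise cycles fail.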

Other plugins

Frontend Design

Frontend design skill for UI/UX implementation.

Superpowers

Core skills library for Claude Code: TDD, debugging, collaboration patterns, and proven techniques.

Code Review

Automated code review for pull requests, using multiple specialized agents with confidence-based scoring.
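
A sketch of confidence-based scoring applied to findings from several agents, using a 0 to 100 scale and a cutoff of 80. The sample findings and all names are hypothetical and not taken from the plugin.

```python
from dataclasses import dataclass


@dataclass(frozen=True)
class Finding:
    """Hypothetical review comment produced by one agent."""
    agent: str
    path: str
    line: int
    confidence: int  # scale: 0 to 100


def select_findings(findings: list[Finding], cutoff: int = 80) -> list[Finding]:
    """Keep only the findings at or above the cutoff."""
    return [f for f in findings if f.confidence >= cutoff]


# Illustrative input only.
raw = [
    Finding("bugs", "app.py", 10, 70),
    Finding("security", "app.py", 10, 95),
    Finding("style", "util.py", 3, 40),
]
print(select_findings(raw))
```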

Context7

Upstash Context7 MCP server for up-to-date documentation lookup. Connects to Context7's hosted remote MCP server (https://mcp.context7.com/mcp) to pull version-specific documentation and code examples directly from source repositories into your LLM context. No local Node.js or npx is required. Authenticate with Context7 when prompted.
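
A rough sketch of what a client entry for a hosted server like this might look like. Only the URL comes from the listing; the key names (mcpServers, type, url), the "http" value, and the "context7" label are assumptions to check against your MCP client's documentation.

```python
import json

# URL taken from the listing; the surrounding schema is an assumption.
config = {
    "mcpServers": {
        "context7": {  # hypothetical label
            "type": "http",  # assumed transport name for a remote server
            "url": "https://mcp.context7.com/mcp",
        }
    }
}

rendered = json.dumps(config, indent=2)
print(rendered)
```

The entry holds a URL rather than a command to launch, which is why nothing has to run locally.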

Code Simplifier

Agent that simplifies and refines code for clarity, consistency, and maintainability while preserving functionality.

Playwright

Browser automation and end-to-end testing MCP server by Microsoft. Enables Claude to interact with web pages, take screenshots, fill forms, click elements, and perform automated browser testing workflows.