Matt Pocock's Skills

Matt Pocock's agent skills for real engineering: grilling, spec/ticket flows, TDD, code review, domain modeling and...

A collection of 21 composable agent skills that embed real software engineering discipline into your AI-assisted workflow. Instead of leaving you to vibe code, these skills enforce structured practices: grilling sessions that stress-test your thinking before you write code, test-driven development (TDD) with red-green-refactor loops, dual-axis code review (standards + spec compliance), domain modeling that builds a shared vocabulary, and spec/ticket generation that converts conversations into actionable work items.
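To make the red-green-refactor loop concrete, here is a minimal sketch of one pass through it. The slug function and every name in it are hypothetical and are not taken from the skills. The three stages appear side by side for comparison, whereas in a real session they would be successive edits to the same function.

```python
from typing import Callable


def passes(slugify: Callable[[str], str]) -> bool:
    """The test, written first (hypothetical requirement: lowercase, hyphenated)."""
    return slugify("Add Login Form") == "add-login-form"


def slug_red(title: str) -> str:
    # Red: a stub with no behavior, so the test fails.
    return ""


def slug_green(title: str) -> str:
    # Green: the least code that makes the test pass.
    return title.lower().replace(" ", "-")


SEPARATOR = "-"


def slug_refactored(title: str) -> str:
    # Refactor: same behavior, with the separator and the words named explicitly.
    words = title.lower().split(" ")
    return SEPARATOR.join(words)


for stage in (slug_red, slug_green, slug_refactored):
    print(stage.__name__, passes(stage))
# slug_red False
# slug_green True
# slug_refactored True
```

Watching the test fail first shows that it can detect missing behavior, and keeping it green afterward shows that the refactor preserved the tested behavior.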

The skills address four core failure modes of working with AI agents: misalignment (grilling clarifies intent before you build), verbosity (CONTEXT.md and architecture decision records, or ADRs, build a domain language), code that doesn't work (TDD and structured debugging loops catch it), and architectural decay (specs, architecture review, and codebase design skills counter it).
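One way to picture the domain-language idea is as a glossary that maps each agreed term to the looser wording it replaces. This sketch flags that looser wording in a piece of text. The glossary entries and the helper function are hypothetical.

```python
import re

# Hypothetical glossary: agreed term -> wording it replaces.
GLOSSARY = {
    "ticket": ["task", "work item"],
    "spec": ["requirements doc"],
}


def off_glossary_terms(text: str) -> dict:
    """Hypothetical helper: map each loose phrase found in text to its agreed term."""
    found = {}
    for term, aliases in GLOSSARY.items():
        for alias in aliases:
            # Whole-word, case-insensitive match, so "multitasking" is not flagged.
            if re.search(rf"\b{re.escape(alias)}\b", text, re.IGNORECASE):
                found[alias] = term
    return found


print(off_glossary_terms("Open a task for each section of the requirements doc"))
# {'task': 'ticket', 'requirements doc': 'spec'}
```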

How to use: Run /setup-matt-pocock-skills once per repo to configure issue tracking and documentation paths. Then use skills like /grill-me to stress-test a decision, /tdd for test-driven development, /to-spec to turn a conversation into a formal spec, /to-tickets to break plans into trackable tickets, /implement to build from specs with TDD, /code-review for dual-axis review, /domain-modeling to refine project terminology, /improve-codebase-architecture for architecture optimization, and /wayfinder to plan large multi-session work.
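Because the skills are composable, they can be chained. The sketch below lists one plausible order for building a single feature. The command names come from the description above, but the ordering and the plan_session helper are assumptions for illustration, not a prescribed flow.

```python
SETUP = "/setup-matt-pocock-skills"  # run once per repo

# Assumed order for one feature; the skills can be combined in other ways.
FEATURE_FLOW = [
    "/grill-me",     # stress-test the decision
    "/to-spec",      # turn the conversation into a formal spec
    "/to-tickets",   # break the plan into trackable tickets
    "/implement",    # build from the spec with TDD
    "/code-review",  # review against standards and the spec
]


def plan_session(repo_is_configured: bool) -> list:
    """Hypothetical helper: prepend the setup step only for an unconfigured repo."""
    setup_steps = [] if repo_is_configured else [SETUP]
    return setup_steps + FEATURE_FLOW


for command in plan_session(repo_is_configured=False):
    print(command)
```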

Other plugins

Frontend Design

Frontend design skill for UI/UX implementation

Superpowers

Core skills library for Claude Code: TDD, debugging, collaboration patterns, and proven techniques

Code Review

Automated code review for pull requests using multiple specialized agents with confidence-based scoring

Context7

Upstash Context7 MCP server for up-to-date documentation lookup. Connects to Context7's hosted remote MCP server (https://mcp.context7.com/mcp) to pull version-specific documentation and code examples directly from source repositories into your LLM context. No local Node.js or npx is required. Authenticate with Context7 when prompted.
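As a rough illustration of why nothing runs locally, a client entry for a remote server may need little more than a URL. This sketch prints such an entry as JSON. Only the URL comes from the description; the "mcpServers", "type", and "url" keys and the "context7" name are assumptions about the client's config format, and the plugin's own configuration may differ.

```python
import json

# Assumed config layout: key names depend on the MCP client in use.
config = {
    "mcpServers": {
        "context7": {  # hypothetical server name
            "type": "http",  # assumed remote transport, so no local command to launch
            "url": "https://mcp.context7.com/mcp",
        }
    }
}

rendered = json.dumps(config, indent=2)
print(rendered)
```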

Code Simplifier

Agent that simplifies and refines code for clarity, consistency, and maintainability while preserving functionality

Playwright

Browser automation and end-to-end testing MCP server by Microsoft. Enables Claude to interact with web pages, take screenshots, fill forms, click elements, and perform automated browser testing workflows.