Maven Bio

Biopharma catalysts, pipelines, trials, deals, and the citable primary sources behind them

Maven Bio gives Claude real-time, structured life sciences data: drug products, companies, clinical trials, indications, deals, financings, mechanisms, and targets, all linked to each other and to the source documents behind them.

Ask in plain language. Claude resolves the entity, pulls canonical records, then reads the primary source. "AZD6738" and "ceralasertib" land on the same drug. A landscape query returns the programs in a given indication. A claim about an approval traces back to the FDA letter itself.
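
To illustrate how two names can land on the same drug, here is a minimal sketch of alias lookup, assuming simple normalization plus an exact-match index. Only the AZD6738/ceralasertib pairing comes from the text above; the record ID, field names, and functions are hypothetical, and Maven Bio's actual matching logic is not described here.

```python
import re

# Hypothetical canonical record: the ID and field names are invented.
RECORDS = {
    "drug:001": {"name": "ceralasertib", "aliases": ["AZD6738"]},
}


def normalize(name):
    """Lowercase the name and drop everything except letters and digits."""
    return re.sub(r"[^a-z0-9]", "", name.lower())


def build_alias_index(records):
    """Map each normalized name and alias to its canonical record ID."""
    index = {}
    for record_id, record in records.items():
        for alias in [record["name"], *record["aliases"]]:
            index[normalize(alias)] = record_id
    return index


def resolve(name, index):
    """Return the canonical ID for a name, or None if nothing matches."""
    return index.get(normalize(name))


alias_index = build_alias_index(RECORDS)
print(resolve("AZD-6738", alias_index))      # drug:001
print(resolve("Ceralasertib", alias_index))  # drug:001
```

Returning None for an unknown name, rather than a closest guess, avoids attaching records to the wrong drug.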

The Maven Bio connector enables:

- Resolving messy names, aliases, and internal codes to canonical entities

- Proactively monitoring opportunities: FDA actions, trial readouts, and press releases scoped to the entities a monitor tracks, each signal carrying its source

- Discovery by criteria: "Phase 3 KRAS G12C inhibitors," "public oncology companies with late-stage pipelines"

- Competitive landscaping by indication, grouped by phase, company, or mechanism

- Evidence-based analysis: searching and reading FDA filings, SEC filings, clinical papers, press releases, and conference abstracts as full text, structured sections, or extracted citations

- Deal benchmarking: public-company financials, financing rounds, and business development (BD) deals, filterable by indication

- Counts and aggregations across the entity graph
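
Discovery by criteria, landscape grouping, and counts can all be pictured as filter and group operations over linked records. This is a rough sketch, assuming programs are flat records held in memory; every drug, company, indication, field, and function name is a placeholder, not Maven Bio data or its API.

```python
from collections import Counter, defaultdict

# Placeholder records for illustration only; not real pipeline data.
PROGRAMS = [
    {"drug": "Drug A", "company": "Company X", "indication": "Indication 1", "phase": "Phase 3"},
    {"drug": "Drug B", "company": "Company Y", "indication": "Indication 1", "phase": "Phase 2"},
    {"drug": "Drug C", "company": "Company X", "indication": "Indication 1", "phase": "Phase 3"},
    {"drug": "Drug D", "company": "Company Y", "indication": "Indication 2", "phase": "Phase 1"},
]


def discover(programs, **criteria):
    """Keep only the programs whose fields equal every given criterion."""
    return [p for p in programs if all(p[k] == v for k, v in criteria.items())]


def landscape(programs, indication, group_by):
    """Group the drugs in one indication by a chosen field."""
    groups = defaultdict(list)
    for program in discover(programs, indication=indication):
        groups[program[group_by]].append(program["drug"])
    return dict(groups)


def count_by(programs, field):
    """Count programs per distinct value of a field."""
    return Counter(p[field] for p in programs)


print(landscape(PROGRAMS, "Indication 1", group_by="phase"))
# {'Phase 3': ['Drug A', 'Drug C'], 'Phase 2': ['Drug B']}
```

Passing group_by="company" regroups the same landscape by sponsor without changing the filter.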

The Maven Bio MCP server authenticates every call and enforces read-only access and response limits. Users sign in via OAuth 2.1 with their existing Maven Bio identity.
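
OAuth 2.1 builds PKCE (RFC 7636) into the authorization code flow. As a minimal sketch, the verifier and challenge step with the standard S256 challenge method looks roughly like this. The function names are hypothetical, and Maven Bio's endpoints and scopes are not shown.

```python
import base64
import hashlib
import hmac
import secrets


def s256_challenge(verifier):
    """Unpadded base64url encoding of SHA-256(verifier), per RFC 7636."""
    digest = hashlib.sha256(verifier.encode("ascii")).digest()
    return base64.urlsafe_b64encode(digest).rstrip(b"=").decode("ascii")


def make_pkce_pair():
    """Client side (hypothetical helper): create a verifier and its challenge."""
    verifier = secrets.token_urlsafe(32)  # 32 random bytes, 43 characters
    return verifier, s256_challenge(verifier)


def verify_pkce(verifier, stored_challenge):
    """Server side (hypothetical helper): check the verifier at token exchange."""
    return hmac.compare_digest(s256_challenge(verifier), stored_challenge)


# The challenge goes out with the authorization request;
# the verifier is revealed only when the code is exchanged for a token.
verifier, challenge = make_pkce_pair()
print(verify_pkce(verifier, challenge))  # True
```

Because only the hash travels in the first request, an intercepted authorization code cannot be redeemed without the original verifier.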

Tools

  • aggregate_records
  • fetch_related
  • get_artifact
  • get_deals
  • get_financials
  • get_financings
  • get_monitors
  • get_recent_events
  • list_artifacts
  • match_entity
  • read_document
  • research_bio_evidence
  • research_entity
  • research_landscape
  • search_documents
  • search_entities
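
MCP clients invoke tools like these through JSON-RPC 2.0 tools/call requests. The sketch below only builds such a message and does not send it. The tool name comes from the list above and the helper function is hypothetical; the arguments are left empty, and the real input schemas would come from the server's tools/list response.

```python
import json


def tool_call(request_id, name, arguments):
    """Hypothetical helper: build an MCP tools/call request as a dict."""
    return {
        "jsonrpc": "2.0",
        "id": request_id,
        "method": "tools/call",
        "params": {"name": name, "arguments": arguments},
    }


# Fill in the arguments from the tool's input schema in the tools/list response.
request = tool_call(1, "match_entity", {})
payload = json.dumps(request)
print(payload)
```

In practice Claude issues these calls itself, so users only ask in plain language.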

Only use plugins from developers you trust. Anthropic does not control which tools developers make available and cannot verify that they will work as intended or that they won’t change.
