McAfee

Instant scam protection for messages, links, and more

Steer clear of scams while you chat. McAfee brings real-time scam detection directly into Claude, so you know what to trust before you click. Share a suspicious email, text, social media message, or link to get an instant analysis, a clear explanation of the risk, and guidance on what to do next.

Tools

  • check_email_for_scam
  • check_text_for_scam
  • check_website_url

Only use plugins from developers you trust. Anthropic does not control which tools developers make available and cannot verify that they will work as intended or that they won’t change.

Other plugins

Gmail

Draft replies, summarize threads, and search your inbox

By Google

Microsoft 365

Access SharePoint, OneDrive, Outlook, and Teams directly in Claude

By Anthropic

Slack

Auto-connect

Send messages, create canvases, and fetch Slack data

By Slack

Shopify

Build, manage, and analyze your Shopify store

By Shopify

HubSpot

Auto-connect

CRM context for every answer, insight, and action

By HubSpot

Firecrawl

Search and extract web data

By Firecrawl
