MCP Apps
Anthropic verified
Claude Code skill for building MCP Apps with interactive UIs
- Installs: 2,088
Skills for creating MCP Apps with the MCP Apps SDK
Other plugins
Frontend Design
Anthropic verified
Frontend design skill for UI/UX implementation
Superpowers
Anthropic verified
Core skills library for Claude Code: TDD, debugging, collaboration patterns, and proven techniques
Code Review
Anthropic verified
Automated code review for pull requests using multiple specialized agents with confidence-based scoring
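The listing does not describe how the scoring works. The Code Review plugin's own page does: each finding is scored on a 0 to 100 confidence scale, and only high-confidence issues (default threshold: 80) are posted as comments. That filtering is sketched here. The Finding type, the keep_confident helper, the agent names, and the sample findings are all hypothetical, not taken from the plugin.

```python
from dataclasses import dataclass


@dataclass(frozen=True)
class Finding:
    """Hypothetical record for one issue raised by one review agent."""
    agent: str
    message: str
    confidence: int  # Scale: 0 to 100


def keep_confident(findings, threshold=80):
    """Hypothetical helper: drop findings below the threshold,
    then order the rest from most to least confident."""
    kept = [f for f in findings if f.confidence >= threshold]
    return sorted(kept, key=lambda f: f.confidence, reverse=True)


# Made-up sample findings from three hypothetical agents.
findings = [
    Finding("security", "user input reaches a shell command", 85),
    Finding("style", "variable name could be clearer", 40),
    Finding("bugs", "loop skips the last element", 92),
]

for finding in keep_confident(findings):
    print(finding.confidence, finding.agent, finding.message)
```

Raising the threshold trades recall for fewer false positives in the review.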
Context7
Anthropic verified
Upstash Context7 MCP server for up-to-date documentation lookup. Connects to Context7's hosted remote MCP server (https://mcp.context7.com/mcp) to pull version-specific documentation and code examples directly from source repositories into your LLM context. No local Node.js or npx is required. Authenticate with Context7 when prompted.
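To show what a hosted remote server means in practice, this minimal sketch prints a JSON client entry that points at the URL instead of launching a local process. Only the URL comes from the listing. The mcpServers layout, the type and url keys, and the entry name context7 are assumptions about a typical MCP client config file, so check your client's documentation for its exact schema.

```python
import json

CONTEXT7_URL = "https://mcp.context7.com/mcp"  # From the listing

# Assumed config layout: key names and the entry name are not from the listing.
config = {
    "mcpServers": {
        "context7": {
            "type": "http",       # Assumed label for a remote HTTP transport
            "url": CONTEXT7_URL,  # No command to run, so no local Node.js or npx
        }
    }
}

rendered = json.dumps(config, indent=2)
print(rendered)
```

The sketch stores no credentials, since the listing says authentication happens when prompted.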
Code Simplifier
Anthropic verified
Agent that simplifies and refines code for clarity, consistency, and maintainability while preserving functionality
Playwright
Anthropic verified
Browser automation and end-to-end testing MCP server by Microsoft. Enables Claude to interact with web pages, take screenshots, fill forms, click elements, and perform automated browser testing workflows.
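The listing does not say how the Playwright server is started. As a rough sketch, assuming it runs as a local process launched through npx, a JSON client entry might be generated like this. The mcpServers layout, the command and args keys, the entry name playwright, and the package name @playwright/mcp are assumptions, not details from the listing, and the plugin may configure this for you.

```python
import json

# Assumed config layout and package name; neither is from the listing.
config = {
    "mcpServers": {
        "playwright": {
            "command": "npx",                    # Assumes Node.js is installed locally
            "args": ["@playwright/mcp@latest"],  # Assumed package for the MCP server
        }
    }
}

rendered = json.dumps(config, indent=2)
print(rendered)
```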