BrowserStack

Plan, run, debug, and fix tests across web and mobile

Manage test cases, execute manual or automated tests, debug failures, and get suggested fixes.

Test from any AI tool: Connect the BrowserStack Test Platform to the tools you already use, such as IDEs, LLMs, or agentic workflows.

Test with natural language: Create test cases and test runs, launch sessions on real browsers and devices, run accessibility and visual checks, pull failure logs, and get AI root cause analysis, all from plain-English prompts.

Reduce context switching: Keep all project context in one place and trigger actions directly from your IDE or LLM.

Tools

  • accessibilityExpert
  • addTestResult
  • createAccessibilityAuthConfig
  • createLCASteps
  • createProjectOrFolder
  • createTestCase
  • createTestRun
  • fetchAccessibilityIssues
  • fetchAutomationScreenshots
  • fetchBuildInsights
  • fetchRCA
  • fetchSelfHealedSelectors
  • getAccessibilityAuthConfig
  • getBuildId
  • getFailureLogs
  • getSubTestPlan
  • getTestPlan
  • help-asset-upload
  • listBuildId
  • listFolders
  • listSubTestPlans
  • listTestCaseTemplates
  • listTestCases
  • listTestIds

Only use plugins from developers you trust. Anthropic does not control which tools developers make available and cannot verify that they will work as intended or that they won’t change.

Atlassian

Auto-connect

Search, read, and update Jira, Confluence, Bitbucket, Loom, and other Atlassian apps with your existing Atlassian permissions.

By Atlassian

Linear

Auto-connect

Manage issues, projects, and team workflows in Linear

By Linear (Linear Orbit, Inc.)

Wispr Flow

Auto-connect

Your meetings, notes, and tasks from Wispr Flow, now available as native context for Claude.

By Wispr Flow

Notion

Auto-connect

Connect your Notion workspace to search, update, and power workflows across tools

By Notion

Supabase

Auto-connect

Manage databases, authentication, and storage

By Supabase

Vercel

Auto-connect

Analyze, debug, and manage projects and deployments

By Vercel
