MCP Connections - Automations.app

12 MCP connection skills for remote servers, OAuth, API keys, tool discovery, scoped agent access, safe gateway mapping, troubleshooting and revocation.

  • Developer tier: Verified. Verified plugins come from developers whose identity Anthropic has verified.
  • Made by Automations.app

What’s included

  • mcp-agent-connection-plan: Prepare an MCP connection plan for an AI host that uses an authorized workspace connection, including the supported host configuration, the grant flow and a read-only test.
  • mcp-auth-method-selection: Choose or review a documented authentication mechanism for an external MCP server (OAuth, custom-header API keys, bearer tokens or truly public tools) without exposing secrets.
  • mcp-error-and-rate-limit-triage: Diagnose failed MCP connections and approved reads using sanitized HTTP/JSON-RPC evidence, protocol version, scopes, timeouts, quotas and bounded retry design.
  • mcp-gateway-mapping: Plan how an authorized platform can act as MCP host/client to an external server and present explicitly approved capabilities to downstream agents without conflating credentials or server roles.
  • mcp-oauth-connection-review: Plan or review an MCP OAuth authorization flow using resource and authorization-server metadata, issuer/resource binding, PKCE and explicit account selection.
  • mcp-read-only-tool-review: Review MCP tools for actual read-only behavior, downstream effects, sensitive results and account isolation before approving narrowly scoped access.
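
Two of the mechanisms these skills mention, PKCE and bounded retries, can be sketched in a few lines. This is a minimal illustration, not the plugin's own code: it assumes the S256 PKCE method from RFC 7636 and capped exponential backoff for read requests. The function names, the set of retryable status codes and the numeric limits are all hypothetical choices.

```python
import base64
import hashlib
import secrets
from typing import Optional, Tuple

# Assumed retry policy: these values are illustrative, not from the plugin.
RETRYABLE_STATUSES = {429, 502, 503, 504}
MAX_ATTEMPTS = 4
BASE_DELAY_SECONDS = 0.5
MAX_DELAY_SECONDS = 8.0


def s256_challenge(verifier: str) -> str:
    """Hypothetical helper: base64url(SHA-256(verifier)) without padding."""
    digest = hashlib.sha256(verifier.encode("ascii")).digest()
    return base64.urlsafe_b64encode(digest).rstrip(b"=").decode("ascii")


def new_pkce_pair() -> Tuple[str, str]:
    """Hypothetical helper: return a fresh (verifier, challenge) pair."""
    # 32 random bytes encode to 43 URL-safe characters, the RFC 7636 minimum.
    verifier = secrets.token_urlsafe(32)
    return verifier, s256_challenge(verifier)


def retry_delay(
    status: int, attempts_made: int, retry_after: Optional[float] = None
) -> Optional[float]:
    """Hypothetical helper: seconds to wait before retrying, or None to stop."""
    # Stop on non-transient errors (such as 401 or 403) or an exhausted budget.
    if status not in RETRYABLE_STATUSES or attempts_made >= MAX_ATTEMPTS:
        return None
    # Honor a server-supplied wait, but give up if it exceeds the cap.
    if retry_after is not None:
        return retry_after if retry_after <= MAX_DELAY_SECONDS else None
    # Otherwise double the delay after each attempt, up to the cap.
    return min(BASE_DELAY_SECONDS * 2 ** (attempts_made - 1), MAX_DELAY_SECONDS)


verifier, challenge = new_pkce_pair()  # keep the verifier secret; never log it
print([retry_delay(429, n) for n in range(1, 5)])  # [0.5, 1.0, 2.0, None]
```

The challenge goes in the authorization request, and the verifier is sent only in the later token request. The sketch treats 401 and 403 as non-retryable because they usually point to a credential or scope problem that waiting will not fix.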

Other plugins

Supabase

Auto-connect

Manage databases, authentication, and storage

Vercel

Auto-connect

Analyze, debug, and manage projects and deployments

Cloudflare

Build websites and applications, and manage your Cloudflare account

Small Business

Pre-built small business workflows to help you run and grow your business. Supports a majority of the tools you already use. You approve every step that touches money or customers. Install and then ask Claude to help you get onboarded.

Datadog

Auto-connect

Debug and resolve issues using Datadog telemetry

Netlify

Create, deploy, manage, and secure websites on Netlify.
