Convex

Get Convex setup instructions, integration guidance, and scaling advice directly in Claude.

Connect Claude to official Convex guidance for building full-stack JavaScript and TypeScript applications.

The connector provides four tools:

• Start a Convex app: get a scaffold command, template recommendations, and setup steps.

• Add Convex to an existing project: get installation instructions, framework-specific client wiring, and authentication guidance.

• Get scaling guidance: explore indexes, pagination, realtime queries, workflows, storage, and multi-tenant architecture.

• Read the Convex runbook: retrieve the complete setup guide or a specific section.
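Three of the scaling topics above (indexes, pagination, and multi-tenant architecture) tend to work together. Here is a minimal sketch in plain TypeScript of cursor pagination over a tenant-scoped index. It does not use the Convex API and is not output from the connector. The Task type, buildIndex, pageForTenant, and the sample rows are hypothetical, and it assumes seq is unique within a tenant and the page size is at least 1.

```typescript
// Hypothetical row type for illustration; not a Convex schema.
interface Task {
  tenantId: string;
  seq: number; // assumed unique within a tenant
  title: string;
}

interface Page {
  items: Task[];
  cursor: number | null; // seq of the last item, or null when no rows remain
}

// Stand-in for an index on (tenantId, seq): group by tenant, sort by seq.
function buildIndex(rows: Task[]): Map<string, Task[]> {
  const index = new Map<string, Task[]>();
  for (const row of rows) {
    const bucket = index.get(row.tenantId) ?? [];
    bucket.push(row);
    index.set(row.tenantId, bucket);
  }
  index.forEach((bucket) => bucket.sort((a, b) => a.seq - b.seq));
  return index;
}

// Returns up to `size` rows (assumed >= 1) for one tenant, after the cursor.
function pageForTenant(
  index: Map<string, Task[]>,
  tenantId: string,
  after: number | null,
  size: number,
): Page {
  const bucket = index.get(tenantId) ?? [];
  // Binary search for the first row with seq > after (skipped on page one).
  let lo = 0;
  let hi = bucket.length;
  while (after !== null && lo < hi) {
    const mid = (lo + hi) >> 1;
    if (bucket[mid].seq <= after) lo = mid + 1;
    else hi = mid;
  }
  const items = bucket.slice(lo, lo + size);
  const hasMore = lo + size < bucket.length;
  return { items, cursor: hasMore ? items[items.length - 1].seq : null };
}

// Made-up sample data for two tenants.
const taskIndex = buildIndex([
  { tenantId: "acme", seq: 3, title: "a3" },
  { tenantId: "globex", seq: 1, title: "g1" },
  { tenantId: "acme", seq: 1, title: "a1" },
  { tenantId: "acme", seq: 2, title: "a2" },
]);
const firstPage = pageForTenant(taskIndex, "acme", null, 2); // a1, a2; cursor 2
const secondPage = pageForTenant(taskIndex, "acme", firstPage.cursor, 2); // a3; cursor null
```

Because the lookup starts from the tenant key, one tenant's page never scans or returns another tenant's rows. The cursor lets each page resume from a known position instead of counting past an offset.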

These tools only return instructions and reference material. They do not execute commands, modify projects, inspect customer databases, or deploy applications.

Tools

  • add_convex_to_existing_project
  • get_convex_scaling_guidance
  • get_runbook
  • start_convex_app
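To show where these identifiers appear in practice, here is a minimal sketch for the Model Context Protocol (MCP), where a client invokes a tool with a JSON-RPC tools/call message. Only the four tool names come from this listing. The buildToolCall helper is hypothetical, so check the connector's published input schema for the real parameters.

```typescript
// The four tool names, as listed by the connector.
type ConvexTool =
  | "add_convex_to_existing_project"
  | "get_convex_scaling_guidance"
  | "get_runbook"
  | "start_convex_app";

// MCP uses JSON-RPC 2.0 messages.
interface ToolCallRequest {
  jsonrpc: "2.0";
  id: number;
  method: "tools/call";
  params: { name: ConvexTool; arguments: Record<string, unknown> };
}

// Hypothetical helper: builds the request object only and sends nothing.
function buildToolCall(
  id: number,
  tool: ConvexTool,
  args: Record<string, unknown> = {},
): ToolCallRequest {
  return {
    jsonrpc: "2.0",
    id,
    method: "tools/call",
    params: { name: tool, arguments: args },
  };
}

// Builds a request for the get_runbook tool.
const runbookCall = buildToolCall(1, "get_runbook");
```

Typing the tool name as a union means a misspelled identifier fails at compile time.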

Only use plugins from developers you trust. Anthropic does not control which tools developers make available and cannot verify that they will work as intended or that they won’t change.

Other plugins

Atlassian

Auto-connect

Search, read and update Jira, Confluence, Bitbucket, Loom and other Atlassian apps with your existing Atlassian permissions.

By Atlassian

Supabase

Auto-connect

Manage databases, authentication, and storage

By Supabase

Vercel

Auto-connect

Analyze, debug, and manage projects and deployments

By Vercel

Linear

Auto-connect

Manage issues, projects & team workflows in Linear

By Linear (Linear Orbit, Inc.)

Context7

Up-to-date docs for LLMs and AI code editors

By Context7

Cloudflare

Build websites and applications, and manage your Cloudflare account

By Cloudflare
