MCP Instana Server

MCP Instana Server for Observability

  • Developer tier: Verified. Verified plugins come from developers whose identity Anthropic has verified.
  • Made by MCP Instana Team

Other plugins

Google Drive

Search, read, and upload files instantly

Gmail

Draft replies, summarize threads, and search your inbox

Google Calendar

Manage your schedule and coordinate meetings effortlessly

Microsoft 365

Access SharePoint, OneDrive, Outlook, and Teams directly in Claude

Canva (Auto-connect)

Search, create, autofill, and export Canva designs

Slack (Auto-connect)

Send messages, create canvases, and fetch Slack data
