MCP Memory

Hosted persistent memory for AI agents that learns which facts help and lets the rest fade. One key works across Claude Code, Cursor, VS Code, and ChatGPT, with no infrastructure to run.

  • Developer tier: Verified (verified plugins come from developers whose identity Anthropic has verified)
  • Made by Mnemoverse <hello@mnemoverse.com>
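
The listing does not say how MCP Memory decides which facts help and which fade. As a rough illustration of the idea only, here is a minimal sketch assuming exponential decay with feedback-based reweighting. The technique, the `Fact` class, the `rank` helper, the 30-day half-life, and the feedback step are all hypothetical and are not Mnemoverse's algorithm.

```python
from dataclasses import dataclass

# Assumption: hypothetical tuning values, not taken from the product.
HALF_LIFE_DAYS = 30.0
FEEDBACK_STEP = 0.5


@dataclass
class Fact:
    """Hypothetical stored memory whose relevance decays over time."""

    text: str
    weight: float = 1.0
    last_updated_day: float = 0.0

    def score(self, today: float) -> float:
        # The weight halves every HALF_LIFE_DAYS since the last update.
        age = today - self.last_updated_day
        return self.weight * 0.5 ** (age / HALF_LIFE_DAYS)

    def feedback(self, helpful: bool, today: float) -> None:
        # Fold in the decay so far, then scale the weight up or down.
        factor = 1 + FEEDBACK_STEP if helpful else 1 - FEEDBACK_STEP
        self.weight = self.score(today) * factor
        self.last_updated_day = today


def rank(facts: list, today: float) -> list:
    """Hypothetical helper: return facts ordered from highest to lowest score."""
    return sorted(facts, key=lambda fact: fact.score(today), reverse=True)


# Made-up example facts, both stored on day 0.
useful = Fact("Project uses tabs for indentation")
ignored = Fact("Meeting moved to Tuesday")
useful.feedback(helpful=True, today=30)

for fact in rank([ignored, useful], today=60):
    print(fact.text, fact.score(60))
```

Under these assumptions, the fact marked helpful on day 30 scores 0.375 on day 60, while the fact that never received feedback has faded to 0.25.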

Tools

  • memory_write
  • memory_read
  • memory_list_recent
  • memory_feedback
  • memory_stats
  • memory_delete
  • memory_delete_domain
  • memory_create_room
  • memory_invite_to_room
  • memory_join_room
  • memory_list_rooms
  • vault_list
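
An MCP client invokes tools like these with a JSON-RPC 2.0 `tools/call` request that carries the tool name and its arguments. The minimal sketch below only builds those messages and sends nothing. The tool names come from the list above; `tool_call` is the sketch's own helper, and `<argument name>` is a placeholder, since the listing does not publish input schemas.

```python
import itertools
import json

# Each JSON-RPC request gets its own id so responses can be matched to it.
_request_ids = itertools.count(1)


def tool_call(name: str, arguments: dict) -> str:
    """Hypothetical helper: serialize an MCP tools/call request."""
    return json.dumps({
        "jsonrpc": "2.0",
        "id": next(_request_ids),
        "method": "tools/call",
        "params": {"name": name, "arguments": arguments},
    })


# Replace <argument name> with the name from each tool's inputSchema.
write_request = tool_call("memory_write", {"<argument name>": "Project uses tabs"})
read_request = tool_call("memory_read", {"<argument name>": "indentation style"})

print(write_request)
print(read_request)
```

The real argument names should come from the server itself: a `tools/list` request returns an `inputSchema` for each tool.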

Only use plugins from developers you trust. Anthropic does not control which tools developers make available and cannot verify that they will work as intended or that they won’t change.

Other plugins

Google Drive

Search, read, and upload files instantly

By Google

Gmail

Draft replies, summarize threads, and search your inbox

By Google

Google Calendar

Manage your schedule and coordinate meetings effortlessly

By Google

Microsoft 365

Access SharePoint, OneDrive, Outlook, and Teams directly in Claude

By Anthropic

Canva

Auto-connect

Search, create, autofill, and export Canva designs

By Canva

Slack

Auto-connect

Send messages, create canvases, and fetch Slack data

By Slack
