MCP Server Dev

Skills for designing and building MCP servers that work seamlessly with Claude. Guides you through deployment models (remote HTTP, MCPB, local), tool design patterns, auth, and interactive MCP apps.

  • Installs: 33,959

This plugin is a guide to designing and building MCP (Model Context Protocol) servers for Claude. It provides three composable skills that walk you through the whole process: choosing a deployment model and tool design pattern, scaffolding code, adding authentication, and packaging for distribution. It covers remote streamable-HTTP servers, interactive MCP apps with embedded UI widgets, and MCPB bundles for local machine access.
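
To see what the remote and local options have in common, here is a minimal sketch of one tool handler behind two transports. MCP messages are JSON-RPC 2.0, and the stdio transport sends one message per line. The echo tool and the functions handle, serve_stdio, and serve_http_body are hypothetical names, not code the plugin generates. The sketch skips the initialize handshake, input validation, auth, and HTTP streaming.

```python
import io
import json

# Hypothetical tool: the name "echo" and its schema are illustrative only.
TOOLS = [{
    "name": "echo",
    "description": "Return the given text unchanged.",
    "inputSchema": {
        "type": "object",
        "properties": {"text": {"type": "string"}},
        "required": ["text"],
    },
}]


def handle(request: dict) -> dict:
    """Map one JSON-RPC request to one response, independent of transport."""
    response = {"jsonrpc": "2.0", "id": request["id"]}
    method = request["method"]
    params = request.get("params", {})
    if method == "tools/list":
        response["result"] = {"tools": TOOLS}
    elif method == "tools/call" and params.get("name") == "echo":
        text = params["arguments"]["text"]
        response["result"] = {"content": [{"type": "text", "text": text}]}
    elif method == "tools/call":
        response["error"] = {"code": -32602, "message": "Unknown tool"}
    else:
        response["error"] = {"code": -32601, "message": "Method not found"}
    return response


def serve_stdio(stdin, stdout) -> None:
    """Local transport (hypothetical helper): one JSON message per line."""
    for line in stdin:
        if not line.strip():
            continue
        message = json.loads(line)
        if "id" not in message:  # notifications get no response
            continue
        stdout.write(json.dumps(handle(message)) + "\n")
        stdout.flush()


def serve_http_body(body: bytes) -> bytes:
    """Remote transport (hypothetical helper): POST body in, JSON body out."""
    return json.dumps(handle(json.loads(body))).encode("utf-8")


# Send the same call through both transports, using in-memory streams for stdio.
call = {"jsonrpc": "2.0", "id": 1, "method": "tools/call",
        "params": {"name": "echo", "arguments": {"text": "hi"}}}
out = io.StringIO()
serve_stdio(io.StringIO(json.dumps(call) + "\n"), out)
stdio_reply = json.loads(out.getvalue())
http_reply = json.loads(serve_http_body(json.dumps(call).encode("utf-8")))
print(stdio_reply == http_reply)  # True
```

Keeping tool logic separate from the transport is what makes the deployment choice easier to revisit later.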

The core build-mcp-server skill follows a five-phase workflow: it asks about your use case, recommends a deployment model (remote HTTP, elicitation, MCP app, MCPB, or local stdio), selects a tool design pattern (one-tool-per-action, or search+execute for large APIs), picks a framework (the TypeScript SDK, or FastMCP for Python), and scaffolds your project.

The build-mcp-app skill adds interactive UI rendered directly in chat via sandboxed iframes: form widgets, searchable pickers, confirmation dialogs, charts, and live-updating status displays.

The build-mcpb skill packages local stdio servers, together with their runtime, into installable bundles that require no Node.js or Python on the user's machine.
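
The search+execute pattern is easiest to see in code. In this minimal sketch, the server exposes two tools, one to find an action and one to run it, instead of registering a separate tool for every API action. The invoice catalog, the names search_actions and execute_action, and the keyword-count ranking are all assumptions for illustration, not the plugin's scaffold or any SDK's API.

```python
import inspect
from dataclasses import dataclass
from typing import Any, Callable


@dataclass(frozen=True)
class Action:
    description: str
    run: Callable[..., Any]


# Hypothetical catalog standing in for a large API; the handlers are stubs.
CATALOG = {
    "create_invoice": Action(
        "Create an invoice for a customer",
        lambda customer, cents: {"customer": customer, "cents": cents},
    ),
    "void_invoice": Action(
        "Void an existing invoice",
        lambda invoice_id: {"voided": invoice_id},
    ),
    "list_customers": Action("List all customers", lambda: ["acme", "globex"]),
}


def search_actions(query: str, limit: int = 5) -> list:
    """Tool 1 (hypothetical): rank actions by how many query words they contain."""
    words = query.lower().split()
    scored = []
    for name, action in CATALOG.items():
        haystack = f"{name} {action.description}".lower()
        score = sum(word in haystack for word in words)
        if score:
            scored.append((-score, name))  # negate so the best match sorts first
    return [
        {
            "name": name,
            "description": CATALOG[name].description,
            # Parameter names tell the caller what execute_action expects.
            "parameters": list(inspect.signature(CATALOG[name].run).parameters),
        }
        for _, name in sorted(scored)[:limit]
    ]


def execute_action(name: str, arguments: dict) -> Any:
    """Tool 2 (hypothetical): run one catalog action by name."""
    if name not in CATALOG:
        raise ValueError(f"Unknown action: {name}")
    return CATALOG[name].run(**arguments)


matches = search_actions("void invoice")
result = execute_action(matches[0]["name"], {"invoice_id": "inv_1"})
print(result)  # {'voided': 'inv_1'}
```

The tool list stays at two entries however large the catalog grows, at the cost of an extra search call before an action runs. For a small API, one-tool-per-action avoids that extra step.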

How to use:

  • /mcp-server-dev:build-mcp-server is the entry skill and starts the guided workflow. Asking "help me build an MCP server" does the same.
  • /mcp-server-dev:build-mcp-app adds interactive widgets, such as contact pickers or confirmation dialogs, to your server.
  • /mcp-server-dev:build-mcpb packages a local server into a distributable MCPB bundle.

The skills include reference files covering auth flows, widget templates, iframe sandbox constraints, manifest schemas, and security hardening.
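
For a rough picture of what the packaging step produces, the sketch below assumes an MCPB bundle is a zip archive with a manifest.json at its root next to the server files. The build_bundle helper, the server name, and the paths are hypothetical, and the manifest fields shown are an assumed, incomplete subset. Use the manifest schema in the skill's reference files as the authority.

```python
import io
import json
import zipfile

# Assumed, incomplete manifest; check field names against the real schema.
manifest = {
    "name": "example-server",  # hypothetical name
    "version": "0.1.0",
    "description": "Example local stdio MCP server",
    "server": {"type": "binary", "entry_point": "server/example-server"},
}


def build_bundle(manifest: dict, files: dict) -> bytes:
    """Hypothetical helper: zip manifest.json plus the server files."""
    entry_point = manifest["server"]["entry_point"]
    if entry_point not in files:
        # Fail at build time rather than on the user's machine.
        raise ValueError(f"Entry point missing from bundle: {entry_point}")
    buffer = io.BytesIO()
    with zipfile.ZipFile(buffer, "w", zipfile.ZIP_DEFLATED) as archive:
        archive.writestr("manifest.json", json.dumps(manifest, indent=2))
        for path, content in sorted(files.items()):
            archive.writestr(path, content)
    return buffer.getvalue()


# Placeholder bytes stand in for a self-contained server executable.
bundle = build_bundle(manifest, {"server/example-server": b"placeholder"})
with zipfile.ZipFile(io.BytesIO(bundle)) as archive:
    names = archive.namelist()
print(names)  # ['manifest.json', 'server/example-server']
```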

Other plugins

Frontend Design

Frontend design skill for UI/UX implementation

Superpowers

Core skills library for Claude Code: TDD, debugging, collaboration patterns, and proven techniques

Code Review

Automated code review for pull requests using multiple specialized agents with confidence-based scoring

Context7

Upstash Context7 MCP server for up-to-date documentation lookup. Connects to Context7's hosted remote MCP server (https://mcp.context7.com/mcp) to pull version-specific documentation and code examples directly from source repositories into your LLM context. No local Node.js or npx is required. Authenticate with Context7 when prompted.

Code Simplifier

Agent that simplifies and refines code for clarity, consistency, and maintainability while preserving functionality

Playwright

Browser automation and end-to-end testing MCP server by Microsoft. Lets Claude interact with web pages, take screenshots, fill forms, click elements, and run automated browser tests.