Trainual

Search your training, operations, and performance data.

Connect Trainual to Claude to get answers grounded in how your company actually works, across Training, Operations, and Performance. Search processes, policies, and role responsibilities, and see who has completed their training. Pull goals, scorecards, meetings, and team updates. Look up feedback, review cycles, and growth areas. Access follows your Trainual permissions.

Tools

  • fetch_curriculum_assignments
  • fetch_curriculums
  • fetch_goals
  • fetch_groups
  • fetch_meeting_items
  • fetch_meeting_transcripts
  • fetch_meetings
  • fetch_profile_documents
  • fetch_responsibilities
  • fetch_scorecards
  • fetch_softwares
  • fetch_update_assignments
  • fetch_update_templates
  • fetch_users
  • search_content

Only use plugins from developers you trust. Anthropic does not control which tools developers make available and cannot verify that they will work as intended or that they won’t change.

More plugins

Wispr Flow

Auto-connect

Your meetings, notes, and tasks from Wispr Flow are now native context for Claude.

By Wispr Flow

Notion

Auto-connect

Connect your Notion workspace to search it, update it, and power workflows across tools.

By Notion

Atlassian

Auto-connect

Search, read, and update Jira, Confluence, Bitbucket, Loom, and other Atlassian apps with your existing Atlassian permissions.

By Atlassian

HubSpot

Auto-connect

CRM context for every answer, insight, and action.

By HubSpot

Linear

Auto-connect

Manage issues, projects, and team workflows in Linear.

By Linear (Linear Orbit, Inc.)

Granola

Auto-connect

The AI notepad for meetings, now in Claude. Ask about your notes, transcripts, and meeting context.

By Granola
