MCP Tunnels

Connect Claude to a private MCP server through an Anthropic MCP tunnel. Drives the Docker Compose quickstart end to end: certificates, proxy config, cloudflared, and a verifiable sample server.

  • Installs: 1,525

The /create-docker-mcp-tunnel command runs the Docker Compose quickstart end to end, covering certificates, proxy configuration, cloudflared (Cloudflare's tunnel client), and a sample server for verifying the setup.
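
One way to check a sample server by hand is to send it an MCP `initialize` request and confirm that a JSON-RPC result comes back. The following is a minimal sketch, not the plugin's own verification step. It assumes the server speaks MCP over Streamable HTTP and is reachable from where the script runs. The protocol version, client name, helper functions, URL, and CA file path are all assumptions for illustration.

```python
import json
import ssl
import urllib.request

# Assumption: the server accepts this MCP protocol revision.
PROTOCOL_VERSION = "2025-06-18"


def build_initialize(request_id=1):
    """Hypothetical helper: build a JSON-RPC 2.0 `initialize` request."""
    return {
        "jsonrpc": "2.0",
        "id": request_id,
        "method": "initialize",
        "params": {
            "protocolVersion": PROTOCOL_VERSION,
            "capabilities": {},
            # Hypothetical client identity.
            "clientInfo": {"name": "tunnel-check", "version": "0.1.0"},
        },
    }


def parse_reply(content_type, body, request_id=1):
    """Hypothetical helper: return the result from a JSON or SSE reply."""
    if content_type.startswith("text/event-stream"):
        payloads = []
        # SSE events are separated by blank lines; keep only non-empty data.
        for event in body.replace("\r\n", "\n").split("\n\n"):
            data = [line[5:].lstrip(" ") for line in event.split("\n")
                    if line.startswith("data:")]
            if any(data):
                payloads.append("\n".join(data))
    else:
        payloads = [body]

    for payload in payloads:
        message = json.loads(payload)
        if message.get("id") != request_id:
            continue  # skip notifications and unrelated messages
        if "error" in message:
            raise RuntimeError(f"server returned an error: {message['error']}")
        if "result" in message:
            return message["result"]
    raise RuntimeError("no response matched the request id")


def probe(url, cafile=None):
    """Hypothetical helper: POST `initialize` to `url`, return serverInfo."""
    request = urllib.request.Request(
        url,
        data=json.dumps(build_initialize()).encode("utf-8"),
        headers={
            "Content-Type": "application/json",
            "Accept": "application/json, text/event-stream",
        },
        method="POST",
    )
    # With cafile set, TLS is verified against that CA certificate.
    context = ssl.create_default_context(cafile=cafile)
    with urllib.request.urlopen(request, context=context, timeout=10) as reply:
        content_type = reply.headers.get("Content-Type", "")
        result = parse_reply(content_type, reply.read().decode("utf-8"))
    return result["serverInfo"]
```

A call such as `probe("https://localhost:8443/mcp", cafile="ca.pem")` (hypothetical URL and path) would return the server's name and version if the certificate and endpoint are both working. The parser accepts plain JSON and event streams because a Streamable HTTP server may answer with either.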

Other plugins

Frontend Design

Frontend design skill for UI/UX implementation

Superpowers

Core skills library for Claude Code: TDD, debugging, collaboration patterns, and proven techniques

Code Review

Automated code review for pull requests using multiple specialized agents with confidence-based scoring

Context7

Upstash Context7 MCP server for up-to-date documentation lookup. Connects to Context7's hosted remote MCP server (https://mcp.context7.com/mcp) to pull version-specific documentation and code examples directly from source repositories into your LLM context. No local Node.js or npx is required. Authenticate with Context7 when prompted.
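
Because the server is remote, a client entry needs only a URL rather than a local launch command. This is a minimal sketch, assuming the `mcpServers` layout with `type` and `url` keys used in Claude Code's `.mcp.json`. It is not the plugin's actual configuration; only the URL comes from the listing, and the helper and entry name are hypothetical.

```python
import json


def remote_server_config(name, url):
    """Hypothetical helper: describe one remote HTTP MCP server."""
    # Assumption: the client reads an "mcpServers" map with "type" and "url".
    return {"mcpServers": {name: {"type": "http", "url": url}}}


# "context7" is a hypothetical entry name; no command or npx args are needed.
config = remote_server_config("context7", "https://mcp.context7.com/mcp")
print(json.dumps(config, indent=2))
```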

Code Simplifier

Agent that simplifies and refines code for clarity, consistency, and maintainability while preserving functionality

Playwright

Microsoft's MCP server for browser automation and end-to-end testing. Lets Claude interact with web pages, take screenshots, fill forms, click elements, and run automated browser tests.