MCPJam

Test MCP servers, manage evaluation suites, and investigate test results from Claude.

Connect Claude to your MCPJam projects to test and improve your MCP servers. Browse saved servers, inspect their tools, create and manage evaluation suites, launch evaluation runs, and investigate failures through results and traces.

An MCPJam account and access to a project are required. Evaluation runs consume your organization’s MCPJam credits or configured provider keys. This connector accesses hosted project resources; it does not launch local stdio servers on your computer.

Tools

  • archive_goal
  • archive_swarm
  • backtest_eval_run
  • backtest_eval_run_judge
  • call_server_tool
  • cancel_eval_run
  • cancel_goal_run
  • cancel_project_server_connection
  • cancel_study_insights
  • cancel_swarm_run_insights
  • check_host_compatibility
  • compare_eval_run
  • connect_project_server
  • create_client
  • create_eval_case
  • create_eval_cases
  • create_eval_suite
  • create_goal
  • create_persona
  • create_project
  • create_project_server
  • create_swarm
  • delete_eval_case
  • delete_eval_suite
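
To show how a client invokes tools like these, here is a minimal sketch of the JSON-RPC 2.0 messages MCP uses: tools/list to discover each tool's input schema, then tools/call to run one. The tool name cancel_eval_run comes from the list. The helper mcp_request is hypothetical, and the argument name and value are placeholders to fill in from the tools/list response, since this listing does not give MCPJam's input schemas. The sketch only builds the messages; it does not connect to or authenticate with MCPJam.

```python
import json


def mcp_request(request_id, method, params=None):
    """Hypothetical helper: build a JSON-RPC 2.0 request as a dict."""
    message = {"jsonrpc": "2.0", "id": request_id, "method": method}
    # "params" is optional in JSON-RPC, so include it only when given.
    if params is not None:
        message["params"] = params
    return message


# Step 1: ask the server which tools it exposes and what inputs they take.
list_request = mcp_request(1, "tools/list")

# Step 2: call one tool by name.
# Replace the placeholders with the arguments in the tool's input schema.
call_request = mcp_request(
    2,
    "tools/call",
    {"name": "cancel_eval_run", "arguments": {"<argument-name>": "<value>"}},
)

# Serialize both messages to JSON, one per line.
for request in (list_request, call_request):
    print(json.dumps(request))
```

Reading the schemas from the tools/list response, rather than hard-coding argument names, helps a client notice when a developer changes a tool.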

Only use plugins from developers you trust. Anthropic does not control which tools developers make available and cannot verify that those tools will work as intended or that they won’t change.

Atlassian

Auto-connect

Search, read, and update Jira, Confluence, Bitbucket, Loom, and other Atlassian apps with your existing Atlassian permissions.

By Atlassian

Supabase

Auto-connect

Manage databases, authentication, and storage

By Supabase

Vercel

Auto-connect

Analyze, debug, and manage projects and deployments

By Vercel

Linear

Auto-connect

Manage issues, projects, and team workflows in Linear

By Linear (Linear Orbit, Inc.)

Context7

Up-to-date docs for LLMs and AI code editors

By Context7

Cloudflare

Build websites and applications, and manage your Cloudflare account

By Cloudflare
