MDN

Search and retrieval of MDN docs and browser compatibility data

The official MDN Claude Connector provides up-to-date search and retrieval of MDN’s web platform documentation and Browser Compatibility Data.

Tools

  • get-compat
  • get-doc
  • search
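
As a rough illustration of how a client might invoke one of these tools, the sketch below builds a request message. It assumes the connector is exposed over the Model Context Protocol (MCP), where tools are invoked with a JSON-RPC 2.0 tools/call request. The tool names come from the list above. The helper build_tool_call is hypothetical, and the arguments are left empty, since this page does not document the tools' input schemas.

```python
import json

# Tool names as listed for the MDN connector.
MDN_TOOLS = {"get-compat", "get-doc", "search"}


def build_tool_call(request_id: int, tool: str, arguments: dict) -> str:
    """Hypothetical helper: serialize an MCP tools/call request as JSON-RPC 2.0."""
    # Reject names that are not among the listed tools.
    if tool not in MDN_TOOLS:
        raise ValueError(f"unknown MDN tool: {tool}")
    # Assumption: the connector speaks MCP, so the tool name and its
    # arguments are carried in the params object.
    return json.dumps({
        "jsonrpc": "2.0",
        "id": request_id,
        "method": "tools/call",
        "params": {"name": tool, "arguments": arguments},
    })


# The arguments are left empty; fill them in from the tool's input schema.
message = build_tool_call(1, "search", {})
print(message)
```

The sketch only builds the message and does not send it. Under the same MCP assumption, a tools/list request would return each tool's actual input schema, which gives the arguments to fill in.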

Only use plugins from developers you trust. Anthropic does not control which tools developers make available and cannot verify that they will work as intended or that they won’t change.

Other plugins

Vercel

Auto-connect

Analyze, debug, and manage projects and deployments

Context7

Up-to-date docs for LLMs and AI code editors

Atlassian

Auto-connect

Search, read, and update Jira, Confluence, Bitbucket, Loom, and other Atlassian apps with your existing Atlassian permissions

Superpowers

Core skills library for Claude Code: TDD, debugging, collaboration patterns, and proven techniques

Supabase

Auto-connect

Manage databases, authentication, and storage

Linear

Auto-connect

Manage issues, projects, and team workflows in Linear
