Medidata

Medidata's MCP (Model Context Protocol) integration provides two sets of tools: Platform Help and Predictive Site Ranking. Platform Help lets users query Medidata's platform documentation for answers about products such as Rave EDC, Data Connect, and Clinical Data Studio. Predictive Site Ranking helps Intelligent Trials customers predict, during protocol planning, which clinical trial sites are likely to meet enrollment goals. It ranks sites by indication, past performance, and other study criteria.
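
To make the idea of site ranking concrete, here is a minimal sketch, assuming a simple filter-then-sort heuristic rather than Medidata's predictive model, which this page does not describe. The `Site` fields, the `rank_sites` function, the use of country as a study criterion, the scoring ratio, and the sample sites are all hypothetical and are not part of Medidata's tools or data.

```python
from dataclasses import dataclass


@dataclass(frozen=True)
class Site:
    # Hypothetical fields, not Medidata's schema.
    name: str
    indications: frozenset[str]  # indications the site has experience in
    country: str                 # stands in for "other study criteria"
    past_rate: float             # past performance: patients enrolled per month


def rank_sites(
    sites: list[Site],
    indication: str,
    countries: set[str],
    target_rate: float,
) -> list[tuple[str, float]]:
    """Hypothetical helper: return (name, score) pairs, best site first."""
    if target_rate <= 0:
        raise ValueError("target_rate must be positive")
    # Keep only sites that match the indication and the study's countries.
    eligible = [
        s for s in sites
        if indication in s.indications and s.country in countries
    ]
    # Assumed score: past rate divided by the per-site enrollment goal.
    scored = [(s.name, s.past_rate / target_rate) for s in eligible]
    # Highest score first; ties are broken alphabetically by name.
    return sorted(scored, key=lambda pair: (-pair[1], pair[0]))


# Made-up sample sites, for illustration only.
sites = [
    Site("Site A", frozenset({"oncology"}), "US", 3.0),
    Site("Site B", frozenset({"oncology", "cardiology"}), "DE", 4.5),
    Site("Site C", frozenset({"cardiology"}), "US", 6.0),
    Site("Site D", frozenset({"oncology"}), "JP", 5.0),
]
ranking = rank_sites(sites, "oncology", {"US", "DE"}, target_rate=3.0)
print(ranking)  # [('Site B', 1.5), ('Site A', 1.0)]
```

In this sketch, a score of 1.0 or more means the site has historically enrolled at or above the goal. Site C drops out on indication and Site D on country, even though both have higher past rates than the sites that remain.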

What’s included

Atlassian

Auto-connect

Search, read and update Jira, Confluence, Bitbucket, Loom and other Atlassian apps with your existing Atlassian permissions.

Vercel

Auto-connect

Analyze, debug, and manage projects and deployments

HubSpot

Auto-connect

CRM context for every answer, insight, and action

Linear

Auto-connect

Manage issues, projects, and team workflows in Linear

PubMed

Search biomedical literature from PubMed

Asana

Auto-connect

Connect to Asana to coordinate tasks, projects, and goals
