Medidata

Clinical trial software and site ranking tools

Medidata's Model Context Protocol (MCP) Connector for Claude gives Medidata users two capabilities, Platform Help and Predictive Site Ranking, exposed through the three tools listed under Tools.

Platform Help lets users search Medidata's platform documentation for answers about products such as Rave EDC, Data Connect, and Clinical Data Studio.

Predictive Site Ranking lets Intelligent Trials customers predict, during protocol planning, which clinical trial sites align with their enrollment goals. It ranks sites by indication, past performance, and other study criteria.

Tools

  • search_support_documentation
  • get_ranked_sites
  • get_supported_disease_areas

Only use plugins from developers you trust. Anthropic does not control which tools developers make available and cannot verify that they will work as intended or that they won’t change.

Other plugins

Vercel

Analyze, debug, and manage projects and deployments

PubMed

Search biomedical literature from PubMed

Context7

Up-to-date docs for LLMs and AI code editors

Stripe

Payment processing and financial infrastructure tools

Clinical Trials

Access ClinicalTrials.gov data

ChEMBL

Access the ChEMBL Database
