Meerko

Meerko is an open-source outbound engine: find B2B leads, verify their work emails, send email sequences from your own Gmail or Outlook, and sort and answer the replies. By default, every email waits for your approval.

What’s included

  • Meerko: Connects to api.meerko.ai

  • find-leads: Build a lead list from your ideal customer, with verified emails. Uses the Meerko MCP server.
  • first-customers: From your website, find 10 companies that could buy from you and who to talk to at each. Uses the Meerko MCP server.
  • pipeline: See who's interested, booked and won, and what needs you. Uses the Meerko MCP server.
  • triage-replies: Sort new replies by intent and draft answers for you to approve. Uses the Meerko MCP server.
  • write-sequence: Draft a 3-step email sequence for a table, in your voice. Uses the Meerko MCP server.

HubSpot

Auto-connect

CRM context for every answer, insight, and action

Small Business

Pre-built workflows to help you run and grow your small business. Supports most of the tools you already use. You approve every step that touches money or customers. Install it, then ask Claude to help you get onboarded.

Gmail

Draft replies, summarize threads, and search your inbox

Microsoft 365

Access SharePoint, OneDrive, Outlook, and Teams directly in Claude

Slack

Auto-connect

Send messages, create canvases, and fetch Slack data

Shopify

Build, manage, and analyze your Shopify store
