MeetGeek

MCP server for MeetGeek API integration, providing tools to manage meetings, transcripts, highlights, and insights.

MeetGeek MCP Server provides programmatic access to MeetGeek.ai’s meeting intelligence through the Model Context Protocol (MCP). Built on the official MeetGeek API, it lets developers and organizations integrate meeting data and AI-generated insights directly into their internal tools, workflows, and applications.

MeetGeek.ai is an AI-powered meeting assistant that records, transcribes, and analyzes meetings across major conferencing platforms, turning conversations into searchable, actionable knowledge. This server exposes core MeetGeek features: meeting management, detailed metadata, full transcripts, summaries, highlights, insights, team-level views, and recording uploads. Teams can use them to automate post-meeting workflows and work with MeetGeek data outside its native interface.

Designed for self-hosting and secure operation, the server authenticates with a MeetGeek API key that you supply, and offers a reliable way to embed MeetGeek’s meeting intelligence into enterprise systems, automation pipelines, and AI-driven products.

Tools

  • meetings
  • meetingDetails
  • transcript
  • highlights
  • summary
  • insights
  • teamMeetings
  • uploadRecording

Only use plugins from developers you trust. Anthropic does not control which tools developers make available and cannot verify that they will work as intended or that they won’t change.
