Meeting.ai

Record, read, and share your meeting notes with Claude.

What’s included

  • meeting-ai-edit-notes: Use when the user wants to edit, rewrite, tighten, or restructure the notes of a Meeting.ai meeting, rename a meeting, or combine several meetings into one summary, weekly digest, or project recap and…
  • meeting-ai-overview: Use when the user asks what Meeting.ai can do, or asks about their meetings, notes, transcripts, action items, contacts, Drive files, exports, tags, sharing, or workspaces in Meeting.ai. Covers the ev…
  • meeting-ai-record-meeting: Use when the user wants Meeting.ai to record, join, or take notes for an online meeting (Zoom, Google Meet, Microsoft Teams), transcribe a recording, check whether a recording is done, or stop a recor…
  • meeting-ai-setup: Use when the user wants to connect Meeting.ai, is asked to sign in or authorize, sees an authentication error from a meeting-ai tool, or asks how to switch the workspace the connector uses. Walks thro…

Small Business

Pre-built workflows to help you run and grow your small business. Supports most of the tools you already use. You approve every step that touches money or customers. Install it, then ask Claude to help you get onboarded.

Microsoft 365

Access SharePoint, OneDrive, Outlook, and Teams directly in Claude

Slack

Auto-connect

Send messages, create canvases, and fetch Slack data

Notion

Auto-connect

Connect your Notion workspace to search, update, and power workflows across tools

ClickUp

Auto-connect

Project management and collaboration for teams and agents

Zoom for Claude

Auto-connect

Search, recap, and act on your Zoom meetings
