Meeting.ai

Record, read, and share your meeting notes with Claude.

With your meeting notes as context, Claude can act accurately on what was decided in your meetings.

Connect Claude to your Meeting.ai account to access your meeting summaries, transcripts, and visual notes.

Once connected, ask Claude to...

- Brief me before my 3pm sync and find what we decided about pricing in last week's update

- Send the Meeting.ai notetaker to my Google Meet and take notes

- Summarize the decisions and action items from my last meeting

- Create a slide based on our decision from yesterday's project standup meeting

- Draft the follow-up email for my last client meeting, with decisions, owners, and next steps

Claude can only see the meeting notes your Meeting.ai account can access. Sending the notetaker to an online meeting requires a subscription plan.

Tools

  • contacts_search
  • contacts_update
  • drive_rename
  • drive_search
  • drive_tag
  • meetings_create
  • meetings_export
  • meetings_notes
  • meetings_search
  • meetings_share
  • meetings_stop
  • meetings_tag
  • meetings_transcript
  • meetings_transcript_search
  • meetings_update_notes
  • workspace_list
  • workspace_set_active

Only use plugins from developers you trust. Anthropic does not control which tools developers make available and cannot verify that they will work as intended or that they won’t change.

Other plugins

Wispr Flow

Auto-connect

Your meetings, notes, and tasks from Wispr Flow, now available as native context for Claude.

Notion

Auto-connect

Connect your Notion workspace to search, update, and power workflows across tools.

Atlassian

Auto-connect

Search, read, and update Jira, Confluence, Bitbucket, Loom, and other Atlassian apps with your existing Atlassian permissions.

HubSpot

Auto-connect

CRM context for every answer, insight, and action.

Linear

Auto-connect

Manage issues, projects, and team workflows in Linear.

Granola

Auto-connect

The AI notepad for meetings, now in Claude. Ask about your notes, transcripts, and meeting context.
