Meeting Memory by Grain

Turn Grain meeting recordings into answers, follow-ups, prep, patterns, and shareable work product. Catch up on what changed, find the source behind a claim or decision, recover commitments, prepare for meetings, spot patterns across conversations, and draft evidence-backed briefs, updates, and emails.

What’s included

  • follow-up: Draft sendable work product from Grain meetings (a follow-up email, client recap, internal update, brief, decision log, evidence pack, or ticket). Use when the user wants to send, post, or file anythi…
  • heads-up: Give the user a heads-up from Grain meeting history when their work names a specific person, company, account, or project, even though they didn't ask about meetings. Use when an email, doc, or draft…
  • prep-me: Prepare the user for an upcoming conversation using Grain meeting history. Use when the user asks for prep or a briefing on a meeting, person, or account.
  • what-did-we-say: Answer from the Grain meeting record with cited evidence. Use when the user asks what was said or decided and why, whether someone actually said or agreed to something, or what keeps coming up across…
  • what-do-i-owe: Recover open commitments from Grain meetings (a ledger of what the user owes, what others owe them, and unowned loose ends). Use when the user asks about their action items or promises, what others co…
  • where-things-stand: Reconstruct current state from Grain meetings over time. Use when the user asks where things stand or what the latest is on an account, project, topic, or person, wants to catch up after time away, or…

ClickUp

Auto-connect

Project management and collaboration for teams and agents

Small Business

Pre-built workflows to help you run and grow your small business. Supports most of the tools you already use. You approve every step that touches money or customers. Install it, then ask Claude to help you get onboarded.

Wispr Flow

Auto-connect

Your meetings, notes, and tasks from Wispr Flow, now available as native context for Claude.

Gmail

Draft replies, summarize threads, and search your inbox

Microsoft 365

Access SharePoint, OneDrive, Outlook, and Teams directly in Claude

Slack

Auto-connect

Send messages, create canvases, and fetch Slack data
