Meeting Prep Agent

Briefing pack before every client meeting

What’s included

  • client-report: Generate professional client-facing performance reports with portfolio returns, allocation breakdowns, and market commentary. Suitable for quarterly or annual distribution. Triggers on "client report"…
  • client-review: Prepare for client review meetings with portfolio performance summary, allocation analysis, talking points, and action items. Pulls together account data into a concise meeting-ready format. Use befor…
  • investment-proposal: Create professional investment proposals for prospective clients. Covers the firm's approach, proposed allocation, expected outcomes, and fee structure. Use when pitching new clients or presenting a n…
  • pptx-author: Produce a .pptx file on disk (headless) instead of driving a live PowerPoint document. Intended for managed-agent sessions with no open Office app.

  • meeting-prep-agent: Builds a briefing pack before a client or prospect meeting, covering relationship history from CRM, holdings and recent activity, market context, and a suggested agenda. Use ahead of any client meeting; pairs…

Small Business

Pre-built workflows to help you run and grow your small business. Supports most of the tools you already use. You approve every step that touches money or customers. Install it, then ask Claude to help you get onboarded.

HubSpot

Auto-connect

CRM context for every answer, insight, and action

Canva

Auto-connect

Search, create, autofill, and export Canva designs

Figma

Auto-connect

Generate diagrams and better code from Figma context

Shopify

Build, manage, and analyze your Shopify store

Frontend Design

Frontend design skill for UI/UX implementation
