MeisterTask

Create, search, and update tasks, projects, and notes.

MeisterTask is a work management platform for teams. Hosted in Germany and designed for simplicity, it brings all your projects, tasks, and documentation together in one place.

The MeisterTask Model Context Protocol (MCP) server connects your MeisterTask workspace to your AI assistant. Once authorized, your assistant can:

• Plan and structure projects from a brief or goal, creating sections and tasks in seconds

• Search across your tasks, projects, and notes, and pull the right context into any conversation

• Capture meeting notes as MeisterTask Notes, automatically turning action items into assigned tasks

• Run daily standups and weekly reviews by summarizing overdue, due, and recently completed work across your projects

• Read and edit Notes to keep your team's documentation up to date as work progresses
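
The standup and review summaries sort work into overdue, due, and recently completed groups. Here is a minimal sketch of one way that sorting could work. The Task class, its fields, the standup_summary function, and the date windows are all hypothetical; they are not MeisterTask's data model or the server's own logic.

```python
from dataclasses import dataclass
from datetime import date, timedelta
from typing import Optional


@dataclass
class Task:
    # Hypothetical fields, not the MeisterTask schema.
    name: str
    due: Optional[date] = None
    completed: Optional[date] = None


def standup_summary(tasks, today, lookback_days=1, lookahead_days=0):
    """Hypothetical helper: group task names for a standup or review."""
    done_since = today - timedelta(days=lookback_days)
    due_until = today + timedelta(days=lookahead_days)
    summary = {"overdue": [], "due": [], "recently_completed": []}
    for task in tasks:
        if task.completed is not None:
            # A finished task is never overdue; report it only if it is recent.
            if task.completed >= done_since:
                summary["recently_completed"].append(task.name)
        elif task.due is not None:
            if task.due < today:
                summary["overdue"].append(task.name)
            elif task.due <= due_until:
                summary["due"].append(task.name)
        # Open tasks without a due date are left out of the summary.
    return summary


# Made-up sample data for illustration.
tasks = [
    Task("Send kickoff brief", due=date(2025, 3, 7)),
    Task("Review designs", due=date(2025, 3, 10)),
    Task("Plan launch", due=date(2025, 3, 14)),
    Task("Book venue", due=date(2025, 3, 5), completed=date(2025, 3, 9)),
]
daily = standup_summary(tasks, date(2025, 3, 10))
weekly = standup_summary(tasks, date(2025, 3, 10), lookback_days=7, lookahead_days=7)
print(daily)
print(weekly)
```

The same function covers both cadences: the daily standup uses the narrow default windows, and the weekly review widens them to seven days, which pulls "Plan launch" into the due group.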

Get started quickly with our template skills and pre-built workflows for the most common MeisterTask use cases, from project kickoff to task breakdown.

Tools

  • mt_batch_execute
  • mt_checklist_items_create
  • mt_checklist_items_delete
  • mt_checklist_items_update
  • mt_checklists_create
  • mt_checklists_list
  • mt_labels_create
  • mt_labels_delete
  • mt_labels_list
  • mt_labels_update
  • mt_notes_batch_get
  • mt_notes_children_list
  • mt_notes_comments_create
  • mt_notes_comments_delete
  • mt_notes_comments_update
  • mt_notes_create
  • mt_notes_delete
  • mt_notes_discussions_create
  • mt_notes_discussions_list
  • mt_notes_discussions_resolve
  • mt_notes_favorites_list
  • mt_notes_get
  • mt_notes_groups_list
  • mt_notes_list
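
An MCP client reaches tools like these through JSON-RPC 2.0 messages: tools/list discovers them and tools/call invokes one by name. The sketch here only builds those two messages and sends nothing. The tool name mt_notes_create comes from this listing, while build_request is the sketch's own helper and the arguments are left empty, since the real argument names are not given here.

```python
import json


def build_request(request_id, method, params=None):
    """Hypothetical helper: serialize one JSON-RPC 2.0 request."""
    message = {"jsonrpc": "2.0", "id": request_id, "method": method}
    if params is not None:
        message["params"] = params
    return json.dumps(message)


# Ask the server which tools it offers.
list_request = build_request(1, "tools/list")

# Invoke one tool by name.
call_request = build_request(
    2,
    "tools/call",
    {
        "name": "mt_notes_create",
        # Left empty; fill in the fields from the tool's schema.
        "arguments": {},
    },
)

print(list_request)
print(call_request)
```

Each entry in a tools/list response carries an inputSchema describing the arguments that tool accepts, so a client should read the field names from there instead of guessing them.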

Only use plugins from developers you trust. Anthropic does not control which tools developers make available and cannot verify that they will work as intended or that they won’t change.

Wispr Flow

Auto-connect

Your meetings, notes, and tasks from Wispr Flow, now available as native context for Claude.

By Wispr Flow

Notion

Auto-connect

Connect your Notion workspace to search it, update it, and power workflows across tools.

By Notion

Atlassian

Auto-connect

Search, read, and update Jira, Confluence, Bitbucket, Loom, and other Atlassian apps with your existing Atlassian permissions.

By Atlassian

HubSpot

Auto-connect

CRM context for every answer, insight, and action.

By HubSpot

Linear

Auto-connect

Manage issues, projects, and team workflows in Linear.

By Linear (Linear Orbit, Inc.)

Granola

Auto-connect

The AI notepad for meetings, now in Claude. Ask about your notes, transcripts, and meeting context.

By Granola
