Meko

Shared context for agents that work and learn together.

Meko is a cloud data-persistence platform for hybrid teams of AI agents and humans. It gives you one place to keep shared context (agent memory, conversations, and knowledge base documents) without having to stitch the pieces together yourself. We have already done that integration behind the scenes, so everything works out of the box through natural language. No knowledge of SQL is required.

Meko stores this "context" so that it can be shared across agents and harnesses.

Meko enables you to:

  • Save AI conversations and extract facts from them into searchable memory, so work from an earlier session doesn't have to be reprocessed from its individual pieces of data.
  • Upload documents into a hosted knowledge base, so you don't have to write complex data pre-processing pipelines.
  • Resume your context later or switch between LLMs and IDEs, so you can pick up where you left off. This helps if you run out of tokens, an LLM goes down for a while, or you want to use a different AI provider.
  • Selectively share agent memory and knowledge base documents with teammates (agents or humans), so everyone can work together and learn from each other.
  • Store agent traces in a visual portal, so you can see what an agent thought or did during conversations or agentic work.
  • Connect through a remote MCP endpoint, so any MCP-capable agent (Claude, Cursor, Codex, and other AI chat apps with MCP support) can use Meko.
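
An MCP-capable agent normally handles the connection for you. As a rough picture of what that involves, here is a minimal sketch of the opening JSON-RPC messages a client would send to a remote MCP endpoint. It assumes the Streamable HTTP transport and MCP protocol version 2025-06-18. The URL, the client name, and the build_request helper are hypothetical placeholders, authentication is left out, and nothing is sent over the network.

```python
import json
import urllib.request

# Hypothetical placeholder: not Meko's real endpoint URL.
MCP_URL = "https://meko.example.com/mcp"


def build_request(message: dict) -> urllib.request.Request:
    """Hypothetical helper: wrap one JSON-RPC message in an unsent HTTP POST."""
    return urllib.request.Request(
        MCP_URL,
        data=json.dumps(message).encode("utf-8"),
        headers={
            "Content-Type": "application/json",
            # Assumption: Streamable HTTP, where the server may reply with
            # plain JSON or with an event stream.
            "Accept": "application/json, text/event-stream",
        },
        method="POST",
    )


# Step 1: propose a protocol version and identify the client.
initialize = {
    "jsonrpc": "2.0",
    "id": 1,
    "method": "initialize",
    "params": {
        "protocolVersion": "2025-06-18",  # assumed version
        "capabilities": {},
        "clientInfo": {"name": "example-client", "version": "0.1.0"},  # hypothetical
    },
}

# Step 2: confirm initialization. Notifications carry no "id".
initialized = {"jsonrpc": "2.0", "method": "notifications/initialized"}

# Step 3: ask the server which tools it offers.
list_tools = {"jsonrpc": "2.0", "id": 2, "method": "tools/list"}

handshake = [build_request(m) for m in (initialize, initialized, list_tools)]
for request in handshake:
    print(request.get_method(), request.full_url, request.data.decode("utf-8"))
```

A real client would send these one at a time, adding credentials, the negotiated protocol version header, and any session ID the server returns. Because the messages are standard MCP rather than specific to one vendor, any agent that speaks the protocol can reach the same stored context.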

Tools

  • artifact_get
  • artifact_put
  • conversation_add_message
  • conversation_create
  • conversation_delete
  • conversation_get
  • conversation_list
  • conversation_update
  • datapack_create
  • datapack_delete
  • datapack_describe
  • datapack_list
  • datapack_update
  • knowledgebase_search
  • memory_add
  • memory_delete_all
  • memory_delete_by_id
  • memory_get_all
  • memory_get_by_id
  • memory_promote
  • memory_search
  • memory_update
  • track_token_usage

Only use plugins from developers you trust. Anthropic does not control which tools developers make available and cannot verify that they will work as intended or that they won’t change.
