Melio

Access your financial data, review what’s due, and set up bills for secure payment in Melio.

Connect Melio to Claude to ask questions in plain language, understand your business finances, and take action in your Melio account. See which bills are coming due, what you’ve paid and to whom, and which payments are waiting for approval. Look up bills and payments by vendor, amount, status, or date, and see totals for the time period you choose. Results appear as clear cards right in the chat, so you can review the details at a glance.
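
As a rough illustration of that kind of lookup, here is a minimal sketch that filters bills by vendor, amount, status, or date and totals the matches. It runs on local sample data only. The Bill fields, status values, function names, vendors, and amounts are all hypothetical and do not reflect Melio's actual data model or tools.

```python
from dataclasses import dataclass
from datetime import date
from decimal import Decimal


# Hypothetical record shape, not Melio's schema.
@dataclass(frozen=True)
class Bill:
    vendor: str
    amount: Decimal
    status: str
    due: date


def find_bills(bills, vendor=None, min_amount=None, status=None,
               start=None, end=None):
    """Return bills matching every filter that was given (dates inclusive)."""
    return [
        b for b in bills
        if (vendor is None or b.vendor == vendor)
        and (min_amount is None or b.amount >= min_amount)
        and (status is None or b.status == status)
        and (start is None or b.due >= start)
        and (end is None or b.due <= end)
    ]


def total(bills):
    """Sum amounts with Decimal to avoid floating-point rounding."""
    return sum((b.amount for b in bills), Decimal("0"))


# Made-up sample data for illustration.
bills = [
    Bill("Vendor A", Decimal("120.00"), "unpaid", date(2025, 3, 5)),
    Bill("Vendor B", Decimal("80.50"), "unpaid", date(2025, 3, 20)),
    Bill("Vendor A", Decimal("45.00"), "paid", date(2025, 2, 10)),
]

# "Which unpaid bills are due in March, and what do they add up to?"
due_in_march = find_bills(bills, status="unpaid",
                          start=date(2025, 3, 1), end=date(2025, 3, 31))
print(total(due_in_march))  # prints 200.50
```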

Upload vendor invoices as PDFs or images to create bills, or add and update bills and vendors directly in the conversation. When you’re ready to pay, line up a single payment or pay several bills at once across vendors. Claude prepares each payment for you, and you review and confirm it in Melio before any money moves. Set up how your vendors receive payments, and open pending approvals in Melio to approve or decline them.
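
The prepare-then-confirm flow can be pictured as a small state machine. This is a minimal sketch, assuming three states; the state names, classes, functions, vendors, and amounts are hypothetical and are not Melio's implementation or API.

```python
from dataclasses import dataclass
from decimal import Decimal
from enum import Enum


# Hypothetical states and helpers, not Melio's API.
class Status(Enum):
    PREPARED = "prepared"
    CONFIRMED = "confirmed"
    SENT = "sent"


@dataclass
class Payment:
    vendor: str
    amount: Decimal
    status: Status = Status.PREPARED


def prepare_batch(bills):
    """Assistant step: line up one payment per (vendor, amount) pair."""
    return [Payment(vendor, amount) for vendor, amount in bills]


def confirm(payment):
    """User step: approve a prepared payment after reviewing it."""
    if payment.status is not Status.PREPARED:
        raise ValueError("only prepared payments can be confirmed")
    payment.status = Status.CONFIRMED


def send(payment):
    """Mark the payment as sent, refusing if the user has not confirmed it."""
    if payment.status is not Status.CONFIRMED:
        raise PermissionError("payment must be confirmed first")
    payment.status = Status.SENT


# Made-up bills from two vendors, prepared together.
batch = prepare_batch([("Vendor A", Decimal("120.00")),
                       ("Vendor B", Decimal("80.50"))])
confirm(batch[0])
send(batch[0])
print([p.status.value for p in batch])  # prints ['sent', 'prepared']
```

In this sketch, preparing a payment never sends it: the second payment stays in the prepared state until someone confirms it.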

Melio, a Xero company, helps U.S. small businesses and accounting firms pay bills, get paid, and manage cash flow. It is trusted by over 100,000 businesses.

Tools

  • melio_ap_query
  • melio_ap_show
  • melio_bills_manage
  • melio_bills_upload
  • melio_delivery_methods_manage
  • melio_knowledge_base
  • melio_organizations
  • melio_payments_pay
  • melio_payments_pay_batch
  • melio_payments_review
  • melio_vendors_manage

Only use plugins from developers you trust. Anthropic does not control which tools developers make available and cannot verify that they will work as intended or that they won’t change.

Other plugins

Intuit QuickBooks

Categorize bank transactions, reconcile accounts, send invoices, and run reports with QuickBooks in Claude.

By Intuit QuickBooks

Intuit Accountant Suite (Beta)

Categorize, reconcile, close, and report on QuickBooks client books with a plugin built for accounting and bookkeeping firms.

By Intuit QuickBooks

Pennylane

Ask Claude about your Pennylane data (read-only): invoices, bank transactions, ledger, financial statements, and VAT.

By Pennylane

AnythingMCP

Connect Claude to SAP, weclapp, DATEV, Odoo, Etsy, Shopware, Billbee, Sendcloud, Deutsche Bahn, Telegram, Bundesbank, and 180+ business APIs, or turn any REST, SOAP, GraphQL, or SQL API into MCP tools.

By helpcode.ai

Gemini

Connect AI assistants to live crypto markets, prediction markets, and your trading accounts, all through our secure read-only plugin.

By Gemini Space Station, LLC

etoro

etoro. Where Our Collective Intelligence Meets Your Claude

By etoro
