Melon

Browse music charts & your personalized music picks

Explore a variety of Melon charts, get personalized music recommendations, and discover your listening habits, all in one place. You can even play songs directly in the Melon app.

• Browse detailed information about artists, albums, and tracks.

• Search for songs and playlists using Melon charts and trending keywords.

• Enjoy personalized recommendations based on the songs you love and listen to most.

The service is currently available in Korean only. An English version is scheduled for release this year, anticipated in October.

Tools

  • chart_get
  • detail_get_playlist_songs
  • detail_get_content
  • detail_get_artist_songs
  • detail_get_artist_albums
  • detail_get_musicstory
  • detail_get_content_detail_url
  • genre_get_main_genres
  • genre_get_sub_genres
  • genre_get_content
  • mymusic_get_recent_content
  • mymusic_get_playlists
  • mymusic_get_most_listened_songs
  • mymusic_get_liked_list
  • mymusic_get_fan_artists_with_temperature
  • mymusic_get_my_fan_artist_temperature_history
  • newest_get_content
  • player_play_content
  • playlist_get_recommended
  • search_content
  • search_get_suggestions
  • search_musicstories
  • recomm_dj_mallang_songs
  • recomm_similar_songs

Only use plugins from developers you trust. Anthropic does not control which tools developers make available and cannot verify that they will work as intended or that they won’t change.

Other plugins

Spotify

Music and podcast recommendations, just for you.

By Spotify

Sonos

Control your Sonos system.

By Sonos, Inc.

Splice

Search Splice's sound catalog, build stacks, and more!

By Splice

Play Sheet Music

Ask Claude to generate sheet music and play it for you with a visual component.

By Model Context Protocol Community

Descript

Transcribe, edit, clean up, and clip videos and podcasts.

By Descript

beehiiv

Connect your beehiiv workspace to draft, design, analyze, and more.

By beehiiv
