Melso
Anthropic verified
Work with your company's expenses, income, taxes and Gestiones in Melso.
- Made by Melso
Other plugins
Frontend Design
Anthropic verified
Frontend design skill for UI/UX implementation
Superpowers
Anthropic verified
Core skills library for Claude Code: TDD, debugging, collaboration patterns, and proven techniques
Code Review
Anthropic verified
Automated code review for pull requests using multiple specialized agents with confidence-based scoring
Context7
Anthropic verified
Upstash Context7 MCP server for up-to-date documentation lookup. Connects to Context7's hosted remote MCP server (https://mcp.context7.com/mcp) to pull version-specific documentation and code examples directly from source repositories into your LLM context. No local Node.js or npx is required. Authenticate with Context7 when prompted.
Code Simplifier
Anthropic verified
Agent that simplifies and refines code for clarity, consistency, and maintainability while preserving functionality
Playwright
Anthropic verified
Browser automation and end-to-end testing MCP server by Microsoft. Enables Claude to interact with web pages, take screenshots, fill forms, click elements, and perform automated browser testing workflows.