Meltwater

Search and analyze billions of news articles and social posts

The Meltwater MCP server connects AI tools and workflows to Meltwater’s media and social intelligence. Using natural language, you can search billions of news articles and social posts; retrieve live metrics, trends, and sentiment; generate Boolean queries; and manage saved searches. An active Meltwater subscription is required.
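A Boolean query combines search terms with logical operators. The following is a minimal sketch of what such a query might look like, assuming a common syntax of AND, OR, NOT, parentheses, and quoted phrases; Meltwater’s exact query grammar may differ. The functions `quote` and `build_boolean_query` and the sample terms are hypothetical and are not part of the server.

```python
from collections.abc import Sequence


def quote(term: str) -> str:
    """Hypothetical helper: wrap multi-word terms in double quotes."""
    return f'"{term}"' if " " in term else term


def build_boolean_query(
    any_of: Sequence[str],
    all_of: Sequence[str] = (),
    none_of: Sequence[str] = (),
) -> str:
    """Hypothetical helper; assumes a generic AND / OR / NOT syntax."""
    # At least one of these terms must appear.
    clauses = ["(" + " OR ".join(quote(t) for t in any_of) + ")"]
    # Every one of these terms must appear.
    clauses += [quote(t) for t in all_of]
    query = " AND ".join(clauses)
    # None of these terms may appear.
    if none_of:
        query += " NOT (" + " OR ".join(quote(t) for t in none_of) + ")"
    return query


# Hypothetical sample terms.
query = build_boolean_query(["electric vehicle", "EV"], ["recall"], ["stock"])
print(query)  # ("electric vehicle" OR EV) AND recall NOT (stock)
```

Parenthesizing the OR group keeps the meaning unambiguous regardless of how a search engine ranks operator precedence.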

Tools

  • explore_plus_list_searches
  • listening_create_search
  • listening_delete_search
  • listening_get_search
  • listening_list_filter_sets
  • listening_list_searches
  • listening_update_search
  • unified_retrieval_document_retrieval_tool
  • unified_retrieval_query_gen_tool
  • unified_retrieval_statistics_retrieval_tool
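An MCP client invokes a tool by sending a JSON-RPC 2.0 `tools/call` request that names the tool and supplies its arguments. The following is a minimal sketch of building such a request for two of the tools above. It only constructs the message and sends nothing. The helper `tool_call` is hypothetical, and the argument names and values are placeholders.

```python
import json
from itertools import count

# A subset of the tool names listed above.
TOOLS = {"listening_list_searches", "listening_get_search"}

# Each JSON-RPC request gets its own id so responses can be matched to it.
_ids = count(1)


def tool_call(name, arguments=None):
    """Hypothetical helper: serialize an MCP tools/call request."""
    if name not in TOOLS:
        raise ValueError(f"unknown tool: {name}")
    return json.dumps({
        "jsonrpc": "2.0",
        "id": next(_ids),
        "method": "tools/call",
        "params": {"name": name, "arguments": arguments or {}},
    })


# Placeholder arguments: replace them with whatever each tool's inputSchema defines.
list_request = tool_call("listening_list_searches", {"<argument_name>": "<value>"})
get_request = tool_call("listening_get_search", {"<argument_name>": "<value>"})
print(list_request)
print(get_request)
```

The real argument names come from the server: an MCP `tools/list` request returns each tool’s `inputSchema`, which a client should consult rather than guessing.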

Only use plugins from developers you trust. Anthropic does not control which tools developers make available and cannot verify that they will work as intended or that they won’t change.

Other plugins

PubMed

Search biomedical literature from PubMed

By Anthropic

Firecrawl

Search and extract web data

By Firecrawl

Metricool Social Media Management

Use AI to schedule posts and to analyze and manage social media

By Metricool

Windsor.ai

Report on Instagram, Meta Ads, Google Ads, Google Analytics, Google Search Console, Google Business Profile, YouTube, TikTok, LinkedIn, and 350+ sources, and manage ads and posts.

By Windsor.ai

Windsor.ai for Social Media

Analyze and post organic social content across Instagram, Facebook, TikTok, YouTube, LinkedIn, Threads, and Google Business Profile. Reply to comments and reviews, and update videos and listings.

By Windsor.ai

Consensus

Explore scientific research

By Consensus
