Mem

The AI notebook for everything on your mind

Give Claude the full context of your second brain by connecting your Mem knowledge base. Search your AI notebook for context, capture and recall ideas, save chats into new notes, edit and update living docs, and organize your AI workspace — simply by asking Claude. Use for: synthesizing and pulling actions items from meeting notes, deep research, personal knowledge management (PKM), knowledge repository building, task management, prioritization, and content development. Example prompts: "Search my notes for pricing strategy and validate our thinking with research." "Create a note from this chat and add it to our GTM collection." "List all open tasks from this week's notes and add to my to-do list."

Tools

  • list_notes
  • create_note
  • search_notes
  • get_note
  • update_note
  • trash_note
  • restore_note
  • delete_note
  • list_collections
  • create_collection
  • search_collections
  • get_collection
  • delete_collection
  • add_note_to_collection
  • remove_note_from_collection

Only use plugins from developers you trust. Anthropic does not control which tools developers make available and cannot verify that they will work as intended or that they won’t change.

Other plugins

Notion

Auto-connect

Connect your Notion workspace to search, update, and power workflows across tools.

By Notion

Granola

Auto-connect

The AI notepad for meetings, now in Claude. Ask about your notes, transcripts, and meeting context.

By Granola

Zoom for Claude

Auto-connect

Search, recap, and act on your Zoom meetings.

By Zoom

Wispr Flow

Auto-connect

Your meetings, notes, and tasks from Wispr Flow, now native context for Claude.

By Wispr Flow

Fathom – Your Meeting Intelligence Layer

Your meeting notes, transcripts, and context, now part of every Claude conversation.

By Fathom

Plaud

Search and extract insights from your Plaud recordings.

By Plaud
