Mem0

Persistent memory for AI agents & assistants

Connect Mem0 to Claude to give your agent persistent memory across sessions. Claude can store user preferences, project context, and conversation history, then search, update, or forget those memories as new information comes in. This is useful for coding assistants that remember your codebase conventions, support agents that recall customer history, research workflows that build context over weeks, or any use case where Claude would otherwise start each session from zero. Memories are scoped per user, agent, or session. Mem0 is cloud-hosted, so no local install is needed.
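
To make the store, search, update, and forget cycle concrete, here is a minimal sketch of scoped memory. It is a toy model, not Mem0's API or implementation: the names Scope and ToyMemoryStore, their methods, and the sample users are all hypothetical, a plain substring match stands in for whatever retrieval Mem0 actually uses, and an in-process dictionary stands in for cloud storage.

```python
from dataclasses import dataclass
from itertools import count


@dataclass(frozen=True)
class Scope:
    """Hypothetical scope key identifying who owns a memory."""
    kind: str  # "user", "agent", or "session"
    name: str


class ToyMemoryStore:
    """Hypothetical in-process stand-in; not Mem0's API and not persistent."""

    def __init__(self):
        self._ids = count(1)  # sequential ids: 1, 2, 3, ...
        self._items = {}      # memory id -> (scope, text)

    def add(self, scope, text):
        # Store the text under its scope and return the new id.
        memory_id = next(self._ids)
        self._items[memory_id] = (scope, text)
        return memory_id

    def search(self, scope, query):
        # Assumption: case-insensitive substring match, limited to one scope.
        needle = query.lower()
        return [
            text
            for owner, text in self._items.values()
            if owner == scope and needle in text.lower()
        ]

    def update(self, memory_id, text):
        # Replace the text but keep the original scope.
        scope, _ = self._items[memory_id]
        self._items[memory_id] = (scope, text)

    def forget(self, memory_id):
        # Remove the memory entirely.
        del self._items[memory_id]


store = ToyMemoryStore()
alice = Scope("user", "alice")  # hypothetical sample users
bob = Scope("user", "bob")

pref_id = store.add(alice, "Prefers tabs for indentation")
store.add(bob, "Prefers two-space indentation")

# New information arrives, so the old preference is overwritten.
store.update(pref_id, "Prefers four-space indentation")
print(store.search(alice, "indentation"))  # ['Prefers four-space indentation']

store.forget(pref_id)
print(store.search(alice, "indentation"))  # []
```

Because every search in this sketch filters by scope, Alice's queries never return Bob's memories, and updating in place keeps one current preference rather than two conflicting ones.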

Tools

  • add_memory
  • search_memories
  • get_memories
  • get_memory
  • update_memory
  • delete_memory
  • delete_all_memories
  • list_entities
  • delete_entities
  • list_events
  • get_event_status

Only use plugins from developers you trust. Anthropic does not control which tools developers make available and cannot verify that they will work as intended or that they won’t change.

Other plugins

Notion

Auto-connect

Connect your Notion workspace to search, update, and power workflows across tools.

Granola

Auto-connect

The AI notepad for meetings, now in Claude. Ask about your notes, transcripts, and meeting context.

Zoom for Claude

Auto-connect

Search, recap, and act on your Zoom meetings.

Wispr Flow

Auto-connect

Your meetings, notes, and tasks from Wispr Flow, now native context for Claude.

Fathom – Your Meeting Intelligence Layer

Your meeting notes, transcripts, and context – now part of every Claude conversation.

Plaud

Search and extract insights from your Plaud recordings.
