Mend AppSec MCP

Secure code as it’s created, resolve risk faster, and make better AppSec decisions.

Bring Mend.io AppSec intelligence directly into Claude, so developers can secure software as they build it and security teams can understand and act on risk across the organization.

For developers, Mend AppSec MCP brings security into AI-assisted development workflows. Use Claude to help validate AI-generated code, check libraries before an agent installs them, investigate findings detected by Mend.io, and work through remediation with the security context Mend.io already has about your application.
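
Checking a library before an agent installs it amounts to a gate in front of the install step. Here is a minimal sketch of that idea, assuming some lookup returns known advisories for a package version. The Advisory record, the severity scale, allow_install, fake_lookup, and the sample data are all hypothetical and do not describe Mend.io's API.

```python
from dataclasses import dataclass
from typing import Callable

# Assumption: a four-level severity scale, used here for illustration only.
SEVERITY_RANK = {"low": 1, "medium": 2, "high": 3, "critical": 4}


@dataclass(frozen=True)
class Advisory:
    """Hypothetical advisory record; real results may have a different shape."""
    advisory_id: str
    severity: str


def allow_install(
    package: str,
    version: str,
    lookup: Callable[[str, str], list[Advisory]],
    block_at: str = "high",
) -> tuple[bool, list[Advisory]]:
    """Return (allowed, blocking advisories) for one package version."""
    threshold = SEVERITY_RANK[block_at]
    blocking = [
        a for a in lookup(package, version)
        if SEVERITY_RANK[a.severity] >= threshold
    ]
    return not blocking, blocking


def fake_lookup(package: str, version: str) -> list[Advisory]:
    """Hypothetical stand-in for a real dependency check, with made-up data."""
    known = {("example-lib", "1.0.0"): [Advisory("EXAMPLE-1", "critical")]}
    return known.get((package, version), [])


print(allow_install("example-lib", "1.0.0", fake_lookup)[0])  # False
print(allow_install("example-lib", "1.1.0", fake_lookup)[0])  # True
```

If the lookup raises an error, the exception propagates instead of returning an approval, so a failed check does not silently let the install through.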

For security teams, Mend AppSec MCP provides a direct way to query Mend.io platform data without digging through dashboards or building manual reports. Ask Claude to summarize critical findings, identify overdue or blocked remediation work, compare risk across applications or teams, surface trends, and generate executive-ready security updates from your data.
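
A question such as "which teams have overdue critical findings?" comes down to filtering and grouping. The sketch below shows one way that logic could look, assuming each finding carries a team, a severity, a due date, and a resolved flag. The Finding fields, the function name, and the sample records are hypothetical, not Mend.io's data model.

```python
from collections import Counter
from dataclasses import dataclass
from datetime import date


@dataclass(frozen=True)
class Finding:
    """Hypothetical finding record; the fields are assumptions."""
    team: str
    severity: str
    due: date
    resolved: bool = False


def overdue_critical_by_team(
    findings: list[Finding], today: date
) -> list[tuple[str, int]]:
    """Count unresolved critical findings past their due date, highest count first."""
    counts = Counter(
        f.team
        for f in findings
        if f.severity == "critical" and not f.resolved and f.due < today
    )
    return counts.most_common()


# Made-up sample data for illustration only.
sample = [
    Finding("payments", "critical", date(2025, 1, 10)),
    Finding("payments", "critical", date(2025, 1, 20)),
    Finding("web", "critical", date(2025, 1, 5), resolved=True),
    Finding("web", "critical", date(2025, 1, 15)),
    Finding("web", "high", date(2025, 1, 1)),
]

print(overdue_critical_by_team(sample, date(2025, 2, 1)))
# [('payments', 2), ('web', 1)]
```

Passing the date in as a parameter keeps the result reproducible, which also makes it possible to compare the same summary across reporting periods.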

From the developer fixing a single issue to the security leader running an AppSec program, Mend AppSec MCP puts the right Mend.io context into the workflow where decisions are made. It helps teams prevent new risk, resolve existing findings faster, prioritize what matters, and demonstrate measurable security progress.

Tools

  • mend-code-security-assistant
  • mend-dependencies-assistant
  • mend-findings
  • mend-get-finding-details
  • mend-get-mcp-rules
  • mend-get-projects-tree
  • search_docs
  • mend-custom-sast-protocol-guide
  • mend-custom-sast-protocol-validate
  • mend-custom-sast-protocol-upload
  • mend-custom-sast-protocol-download
  • mend-custom-sast-protocol-approve
  • mend-cli
  • mend-suppress

Only use plugins from developers you trust. Anthropic does not control which tools developers make available and cannot verify that they will work as intended or that they won’t change.
