Menti

Make Mentimeter presentations

Create interactive presentations for free with Menti. Engage your audience, online or in person, with real-time polls, live quizzes, Q&As and word clouds.

Participants can join from their phone or laptop to answer questions, share ideas and contribute in the moment.

Turn an idea for your next meeting into a Menti in seconds. From town halls and workshops to lectures and classes, simply describe what you want to ask your audience and Menti will create the right interactive slides. Edit and reorder them as much as you like, then choose whether responses should be visible to everyone or kept private to reduce bias.

Turn presentations into conversations with Menti by Mentimeter.

Tools

  • create_presentation
  • get_presentation
  • get_presentation_results
  • list_presentations
  • list_themes
  • modify_presentation
  • modify_presentation_settings
  • show_presentation_preview

Only use plugins from developers you trust. Anthropic does not control which tools developers make available and cannot verify that they will work as intended or that they won’t change.

Other plugins

Small Business

Pre-built workflows to help you run and grow your small business. Supports most of the tools you already use. You approve every step that touches money or customers. Install it, then ask Claude to help you get onboarded.

Canva

Auto-connect

Search, create, autofill, and export Canva designs

Notion

Auto-connect

Connect your Notion workspace to search, update, and power workflows across tools

Figma

Auto-connect

Generate diagrams and better code from Figma context

Frontend Design

Frontend design skill for UI/UX implementation

Adobe

Design, combine, and edit with Adobe pro tools
