Mercado Pago

Mercado Pago integration toolkit for Claude Code. One agent routes requests to four skills:

  • mp-integrate: wizard for Checkout Pro, Checkout API, Bricks, QR Code, Point, Subscriptions, Marketplace, Wallet Connect, Payouts, and SmartApps, plus migration of legacy Instore integrations to the Orders API
  • mp-webhooks: HMAC-validated receiver scaffold and diagnostics
  • mp-test-setup: test users, credentials, and test cards
  • mp-review: quality and security checks

Scaffolding works offline where possible.
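
To show what "HMAC-validated" means for a webhook receiver, here is a minimal sketch of the check, not the scaffold that mp-webhooks generates. It assumes HMAC-SHA256, a signature header shaped like "ts=...,v1=...", and a signed string built from the notification's data ID, request ID, and timestamp; confirm these against the Mercado Pago webhook documentation. The function names and sample values are hypothetical.

```python
import hashlib
import hmac


def parse_signature_header(header: str) -> dict:
    """Split a header into key/value pairs (assumed format: 'ts=...,v1=...')."""
    fields = {}
    for part in header.split(","):
        key, sep, value = part.partition("=")
        if sep:  # skip fragments that have no '='
            fields[key.strip()] = value.strip()
    return fields


def compute_signature(secret: str, data_id: str, request_id: str, ts: str) -> str:
    """Hypothetical helper: hex HMAC-SHA256 over an assumed signed-string layout."""
    manifest = f"id:{data_id};request-id:{request_id};ts:{ts};"  # assumed layout
    return hmac.new(secret.encode(), manifest.encode(), hashlib.sha256).hexdigest()


def is_valid_notification(secret: str, header: str, data_id: str, request_id: str) -> bool:
    """Hypothetical helper: True only if the header's signature matches ours."""
    fields = parse_signature_header(header)
    ts, received = fields.get("ts"), fields.get("v1")
    if not ts or not received:
        return False  # reject malformed or unsigned requests
    expected = compute_signature(secret, data_id, request_id, ts)
    # compare_digest avoids short-circuiting on the first differing byte
    return hmac.compare_digest(expected.encode(), received.encode())


# Hypothetical values: sign a notification, then verify it
secret = "example-webhook-secret"
signature = compute_signature(secret, "12345", "req-1", "1700000000")
header = f"ts=1700000000,v1={signature}"
print(is_valid_notification(secret, header, "12345", "req-1"))  # True
print(is_valid_notification(secret, header, "99999", "req-1"))  # False
```

Because the timestamp is part of the signed string in this sketch, a receiver could also reject old timestamps to limit replayed notifications.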

  • Installs: 849

Mercado Pago full-product integration toolkit. Covers online checkout (Pro, Bricks, API), in-store payments (QR, Point), subscriptions, marketplace, wallet, money-out, security (3DS, PCI), reporting, SDKs, and specialized integrations. Hybrid architecture: 13 skills provide stable integration knowledge, while MCP provides live API data.

Other plugins

Frontend Design

Frontend design skill for UI/UX implementation

Superpowers

Core skills library for Claude Code: TDD, debugging, collaboration patterns, and proven techniques

Code Review

Automated code review for pull requests using multiple specialized agents with confidence-based scoring

Context7

Upstash Context7 MCP server for up-to-date documentation lookup. Connects to Context7's hosted remote MCP server (https://mcp.context7.com/mcp) to pull version-specific documentation and code examples directly from source repositories into your LLM context. No local Node.js or npx is required. Authenticate with Context7 when prompted.
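
A minimal sketch of why no local runtime is needed: a remote MCP server entry holds a URL rather than a command to launch. Only the URL comes from the listing; the "mcpServers", "type", and "url" keys are assumed from common MCP client configs, the add_remote_server helper is hypothetical, and the plugin's own config may differ.

```python
import json


def add_remote_server(config: dict, name: str, url: str) -> dict:
    """Hypothetical helper: return a copy of config with one remote server added."""
    # Assumed schema: {"mcpServers": {name: {"type": "http", "url": url}}}
    entry = {"type": "http", "url": url}
    servers = {**config.get("mcpServers", {}), name: entry}
    return {**config, "mcpServers": servers}


# The entry has no command or args, so nothing runs locally
config = add_remote_server({}, "context7", "https://mcp.context7.com/mcp")
print(json.dumps(config, indent=2))
```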

Code Simplifier

Agent that simplifies and refines code for clarity, consistency, and maintainability while preserving functionality

Playwright

Browser automation and end-to-end testing MCP server by Microsoft. Enables Claude to interact with web pages, take screenshots, fill forms, click elements, and perform automated browser testing workflows.