Merch Maker

Turn an idea into merch

Merch Maker designs custom merch with you, right in the chat. Tell it what you need, such as shirts for your team, hoodies for an event, or a gift with your logo. It suggests products, picks up your branding from your website or a logo you upload, and prepares design options on real products, each with a price.

Pick the designs you like, refine them in plain words, and save them to a collection. When you're ready, order for yourself or your team, share a group-buy link so everyone picks their own size, or publish a small storefront. Checkout and payment happen securely on merchmaker.ai, never in the chat.

Who it is for: people and teams who want branded merch without using a design tool or dealing with a print vendor, such as a company ordering for staff, a club or event organiser, or someone making a gift.

What to know: when you connect, you sign in to Merch Maker with a code sent to your email. Merch Maker offers only products and designs it can actually make, so if you ask for something it does not sell, it says so plainly and suggests the closest products it does sell. It never places an order or takes payment on its own; you confirm and pay on the checkout page.

Tools

  • account.profile
  • shop.browse
  • shop.cart
  • shop.choose_product
  • shop.collections
  • shop.open_link
  • shop.orders
  • shop.pick_design
  • shop.preview_collection
  • shop.products
  • shop.proposals
  • shop.propose
  • shop.publish_collection
  • shop.report_feedback
  • shop.round_status
  • shop.set_destination
  • shop.unpublish_collection
  • shop.update_cart
  • shop.update_collection

Only use plugins from developers you trust. Anthropic does not control which tools developers make available and cannot verify that they will work as intended or that they won’t change.
