Merchkit

AI-Native Product Catalog (PIM / PXM / Product Feed / Agentic Commerce Optimization)

Merchkit is an AI-native product catalog built for agentic commerce. Connect it to Claude and work on your live catalog in conversation: no exports, no spreadsheets, no switching tabs.

WHAT YOU CAN DO

• Search and inspect your catalog. Find products and data gaps by SKU, attribute value, or missing field across products, variants, images, vendors, and categories.

• Enrich at scale. Create and update products and attribute values one at a time or in bulk, and let Claude fill the gaps that make products invisible to shoppers and AI agents.

• Audit channel readiness. See exactly which attributes a product is missing for Wayfair, Amazon, Google Shopping, or any other channel you sell on, along with the specific issues to fix.

• Manage your taxonomy and schema. Inspect and edit attribute definitions, acceptable values, AI generation instructions, and attribute classes.

• Track changes. Audit the edits your team members make to the product catalog.
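
To make the channel readiness audit concrete, here is a minimal local sketch of the idea: compare each product against a channel's required attributes and acceptable values, then list the issues to fix. It is an illustration, not Merchkit's code. The per-channel requirements, attribute names, SKUs, and function names are all hypothetical.

```python
from typing import Any

# Hypothetical requirements; not the real rules of these channels.
REQUIRED_BY_CHANNEL: dict[str, list[str]] = {
    "amazon": ["title", "brand", "image_url"],
    "wayfair": ["title", "material"],
}

# Hypothetical acceptable values; attributes not listed here accept any value.
ACCEPTABLE_VALUES: dict[str, set[str]] = {"material": {"oak", "steel", "glass"}}


def product_issues(product: dict[str, Any], channel: str) -> list[str]:
    """Return one message per required attribute that is empty or not allowed."""
    issues = []
    for attr in REQUIRED_BY_CHANNEL[channel]:
        value = product.get(attr)
        if value in (None, ""):
            issues.append(f"missing: {attr}")
        elif attr in ACCEPTABLE_VALUES and value not in ACCEPTABLE_VALUES[attr]:
            issues.append(f"invalid: {attr}={value}")
    return issues


def audit(catalog: dict[str, dict[str, Any]], channel: str) -> dict[str, list[str]]:
    """Map each SKU that has at least one issue to its list of issues."""
    report = {sku: product_issues(p, channel) for sku, p in catalog.items()}
    return {sku: issues for sku, issues in report.items() if issues}


# Hypothetical two-product catalog.
catalog = {
    "SKU-1": {"title": "Desk", "brand": "Acme", "image_url": "", "material": "oak"},
    "SKU-2": {"title": "Shelf", "brand": "Acme", "image_url": "s.jpg", "material": "pine"},
}

print(audit(catalog, "amazon"))   # {'SKU-1': ['missing: image_url']}
print(audit(catalog, "wayfair"))  # {'SKU-2': ['invalid: material=pine']}
```

The same product can pass one channel and fail another, which is why the report is built per channel.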

BUILT FOR SAFE AGENT OPERATION

Every write tool previews the exact change before applying it, and nothing is written until you confirm. Permissions are scoped when you connect, so you can grant read-only access to an agent that should only inspect the catalog. Every tool is workspace-scoped and runs the same validation as the Merchkit API.
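
The preview-then-confirm flow and the read-only scope can be sketched as a small in-memory model. This shows the general pattern under stated assumptions, not how Merchkit implements it: the Session class, its methods, the can_write flag, and the sample product are hypothetical, and API validation is left out.

```python
from dataclasses import dataclass
from typing import Any


@dataclass
class Session:
    """Hypothetical connection that only sees one workspace's products."""

    can_write: bool  # hypothetical stand-in for the scope granted at connect time
    products: dict[str, dict[str, Any]]

    def _require_write(self) -> None:
        if not self.can_write:
            raise PermissionError("read-only connection")

    def preview_update(self, sku: str, changes: dict[str, Any]) -> dict[str, tuple]:
        """Return {attribute: (old, new)} for values that would change; writes nothing."""
        self._require_write()
        current = self.products[sku]
        return {
            attr: (current.get(attr), new)
            for attr, new in changes.items()
            if current.get(attr) != new
        }

    def apply_update(self, sku: str, diff: dict[str, tuple], confirmed: bool) -> bool:
        """Write the previewed diff only when the user confirmed it."""
        self._require_write()
        if not confirmed:
            return False
        for attr, (_old, new) in diff.items():
            self.products[sku][attr] = new
        return True


session = Session(can_write=True, products={"SKU-1": {"title": "Desk", "color": None}})
diff = session.preview_update("SKU-1", {"title": "Desk", "color": "walnut"})
print(diff)  # {'color': (None, 'walnut')}

session.apply_update("SKU-1", diff, confirmed=False)  # declined: catalog unchanged
session.apply_update("SKU-1", diff, confirmed=True)   # confirmed: color is written
```

Applying the previewed diff, rather than the original request, keeps the write identical to what the user reviewed.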

WHO IT'S FOR

Ecommerce teams at brands, distributors, or retailers managing 500 to 5M SKUs across marketplaces, retail partners, and AI shopping surfaces.

REQUIREMENTS

A Merchkit account. Connect in one click with OAuth: there's no API key to create or paste, and you can revoke access at any time from Settings → API keys → Connected apps.

Full documentation: https://docs.merchkit.com/developers/mcp

TOOLS

  • create_attribute
  • create_attribute_class
  • create_entity
  • create_grid_view
  • get_attribute
  • get_attribute_class
  • get_completeness
  • get_entity
  • get_grid_view
  • get_job
  • get_references
  • list_attribute_classes
  • list_attributes
  • list_channels
  • list_entities
  • list_events
  • list_grid_views
  • list_jobs
  • list_variants
  • reorder_grid_views
  • set_grid_view_column_visibility
  • update_attribute
  • update_attribute_class
  • update_entity
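
The tool names above suggest a split between tools that inspect the catalog and tools that change it. This sketch groups them by prefix and builds an MCP tools/call request for one of them. The argument name and value are placeholders and the helper functions are the sketch's own, so check the full documentation for the real input schemas.

```python
import json
from typing import Any

TOOLS = [
    "create_attribute", "create_attribute_class", "create_entity",
    "create_grid_view", "get_attribute", "get_attribute_class",
    "get_completeness", "get_entity", "get_grid_view", "get_job",
    "get_references", "list_attribute_classes", "list_attributes",
    "list_channels", "list_entities", "list_events", "list_grid_views",
    "list_jobs", "list_variants", "reorder_grid_views",
    "set_grid_view_column_visibility", "update_attribute",
    "update_attribute_class", "update_entity",
]


def has_get_or_list_prefix(tool: str) -> bool:
    """True if the tool name starts with get_ or list_."""
    return tool.startswith(("get_", "list_"))


def tool_call(request_id: int, tool: str, arguments: dict[str, Any]) -> str:
    """Serialize a JSON-RPC 2.0 tools/call request; nothing is sent."""
    if tool not in TOOLS:
        raise ValueError(f"unknown tool: {tool}")
    return json.dumps({
        "jsonrpc": "2.0",
        "id": request_id,
        "method": "tools/call",
        "params": {"name": tool, "arguments": arguments},
    })


get_list_tools = [t for t in TOOLS if has_get_or_list_prefix(t)]
other_tools = [t for t in TOOLS if not has_get_or_list_prefix(t)]
print(len(get_list_tools), len(other_tools))  # 15 9

# Placeholder argument name and value.
request = tool_call(1, "get_completeness", {"<argument_name>": "<value>"})
print(request)
```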

Only use plugins from developers you trust. Anthropic does not control which tools developers make available and cannot verify that they will work as intended or that they won’t change.