Mercury
Understand your finances, organize and categorize transactions, and set up payments and transfers for approval in Mercury.
Connect your Mercury account to Claude to analyze your finances, organize transactions, and move money right from where you're already working.
*Mercury is a fintech company, not an FDIC-insured bank. Banking services provided through Choice Financial Group and Column N.A., Members FDIC. AI-generated responses and suggested actions may vary and are not guaranteed. Please review outputs before taking action.
Tools
- getAccounts
- listTransactions
- requestSendMoney
- requestTransferMoney
- getCashflowSummary
- getAccount
- getTransactionById
- updateTransaction
- getRecipients
- getRecipient
- listSendMoneyApprovalRequests
- listTransferMoneyApprovalRequests
- getTransferMoneyApprovalRequest
- listCards
- getCard
- getAccountCards
- listCredit
- getAccountStatements
- getTreasury
- getTreasuryTransactions
- getInvest
- getInvestActivity
- listInvoices
- getInvoice
Only use plugins from developers you trust. Anthropic does not control which tools developers make available and cannot verify that they will work as intended or that they won’t change.
