Mergify

Mergify CLI: manage merge queues, stacked PRs, Test Insights, merge protections, and config from the terminal.

  • Made by Mergify
  • Installs: 108

Skills for the Mergify CLI: manage merge queues, stacked pull requests, Test Insights (flaky tests, quarantine), merge protections, and Mergify configuration directly from the terminal.

Google Drive

Search, read, and upload files instantly

Gmail

Draft replies, summarize threads, and search your inbox

Google Calendar

Manage your schedule and coordinate meetings effortlessly

Microsoft 365

Access SharePoint, OneDrive, Outlook, and Teams directly in Claude

Canva

Auto-connect

Search, create, autofill, and export Canva designs

Slack

Auto-connect

Send messages, create canvases, and fetch Slack data
