Meridian AI

Query your deals, companies, documents, and more.

Access Meridian data directly from Claude, without exporting spreadsheets or copying and pasting context. Query deal history, investment committee (IC) decisions, relationships, documents, and reports. Your firm’s data security and granular privacy settings remain intact.

Tools

  • get_report_data
  • list_filter_attributes
  • search_companies
  • search_deals
  • search_document_content
  • search_documents
  • search_emails
  • search_interactions
  • search_meetings
  • search_notes
  • search_people
  • search_reports
  • whoami

Only use plugins from developers you trust. Anthropic does not control which tools developers make available and cannot verify that they will work as intended or that they won’t change.
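
Because a developer can change the available tools, one way to notice drift is to compare the names currently advertised against the names you reviewed. This is a minimal sketch, assuming you can obtain the current tool names as a list of strings; diff_tools and the added tool name export_deals are hypothetical.

```python
# Tool names as shown in this listing.
REVIEWED_TOOLS = {
    "get_report_data", "list_filter_attributes", "search_companies",
    "search_deals", "search_document_content", "search_documents",
    "search_emails", "search_interactions", "search_meetings",
    "search_notes", "search_people", "search_reports", "whoami",
}


def diff_tools(advertised):
    """Hypothetical helper: return (added, removed) tool names, sorted."""
    current = set(advertised)
    added = sorted(current - REVIEWED_TOOLS)    # new, not yet reviewed
    removed = sorted(REVIEWED_TOOLS - current)  # no longer offered
    return added, removed


# Hypothetical later snapshot: one tool dropped, one made-up tool added.
snapshot = (REVIEWED_TOOLS - {"search_notes"}) | {"export_deals"}
added, removed = diff_tools(snapshot)
print(added, removed)  # ['export_deals'] ['search_notes']
```

Comparing names catches additions and removals only; a tool whose behavior changes under the same name would pass this check.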

monday.com

Auto-connect

Project management and CRM on monday.com, covering projects, tasks, portfolios, boards, workflows, milestones, dependencies, forms, dashboards, cross-project portfolio status, and critical paths.

By monday.com

Google Drive

Search, read, and upload files instantly.

By Google

Microsoft 365

Access SharePoint, OneDrive, Outlook, and Teams directly in Claude.

By Anthropic

Slack

Auto-connect

Send messages, create canvases, and fetch Slack data.

By Slack

Notion

Auto-connect

Connect your Notion workspace to search it, update it, and power workflows across tools.

By Notion

Atlassian

Auto-connect

Search, read, and update Jira, Confluence, Bitbucket, Loom, and other Atlassian apps with your existing Atlassian permissions.

By Atlassian
