Meridian Connector for QuickBooks

Make changes to QuickBooks Online from within Claude.

This connector lets Claude securely read from and write to QuickBooks Online (QBO).

Some things you can do:

• Connect multiple QuickBooks Online companies to the same agent (great for booking intercompany journal entries)

• Choose read-only or read-write access separately for each company

• Create arbitrary QuickBooks transactions, including journal entries

• Bulk-create invoices or import credit card transactions

• Upload and attach receipts and supporting files to QuickBooks transactions

• Automatically fill in your firm-specific reporting template

• The craziest use case I tried was "Clone the contents of QBO A into QBO B", and… it worked
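
To see why connecting several companies helps with intercompany bookings, here is a minimal sketch of the accounting involved when one company pays an expense on another's behalf: each company needs its own balanced entry, and the two entries must mirror each other. The Line type, the function names, the account names, and the amount are all hypothetical and are not the connector's actual input format.

```python
from dataclasses import dataclass
from decimal import Decimal


@dataclass(frozen=True)
class Line:
    """Hypothetical journal entry line; not the connector's schema."""
    account: str
    debit: Decimal = Decimal("0")
    credit: Decimal = Decimal("0")


def is_balanced(entry: list[Line]) -> bool:
    """An entry balances when total debits equal total credits."""
    return sum(line.debit for line in entry) == sum(line.credit for line in entry)


def intercompany_entries(
    payer: str, beneficiary: str, amount: Decimal, expense_account: str
) -> dict[str, list[Line]]:
    """Build one entry per company (account names are assumptions)."""
    return {
        # The payer spends cash and records a receivable from the other company.
        payer: [
            Line(f"Due from {beneficiary}", debit=amount),
            Line("Cash", credit=amount),
        ],
        # The beneficiary records the expense and the matching payable.
        beneficiary: [
            Line(expense_account, debit=amount),
            Line(f"Due to {payer}", credit=amount),
        ],
    }


# Hypothetical example: company A pays 500.00 of rent for company B.
entries = intercompany_entries("A", "B", Decimal("500.00"), "Rent expense")
all_balanced = all(is_balanced(entry) for entry in entries.values())
```

Because both entries come from the same amount, the "Due from" balance in one company equals the "Due to" balance in the other, which is what makes the two sets of books reconcile.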

Tools

  • batch_entity_operations
  • create_attachment_upload
  • create_bill
  • create_bill_payment
  • create_customer
  • create_deposit
  • create_entity
  • create_expense
  • create_invoice
  • create_journal_entry
  • create_payload_upload
  • create_sales_receipt
  • create_tax_code_with_rates
  • create_vendor_credit
  • deactivate_customer
  • delete_attachment
  • delete_entity
  • delete_transaction
  • describe_entity
  • fetch_quickbooks_report
  • get_aged_payables
  • get_aged_receivables
  • get_attachment
  • get_balance_sheet

Only use plugins from developers you trust. Anthropic does not control which tools developers make available and cannot verify that they will work as intended or that they won’t change.

Other plugins

Stripe

Payment processing and financial infrastructure tools

[Retiring] Intuit QuickBooks

Retiring January 2027. Send QuickBooks invoices, estimates, and payment links; get reports, bills, customers, leads, payroll, benchmarks, and loans. Move to Intuit QuickBooks to keep working in Claude.

Small Business

Pre-built small business workflows to help you run and grow your business. Supports a majority of the tools you already use. You approve every step that touches money or customers. Install and then ask Claude to help you get onboarded.

Xero

Access your Xero financials from any conversation

NetSuite

Connect Claude to NetSuite data for analysis & insights

freee

Draft data, register it automatically, and analyze registered data across freee products
