Meridian Connector for Xero

Delegate client accounting work to Meridian Starter from Claude or Cowork.

Delegating client production work to Meridian Starter from Claude or Cowork frees up your accounting team's time. Work across your authorized Xero clients using reusable checklists and client-specific context, and keep a record of progress that your team can review and reuse on the next run.

Use it for work such as month-end close, books review, new client onboarding and weekly accounts payable, or build checklists for the other deliverables your firm produces. Progress and client-specific instructions stay available for the next run.

Turn your firm's procedures into reusable checklists, keep client context with the work, and have your agent carry out the steps in the client's books. Your team can focus on reviewing the work, resolving exceptions and advising clients.
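
As a rough illustration of this workflow, here is a minimal sketch of one checklist shared across clients, with instructions and progress stored per client and unresolved steps set aside for review. Every name in it (Checklist, ClientRun, run_checklist, cautious_agent, the step names and the example client) is hypothetical and is not Meridian's actual data model or API.

```python
from dataclasses import dataclass, field
from typing import Callable

# Hypothetical model for illustration only; not Meridian's schema or API.


@dataclass(frozen=True)
class Checklist:
    """A firm procedure, reusable across clients."""
    name: str
    steps: tuple[str, ...]


@dataclass
class ClientRun:
    """Per-client context and progress carried from one run to the next."""
    client: str
    notes: dict[str, str] = field(default_factory=dict)  # step -> instruction
    done: set[str] = field(default_factory=set)
    needs_review: list[str] = field(default_factory=list)


def run_checklist(
    checklist: Checklist, run: ClientRun, perform: Callable[[str, str], bool]
) -> None:
    """Attempt each unfinished step and queue the unresolved ones for review."""
    run.needs_review = []  # rebuilt on every run
    for step in checklist.steps:
        if step in run.done:
            continue  # finished on an earlier run
        if perform(step, run.notes.get(step, "")):
            run.done.add(step)
        else:
            run.needs_review.append(step)


def cautious_agent(step: str, note: str) -> bool:
    """Hypothetical stand-in for the agent: defers when the note says to ask."""
    return not note.startswith("Ask")


month_end = Checklist(
    "Month-end close", ("review bills", "post accruals", "review fixed assets")
)
example = ClientRun("Example Client", notes={"post accruals": "Ask before posting"})

run_checklist(month_end, example, cautious_agent)
print(sorted(example.done))  # ['review bills', 'review fixed assets']
print(example.needs_review)  # ['post accruals']
```

In this sketch the procedure is kept separate from the per-client record, so the same checklist serves every client and a later run retries only the steps that are still open.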

Connect the clients you authorize, choose read-only or read-write ledger access for each one, and work from the AI tool your team already uses. Then review the results and any items that need your judgment.

Tools

  • add-contact-group-contacts
  • allocate-credit-note
  • approve-credit-note
  • approve-invoice
  • create-account
  • create-attachment-upload
  • create-bank-transaction
  • create-contact
  • create-contact-group
  • create-credit-note
  • create-fixed-asset
  • create-fixed-asset-type
  • create-invoice
  • create-item
  • create-manual-journal
  • create-payment
  • create-purchase-order
  • create-quote
  • create-tracking-category
  • create-tracking-options
  • delete-manual-journal
  • download-attachment
  • download-invoice-pdf
  • download-purchase-order-pdf

Only use plugins from developers you trust. Anthropic does not control which tools developers make available and cannot verify that they will work as intended or that they won’t change.
