Mermaid Chart
Validates Mermaid syntax, renders diagrams as high-quality SVG, and displays them instantly in an interactive UI where users can preview, zoom, and iterate in real time.
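As a minimal sketch of the kind of source such a tool validates and renders, the Mermaid flowchart here draws the validate, render, preview, and iterate cycle from that description. The node labels, the order of steps, and the "fix the source" branch are illustrative assumptions, not a description of the tool's internals.

```mermaid
flowchart LR
    %% Assumption: labels and step order are illustrative, not the tool's actual internals
    A[Write Mermaid source] --> B{Syntax valid?}
    %% Hypothetical branch: invalid source is corrected and checked again
    B -- No --> C[Fix the source]
    C --> B
    %% Valid source is rendered and shown for review
    B -- Yes --> D[Render as SVG]
    D --> E[Preview and zoom]
    E -- Iterate --> A
```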
Tools
- display_mermaid
- list_personal_diagrams
- save_diagram
- update_diagram
- repair_diagram
- sign_in
- get_diagram_by_url
Only use plugins from developers you trust. Anthropic does not control which tools developers make available and cannot verify that they will work as intended or that they won’t change.

