Meshy
Anthropic verified
Generate 3D models, textures, and images, rig and animate characters, and prepare models for 3D printing with the Meshy AI API.
Other plugins
Frontend Design
Anthropic verified
Frontend design skill for UI/UX implementation.
Superpowers
Anthropic verified
Core skills library for Claude Code: TDD, debugging, collaboration patterns, and proven techniques.
Code Review
Anthropic verified
Automated code review for pull requests using multiple specialized agents with confidence-based scoring.
Context7
Anthropic verified
Upstash Context7 MCP server for up-to-date documentation lookup. Connects to Context7's hosted remote MCP server (https://mcp.context7.com/mcp) to pull version-specific documentation and code examples directly from source repositories into your LLM context. No local Node.js or npx is required. Authenticate with Context7 when prompted.
Code Simplifier
Anthropic verified
Agent that simplifies and refines code for clarity, consistency, and maintainability while preserving functionality.
Playwright
Anthropic verified
Browser automation and end-to-end testing MCP server by Microsoft. Enables Claude to interact with web pages, take screenshots, fill forms, click elements, and perform automated browser testing workflows.
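
The Context7 entry says no local Node.js or npx is required because the server is hosted remotely. A minimal sketch of what a client configuration for such a server might look like, assuming an "mcpServers" map whose entries carry "type" and "url" keys. Only the URL comes from the listing; the key names, the "http" transport value, the server name "context7", and the helper remote_mcp_config are assumptions, and the plugin's actual configuration may differ.

```python
import json


def remote_mcp_config(name: str, url: str) -> dict:
    """Hypothetical helper: describe one remotely hosted MCP server."""
    # Assumption: the client reads an "mcpServers" map keyed by server name,
    # and a remote entry needs only a transport type and an endpoint URL.
    return {"mcpServers": {name: {"type": "http", "url": url}}}


# The URL is from the listing; the name "context7" is an assumed label.
config = remote_mcp_config("context7", "https://mcp.context7.com/mcp")

# Print the configuration as indented JSON.
print(json.dumps(config, indent=2))
```

The entry names an endpoint rather than a command to launch, so nothing has to run locally. It also holds no credentials, on the assumption that authentication happens when Context7 prompts for it.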