Meta Ads by Markifact

Create, manage and report on Meta Ads in Claude. Markifact's Meta Ads MCP (Model Context Protocol) integration builds Facebook and Instagram campaigns, ad sets and ads; manages budgets, bids, audiences and creatives; and pulls reports with breakdowns. Every change waits for your approval.

  • Developer tier: Verified (verified plugins come from developers whose identity Anthropic has verified)
  • Made by: Markifact
  • Categories: Marketing, APIs

What’s included

  • Markifact: Connects to api.markifact.com

  • getting-started: Learn how to use the Markifact plugin to discover and run marketing operations, select connections and accounts, and work with files. Use for onboarding or guidance on the plugin's workflow.
  • meta-ads: Work with Meta Ads (Facebook and Instagram ads) through Markifact. Use for Meta Ads reports, account audits, creative fatigue and wasted spend reviews, audiences, lead forms, and changes to campaigns,…

Other plugins

Metricool Social Media Management

Schedule posts, analyze, and manage social media with AI.

Windsor.ai

Report on 350+ sources, including Instagram, Meta Ads, Google Ads, Google Analytics, Google Search Console, Google Business Profile, YouTube, TikTok and LinkedIn, and manage ads and posts.

Small Business

Pre-built small business workflows to help you run and grow your business. Supports most of the tools you already use. You approve every step that touches money or customers. Install it, then ask Claude to help you get onboarded.

Windsor.ai for Social Media

Analyze and post organic social content across Instagram, Facebook, TikTok, YouTube, LinkedIn, Threads and Google Business Profile. Reply to comments and reviews, and update videos and listings.

Windsor.ai Ads and Marketing Data

Analyze Instagram, Meta Ads (Facebook Ads), Google Ads, Google Analytics 4, YouTube, Search Console, TikTok, Google Business Profile and Facebook Pages in Claude, Cowork and Claude Code through Windsor.ai. It also covers LinkedIn, Shopify, Google Merchant Center, Amazon, Threads, Microsoft Ads, GoHighLevel, HubSpot, Salesforce, Stripe and the rest of Windsor.ai's 350+ sources, and lets you make changes on many of them. Report on campaigns, keywords, search terms, quality score, impression share, ROAS and…

Adspirer

Cross-platform ad management for Google Ads, Meta Ads, TikTok Ads, and LinkedIn Ads. Includes 91 tools for keyword research, campaign creation, performance analysis, and budget optimization.
