Meta Ads by OG: Facebook & Instagram Ads

Connect your Meta ad account and run Facebook and Instagram ads from Claude. Create campaigns, ad sets and ads; manage budgets, audiences and creatives; get live performance reports by age, country and placement; see where ads cost more or were rejected; and check your Meta Pixel. New campaigns start paused, and account changes show a preview first.

What’s included

  • meta-ads: Meta Ads (Facebook and Instagram) with Opus Growth - campaigns, ad sets, ads, Instagram post ads, click-to-WhatsApp, Messenger and Instagram Direct ads, lead forms, audiences, pixels and conversions,…

More plugins

Small Business

Pre-built workflows to help you run and grow your small business. Supports most of the tools you already use. You approve every step that touches money or customers. Install it, then ask Claude to help you get onboarded.

Canva

Auto-connect

Search, create, autofill, and export Canva designs

Figma

Auto-connect

Generate diagrams and better code from Figma context

Shopify

Build, manage, and analyze your Shopify store

Frontend Design

Frontend design skill for UI/UX implementation

vidIQ

Research and create for YouTube, Instagram & TikTok
