Meta Ads Skills - Automations.app

Twelve AI agent skills for cross-platform Meta advertising: Business Portfolio, Facebook and Instagram placements, creative QA, Meta Pixel and Conversions API, catalog ads, lead quality, attribution, and experiments.

  • Developer tier: Verified (verified plugins come from developers whose identity Anthropic has verified)
  • Made by: Automations.app
  • Categories: Marketing, APIs

What’s included

  • meta-ads-ab-test-design: Design a Meta Ads experiment with a single variable, meaningful conversion metric, and guardrails.
  • meta-ads-attribution-reconciliation: Reconcile Meta-attributed conversions with analytics and CRM using explicit windows, conversion definitions, and time zones.
  • meta-ads-campaign-planning: Plan a Meta Ads Manager campaign across Facebook and Instagram aligned to one objective, conversion location, and measurable business outcome.
  • meta-ads-catalog-ads: Review Meta catalog ads feed health, item-set eligibility, and product ID joins before dynamic creative tests.
  • meta-ads-creative-placement-qa: Plan and QA Meta creative variants for feeds, Stories, and Reels without assuming one crop or format works everywhere.
  • meta-ads-cross-platform-reporting: Build a Meta performance scorecard for Facebook and Instagram with stable metrics, breakouts, and freshness.
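
To make the attribution-reconciliation idea concrete, here is a minimal sketch of comparing platform-reported daily conversions with CRM records under one explicit window, one conversion definition, and one time zone. It is not the skill's implementation: the 7-day click window, the UTC-8 reporting offset, bucketing by conversion date, all class and function names, and the sample rows are hypothetical.

```python
from collections import Counter
from dataclasses import dataclass
from datetime import date, datetime, timedelta, timezone
from typing import Optional

# Assumptions: a fixed UTC-8 reporting time zone and a 7-day click window.
REPORT_TZ = timezone(timedelta(hours=-8))
WINDOW = timedelta(days=7)


@dataclass(frozen=True)
class CrmConversion:
    """Hypothetical CRM row; timestamps must be timezone-aware."""
    stage: str
    converted_at: datetime
    last_click_at: Optional[datetime]


def crm_daily_counts(rows, counted_stage, window=WINDOW, tz=REPORT_TZ):
    """Count rows that match the conversion definition and fall in the window."""
    counts = Counter()
    for row in rows:
        # Skip other stages and rows with no recorded ad click.
        if row.stage != counted_stage or row.last_click_at is None:
            continue
        lag = row.converted_at - row.last_click_at
        if timedelta(0) <= lag <= window:
            # Assumption: bucket by conversion date in the reporting time zone.
            counts[row.converted_at.astimezone(tz).date()] += 1
    return counts


def daily_gap(platform, crm):
    """Return platform count minus CRM count for each day seen in either source."""
    days = sorted(set(platform) | set(crm))
    return {day: platform.get(day, 0) - crm.get(day, 0) for day in days}


def utc(month, day, hour):
    """Shorthand for a 2024 UTC timestamp in the sample data."""
    return datetime(2024, month, day, hour, tzinfo=timezone.utc)


# Hypothetical sample data, not real campaign results.
rows = [
    CrmConversion("purchase", utc(3, 2, 5), utc(3, 1, 12)),    # March 1 in UTC-8
    CrmConversion("purchase", utc(3, 2, 18), utc(3, 1, 12)),   # March 2 in UTC-8
    CrmConversion("purchase", utc(3, 2, 20), utc(2, 20, 12)),  # outside the window
    CrmConversion("lead", utc(3, 2, 18), utc(3, 2, 10)),       # different definition
]
platform_counts = {date(2024, 3, 1): 1, date(2024, 3, 2): 3}

crm_counts = crm_daily_counts(rows, "purchase")
gap = daily_gap(platform_counts, crm_counts)
for day, diff in gap.items():
    print(day.isoformat(), diff)
# 2024-03-01 0
# 2024-03-02 2
```

The first sample row converts on March 2 in UTC but lands on March 1 in the reporting time zone, which is the kind of shift that creates false gaps when time zones are left implicit. A fixed offset ignores daylight saving time, so a named zone from `zoneinfo` would likely suit real data better.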

Other plugins

Metricool Social Media Management

Schedule posts, analyze performance, and manage social media with AI.

Windsor.ai

Report on 350+ sources, including Instagram, Meta Ads, Google Ads, Google Analytics, Google Search Console, Google Business Profile, YouTube, TikTok, and LinkedIn, and manage ads and posts.

Small Business

Pre-built workflows to help you run and grow your small business. Supports most of the tools you already use. You approve every step that touches money or customers. Install the plugin, then ask Claude to help you get onboarded.

Windsor.ai for Social Media

Analyze and post organic social content across Instagram, Facebook, TikTok, YouTube, LinkedIn, Threads and Google Business Profile. Reply to comments and reviews, update videos and listings.

Windsor.ai Ads and Marketing Data

Analyze Instagram, Meta Ads (Facebook Ads), Google Ads, Google Analytics 4, YouTube, Search Console, TikTok, Google Business Profile and Facebook Pages in Claude, Cowork and Claude Code through Windsor.ai, along with LinkedIn, Shopify, Google Merchant Center, Amazon, Threads, Microsoft Ads, GoHighLevel, HubSpot, Salesforce, Stripe and the rest of Windsor.ai's 350+ sources, and make changes on many of them. Report on campaigns, keywords, search terms, quality score, impression share, ROAS and

Adspirer

Cross-platform ad management for Google Ads, Meta Ads, TikTok Ads, and LinkedIn Ads. 91 tools for keyword research, campaign creation, performance analysis, and budget optimization.