Meta Ads Skills by PaidSync.ai

Meta Ads skills for Facebook and Instagram ads: account audit, creative fatigue, audience overlap, pixel and Conversions API check, campaign build, budget and bid review, and lead ads. Work from your Ads Manager exports, or work live through the bundled PaidSync connector; the skills ask for your approval before making any change.

What’s included

  • Paidsync: Connects to mcp.paidsync.ai

  • meta-account-audit: Audits a Meta (Facebook and Instagram) ad account end to end: whether each ad set can exit learning on its optimisation event, attribution settings, campaign structure, budget split, audience and plac…
  • meta-audience-overlap: Finds Meta ad sets that aim at the same people: compares each active ad set's locations, ages, custom and lookalike audiences, exclusions and interests, flags pairs that compete in the same auction, r…
  • meta-budget-bid-review: Reviews Meta budgets and bid strategies: month-end pacing against the monthly budget, campaign or ad set budgets, budget spread against results, bid strategy and cost or ROAS goals against the account…
  • meta-campaign-build: Plans a complete Meta (Facebook and Instagram) campaign from a short brief: objective, optimisation event, budget and bid strategy, ad sets with audiences and placements, ads with copy counted to Meta…
  • meta-creative-fatigue: Finds Facebook and Instagram ads that are wearing out: compares each ad's first and second half on CPM, link click rate, frequency and cost per result, adds Meta's own fatigue flag and ad rankings whe…
  • meta-lead-ads: Reviews and builds Meta lead ads (instant forms): cost per lead by ad and form, form type and questions against lead quality, how leads reach the CRM and how fast, whether lead quality is fed back to…
  • meta-pixel-capi-check: Checks a Meta pixel and Conversions API setup: whether each key event is received, browser against server counts, deduplication keys, event match quality and Meta's own fixes, how fresh server events…
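
The pairwise comparison described for meta-audience-overlap could look roughly like this minimal sketch, which is not the skill's actual logic. The AdSet record, the function names, the rule that an empty audience list means broad targeting, and the sample ad sets are all assumptions made for illustration.

```python
from dataclasses import dataclass
from itertools import combinations


@dataclass(frozen=True)
class AdSet:
    """Hypothetical record; field names are not from an Ads Manager export."""
    name: str
    locations: frozenset
    age_min: int
    age_max: int
    audiences: frozenset   # custom, lookalike and interest names; empty = broad (assumption)
    exclusions: frozenset  # audience names this ad set excludes


def may_overlap(a: AdSet, b: AdSet) -> bool:
    """Return True if the two targeting specs could reach the same people."""
    if not a.locations & b.locations:
        return False  # no shared location
    if max(a.age_min, b.age_min) > min(a.age_max, b.age_max):
        return False  # age ranges do not intersect
    if a.audiences and a.audiences <= b.exclusions:
        return False  # b excludes everything a targets
    if b.audiences and b.audiences <= a.exclusions:
        return False  # a excludes everything b targets
    if not a.audiences or not b.audiences:
        return True   # broad targeting covers the other side
    # Otherwise require a shared audience that neither side excludes.
    return bool((a.audiences & b.audiences) - a.exclusions - b.exclusions)


def flag_pairs(ad_sets):
    """List the name pairs that may compete in the same auction."""
    return [(a.name, b.name) for a, b in combinations(ad_sets, 2) if may_overlap(a, b)]


# Made-up sample ad sets.
sample = [
    AdSet("A", frozenset({"US"}), 18, 34, frozenset({"lal_buyers"}), frozenset()),
    AdSet("B", frozenset({"US", "CA"}), 25, 54, frozenset({"lal_buyers", "yoga"}), frozenset()),
    AdSet("C", frozenset({"US"}), 18, 65, frozenset(), frozenset({"lal_buyers"})),
]
print(flag_pairs(sample))  # [('A', 'B'), ('B', 'C')]
```

Matching on names is a coarse filter: two differently named audiences can still contain the same people, and this sketch would miss that case.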
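
The month-end pacing mentioned for meta-budget-bid-review comes down to a short calculation. This is a minimal sketch, assuming a straight-line projection of average daily spend; the function name, its parameters and the sample figures are hypothetical, and the skill may weigh recent days differently.

```python
import calendar
from datetime import date


def month_end_pacing(spend_to_date: float, monthly_budget: float, through: date) -> dict:
    """Hypothetical helper: `through` is the last full day included in spend_to_date."""
    days_in_month = calendar.monthrange(through.year, through.month)[1]
    days_left = days_in_month - through.day
    # Assumption: spend continues at the month's average daily rate so far.
    projected = spend_to_date / through.day * days_in_month
    remaining = max(monthly_budget - spend_to_date, 0.0)
    return {
        "projected": projected,
        "pace": projected / monthly_budget,  # above 1.0 means on course to overspend
        "daily_to_land": remaining / days_left if days_left else 0.0,
    }


# Made-up figures: 4,000 spent by 10 June against a 9,000 monthly budget.
pacing = month_end_pacing(4000.0, 9000.0, date(2025, 6, 10))
print(pacing["projected"], pacing["daily_to_land"])  # 12000.0 250.0
```

In this sample the account averages 400 a day, so landing on budget would mean dropping to 250 a day for the remaining 20 days.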
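
The first-half against second-half comparison described for meta-creative-fatigue can be sketched with the four metrics it names. The Half record, the 20% threshold and the sample numbers are assumptions for illustration, not the skill's rules, and the sketch leaves out Meta's own fatigue flag and ad rankings.

```python
from dataclasses import dataclass


@dataclass(frozen=True)
class Half:
    """Hypothetical totals for one half of an ad's run; all counts assumed non-zero."""
    spend: float
    impressions: int
    reach: int        # reach for the whole half, not a sum of daily reach
    link_clicks: int
    results: int

    def metrics(self) -> dict:
        return {
            "cpm": self.spend / self.impressions * 1000,
            "link_ctr": self.link_clicks / self.impressions,
            "frequency": self.impressions / self.reach,
            "cost_per_result": self.spend / self.results,
        }


def fatigue_signals(first: Half, second: Half, threshold: float = 0.20) -> list:
    """Name the metrics that worsened by more than `threshold` (assumed 20%)."""
    before, after = first.metrics(), second.metrics()
    signals = []
    for name, old in before.items():
        change = (after[name] - old) / old
        # A falling link click rate is worse; for the other three, rising is worse.
        worsening = -change if name == "link_ctr" else change
        if worsening > threshold:
            signals.append(name)
    return signals


# Made-up numbers for one ad.
first_half = Half(500.0, 50_000, 40_000, 750, 25)
second_half = Half(600.0, 48_000, 24_000, 480, 20)
print(fatigue_signals(first_half, second_half))
# ['cpm', 'link_ctr', 'frequency', 'cost_per_result']
```

Reach is taken per half because the same person can be reached on several days, so summing daily reach would understate frequency.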
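
For meta-pixel-capi-check, the browser against server counts and deduplication keys could be tallied as in this minimal sketch. It assumes events pair up on event name plus event ID and ignores any time window; the row layout, the function name and the sample events are hypothetical.

```python
def dedup_report(events: list) -> dict:
    """Hypothetical helper: per event name, count each source and the IDs both share."""
    report = {}
    for name in sorted({e["event_name"] for e in events}):
        rows = [e for e in events if e["event_name"] == name]
        browser = [e["event_id"] for e in rows if e["source"] == "browser"]
        server = [e["event_id"] for e in rows if e["source"] == "server"]
        # Assumption: a pair deduplicates when name and ID match; a missing ID never matches.
        matched = (set(browser) & set(server)) - {None}
        report[name] = {
            "browser": len(browser),
            "server": len(server),
            "matched": len(matched),
            "missing_id": sum(i is None for i in browser + server),
        }
    return report


# Made-up event rows; the layout is an assumption, not an export format.
events = [
    {"event_name": "Purchase", "event_id": "o1", "source": "browser"},
    {"event_name": "Purchase", "event_id": "o1", "source": "server"},
    {"event_name": "Purchase", "event_id": "o2", "source": "browser"},
    {"event_name": "Purchase", "event_id": None, "source": "server"},
    {"event_name": "Lead", "event_id": "l1", "source": "browser"},
]
print(dedup_report(events)["Purchase"])
# {'browser': 2, 'server': 2, 'matched': 1, 'missing_id': 1}
```

Equal browser and server counts do not show that deduplication works: in the sample, both sources report two purchases but only one pair shares an ID.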

Other plugins

Metricool Social Media Management

Schedule posts, analyze, and manage social media with AI.

Windsor.ai

Instagram, Meta Ads, Google Ads, Google Analytics, Google Search Console, Google Business Profile, YouTube, TikTok, LinkedIn & 350+ sources. Report on them and manage ads and posts.

Small Business

Pre-built small business workflows to help you run and grow your business. Supports a majority of the tools you already use. You approve every step that touches money or customers. Install and then ask Claude to help you get onboarded.

Windsor.ai for Social Media

Analyze and post organic social content across Instagram, Facebook, TikTok, YouTube, LinkedIn, Threads and Google Business Profile. Reply to comments and reviews, update videos and listings.

Microsoft Docs

Access official Microsoft documentation, API references, and code samples for Azure, .NET, Windows, and more.

Windsor.ai Ads and Marketing Data

Analyze Instagram, Meta Ads (Facebook Ads), Google Ads, Google Analytics 4, YouTube, Search Console, TikTok, Google Business Profile and Facebook Pages in Claude, Cowork and Claude Code through Windsor.ai, along with LinkedIn, Shopify, Google Merchant Center, Amazon, Threads, Microsoft Ads, GoHighLevel, HubSpot, Salesforce, Stripe and the rest of Windsor.ai's 350+ sources, and make changes on many of them. Report on campaigns, keywords, search terms, quality score, impression share, ROAS and