Meta VR

Agent skills for Meta VR and Horizon OS development. Helps your coding agent with Meta VR app debugging, performance analysis, project setup, Unity and WebXR workflows, Spatial SDK and Platform SDK integration, store submission checks, and metavr device workflows.

What’s included

  • Metavr: Runs on your computer

  • hz-android-2d-porting: Guides porting of existing Android 2D apps to Meta VR and Horizon OS, covering input adaptation, panel layout, and design requirements. Use when adapting a mobile Android app for Meta VR. For UI design decisions…
  • hz-api-upgrade: Upgrades Meta VR apps to newer Horizon OS SDK versions, covering migration guides, deprecated API replacements, and the changelog. Use when updating SDK versions or fixing deprecated API warnings. Build paths: all Me…
  • hz-immersive-designer: Guides design of comfortable, intuitive VR/MR experiences for Meta VR and Horizon OS, covering comfort guidelines, interaction patterns, spatial layout, and accessibility. Use during UX design review or when eval…
  • hz-iwsdk-webxr: Builds WebXR experiences for Meta VR and Horizon OS using the Immersive Web SDK (IWSDK), covering ECS architecture, Three.js integration, and spatial UI. Use when creating web-based VR/MR apps for Quest Browser.
  • hz-metavrx-layout-sdk: Builds multi-window Meta Horizon OS experiences with the MetaVrx Layout SDK in Jetpack Compose or React Native. Covers framework selection, setup, anchoring, semantic offsets, window promotion, fallbac…
  • hz-metavrx-ui-set: Builds app UI for Meta VR and Horizon OS with the MetaVrx UI Set, a Jetpack Compose component library and design system. Covers UiSetTheme, buttons, cards, controls, dialogs, dropdowns, inputs, side n…
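
The hz-iwsdk-webxr skill covers ECS (entity-component-system) architecture. A minimal sketch of that general pattern might look like this: entities are plain IDs, components are data attached to them, and systems update every entity that has the components they need. All names here (World, Vec3, movementSystem, and the component maps) are hypothetical and are not the IWSDK API.

```typescript
// Generic ECS sketch. Every name is hypothetical; this is NOT the IWSDK API.
type Entity = number;

interface Vec3 {
  x: number;
  y: number;
  z: number;
}

class World {
  private nextId = 0;
  // One map per component type, keyed by entity ID.
  readonly positions = new Map<Entity, Vec3>();
  readonly velocities = new Map<Entity, Vec3>();

  // An entity is only a unique ID; it carries no data or behavior itself.
  createEntity(): Entity {
    return this.nextId++;
  }
}

// Moves every entity that has both a position and a velocity by velocity * dt.
function movementSystem(world: World, dt: number): void {
  world.velocities.forEach((velocity, entity) => {
    const position = world.positions.get(entity);
    if (position === undefined) return; // no position component: skip
    position.x += velocity.x * dt;
    position.y += velocity.y * dt;
    position.z += velocity.z * dt;
  });
}

const world = new World();

// A static panel: position only, so the movement system ignores it.
const panel = world.createEntity();
world.positions.set(panel, { x: 0, y: 1.5, z: -2 });

// A drifting orb: position plus velocity.
const orb = world.createEntity();
world.positions.set(orb, { x: 0, y: 1, z: -1 });
world.velocities.set(orb, { x: 0.5, y: 0, z: 0 });

// Two steps with an illustrative, deliberately coarse dt of 0.5 seconds.
movementSystem(world, 0.5);
movementSystem(world, 0.5);

console.log(world.positions.get(orb)); // { x: 0.5, y: 1, z: -1 }
```

In this pattern, behavior comes from which components an entity has rather than from a class hierarchy: giving the panel a velocity would be enough to make it move. In a Three.js app, a separate system would typically copy these positions onto scene objects each frame.
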

Supabase

Auto-connect

Manage databases, authentication, and storage

Vercel

Auto-connect

Analyze, debug, and manage projects and deployments

Cloudflare

Build websites and applications, and manage your Cloudflare account

Datadog

Auto-connect

Debug and resolve issues using Datadog telemetry

Figma

Auto-connect

Generate diagrams and better code from Figma context

Superpowers

Core skills library for Claude Code: TDD, debugging, collaboration patterns, and proven techniques
