Metabase

Query and explore your Metabase data

Search tables and metrics, explore field values, and construct or run queries against your data.

Tools

  • search
  • get_table
  • get_table_field_values
  • get_metric
  • get_metric_field_values
  • construct_query
  • execute_query
  • query
  • visualize_query
  • create_question
  • create_dashboard

Only use plugins from developers you trust. Anthropic does not control which tools developers make available and cannot verify that they will work as intended or that they won’t change.

Google Cloud BigQuery

BigQuery: Advanced analytical insights for agents

By Google

Notion

Auto-connect

Connect your Notion workspace to search, update, and power workflows across tools

By Notion

Supabase

Auto-connect

Manage databases, authentication, and storage

By Supabase

Airtable

Bring your structured data to Claude

By Airtable

Cloudflare

Build websites and applications, and manage your Cloudflare account

By Cloudflare

Lovable

Auto-connect

Build, iterate, inspect, and deploy Lovable apps

By Lovable
