Metal

Access your deal intelligence

Use Metal to search your firm’s companies, deals, documents, people, activities, lists, and workflows. Find relevant firm history, inspect source documents, review deal context, map contacts, and run approved workflows, all within each user’s Metal permissions.

Tools

  • list_companies
  • search_companies
  • list_company_tags
  • get_company
  • get_document
  • search_documents
  • search_people
  • search_users
  • get_user
  • list_teams
  • get_team
  • list_workflows
  • get_workflow
  • list_workflow_runs
  • get_workflow_run
  • run_workflow
  • search_deals
  • get_deal
  • get_person
  • list_lists
  • get_list
  • get_list_entries
  • get_activities
  • get_activity

Only use plugins from developers you trust. Anthropic does not control which tools developers make available and cannot verify that they will work as intended or that they won’t change.

monday.com

Auto-connect

Project management and CRM from monday.com, covering projects, tasks, portfolios, boards, workflows, milestones, dependencies, forms, dashboards, cross-project portfolio status, and critical paths.

By monday.com

Google Drive

Search, read, and upload files instantly

By Google

Microsoft 365

Access SharePoint, OneDrive, Outlook, and Teams directly in Claude

By Anthropic

Slack

Auto-connect

Send messages, create canvases, and fetch Slack data

By Slack

Notion

Auto-connect

Connect your Notion workspace to search and update it, and to power workflows across tools

By Notion

Atlassian

Auto-connect

Search, read, and update Jira, Confluence, Bitbucket, Loom, and other Atlassian apps with your existing Atlassian permissions.

By Atlassian
