Metaview

The AI platform for recruiting.

Bring Metaview's hiring intelligence into Claude. Search and analyze your recruiting data and extract insights from it. Query conversations, source candidates, and start outreach. Use Claude alongside Metaview's AI agents to turn every conversation and signal into faster, better hiring decisions.

Tools

  • get_user_context
  • search_conversations
  • group_conversations
  • get_chart_data
  • list_fields
  • list_field_values
  • create_ai_field
  • create_report
  • search_reports
  • get_enrichment_status
  • list_sequences
  • manage_sequence
  • list_sequence_candidates
  • manage_candidate_sequence
  • find_candidate_in_sequences
  • list_send_on_behalf_permissions

Only use plugins from developers you trust. Anthropic does not control which tools developers make available and cannot verify that they will work as intended or that they won’t change.

Small Business

Pre-built workflows to help you run and grow your small business. Supports most of the tools you already use. You approve every step that touches money or customers. Install it, then ask Claude to help you get onboarded.

Gmail

Draft replies, summarize threads, and search your inbox

Microsoft 365

Access SharePoint, OneDrive, Outlook, and Teams directly in Claude

Slack

Auto-connect

Send messages, create canvases, and fetch Slack data

Shopify

Build, manage, and analyze your Shopify store

HubSpot

Auto-connect

CRM context for every answer, insight, and action
