MethodSeal

Pre-register your methodology and hash-seal it; a pre-tool-use hook then blocks any edit to the frozen files unless the change is first logged in the open. Any model, any field. Pure Python standard library, no network access.
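
To show what hash-sealing can mean in practice, here is a minimal standard-library sketch. It is an illustration, not MethodSeal's own code: the choice of SHA-256, the seal.json manifest, the prereg.md file, and the digest, seal, and verify helpers are all assumptions.

```python
import hashlib
import json
import tempfile
from pathlib import Path

MANIFEST = "seal.json"  # hypothetical manifest name


def digest(path):
    """Return the SHA-256 hex digest of a file (hash choice is assumed)."""
    return hashlib.sha256(path.read_bytes()).hexdigest()


def seal(root, names):
    """Hypothetical helper: record one digest per frozen file."""
    hashes = {name: digest(root / name) for name in sorted(names)}
    (root / MANIFEST).write_text(json.dumps(hashes, indent=2))
    return hashes


def verify(root):
    """Hypothetical helper: list frozen files that changed or disappeared."""
    hashes = json.loads((root / MANIFEST).read_text())
    return [
        name for name, sealed in hashes.items()
        if not (root / name).is_file() or digest(root / name) != sealed
    ]


with tempfile.TemporaryDirectory() as tmp:
    root = Path(tmp)
    (root / "prereg.md").write_text("metric: accuracy\n")  # hypothetical file
    seal(root, ["prereg.md"])
    before = verify(root)
    (root / "prereg.md").write_text("metric: F1\n")  # edit after sealing
    after = verify(root)

print(before)  # []
print(after)   # ['prereg.md']
```

A digest only makes a change detectable. Anyone who can rewrite the manifest can re-seal, so the recorded hashes need to live somewhere others can see them.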

What’s included

  • experiment: Hashed/sealed experiment workflow framework. Auto-invoke when the operator asks to "start an experiment", "pre-register", "design an experiment", "seal the pre-reg", "run the eval/ablation", "log a…

  • PreToolUse: Runs before a tool call
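
The blocking rule such a hook could apply can be sketched as follows; this is not MethodSeal's actual hook. It assumes the hook receives a JSON event with tool_name and tool_input.file_path fields, that the editing tools are named Edit and Write, and that exit code 2 with a message on stderr blocks the call. The run_hook function, the frozen and logged sets, and the file name are hypothetical.

```python
import io
import json
from pathlib import Path

EDIT_TOOLS = {"Edit", "Write"}  # assumed names of file-editing tools
ALLOW, BLOCK = 0, 2             # assumed exit-code convention


def run_hook(stdin, stderr, frozen, logged):
    """Hypothetical hook: block edits to frozen files with no logged change."""
    event = json.load(stdin)
    if event.get("tool_name") not in EDIT_TOOLS:
        return ALLOW
    target = event.get("tool_input", {}).get("file_path")  # assumed field
    if target is None:
        return ALLOW
    path = Path(target).resolve()  # normalize so relative paths still match
    if path in frozen and path not in logged:
        print(f"{path.name} is sealed; log the change first.", file=stderr)
        return BLOCK
    return ALLOW


# In-memory streams stand in for sys.stdin and sys.stderr.
prereg = Path("prereg.md").resolve()  # hypothetical frozen file
event = json.dumps(
    {"tool_name": "Edit", "tool_input": {"file_path": "prereg.md"}}
)
unlogged = run_hook(io.StringIO(event), io.StringIO(), {prereg}, set())
logged = run_hook(io.StringIO(event), io.StringIO(), {prereg}, {prereg})
print(unlogged, logged)  # 2 0
```

This sketch only inspects the listed editing tools, so a write made through a shell command would pass it; re-checking the sealed hashes would still expose that change afterwards.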

Google Drive

Search, read, and upload files instantly

Microsoft 365

Access SharePoint, OneDrive, Outlook, and Teams directly in Claude

Slack

Auto-connect

Send messages, create canvases, and fetch Slack data

Notion

Auto-connect

Connect your Notion workspace to search, update, and power workflows across tools

Atlassian

Auto-connect

Search, read, and update Jira, Confluence, Bitbucket, Loom, and other Atlassian apps with your existing Atlassian permissions

Figma

Auto-connect

Generate diagrams and better code from Figma context
