Metricool Social Media Management

Guided skills for using Metricool in Claude: schedule a first post, review how your social accounts performed over the last 30 days, and find the best times to post on each network. The skills work through the Metricool connector and your Metricool sign-in.

  • Developer tier: Verified (verified plugins come from developers whose identity Anthropic has verified)
  • Made by Metricool Software S.L.

What’s included

  • metricool-best-time: The best days and hours to post on each of the user's networks, according to Metricool. Shows the top three slots per network in the brand's time zone and offers to schedule a post in the top slot. Use when th…
  • metricool-get-started: Set up Metricool and get to a first result. Check the connection, see which brands and networks are connected, connect or reconnect a network, resolve which brand a request refers to, and schedule a first…
  • metricool-insights: How the user's accounts are performing in Metricool. Reads the last 30 days of every connected network, starts with the whole brand at a glance, then names the best post and the one thing to fix first. Use when…
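
The selection step described for metricool-best-time (top three slots per network, shown in the brand's time zone) can be sketched as follows. This is a minimal illustration, not the skill's actual code: the function top_slots, the (network, time, score) input format, the network names, the scores, and the UTC+1 brand time zone are all assumptions, and no Metricool API is called.

```python
from collections import defaultdict
from datetime import datetime, timedelta, timezone


def top_slots(scored_slots, brand_tz, n=3):
    """Hypothetical helper: return the n best slots per network as local-time labels.

    scored_slots is an assumed format: (network, timezone-aware datetime, score).
    """
    by_network = defaultdict(list)
    for network, when, score in scored_slots:
        # Convert before labeling, since the weekday can change across midnight.
        by_network[network].append((score, when.astimezone(brand_tz)))

    result = {}
    for network, rows in by_network.items():
        # Highest score first, then keep only the first n entries.
        best = sorted(rows, key=lambda row: row[0], reverse=True)[:n]
        result[network] = [when.strftime("%A %H:%M") for _, when in best]
    return result


# Made-up sample values, for illustration only.
utc = timezone.utc
sample = [
    ("network_a", datetime(2024, 1, 6, 12, tzinfo=utc), 0.2),
    ("network_a", datetime(2024, 1, 1, 23, tzinfo=utc), 0.9),
    ("network_a", datetime(2024, 1, 5, 8, tzinfo=utc), 0.4),
    ("network_a", datetime(2024, 1, 3, 17, tzinfo=utc), 0.7),
    ("network_b", datetime(2024, 1, 2, 9, tzinfo=utc), 0.5),
]
brand_tz = timezone(timedelta(hours=1))  # assumed brand time zone: UTC+1

slots = top_slots(sample, brand_tz)
print(slots)
```

In this sample, Monday 23:00 UTC becomes Tuesday 00:00 for a brand at UTC+1, which is why the conversion happens before the day is labeled. The first entry in each list would be the slot offered for scheduling.
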

Other plugins

Google Drive

Search, read, and upload files instantly

Gmail

Draft replies, summarize threads, and search your inbox

Google Calendar

Manage your schedule and coordinate meetings effortlessly

Microsoft 365

Access SharePoint, OneDrive, Outlook, and Teams directly in Claude

Canva

Auto-connect

Search, create, autofill, and export Canva designs

Slack

Auto-connect

Send messages, create canvases, and fetch Slack data
