mgdb: metagenomic database

Explore proteins and genomes from public archives

mgdb gives Claude read-only access to a database of proteins from genomes and metagenomes in public sequence archives. Look up a protein by its sequence or match it to close known relatives. Then see its family, Pfam domains, neighboring genes, nearby DNA and the samples it came from. You can also search for distant relatives by sequence or structure.
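
The difference between looking up a protein by its sequence and matching it to a close relative can be sketched locally. This is a rough illustration, not how mgdb works internally: the SHA-256 key, the 3-mer Jaccard score, the 0.5 cutoff, the function names and the toy sequences are all the example's own.

```python
import hashlib


def normalize(seq: str) -> str:
    # Drop whitespace, uppercase, and trim a trailing stop symbol.
    return "".join(seq.split()).upper().rstrip("*")


def seq_key(seq: str) -> str:
    # SHA-256 of the normalized sequence is this example's lookup key.
    return hashlib.sha256(normalize(seq).encode("ascii")).hexdigest()


def kmers(seq: str, k: int = 3) -> set:
    # All overlapping substrings of length k.
    s = normalize(seq)
    return {s[i:i + k] for i in range(len(s) - k + 1)}


def lookup(query: str, db: dict, min_similarity: float = 0.5) -> tuple:
    # Hypothetical helper. Step 1: try an exact match by hash key.
    index = {seq_key(s): pid for pid, s in db.items()}
    hit = index.get(seq_key(query))
    if hit is not None:
        return ("exact", hit)

    # Step 2: fall back to the entry with the highest k-mer Jaccard score.
    q = kmers(query)
    best_id, best = None, 0.0
    for pid, s in db.items():
        t = kmers(s)
        union = q | t
        score = len(q & t) / len(union) if union else 0.0
        if score > best:
            best_id, best = pid, score
    if best_id is not None and best >= min_similarity:
        return ("close", best_id)
    return ("none", None)


# Made-up IDs and sequences, for illustration only.
toy_db = {
    "toy_1": "ACDEFGHIKLMNPQRSTVWY",
    "toy_2": "MKLLAAGGSSTTPPRREEDD",
}

print(lookup("acdefghiklmnpqrstvwy*", toy_db))  # ('exact', 'toy_1')
print(lookup("ACDEFGHIKLMNPQRSTVWA", toy_db))   # ('close', 'toy_1')
```

A single changed residue produces a different hash, so an exact lookup misses it while shared k-mers still point to the relative. Distant relatives share few k-mers, which is where more sensitive sequence or structure searches come in.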

mgdb is in beta. Sign in with your Claude account on a Free, Pro, Max, Ultra, Team or Enterprise plan. Hourly limits apply. To use it in Claude Code, add it on claude.ai first.

mgdb doesn't accept sign-ins from:

  • Claude Console accounts
  • K-12 schools
  • Claude for Teachers accounts
  • organizations with the HIPAA-ready configuration, zero data retention, customer-managed encryption keys, Access Transparency, IP allowlisting or other special data-handling terms

Admins of these organizations shouldn't add it.

Data from GTDB, SPIRE and Biohub's ESM Atlas is licensed under CC BY-SA 4.0, and some data comes from the DOE Joint Genome Institute. Where the source is known, results show its license or credit. The data is a fixed snapshot: genomes released after early February 2026 are not included.

Tools

  • search_fast
  • expand_clusters
  • protein_hash
  • protein_get
  • protein_pfam
  • protein_dnds
  • protein_loci
  • contig_get
  • contig_samples
  • sample_get
  • gtdbvr_get
  • gtdbvr_by_genome
  • seq_search
  • seq_search_status
  • foldseek_search
  • foldseek_search_afdb
  • foldseek_search_esmatlas
  • foldseek_search_all
  • foldseek_to_3di
  • foldseek_afdb_status
  • afdb_structure
  • expand_uniref50