MGT Quoting

For insurance agents: quote MGT small-business commercial insurance from Claude. Check appetite, classify the business, and create, edit, and validate quotes.

MGT Quoting lets licensed insurance agents quote MGT small-business commercial insurance without leaving Claude. Describe the business in plain language, and Claude classifies it, checks it against MGT's appetite, and builds the quote with you. The plugin covers every product you can quote through the MGT platform.

Claude works through MGT's quoting steps for the product you ask for. It classifies the business, asks only for the details that product needs, creates a draft quote, and validates it before rating. You can change limits, coverages, or business details in conversation, and Claude re-validates and re-rates the quote. Quotes are saved to your MGT agency account, so you can pick them up in the MGT agent portal.
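
The draft, validate, rate, and edit cycle described above can be pictured as a small state model. This is a minimal sketch, not MGT's implementation or API: the Quote class, the status names, the helper functions, the product name example_product, and its required fields are all hypothetical. No premium is calculated; the sketch only counts rating runs.

```python
from dataclasses import dataclass, field

# Hypothetical: the details each product needs. Real requirements come from MGT.
REQUIRED_FIELDS = {"example_product": ["state", "annual_revenue", "limit"]}


@dataclass
class Quote:
    """Hypothetical quote record; status is 'draft', 'validated', or 'rated'."""
    product: str
    details: dict = field(default_factory=dict)
    status: str = "draft"
    rating_runs: int = 0


def validate(quote):
    """Return the required fields still missing and update the status."""
    missing = [name for name in REQUIRED_FIELDS[quote.product]
               if name not in quote.details]
    quote.status = "draft" if missing else "validated"
    return missing


def rate(quote):
    """Stand-in for rating: refuses any quote that has not been validated."""
    if quote.status != "validated":
        raise ValueError("validate the quote before rating it")
    quote.status = "rated"
    quote.rating_runs += 1


def edit(quote, **changes):
    """Apply changes, re-validate, and re-rate if nothing is missing."""
    quote.details.update(changes)
    missing = validate(quote)
    if not missing:
        rate(quote)
    return missing


quote = Quote("example_product", {"state": "OH"})
print(validate(quote))                  # ['annual_revenue', 'limit']
edit(quote, annual_revenue=400_000, limit=1_000_000)
print(quote.status, quote.rating_runs)  # rated 1
edit(quote, limit=2_000_000)            # a changed limit triggers a new rating
print(quote.status, quote.rating_runs)  # rated 2
```

In this model, the list of missing fields is what Claude would ask you for, and every edit passes through validation again before a new rating.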

Claude doesn't bind coverage or take payment. Every quote stays subject to MGT underwriting review. You need an MGT agency account with quoting access; sign in with your existing MGT credentials.

Quoting output is not insurance advice. For licensed insurance professionals only.

Tools

  • appetite_check
  • create_quote
  • edit_quote
  • get_product_create_schema
  • get_quote_schema_catalog
  • get_quoting_plan
  • resolve_business_classification
  • validate_quote
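
To show how these tools might fit together in one session, here is a minimal sketch that checks a sequence of calls. The tool names come from the list above. The prerequisite table follows the workflow description (classify the business, check appetite, create the quote, validate it, and re-validate after a change), and the find_problems helper is hypothetical.

```python
# Order from the workflow description: tool -> tools that come earlier.
# An empty set means this sketch checks no earlier step.
PREREQUISITES = {
    "get_quoting_plan": set(),
    "get_quote_schema_catalog": set(),
    "get_product_create_schema": set(),
    "resolve_business_classification": set(),
    "appetite_check": {"resolve_business_classification"},
    "create_quote": {"appetite_check"},
    "edit_quote": {"create_quote"},
    "validate_quote": {"create_quote"},
}


def find_problems(calls):
    """Hypothetical helper: list ordering problems in a sequence of tool calls."""
    problems = []
    seen = set()
    needs_validation = False
    for tool in calls:
        if tool not in PREREQUISITES:
            problems.append(f"unknown tool: {tool}")
            continue
        # Report each prerequisite that has not been called yet.
        for missing in sorted(PREREQUISITES[tool] - seen):
            problems.append(f"{tool} called before {missing}")
        seen.add(tool)
        # Creating or editing a quote calls for a fresh validation.
        if tool in ("create_quote", "edit_quote"):
            needs_validation = True
        elif tool == "validate_quote":
            needs_validation = False
    if needs_validation:
        problems.append("quote not validated since its last change")
    return problems


session = [
    "resolve_business_classification",
    "appetite_check",
    "create_quote",
    "validate_quote",
    "edit_quote",
    "validate_quote",
]
print(find_problems(session))       # []
print(find_problems(session[:-1]))  # ['quote not validated since its last change']
```

None of the listed tools binds coverage or takes payment, so a call of that kind would be reported as an unknown tool.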

Only use plugins from developers you trust. Anthropic does not control which tools developers make available and cannot verify that they will work as intended or that they won’t change.
