Microsoft 365

Access SharePoint, OneDrive, Outlook, and Teams directly in Claude

Search and analyze documents across sites and libraries, review email threads, and extract insights from calendar and chat data. Make Microsoft 365 a native part of your Claude workflows while respecting all existing permissions and security controls.

On Free, Pro, Max, and Ultra plans, you can connect either a work or school account (you@yourcompany.com) or a personal account (outlook.com, hotmail.com, or live.com). Team and Enterprise plans support work or school accounts only.
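
Not sure which account works with your plan? Here is a minimal sketch of the rule above. The function `can_connect` and both constants are hypothetical names for illustration, not part of any Claude or Microsoft API. The sketch takes the kind of account as input: a personal account (such as an Outlook.com, Hotmail, Live, or MSN account) or a work or school account.

```python
# Illustrative sketch only: all names here are hypothetical, not a real API.

# The two kinds of Microsoft account.
ACCOUNT_TYPES = {"personal", "work_or_school"}

# Maps each plan to whether it accepts personal accounts.
PLAN_ALLOWS_PERSONAL = {
    "free": True,
    "pro": True,
    "max": True,
    "ultra": True,
    "team": False,
    "enterprise": False,
}


def can_connect(plan: str, account_type: str) -> bool:
    """Return True if the given plan accepts this kind of account."""
    plan_key = plan.strip().lower()
    if plan_key not in PLAN_ALLOWS_PERSONAL:
        raise ValueError(f"unknown plan: {plan}")

    account_key = account_type.strip().lower()
    if account_key not in ACCOUNT_TYPES:
        raise ValueError(f"unknown account type: {account_type}")

    if account_key == "personal":
        return PLAN_ALLOWS_PERSONAL[plan_key]

    # Every listed plan supports a work or school account.
    return True
```

For example, `can_connect("Pro", "personal")` returns `True`, while `can_connect("Team", "personal")` returns `False`.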

Tools

  • sharepoint_search
  • sharepoint_folder_search
  • outlook_email_search
  • outlook_calendar_search
  • find_meeting_availability
  • chat_message_search
  • read_resource

Slack

Auto-connect

Send messages, create canvases, and fetch Slack data

By Slack

ClickUp

Auto-connect

Project management and collaboration for teams and agents

By ClickUp

Google Drive

Search, read, and upload files instantly

By Google

Gmail

Draft replies, summarize threads, and search your inbox

By Google

Google Calendar

Manage your schedule and coordinate meetings effortlessly

By Google

Notion

Auto-connect

Connect your Notion workspace to search, update, and power workflows across tools

By Notion
