Microsoft Ads by Markifact

Create, manage and report on Microsoft Ads in Claude. Markifact's Microsoft Ads (Bing Ads) MCP builds Search and Performance Max campaigns; imports from Google Ads; manages budgets, bids, keywords and negative keywords; and runs reports and audits. Every change waits for your approval.

  • Developer tier: Verified (verified plugins come from developers whose identity Anthropic has verified)
  • Made by Markifact
  • Categories: Marketing, APIs

What’s included

  • Markifact: Connects to api.markifact.com

  • getting-started: Learn how to use the Markifact plugin to discover and run marketing operations, select connections and accounts, and work with files. Use for onboarding or guidance on the plugin's workflow.
  • microsoft-ads: Work with Microsoft Advertising (Bing Ads) through Markifact. Use for Microsoft Ads reports, account audits, search terms and negatives, keyword research, Google Ads imports, recommendations, and chan…

Metricool Social Media Management

Schedule posts, analyze, and manage social media with AI.

Windsor.ai

Report on Instagram, Meta Ads, Google Ads, Google Analytics, Google Search Console, Google Business Profile, YouTube, TikTok, LinkedIn & 350+ sources, and manage ads and posts.

Small Business

Pre-built small business workflows to help you run and grow your business. Supports a majority of the tools you already use. You approve every step that touches money or customers. Install and then ask Claude to help you get onboarded.

Windsor.ai for Social Media

Analyze and post organic social content across Instagram, Facebook, TikTok, YouTube, LinkedIn, Threads and Google Business Profile. Reply to comments and reviews, update videos and listings.

Windsor.ai Ads and Marketing Data

Analyze Instagram, Meta Ads (Facebook Ads), Google Ads, Google Analytics 4, YouTube, Search Console, TikTok, Google Business Profile and Facebook Pages in Claude, Cowork and Claude Code through Windsor.ai. You can also analyze LinkedIn, Shopify, Google Merchant Center, Amazon, Threads, Microsoft Ads, GoHighLevel, HubSpot, Salesforce, Stripe and the rest of Windsor.ai's 350+ sources, and make changes on many of these platforms. Report on campaigns, keywords, search terms, quality score, impression share, ROAS and

Adspirer

Cross-platform ad management for Google Ads, Meta Ads, TikTok Ads, and LinkedIn Ads. 91 tools for keyword research, campaign creation, performance analysis, and budget optimization.
