Microsoft Ads Optimizer - Automations.app

Audit Microsoft Advertising (Bing Ads) campaigns, find search-term waste, validate UET and conversion tracking, and draft PPC improvements for Search, Shopping, and Performance Max. Includes 11 read-only agent skills.
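
To make "search-term waste" concrete, here is a minimal sketch of one common rule of thumb: flag queries that have spent well past the target cost per acquisition (CPA) without converting. The listing does not say how the plugin defines waste, so this rule, the field names, the 2x threshold, and the sample rows are all illustrative assumptions.

```python
from dataclasses import dataclass


@dataclass
class SearchTerm:
    # Hypothetical fields; a real search-term report export may name them differently.
    query: str
    spend: float
    conversions: float


def find_waste(terms, target_cpa, multiple=2.0):
    """Return non-converting terms whose spend reached multiple * target_cpa."""
    # Assumption: 2x target CPA with zero conversions is worth a manual review.
    threshold = multiple * target_cpa
    flagged = [t for t in terms if t.conversions == 0 and t.spend >= threshold]
    # Highest spend first, so the largest leaks are reviewed first.
    return sorted(flagged, key=lambda t: t.spend, reverse=True)


# Made-up rows, for illustration only.
sample = [
    SearchTerm("running shoes sale", 120.0, 4),
    SearchTerm("free running shoes", 75.0, 0),
    SearchTerm("shoe repair near me", 90.0, 0),
    SearchTerm("trail shoes review", 20.0, 0),
]

for term in find_waste(sample, target_cpa=30.0):
    print(term.query, term.spend)
```

The function only returns candidates for review and changes nothing in the account, which matches the read-only scope of the skills.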

  • Developer tier: Verified (verified plugins come from developers whose identity Anthropic has verified)
  • Made by: Automations.app
  • Categories: Marketing, APIs

What’s included

  • microsoft-ads-account-audit: Audit Microsoft Advertising (Bing Ads) accounts and diagnose material PPC performance changes across Search, Shopping, Performance Max, and Audience campaigns.
  • microsoft-ads-action-plan: Turn a Microsoft Ads audit into a prioritized Bing PPC optimization roadmap with evidence, owners, proposed tests, and check dates.
  • microsoft-ads-ad-copy: Draft Bing Search responsive ad headlines and descriptions, and review landing pages for message match, mobile usability, and conversion clarity.
  • microsoft-ads-budget-bidding: Evaluate Microsoft Ads budgets, automated bidding, target CPA, target ROAS, and marginal efficiency without spending money.
  • microsoft-ads-conversion-qa: Audit Microsoft Ads Universal Event Tracking (UET), conversion goals, Microsoft Click ID (MSCLKID), CAPI, and offline conversion readiness.
  • microsoft-ads-experiments: Design controlled Microsoft Advertising experiments to test bidding, messaging, landing pages, or targeting without launching any campaign.
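
The "marginal efficiency" that microsoft-ads-budget-bidding evaluates differs from average CPA or ROAS: it asks what the extra spend bought. A minimal sketch, assuming two comparable periods at different budget levels, might look like this. The class, function names, and numbers are hypothetical and are not the plugin's own method.

```python
from dataclasses import dataclass


@dataclass
class Period:
    # Hypothetical summary of one reporting period.
    spend: float
    conversions: float
    revenue: float


def average_cpa(p):
    """Total spend divided by total conversions."""
    return p.spend / p.conversions


def marginal_cpa(low, high):
    """Extra spend per extra conversion when moving from low to high."""
    extra = high.conversions - low.conversions
    # Extra spend that bought no extra conversions has unbounded marginal cost.
    if extra <= 0:
        return float("inf")
    return (high.spend - low.spend) / extra


def marginal_roas(low, high):
    """Extra revenue per unit of extra spend (assumes high.spend > low.spend)."""
    return (high.revenue - low.revenue) / (high.spend - low.spend)


# Made-up figures; assumes seasonality and other changes are negligible.
low = Period(spend=1000.0, conversions=50, revenue=5000.0)
high = Period(spend=1500.0, conversions=60, revenue=5800.0)

print(f"average CPA:   {average_cpa(high):.2f}")         # 25.00
print(f"marginal CPA:  {marginal_cpa(low, high):.2f}")   # 50.00
print(f"marginal ROAS: {marginal_roas(low, high):.2f}")  # 1.60
```

With these made-up numbers, an average CPA of 25 could sit under a target of 30 while each additional conversion costs 50, so the average alone would hide a budget increase that misses the target.
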

Metricool Social Media Management

Schedule posts, analyze, and manage social media with AI.

Windsor.ai

Report on 350+ sources, including Instagram, Meta Ads, Google Ads, Google Analytics, Google Search Console, Google Business Profile, YouTube, TikTok, and LinkedIn, and manage ads and posts.

Small Business

Pre-built small business workflows to help you run and grow your business. Supports most of the tools you already use. You approve every step that touches money or customers. Install it, then ask Claude to help you get onboarded.

Windsor.ai for Social Media

Analyze and post organic social content across Instagram, Facebook, TikTok, YouTube, LinkedIn, Threads and Google Business Profile. Reply to comments and reviews, update videos and listings.

Windsor.ai Ads and Marketing Data

Analyze Instagram, Meta Ads (Facebook Ads), Google Ads, Google Analytics 4, YouTube, Search Console, TikTok, Google Business Profile and Facebook Pages in Claude, Cowork and Claude Code through Windsor.ai. It also covers LinkedIn, Shopify, Google Merchant Center, Amazon, Threads, Microsoft Ads, GoHighLevel, HubSpot, Salesforce, Stripe and the rest of Windsor.ai's 350+ sources, and lets you make changes on many of them. Report on campaigns, keywords, search terms, quality score, impression share, ROAS and

Adspirer

Cross-platform ad management for Google Ads, Meta Ads, TikTok Ads, and LinkedIn Ads. 91 tools for keyword research, campaign creation, performance analysis, and budget optimization.
