Microsoft Ads Skills by PaidSync.ai

Microsoft Advertising (Bing Ads) skills: account audit, search terms and negatives, UET and conversion goal check, Google Ads import check, Search campaign build and results recap. Work from your Microsoft Advertising reports or live through the bundled PaidSync connector; the skills ask for your approval before making any change.

What’s included

  • Paidsync: Connects to mcp.paidsync.ai

  • microsoft-ads-audit: Audits a Microsoft Advertising (Bing Ads) account end to end: conversion tracking first, then campaign structure, bid strategy against conversion volume, budgets and lost impression share, search term…
  • microsoft-campaign-build: Plans a complete Microsoft Advertising (Bing Ads) Search campaign from a short brief: conversion goal, budget and bid strategy, locations and location intent, networks, ad groups by theme with keyword…
  • microsoft-google-import-check: Plans and checks a Google Ads import into Microsoft Advertising: what comes over under the options chosen (goals, audiences, account negatives, URL settings), the settings to recheck afterwards (budge…
  • microsoft-results-recap: Writes a plain-words recap of Microsoft Advertising (Bing Ads) results for a week or month: spend, clicks, conversions, cost per conversion and revenue against target and the period before, what moved…
  • microsoft-search-terms-waste: Finds wasted spend in a Microsoft Advertising (Bing Ads) account: search terms that cost money and never convert, irrelevant themes grouped by word, weak syndicated search partner sites, and negatives…
  • microsoft-uet-conversion-check: Checks Microsoft Advertising conversion tracking: whether the UET tag is installed and recording, each conversion goal's type, tracking status, count type, window and revenue setting, which goals coun…
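
To give a feel for the kind of check microsoft-search-terms-waste describes, here is a minimal sketch that flags search terms with spend but no conversions and groups that spend by word. It is not the skill's own code: the function names, the row fields (term, spend, conversions), the spend threshold and the sample rows are all hypothetical.

```python
from collections import defaultdict


def wasted_terms(rows, min_spend=20.0):
    """Return non-converting terms at or above min_spend, costliest first.

    Assumption: the 20.0 threshold and the field names are hypothetical.
    """
    hits = [r for r in rows if r["conversions"] == 0 and r["spend"] >= min_spend]
    return [r["term"] for r in sorted(hits, key=lambda r: -r["spend"])]


def waste_by_word(rows):
    """Sum non-converting spend per word, skipping words that ever convert."""
    # Words seen in any converting term are left out of the candidates.
    converting = {
        word
        for r in rows
        if r["conversions"] > 0
        for word in r["term"].lower().split()
    }
    totals = defaultdict(float)
    for r in rows:
        if r["conversions"] == 0:
            # A set counts each word once per term.
            for word in set(r["term"].lower().split()) - converting:
                totals[word] += r["spend"]
    # Highest spend first, ties broken alphabetically.
    return sorted(totals.items(), key=lambda item: (-item[1], item[0]))


# Made-up rows standing in for a search term report export.
report = [
    {"term": "running shoes sale", "spend": 120.0, "conversions": 6},
    {"term": "free running shoes", "spend": 35.0, "conversions": 0},
    {"term": "free shoe repair", "spend": 12.5, "conversions": 0},
    {"term": "shoe repair jobs", "spend": 22.0, "conversions": 0},
]

print(wasted_terms(report))
print(waste_by_word(report))
```

The word totals are only candidates for negatives. In the sample rows, "shoe" is flagged alongside "free" and "repair" even though it is close to the product being sold, which is why a person should review the list before anything is blocked.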

Metricool Social Media Management

Schedule posts, analyze, and manage social media with AI.

Windsor.ai

Report on Instagram, Meta Ads, Google Ads, Google Analytics, Google Search Console, Google Business Profile, YouTube, TikTok, LinkedIn & 350+ sources, and manage ads and posts.

Small Business

Pre-built small business workflows to help you run and grow your business. Supports most of the tools you already use. You approve every step that touches money or customers. Install it, then ask Claude to help you get onboarded.

Windsor.ai for Social Media

Analyze and post organic social content across Instagram, Facebook, TikTok, YouTube, LinkedIn, Threads and Google Business Profile. Reply to comments and reviews, and update videos and listings.

Meta Ads Skills by PaidSync.ai

Meta Ads skills for Facebook and Instagram ads: account audit, creative fatigue, audience overlap, pixel and Conversions API check, campaign build, budget and bid review, and lead ads. Work from your Ads Manager exports or live through the bundled PaidSync connector; the skills ask for your approval before making any change.

Microsoft Docs

Access official Microsoft documentation, API references, and code samples for Azure, .NET, Windows, and more.