Microsoft Clarity

MCP Server for Microsoft Clarity

This extension is a Model Context Protocol (MCP) server that connects AI systems to Microsoft Clarity, giving them access to project analytics, documentation, and session recordings.

Tools

  • list-session-recordings
  • query-documentation-data
  • query-analytics-data
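
To show how a client might invoke one of these tools, here is a minimal sketch that builds an MCP tools/call request, which MCP encodes as a JSON-RPC 2.0 message. Only the three tool names come from this listing. The build_tool_call helper is hypothetical, and the sketch only serializes the message without sending it to a server.

```python
import json

# Tool names exactly as listed for this extension.
CLARITY_TOOLS = (
    "list-session-recordings",
    "query-documentation-data",
    "query-analytics-data",
)


def build_tool_call(request_id, tool, arguments):
    """Hypothetical helper: serialize an MCP tools/call request as JSON-RPC 2.0."""
    # Reject names that are not in the listing before building the message.
    if tool not in CLARITY_TOOLS:
        raise ValueError(f"unknown tool: {tool}")
    return json.dumps({
        "jsonrpc": "2.0",
        "id": request_id,  # lets the client match the response to this request
        "method": "tools/call",
        "params": {"name": tool, "arguments": arguments},
    })


message = build_tool_call(1, "query-analytics-data", {})
print(message)
```

In practice, a client would first send a tools/list request and read each tool's input schema from the response to learn the real argument names.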

Only use plugins from developers you trust. Anthropic does not control which tools developers make available and cannot verify that they will work as intended or that they won’t change.

Other plugins

Google Drive

Search, read, and upload files instantly

By Google

Gmail

Draft replies, summarize threads, and search your inbox

By Google

Google Calendar

Manage your schedule and coordinate meetings effortlessly

By Google

Microsoft 365

Access SharePoint, OneDrive, Outlook, and Teams directly in Claude

By Anthropic

Canva

Auto-connect

Search, create, autofill, and export Canva designs

By Canva

Slack

Auto-connect

Send messages, create canvases, and fetch Slack data

By Slack
