Microsoft Clarity Skills - Automations.app

14 practical Microsoft Clarity Agent Skills covering aggregate click and scroll heatmaps, session-review planning, segmentation, rage and dead clicks, mobile UX, accessibility, privacy, conversion rate optimization (CRO), Google Analytics 4 (GA4) comparison, funnel diagnosis, experiments and reporting.

  • Developer tier: Verified (verified plugins come from developers whose identity Anthropic has verified)
  • Made by: Automations.app
  • Categories: Product, Websites

What’s included

  • clarity-accessibility: Turn behavior signals into accessibility review hypotheses while distinguishing analytics clues from direct accessibility testing.
  • clarity-audit-brief: Scope a Clarity website behavior audit, define evidence and success metrics, and produce a focused evidence collection plan.
  • clarity-click-heatmaps: Interpret aggregate Clarity click heatmaps and element-level click distributions without confusing clicks with users or conversions.
  • clarity-cro-prioritization: Turn aggregate behavioral clues from Clarity into an evidence-ranked conversion optimization backlog.
  • clarity-experiment-design: Design a controlled UX experiment from Clarity aggregate observations with explicit outcomes, sample assumptions and guardrails.
  • clarity-ga4-comparison: Compare separate sanitized GA4 and Clarity aggregates without conflating sessions, attribution, coverage or conversion metrics.
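
To illustrate what "explicit sample assumptions" can mean for an experiment like the ones clarity-experiment-design targets, here is a minimal sketch. It assumes a two-variant test on a conversion rate, an equal traffic split, and the standard normal approximation for comparing two proportions. The function name, the alpha and power defaults, and the example rates are all hypothetical; the listing does not say how the skill sizes experiments.

```python
from math import ceil, sqrt
from statistics import NormalDist


def sample_size_per_variant(baseline, target, alpha=0.05, power=0.80):
    """Hypothetical helper: users needed in each arm of a two-sided A/B test.

    Assumes an equal split and the two-proportion normal approximation.
    """
    if not (0 < baseline < 1 and 0 < target < 1) or baseline == target:
        raise ValueError("rates must differ and lie strictly between 0 and 1")

    quantile = NormalDist().inv_cdf
    z_alpha = quantile(1 - alpha / 2)  # critical value for a two-sided test
    z_power = quantile(power)          # quantile for the desired power

    # Spread under the null hypothesis uses the pooled rate.
    pooled = (baseline + target) / 2
    null_sd = sqrt(2 * pooled * (1 - pooled))
    # Spread under the alternative uses each arm's own rate.
    alt_sd = sqrt(baseline * (1 - baseline) + target * (1 - target))

    n = ((z_alpha * null_sd + z_power * alt_sd) / (target - baseline)) ** 2
    return ceil(n)  # round up to a whole number of users


# Hypothetical rates: detect a lift from 10% to 12%.
print(sample_size_per_variant(0.10, 0.12))  # prints 3841
```

The result counts independent users per variant, not clicks: one user can click many times, so a heatmap click total cannot stand in for this number.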

Shopify

Build, manage, and analyze your Shopify store

HubSpot

Auto-connect

CRM context for every answer, insight, and action

Firecrawl

Search and extract web data

Playwright

Browser automation and end-to-end testing MCP server by Microsoft. Enables Claude to interact with web pages, take screenshots, fill forms, click elements, and perform automated browser testing workflows.

Netlify

Create, deploy, manage, and secure websites on Netlify.

Lovable

Auto-connect

Build, iterate, inspect, and deploy Lovable apps
