Microsoft Docs

Access official Microsoft documentation, API references, and code samples for Azure, .NET, Windows, and more.

  • Installs: 26,765

This plugin connects Claude directly to the official Microsoft documentation on learn.microsoft.com, giving you accurate, up-to-date technical information for Azure, .NET, Windows, Microsoft 365, Power Platform, and more. It provides three core tools: semantic search across Microsoft's documentation library, full-page fetching that converts docs to markdown, and a dedicated code sample search with language filtering. Because responses are grounded in first-party Microsoft content rather than the model's memory alone, the plugin helps prevent hallucinations.

The plugin includes three skills:

  • microsoft-docs guides documentation lookups for concepts, tutorials, configuration, and best practices.
  • microsoft-code-reference validates SDK code against official API references and working examples, confirming method signatures, parameter types, and deprecation status before you ship.
  • microsoft-skill-creator helps you build custom hybrid knowledge packages for specific Microsoft technologies, combining local reference content with dynamic documentation lookups.

How to use: Ask Claude to look up any Microsoft technology topic and it will automatically search the official docs. Try prompts like:

  • "How does Cosmos DB partitioning work?"
  • "Find the quickstart guide for Azure Functions in Python"
  • "Show me code samples for the Azure Blob Storage SDK in C#"
  • "Verify that the method HttpClient.GetStringAsync exists in .NET 8"

You can also ask Claude to fetch full documentation pages when you need complete tutorials or detailed API references.
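
The HttpClient.GetStringAsync prompt asks for the kind of check microsoft-code-reference is described as making: does the method exist, do the parameter types match an overload, and is it deprecated? A minimal sketch of that logic follows, assuming the reference data has already been retrieved into a table. The MethodInfo type, the check_call function, and the ExampleClient.FetchText entry are hypothetical, and the exact-match comparison is a simplification that ignores implicit conversions.

```python
from dataclasses import dataclass
from typing import Dict, FrozenSet, List, Tuple


@dataclass(frozen=True)
class MethodInfo:
    """Hypothetical record of what an API reference page says about a method."""
    overloads: FrozenSet[Tuple[str, ...]]  # each tuple lists parameter types
    deprecated: bool = False


# Hand-filled stand-in for data that would come from the official docs.
REFERENCE: Dict[str, MethodInfo] = {
    "HttpClient.GetStringAsync": MethodInfo(frozenset({
        ("String",),
        ("Uri",),
        ("String", "CancellationToken"),
        ("Uri", "CancellationToken"),
    })),
    # Hypothetical method, included only to exercise the deprecation branch.
    "ExampleClient.FetchText": MethodInfo(frozenset({("String",)}), deprecated=True),
}


def check_call(method: str, arg_types: Tuple[str, ...]) -> List[str]:
    """Return a list of problems; an empty list means the call checks out."""
    info = REFERENCE.get(method)
    if info is None:
        return [f"{method} not found in reference"]
    problems = []
    # Simplification: type names must match an overload exactly.
    if arg_types not in info.overloads:
        problems.append(f"no overload of {method} accepts ({', '.join(arg_types)})")
    if info.deprecated:
        problems.append(f"{method} is deprecated")
    return problems


print(check_call("HttpClient.GetStringAsync", ("String",)))  # []
print(check_call("HttpClient.GetStringAsync", ("Int32",)))
print(check_call("ExampleClient.FetchText", ("String",)))
```

Returning a list rather than a single flag lets one call report both a signature mismatch and a deprecation at once.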

Other plugins

Frontend Design

Frontend design skill for UI/UX implementation

Superpowers

Core skills library for Claude Code: TDD, debugging, collaboration patterns, and proven techniques

Code Review

Automated code review for pull requests using multiple specialized agents with confidence-based scoring

Context7

Upstash Context7 MCP server for up-to-date documentation lookup. Connects to Context7's hosted remote MCP server (https://mcp.context7.com/mcp) to pull version-specific documentation and code examples directly from source repositories into your LLM context. No local Node.js or npx is required. Authenticate with Context7 when prompted.

Code Simplifier

Agent that simplifies and refines code for clarity, consistency, and maintainability while preserving functionality

Playwright

Browser automation and end-to-end testing MCP server by Microsoft. Enables Claude to interact with web pages, take screenshots, fill forms, click elements, and perform automated browser testing workflows.