Microsoft Learn

Search trusted Microsoft docs to power your development

The Microsoft Learn MCP Server lets clients such as GitHub Copilot and other AI agents pull trusted, up-to-date information directly from Microsoft's official documentation. It is a remote Model Context Protocol (MCP) server that uses the Streamable HTTP transport. Clients can use it to search the documentation, fetch a complete article, and search code samples.
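
To show roughly what a client does on this transport, here is a minimal sketch. It assumes the general MCP pattern: JSON-RPC messages are POSTed to a single endpoint, and the server replies with either plain JSON or a server-sent event (SSE) stream. The endpoint URL, client name, and helper functions are hypothetical placeholders, and the sketch builds and parses messages without sending anything.

```python
import json
import urllib.request

# Assumption: hypothetical placeholder, not the server's real address.
ENDPOINT = "https://example.com/mcp"
PROTOCOL_VERSION = "2026-07-28"


def build_request(message):
    """Wrap one JSON-RPC message in an HTTP POST (hypothetical helper)."""
    return urllib.request.Request(
        ENDPOINT,
        data=json.dumps(message).encode("utf-8"),
        headers={
            "Content-Type": "application/json",
            # The client advertises both reply formats it can handle.
            "Accept": "application/json, text/event-stream",
            "MCP-Protocol-Version": PROTOCOL_VERSION,
            "Mcp-Method": message["method"],
        },
        method="POST",
    )


def parse_response(content_type, body):
    """Return the JSON-RPC messages in a reply body (hypothetical helper)."""
    if content_type.startswith("application/json"):
        return [json.loads(body)]
    messages = []
    # SSE events are separated by blank lines; payloads are on "data:" lines.
    for event in body.replace("\r\n", "\n").split("\n\n"):
        payload = "\n".join(
            line[len("data:"):].lstrip()
            for line in event.split("\n")
            if line.startswith("data:")
        )
        if payload.strip():
            messages.append(json.loads(payload))
    return messages


# Asks the server what it supports before other requests are issued.
discover = {
    "jsonrpc": "2.0",
    "id": 1,
    "method": "server/discover",
    "params": {
        "_meta": {
            "io.modelcontextprotocol/protocolVersion": PROTOCOL_VERSION,
            "io.modelcontextprotocol/clientInfo": {"name": "example-client", "version": "0.1.0"},  # hypothetical
            "io.modelcontextprotocol/clientCapabilities": {},
        },
    },
}
request = build_request(discover)
```

In practice, an MCP client such as Claude or GitHub Copilot handles this exchange on your behalf.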

Tools

  • microsoft_docs_search
  • microsoft_docs_fetch
  • microsoft_code_sample_search
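
As a rough sketch, a client invokes each of these tools with an MCP tools/call message. The tool names come from the list above. The argument names (query, url), the example values, and the call_tool helper are assumptions; the server's tools/list response is the authoritative source for each tool's input schema.

```python
import itertools
import json

# Tool names as listed on this page.
TOOLS = {
    "microsoft_docs_search",
    "microsoft_docs_fetch",
    "microsoft_code_sample_search",
}

# Each JSON-RPC request needs its own id so replies can be matched to it.
_ids = itertools.count(1)


def call_tool(name, **arguments):
    """Build a JSON-RPC tools/call message (hypothetical helper)."""
    if name not in TOOLS:
        raise ValueError(f"unknown tool: {name}")
    return {
        "jsonrpc": "2.0",
        "id": next(_ids),
        "method": "tools/call",
        "params": {"name": name, "arguments": arguments},
    }


# Assumption: "query" and "url" are illustrative argument names and values.
search = call_tool("microsoft_docs_search", query="Azure Functions triggers")
fetch = call_tool("microsoft_docs_fetch", url="https://example.com/article")
samples = call_tool("microsoft_code_sample_search", query="upload a blob")

for message in (search, fetch, samples):
    print(json.dumps(message))
```

One plausible workflow is to search first, then fetch the full article for whichever result looks most relevant.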

Only use plugins from developers you trust. Anthropic does not control which tools developers make available and cannot verify that they will work as intended or that they won’t change.

Vercel

Auto-connect

Analyze, debug, and manage projects and deployments

Context7

Up-to-date docs for LLMs and AI code editors

Atlassian

Auto-connect

Search, read and update Jira, Confluence, Bitbucket, Loom and other Atlassian apps with your existing Atlassian permissions.

Superpowers

Core skills library for Claude Code: TDD, debugging, collaboration patterns, and proven techniques

Supabase

Auto-connect

Manage databases, authentication, and storage

Linear

Auto-connect

Manage issues, projects & team workflows in Linear
