Middesk

Business verification, orders, and instant risk signals, delivered through Middesk's hosted MCP server.

What’s included

  • Middesk: Connects to mcp.middesk.com
  • lookup: Find businesses in the user's Middesk account and report on them. Search by name, tag, or external ID, then give full detail on whichever business the user means, including status, addresses, formation, review…
  • verify: Run a Middesk verification end to end. Work out which checks the decision calls for, create or find the business, place the orders in the right sequence, and report the result against the question be…
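The lookup and verify steps above can be sketched as a small in-memory model. This is only an illustration of the control flow, not Middesk's API or the plugin's implementation: the Business fields, the check names, the decision-to-check table, the prerequisite table, and the place_order callback are all hypothetical, and the topological sort is one assumed way to get orders into "the right sequence".

```python
from dataclasses import dataclass, field
from graphlib import TopologicalSorter  # Python 3.9+
from typing import Optional


@dataclass
class Business:
    """Hypothetical record; not Middesk's schema."""
    name: str
    external_id: Optional[str] = None
    tags: set = field(default_factory=set)


def lookup(account, name=None, tag=None, external_id=None):
    """Return every business that matches all of the given filters."""
    return [
        b for b in account
        if (name is None or name.lower() in b.name.lower())
        and (tag is None or tag in b.tags)
        and (external_id is None or b.external_id == external_id)
    ]


# Hypothetical tables: placeholder names, not real Middesk checks.
CHECKS_BY_DECISION = {"onboard": {"check_b", "check_c"}}
PREREQUISITES = {
    "check_a": set(),
    "check_b": {"check_a"},
    "check_c": {"check_b"},
}


def plan_orders(decision):
    """Collect the required checks plus prerequisites, prerequisites first."""
    needed = {}
    pending = list(CHECKS_BY_DECISION[decision])
    while pending:
        check = pending.pop()
        if check not in needed:
            needed[check] = PREREQUISITES[check]
            pending.extend(PREREQUISITES[check])
    return list(TopologicalSorter(needed).static_order())


def verify(account, name, decision, place_order):
    """Plan checks, find or create the business, order, then report."""
    plan = plan_orders(decision)
    # Keep only exact (case-insensitive) name matches from the search.
    matches = [b for b in lookup(account, name=name)
               if b.name.lower() == name.lower()]
    if len(matches) > 1:
        raise ValueError(f"ambiguous business name: {name}")
    if matches:
        business = matches[0]
    else:
        business = Business(name)
        account.append(business)
    # place_order is a hypothetical callback returning True on a pass.
    results = {check: place_order(business, check) for check in plan}
    return {"business": business.name, "decision": decision,
            "results": results, "passed": all(results.values())}


account = [Business("Example Co", external_id="ext-1", tags={"new"})]
report = verify(account, "example co", "onboard", lambda b, check: True)
print(list(report["results"]))  # ['check_a', 'check_b', 'check_c']
```

In this sketch, lookup matches names loosely so it can return candidates to choose from, while verify refuses an ambiguous name rather than placing orders against the wrong business.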

HubSpot

Auto-connect

CRM context for every answer, insight, and action.

Shopify

Build, manage, and analyze your Shopify store.

monday.com

Auto-connect

monday.com project management & CRM for projects, tasks, portfolios, boards, workflows, milestones, dependencies, forms, dashboards, cross-project portfolio status, and critical paths.

Small Business

Pre-built workflows to help you run and grow your small business. Supports most of the tools you already use. You approve every step that touches money or customers. Install it, then ask Claude to help you get onboarded.

Apollo.io

Auto-connect

Find leads by hiring and funding signals, enrich contacts, and manage outreach sequences.

Salesforce - Beta

Sell, serve, and operate at scale with Salesforce.
