Midpage Legal Research

Research US case law, statutes, and regulations, plus live dockets from federal and state courts.

Midpage connects Claude to US case law, statutes, regulations, and agency guidance for legal research and litigation work.

Search court opinions by legal issue, citation, or keyword. Analyze case law, examine a court's reasoning, and retrieve supporting quotations with links to the source. Research federal and state law, identify governing standards, and review dockets and filings from PACER and state courts.

Use this research to develop arguments and to draft briefs, motions, and legal memoranda grounded in primary law.

A Midpage account is required.

Tools

  • search
  • getCaseDocument
  • analyzeCaseDocument
  • analyzeCaseDocket
  • searchLaws
  • analyzeLaw

Only use plugins from developers you trust. Anthropic does not control which tools developers make available and cannot verify that they will work as intended or that they won’t change.

Other plugins

Vercel

Analyze, debug, and manage projects and deployments

By Vercel

Context7

Up-to-date docs for LLMs and AI code editors

By Context7

Stripe

Payment processing and financial infrastructure tools

By Stripe

Microsoft Learn

Search trusted Microsoft docs to power your development

By Microsoft

CoCounsel Legal

Thomson Reuters CoCounsel Legal, in Claude

By Thomson Reuters

Descrybe Legal Engine

Ground your work in clean, structured U.S. primary law

By Descrybe
