Miggo

MCP server for Miggo's public API: query services, endpoints, vulnerabilities, findings, dependencies, and third-party integrations

Connect Claude to your Miggo security environment. This extension provides 25 tools (24 are listed under Tools) for exploring and analyzing your application security posture, including services, endpoints, vulnerabilities, findings, dependencies, and third-party integrations. Use natural language to assess risk, investigate threats, onboard security teams, and prioritize remediation across your entire environment.
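
To show roughly what happens behind a natural-language question, here is a minimal sketch of the JSON-RPC 2.0 messages an MCP client sends to discover and invoke a tool. The tools/list and tools/call methods come from the MCP specification, and vulnerabilities_count is a Miggo tool name. The helper function names are hypothetical, and the call is built with no arguments, since this page does not document Miggo's input schemas. Session initialization and transport are omitted.

```python
import itertools
import json

# JSON-RPC request ids, unique within one session.
_ids = itertools.count(1)


def rpc_request(method, params=None):
    """Hypothetical helper: serialize one JSON-RPC 2.0 request."""
    message = {"jsonrpc": "2.0", "id": next(_ids), "method": method}
    if params is not None:
        message["params"] = params
    return json.dumps(message)


def call_tool(name, arguments=None):
    """Hypothetical helper: build an MCP tools/call request."""
    return rpc_request("tools/call", {"name": name, "arguments": arguments or {}})


# Ask the server which tools it exposes and what arguments they accept.
list_message = rpc_request("tools/list")

count_message = call_tool("vulnerabilities_count")

print(list_message)
print(count_message)
```

The tools/list response carries an input schema for each tool, so a client should take real argument names from there.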

Tools

  • services_search
  • services_get
  • services_count
  • services_facets
  • endpoints_search
  • endpoints_get
  • endpoints_count
  • endpoints_facets
  • third_parties_search
  • third_parties_get
  • third_parties_count
  • third_parties_facets
  • findings_search
  • findings_get
  • findings_count
  • findings_facets
  • vulnerabilities_search
  • vulnerabilities_get
  • vulnerabilities_count
  • vulnerabilities_facets
  • dependencies_search
  • dependencies_get
  • dependencies_count
  • dependencies_facets
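
The names above follow a regular pattern: six resources, each paired with the same four operations. The sketch here rebuilds that grid and splits a name back into its parts, which can help when grouping or allow-listing tools. The helper name is hypothetical.

```python
from itertools import product

RESOURCES = (
    "services", "endpoints", "third_parties",
    "findings", "vulnerabilities", "dependencies",
)

OPERATIONS = ("search", "get", "count", "facets")

# Every resource/operation pair, in the same order as the list above.
TOOLS = [f"{resource}_{op}" for resource, op in product(RESOURCES, OPERATIONS)]


def parse_tool(name):
    """Hypothetical helper: split a tool name into (resource, operation)."""
    if name not in TOOLS:
        raise ValueError(f"unknown tool: {name}")
    # Split on the last underscore, because "third_parties" contains one.
    resource, operation = name.rsplit("_", 1)
    return resource, operation


print(len(TOOLS))                       # 24
print(parse_tool("third_parties_get"))  # ('third_parties', 'get')
```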

Only use plugins from developers you trust. Anthropic does not control which tools developers make available and cannot verify that they will work as intended or that they won’t change.
