Migma

Run your entire email marketing from Claude. Migma designs on-brand campaigns, sends when you approve, and gets better with every send.

Start with your brand. Migma reads your site and builds your Brand DNA: logo, colors, fonts, and tone of voice. Save lasting facts such as products, offers, and policies, and every new email starts with them in place.

Already on Klaviyo, Mailchimp, or HubSpot? Connect your account and bring your recent emails and audience with you. Migma learns from the emails that already work for you and creates new ones in the same style, for the same people. Got HTML emails from anywhere else? Bring those in too.

Create campaigns, welcome series, and transactional emails. Previews appear right in the conversation. Ask for changes in plain language, or open any email in Migma's visual editor and perfect it by hand. Every email is built on six research-backed principles: personalization, tone, visuals, emotion, values, and clarity.

Skip the filters. Describe who you want to reach, and Migma uses AI to suggest segments. Relevant emails keep subscribers around, lift engagement, and help every campaign convert.

Beautiful is only half the job. Migma's email engine draws on insights from 100,000+ emails and renders across modern and legacy inboxes, from Gmail to Outlook 2003. Deliverability checks help you stay out of spam, and consent and unsubscribe tools help you follow email laws like CAN-SPAM and GDPR.

Nothing goes out until you say yes. Review the audience, recipient count, sender, subject, and final preview, then send from Migma or push your finished emails straight to Klaviyo, Mailchimp, or HubSpot.
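
To picture how an approval step like this can work, here is a minimal sketch in Python. It is not Migma's implementation or API: the names `Draft` and `release` are hypothetical.

```python
from dataclasses import dataclass

# The four places a finished email can go, as listed above.
DESTINATIONS = {"migma", "klaviyo", "mailchimp", "hubspot"}


@dataclass(frozen=True)
class Draft:
    """Hypothetical record of the five items you review before sending."""
    audience: str
    recipient_count: int
    sender: str
    subject: str
    preview: str


def release(draft: Draft, approved: bool, destination: str) -> str:
    """Hypothetical gate: report what would happen to this draft."""
    if destination not in DESTINATIONS:
        raise ValueError(f"unknown destination: {destination}")
    # Nothing goes out until you say yes.
    if not approved:
        return "held for approval"
    if destination == "migma":
        return "sent from migma"
    return f"pushed to {destination}"
```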

Then see what landed. Ask for delivery, open, click, and bounce numbers, and Claude turns your strongest signals into the brief for your next email. Every campaign teaches you something, and the next one starts smarter.
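
One way to compare campaigns of different sizes is to turn those counts into rates. The sketch below is illustrative, not how Migma or Claude scores results: `CampaignStats`, `rates`, and `strongest` are hypothetical names, and it assumes delivered means sent minus bounced and that open and click rates are measured against delivered emails.

```python
from dataclasses import dataclass


@dataclass(frozen=True)
class CampaignStats:
    """Hypothetical per-campaign counts."""
    name: str
    sent: int
    bounced: int
    opened: int
    clicked: int


def rates(stats: CampaignStats) -> dict:
    """Convert raw counts into fractions between 0 and 1."""
    # Assumption: every email that did not bounce counts as delivered.
    delivered = stats.sent - stats.bounced

    def ratio(part: int, whole: int) -> float:
        # Return 0.0 instead of dividing by zero for an empty campaign.
        return part / whole if whole > 0 else 0.0

    return {
        "delivery": ratio(delivered, stats.sent),
        "bounce": ratio(stats.bounced, stats.sent),
        # Assumption: opens and clicks are measured against delivered emails.
        "open": ratio(stats.opened, delivered),
        "click": ratio(stats.clicked, delivered),
    }


def strongest(campaigns: list, signal: str) -> str:
    """Name the campaign with the highest rate for the chosen signal."""
    return max(campaigns, key=lambda c: rates(c)[signal]).name
```

Ranking by rate keeps a large send from winning on volume alone, so a small campaign with a higher click rate can still shape the next brief.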

Tools

  • migma_add_contact
  • migma_add_dns_record
  • migma_add_knowledge_base
  • migma_archive_campaign
  • migma_batch_delete_contacts_by_email
  • migma_bulk_import_contacts
  • migma_buy_domain
  • migma_cancel_campaign
  • migma_check_domain_availability
  • migma_create_campaign
  • migma_create_contact_import
  • migma_create_managed_domain
  • migma_create_segment
  • migma_create_tag
  • migma_create_webhook
  • migma_delete_segment
  • migma_delete_tag
  • migma_delete_webhook
  • migma_edit_email
  • migma_export_html
  • migma_export_hubspot
  • migma_export_klaviyo
  • migma_export_mailchimp
  • migma_export_pdf

Only use plugins from developers you trust. Anthropic does not control which tools developers make available and cannot verify that they will work as intended or that they won’t change.
