Migration to AWS

This no-cost tool assesses your usage, geography, and billing data from your current cloud provider, estimates comparable AWS services and pricing, and recommends either migrating or staying with your current provider. Supports GCP and Heroku migrations. AWS pricing is based on currently published prices and may change over time. The tool may generate a .migration folder containing comparison and migration execution data, which you can delete when finished or use to carry out the migration to AWS.

  • Installs: 2,370

Provides a structured, five-phase workflow for migrating cloud infrastructure from Google Cloud Platform (GCP) to Amazon Web Services (AWS). The plugin analyzes your existing Terraform-defined GCP resources, maps them to AWS equivalents using a re-platform strategy (moving each workload to a comparable AWS service rather than redesigning it), estimates costs with live AWS pricing data, and produces a detailed execution plan that covers risk mitigation and rollback.
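
To illustrate the analyze-and-map step, here is a rough sketch that finds GCP resources in Terraform source and looks up an AWS target for each. The service pairs come from this listing (Cloud Run to Fargate, Cloud SQL to RDS, GKE to EKS). The regular-expression scan is a stand-in for a real HCL parser, and map_resources and the sample resources are hypothetical, not the plugin's own code.

```python
import re

# Assumption: a regex is enough here; it only reads `resource "type" "name"` headers.
RESOURCE_RE = re.compile(r'^\s*resource\s+"(google_\w+)"\s+"([\w-]+)"', re.MULTILINE)

# Terraform resource type -> AWS service (illustrative subset).
GCP_TO_AWS = {
    "google_cloud_run_v2_service": "Fargate",
    "google_sql_database_instance": "RDS",
    "google_container_cluster": "EKS",
}


def map_resources(tf_source):
    """Hypothetical helper: return (type, name, AWS target) per GCP resource."""
    return [
        (rtype, name, GCP_TO_AWS.get(rtype, "needs review"))
        for rtype, name in RESOURCE_RE.findall(tf_source)
    ]


# Hypothetical Terraform input with the resource bodies omitted.
SAMPLE = '''
resource "google_cloud_run_v2_service" "api" {}
resource "google_sql_database_instance" "main" {}
resource "google_pubsub_topic" "events" {}
'''

for row in map_resources(SAMPLE):
    print(row)
```

Flagging unknown types as "needs review" keeps them in the inventory instead of silently dropping them from the plan.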

The migration workflow progresses through five phases:

  • Discover: parse Terraform files to inventory GCP resources
  • Clarify: gather migration requirements via a structured questionnaire
  • Design: map each GCP service to its AWS equivalent, e.g. Cloud Run to Fargate, Cloud SQL to RDS
  • Estimate: project monthly AWS costs with ROI analysis
  • Execute: create an implementation timeline with a risk register

Progress is tracked across sessions in timestamped migration directories so you can resume where you left off.

Connects to two MCP servers to improve accuracy: AWS Pricing for real-time cost data (with an offline fallback) and AWS Knowledge for service documentation, regional availability, and architecture best practices.
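
The live-with-offline-fallback pattern can be sketched as follows, assuming the live lookup signals failure with a connection or timeout error. The fetch_live callable stands in for a query to the pricing server; get_price, the SKU key, and the cached price are hypothetical placeholders rather than real AWS rates.

```python
# Placeholder value, not a real AWS price.
OFFLINE_PRICES = {"example-sku": 0.05}


def get_price(sku, fetch_live):
    """Hypothetical helper: return (price, source), preferring live data."""
    try:
        return fetch_live(sku), "live"
    except (ConnectionError, TimeoutError):
        # Assumption: these errors mean the server is unreachable.
        return OFFLINE_PRICES[sku], "offline"


def unreachable(sku):
    """Simulate a pricing server that cannot be contacted."""
    raise ConnectionError("pricing server unavailable")


print(get_price("example-sku", unreachable))  # (0.05, 'offline')
```

Returning the source alongside the price lets an estimate show which figures may be out of date.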

How to use: Point the plugin at a project containing Terraform files (.tf) and use prompts like:

  • "Migrate my GCP infrastructure to AWS"
  • "Move off Google Cloud"
  • "Migrate Cloud SQL to RDS"
  • "Migrate GKE to EKS"
  • "Estimate the cost of moving our Google Cloud setup to AWS"

The plugin will guide you through each phase interactively, asking clarifying questions about scope, compliance, and budget before producing architecture mappings and cost estimates.
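
Since the workflow starts from .tf files, a quick check that a project contains them may be useful beforehand. This is a small optional sketch, not part of the plugin; find_tf_files is a hypothetical helper, and skipping the .terraform directory (where Terraform caches downloaded modules) is an assumption.

```python
import tempfile
from pathlib import Path


def find_tf_files(project):
    """Hypothetical helper: list .tf files relative to the project root."""
    paths = (p.relative_to(project) for p in project.rglob("*.tf"))
    # Assumption: cached modules under .terraform are not your own definitions.
    return sorted(p.as_posix() for p in paths if ".terraform" not in p.parts)


with tempfile.TemporaryDirectory() as tmp:
    project = Path(tmp)
    (project / ".terraform").mkdir()
    (project / ".terraform" / "cached.tf").touch()
    (project / "main.tf").touch()
    print(find_tf_files(project))  # ['main.tf']
```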

Other plugins

Frontend Design

Frontend design skill for UI/UX implementation

Superpowers

Core skills library for Claude Code: TDD, debugging, collaboration patterns, and proven techniques

Code Review

Automated code review for pull requests using multiple specialized agents with confidence-based scoring

Context7

Upstash Context7 MCP server for up-to-date documentation lookup. Connects to Context7's hosted remote MCP server (https://mcp.context7.com/mcp) to pull version-specific documentation and code examples directly from source repositories into your LLM context. No local Node.js or npx required. Authenticate with Context7 when prompted.

Code Simplifier

Agent that simplifies and refines code for clarity, consistency, and maintainability while preserving functionality

Playwright

Browser automation and end-to-end testing MCP server by Microsoft. Enables Claude to interact with web pages, take screenshots, fill forms, click elements, and perform automated browser testing workflows.