Military and Veteran Family Assistant

An assistant to help military and veteran families find and access resources.

Military and Veteran Family Assistant gives Claude a reviewed list of programs for military and veteran families. It can help with child care, schools and special education, jobs and training, food, kids' programs and more. It also shows you where to start and how to reach each program.

This connector is currently in pilot. It includes local resources for the Hampton Roads region of Virginia, along with programs that work from anywhere.

This connector was built in partnership with Blue Star Families: https://bluestarfam.org/

When you ask for this kind of help, Claude first loads notes written by the team that built this connector, and you can ask Claude what those notes say. The connector is free, needs no sign-in and only looks things up. It is not the VA or the military.

Tools

  • get_program
  • search_programs
  • start_here

Only use plugins from developers you trust. Anthropic does not control which tools developers make available and cannot verify that they will work as intended or that they won’t change.

Other plugins

Jotform

Create forms, surveys and quizzes, and analyze submissions.

Jotform App Builder

Build and manage no-code apps with AI. Create CRM apps, event apps, school apps, and internal tools. Customize layouts, automate workflows, and publish and share apps.

Fundraise Up for Organizations

Turn your fundraising data into actionable insights, right in your AI chat.

Salesforce

Sell, serve, and operate at scale with Salesforce.

Blackthorn Forge MCP for Native Salesforce Event Management

Blackthorn's MCP server for Salesforce events: create, query, and report on events, attendees, tickets, sessions, forms, and email campaigns live against your org, with over 100 available tools.

Community Funding NZ

Search 380+ New Zealand community grant funders, with deadlines, priorities and application questions, so your AI can find funders and draft applications.
