Millentic

Query your business data and build dashboards, automations and internal apps.

Millentic connects your business systems, such as webshops, ERPs and CRMs, to your own data warehouse. This connector brings that data into Claude.

Ask questions in plain language and get answers from live data. Claude finds the right tables, builds the query, checks it and shows the result as a table, pivot or chart directly in the conversation.

Build internal apps without a development team. Describe what you need, such as an order follow-up tool, a supplier portal or a stock overview for the warehouse, and Claude builds it as a Millentic Interface. Interfaces run on your live data, follow your company’s brand, and can include forms and trigger automations. Share them with your team, or give guests outside the company access only to what they should see.

Claude can also create and edit the rest of your Millentic setup: saved queries and models that keep business logic in one place, dashboards, scheduled automations, forms, and reports that deliver recurring analysis.

Every change follows your account’s permissions, and resources keep a full revision history. Claude remembers business rules you teach it, such as what counts as revenue, so answers stay consistent across conversations.
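
To see why a single definition keeps answers consistent, here is a minimal sketch of the general idea, using a SQLite view as a stand-in. It does not use Millentic's API and does not show how Millentic models or Claude's memory work internally. The orders table, its columns, the sample rows and the rule itself (revenue means paid orders, net of VAT) are all hypothetical.

```python
import sqlite3

conn = sqlite3.connect(":memory:")
conn.executescript("""
    -- Hypothetical source table with made-up rows; amounts are in cents.
    CREATE TABLE orders (
        id INTEGER, channel TEXT, status TEXT,
        gross_cents INTEGER, vat_cents INTEGER
    );
    INSERT INTO orders VALUES
        (1, 'webshop', 'paid',      12500, 2500),
        (2, 'webshop', 'cancelled',  5000, 1000),
        (3, 'b2b',     'paid',      25000, 5000);

    -- Assumed business rule, defined once: paid orders only, net of VAT.
    CREATE VIEW revenue AS
        SELECT id, channel, gross_cents - vat_cents AS net_cents
        FROM orders
        WHERE status = 'paid';
""")

# Both questions read from the view, so they apply the same rule.
total = conn.execute("SELECT SUM(net_cents) FROM revenue").fetchone()[0]
by_channel = dict(conn.execute(
    "SELECT channel, SUM(net_cents) FROM revenue "
    "GROUP BY channel ORDER BY channel"
))
conn.close()

print(total)       # 30000
print(by_channel)  # {'b2b': 20000, 'webshop': 10000}
```

Because neither query repeats the rule, the per-channel figures add up to the total, and changing the definition in one place updates both.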

Built for finance and operations teams who need reliable numbers and want their reporting under control. Requires a Millentic account.

Tools

  • add_interface_asset
  • add_resources_to_workspace
  • analyze_query_performance
  • apply_source_replacement
  • close_form
  • compare_model_to_query
  • configure_form_access
  • configure_interface_access
  • construct_query
  • create_agent
  • create_automation
  • create_dashboard
  • create_form
  • create_interface
  • create_model
  • create_report
  • create_workspace
  • delete_agent
  • delete_automation
  • delete_dashboard
  • delete_form
  • delete_interface
  • delete_model
  • delete_report

Only use plugins from developers you trust. Anthropic does not control which tools developers make available and cannot verify that they will work as intended or that they won’t change.
