MindMeister

Build, search, and edit mind maps in Claude.

MindMeister is the refreshingly simple mind mapping tool for exploring ideas and visualizing information. Map your ideas, store them, and share them with a tool trusted by millions since 2007.

The MindMeister MCP (Model Context Protocol) server connects your MindMeister workspace to your AI assistant. Once authorized, your assistant can:

• Build mind maps from any prompt: turn a topic, outline, or brain dump into a structured visual map

• Search and summarize existing maps so you can bring their insights into any conversation

• Convert documents and notes into maps: upload a file or paste an outline and get a clean, organized structure

• Lay out planning frameworks visually: SWOT analyses, OKRs, lesson plans, meeting agendas, concept maps, and more

• Share and export maps as view-only links or as PDF, PNG, DOCX, or TXT
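
To illustrate what turning a pasted outline into a map involves, here is a minimal sketch that reads a space-indented outline into a tree with one central topic and nested branches. It is not MindMeister's own conversion logic: the function name outline_to_tree, the "title"/"children" node shape, and the sample outline are all assumptions made for illustration.

```python
def outline_to_tree(text):
    """Hypothetical helper: parse a space-indented outline into a nested tree."""
    root = None
    stack = []  # Open ancestors as (indent width, node) pairs, outermost first.
    for line in text.splitlines():
        if not line.strip():
            continue  # Skip blank lines.
        depth = len(line) - len(line.lstrip(" "))
        # Assumed node shape; not MindMeister's actual data model.
        node = {"title": line.strip(), "children": []}
        # Close every branch indented as deeply as this line or deeper.
        while stack and stack[-1][0] >= depth:
            stack.pop()
        if stack:
            stack[-1][1]["children"].append(node)
        elif root is None:
            root = node  # The first line becomes the central topic.
        else:
            raise ValueError("expected a single central topic")
        stack.append((depth, node))
    return root


# Made-up sample outline in the shape of a SWOT analysis.
outline = """Product launch SWOT
  Strengths
    Loyal users
  Weaknesses
  Opportunities
  Threats"""

tree = outline_to_tree(outline)
print([child["title"] for child in tree["children"]])
# prints ['Strengths', 'Weaknesses', 'Opportunities', 'Threats']
```

Comparing raw indent widths, rather than assuming a fixed step, lets the sketch accept outlines indented with two spaces, four spaces, or any other width.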

Get started quickly with our template skills: pre-built workflows for brainstorming, OKR planning, strategic frameworks, lesson plans, team meetings, and more.

Tools

  • mm_attachments_delete
  • mm_attachments_list
  • mm_attachments_upload
  • mm_changes_apply
  • mm_collaborators_list
  • mm_folders_create
  • mm_folders_delete
  • mm_folders_list
  • mm_folders_move
  • mm_folders_rename
  • mm_images_delete
  • mm_images_list
  • mm_images_update
  • mm_images_upload
  • mm_maps_create
  • mm_maps_create_from_template
  • mm_maps_delete
  • mm_maps_duplicate
  • mm_maps_export
  • mm_maps_get
  • mm_maps_list
  • mm_maps_move
  • mm_share_links_create
  • mm_share_links_delete

Only use plugins from developers you trust. Anthropic does not control which tools developers make available and cannot verify that they will work as intended or that they won’t change.
