Mintlify

Build beautiful documentation sites with Mintlify. Convert non-Markdown files into properly formatted MDX pages, add and edit content using the correct components, and automate documentation updates.

  • Installs: 6,930

The Mintlify plugin gives Claude accurate knowledge of the Mintlify platform and direct access to your project. Claude draws component syntax and configuration options from built-in reference material that covers every Mintlify component, navigation pattern, and configuration setting. It can also read and edit your content directly through Mintlify's MCP server.
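
To give a feel for the page and component syntax involved, here is a minimal sketch that turns plain text into an MDX page. It is not the plugin's own code: the helpers escape_mdx and to_mdx_page are hypothetical, and it assumes a page consists of YAML frontmatter with title and description fields, followed by paragraphs and an optional Note component.

```python
import json
import re
from typing import Optional


def escape_mdx(text: str) -> str:
    """Hypothetical helper: backslash-escape characters MDX parses as JSX or expressions."""
    # The backslash is handled first so the escapes added later are not doubled.
    for ch in "\\{}<":
        text = text.replace(ch, "\\" + ch)
    return text


def to_mdx_page(title: str, description: str, body: str, note: Optional[str] = None) -> str:
    """Hypothetical helper: build an MDX page from plain text."""
    # Assumption: the frontmatter uses title and description fields.
    # A JSON string is also a valid YAML double-quoted scalar.
    frontmatter = "\n".join([
        "---",
        f"title: {json.dumps(title, ensure_ascii=False)}",
        f"description: {json.dumps(description, ensure_ascii=False)}",
        "---",
    ])

    # Split on blank lines, then join the hard-wrapped lines of each paragraph.
    paragraphs = [" ".join(p.split()) for p in re.split(r"\n\s*\n", body) if p.strip()]
    blocks = [escape_mdx(p) for p in paragraphs]

    # Assumption: a Note component is available for callouts.
    if note:
        blocks.append(f"<Note>\n  {escape_mdx(note)}\n</Note>")

    return frontmatter + "\n\n" + "\n\n".join(blocks) + "\n"


page = to_mdx_page(
    "Quickstart",
    "Get started",
    "Run the\ntool.\n\nSet {name} if x < 3.",
    note="Read this.",
)
print(page)
```

The escaping step matters because MDX reads a bare curly brace as the start of a JavaScript expression and a bare angle bracket as the start of JSX, so unescaped plain text can fail to compile.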

Key capabilities include creating and editing pages with correct MDX and component syntax, restructuring navigation, updating site configuration, and opening pull requests with your changes. If the built-in knowledge is not enough to complete a task, a live documentation lookup lets Claude consult Mintlify's published docs in real time.
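
Restructuring navigation comes down to editing the site configuration. The sketch below shows one such edit, moving a page into another group. It is an illustration under stated assumptions rather than the plugin's implementation: move_page and the page and group names are hypothetical, and it assumes a JSON configuration whose navigation key holds a flat list of groups, each with a group name and a pages list.

```python
import copy
import json


def move_page(config: dict, page: str, target_group: str) -> dict:
    """Hypothetical helper: return a copy of config with page moved into target_group."""
    updated = copy.deepcopy(config)  # leave the caller's config untouched

    # Assumption: navigation.groups is a flat list of {"group": ..., "pages": [...]}.
    groups = updated["navigation"]["groups"]

    # Remove the page from every group so it ends up listed exactly once.
    for group in groups:
        group["pages"] = [p for p in group["pages"] if p != page]

    # Reuse the target group if it exists; otherwise create it at the end.
    target = next((g for g in groups if g["group"] == target_group), None)
    if target is None:
        target = {"group": target_group, "pages": []}
        groups.append(target)
    target["pages"].append(page)

    # Drop any group that has no pages left.
    updated["navigation"]["groups"] = [g for g in groups if g["pages"]]
    return updated


# Hypothetical site configuration.
site = {
    "navigation": {
        "groups": [
            {"group": "Getting started", "pages": ["index", "quickstart", "changelog"]},
        ]
    }
}

moved = move_page(site, "changelog", "Updates")
print(json.dumps(moved, indent=2))
```

Returning a copy keeps the old and new configurations side by side, which makes the change easy to review before it goes into a pull request.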

How to use: Ask Claude for help with any Mintlify task, and the skill activates automatically. Try prompts like "Update the quickstart guide based on this user feedback," "Set up a changelog," or "Use the mint CLI to get recent user comments and identify any pages to update." For a live editing session, start with "Check out my Mintlify project." Claude will authenticate and open a preview so you can watch changes render in real time.

Other plugins

Frontend Design

Frontend design skill for UI/UX implementation

Superpowers

Core skills library for Claude Code: TDD, debugging, collaboration patterns, and proven techniques

Code Review

Automated code review for pull requests using multiple specialized agents with confidence-based scoring

Context7

Upstash Context7 MCP server for up-to-date documentation lookup. Connects to Context7's hosted remote MCP server (https://mcp.context7.com/mcp) to pull version-specific documentation and code examples directly from source repositories into your LLM context. No local Node.js or npx is required. Authenticate with Context7 when prompted.

Code Simplifier

Agent that simplifies and refines code for clarity, consistency, and maintainability while preserving functionality

Playwright

Browser automation and end-to-end testing MCP server by Microsoft. Enables Claude to interact with web pages, take screenshots, fill forms, click elements, and perform automated browser testing workflows.