Mintlify

Search, read, and edit your documentation

Connect Mintlify to Claude to keep your documentation accurate and up to date without leaving your conversations. Claude can search across every page, read and edit content directly, and ship changes. Use it to fix outdated pages after a product change, reorganize sections as your product grows, or draft new content alongside the code it documents.

Tools

  • checkout
  • save
  • discard_session
  • read
  • search
  • list_nodes
  • get_session_state
  • diff
  • edit_page
  • write_page
  • create_node
  • update_node
  • move_node
  • delete_node
  • update_config

Only use plugins from developers you trust. Anthropic does not control which tools developers make available and cannot verify that they will work as intended or that they won’t change.

View all plugins

Vercel

Auto-connect

Analyze, debug, and manage projects and deployments

Context7

Up-to-date docs for LLMs and AI code editors

Atlassian

Auto-connect

Search, read, and update Jira, Confluence, Bitbucket, Loom, and other Atlassian apps with your existing Atlassian permissions

Superpowers

Core skills library for Claude Code: TDD, debugging, collaboration patterns, and proven techniques

Supabase

Auto-connect

Manage databases, authentication, and storage

Linear

Auto-connect

Manage issues, projects, and team workflows in Linear
