Minutes Conversation Memory

The private, owned conversation-memory layer for AI. Record, transcribe, and search every meeting, voice memo, and dictation entirely on your own machine — nothing uploaded — then let any AI you connect recall it. Plain-markdown output you keep forever; no cloud, no API key, no vendor to outlive.

Minutes is the private, owned conversation-memory layer. Record meetings, voice memos, and dictation, transcribe them on your own machine, and get structured markdown in `~/meetings/`. Policy-aware local tools expose that markdown to Claude Desktop, Claude Code, Codex, Gemini CLI, Cursor, OpenCode, Pi, and other MCP-compatible clients, with no proprietary SDK and no API key.

Minutes never uploads your audio; meeting text leaves your device only when you explicitly send policy-authorized context to a connected cloud agent or summarizer. Restricted meetings are excluded from agent results by default, and explicit access requires all three of a trusted launch policy, a per-call request, and a durable audit record.

When a cloud memory tool gets acquired or subpoenaed, your recordings aren't theirs to hand over. There is no vendor to outlive: ten years from now, `grep` still works on your corpus.

34 tools • 11 resources • Interactive MCP App dashboard • 6 prompt templates

What you get:

• On-device transcription with sealed local whisper.cpp and optional on-device summarization (Apple Foundation Models on macOS 26+), so your audio never leaves the machine. Saved preferences for Parakeet or Apple Speech are retained but resolve to Whisper until those helpers support secure byte transport.

• A re-runnable AI pass for edited meetings and memos: output is previewed first, a backup is written when you apply it, and the merge preserves your edits.

• A native chat panel that recalls policy-authorized meetings, with token streaming and read-only, policy-bound search.

• Dictation that types straight at your cursor, on the same local engine.

• Live sessions that become diarized, summarized meetings when you stop them.

• Consent provenance in every file, and sensitivity gating that agents must respect.

• Diarized speaker labels, structured action items and decisions, and policy-safe search over markdown you own. Answers about relationships across meetings are rebuilt from bounded, live, policy-authorized snapshots. Reads of derived insights and annotations, kept only for compatibility, still fail explicitly until their source provenance can be revalidated.

**Before you start.** Minutes runs entirely on your own machine, so it needs the Minutes engine installed locally. The extension normally downloads the engine for you the first time it runs. If your machine cannot reach the internet, or you are on a platform we do not publish a binary for, install it yourself. On macOS and Windows, get the free desktop app from https://useminutes.app, which includes the engine and keeps it updated; on Linux, install the CLI from the same page. Until the engine is present, the extension still starts and lists its tools, and each tool tells you what is missing.
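
One way to get that behavior is to check for the engine when a tool is called rather than at startup. The sketch below shows the idea using the MCP tool-result shape (`content` plus `isError`). The caller supplies the engine lookup, and the message wording and function names are the sketch's own, not the extension's actual logic.

```python
import sys
from typing import Callable, Optional

TOOLS = ["get_status", "start_recording", "search_meetings"]  # sample subset


def install_hint(platform: str) -> str:
    # sys.platform is "darwin" on macOS and "win32" on Windows.
    product = "desktop app" if platform in ("darwin", "win32") else "CLI"
    return f"Minutes engine not found. Install the {product} from https://useminutes.app"


def list_tools() -> list[str]:
    # Listing never touches the engine, so it works before installation.
    return list(TOOLS)


def call_tool(name: str,
              find_engine: Callable[[], Optional[str]],
              platform: str = sys.platform) -> dict:
    """Report a missing engine as a tool error instead of crashing."""
    if name not in TOOLS:
        raise KeyError(f"unknown tool: {name}")
    engine = find_engine()  # caller-supplied: returns the engine's location or None
    if engine is None:
        text, failed = install_hint(platform), True
    else:
        # Placeholder: a real server would invoke the engine here.
        text, failed = f"{name} would run via {engine}", False
    return {"content": [{"type": "text", "text": text}], "isError": failed}
```

Because the lookup happens on every call, installing the engine later would take effect in this sketch without restarting the server.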

Tools

  • start_recording
  • stop_recording
  • get_status
  • list_processing_jobs
  • list_meetings
  • search_meetings
  • get_meeting
  • activity_summary
  • search_context
  • get_moment
  • get_screen_context
  • process_audio
  • add_note
  • consistency_report
  • get_person_profile
  • research_topic
  • start_dictation
  • stop_dictation
  • track_commitments
  • relationship_map
  • list_voices
  • confirm_speaker
  • get_meeting_insights
  • start_live_transcript
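
An MCP client reaches these tools through JSON-RPC 2.0 messages. This minimal sketch builds the `tools/list` and `tools/call` requests as newline-delimited JSON, the framing MCP uses over stdio. It skips the initialization handshake and the transport itself. The helper names are the sketch's own; the real parameters come from each tool's `inputSchema`.

```python
import itertools
import json
from typing import Optional

_ids = itertools.count(1)  # each request needs an id unique to the session


def request(method: str, params: Optional[dict] = None) -> str:
    """Serialize one JSON-RPC 2.0 request as a single line."""
    message = {"jsonrpc": "2.0", "id": next(_ids), "method": method}
    if params is not None:
        message["params"] = params
    # json.dumps escapes embedded newlines, so the message stays on one line.
    return json.dumps(message) + "\n"


def tool_call(name: str, **arguments) -> str:
    """Build a tools/call request for the named tool."""
    return request("tools/call", {"name": name, "arguments": arguments})


discover = request("tools/list")
status = tool_call("get_status")
```

Sending `tools/list` first lets the client read the names and input schemas the server actually exposes instead of hard-coding them.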

Only use plugins from developers you trust. Anthropic does not control which tools developers make available and cannot verify that they will work as intended or that they won’t change.
