Miro

Secure access to Miro boards. From Claude Code, read board context; create new boards; generate diagrams, docs, and tables; and turn designs into code.

The Miro plugin connects Claude Code directly to your Miro boards. Point Claude at any board URL and it can read the board's structure and content, summarize it, turn it into polished deliverables, or generate working code from your designs.

The plugin includes custom skills. Use /miro-browse to explore and summarize what's on a board, /miro-diagram to create and update diagrams, /miro-doc to write documents on the canvas, and /miro-table to build structured tables.

For development workflows, /miro-code-spec extracts board content into local spec files for planning and implementation. /miro-code-review turns any pull request into a visual code review on a board, complete with a file-changes table, architecture diagrams, and summary docs, and links to that board from the PR.

The plugin also includes the Miro connector, which links Claude to your boards through the Miro MCP server and authenticates with OAuth.
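
To give a feel for what a file-changes table in a visual code review might hold, here is a minimal sketch that turns `git diff --numstat` output into table rows. It is not the plugin's implementation: using numstat as the data source, the column names, the `parse_numstat` helper, and the sample paths and counts are all assumptions for illustration.

```python
# Hypothetical helper: not part of the Miro plugin.
def parse_numstat(text):
    """Parse `git diff --numstat` output into file-change rows."""
    rows = []
    for line in text.splitlines():
        if not line.strip():
            continue  # skip blank lines
        # Each line is: added <TAB> deleted <TAB> path
        added, deleted, path = line.split("\t", 2)
        rows.append({
            "file": path,
            # Git prints "-" instead of line counts for binary files
            "added": None if added == "-" else int(added),
            "deleted": None if deleted == "-" else int(deleted),
        })
    return rows


# Assumed sample input; paths and counts are made up for illustration.
sample = "12\t3\tsrc/login.py\n-\t-\tassets/logo.png\n"
table = parse_numstat(sample)
for row in table:
    print(row)
```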

How to use: After connecting your Miro workspace, share a board URL and describe what you need in natural language. The matching skill loads automatically. Try prompts like "Summarize the board [board URL]", "Create a flowchart for the login flow", "Extract specs from the board", or "Review PR 123 on the board". The plugin handles authentication, permissions, and board formatting for you.
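
The same prompts could also be scripted. This minimal sketch builds shell commands for Claude Code's non-interactive mode (`claude -p`) and only prints them. The board URL and the `build_command` helper are hypothetical, and it is an assumption that the plugin is already installed, authenticated, and permitted to run in that mode.

```python
import shlex

# Hypothetical placeholder: substitute your own board URL.
BOARD_URL = "https://miro.com/app/board/EXAMPLE_ID/"


# Hypothetical helper: not part of the Miro plugin.
def build_command(template, board_url):
    """Fill in the board URL and return a safely quoted shell command."""
    prompt = template.format(board=board_url)
    return shlex.join(["claude", "-p", prompt])


# Assumption: each scripted run starts fresh, so every prompt names the board.
templates = [
    "Summarize the board {board}",
    "Extract specs from the board {board}",
    "Review PR 123 on the board {board}",
]
commands = [build_command(t, BOARD_URL) for t in templates]
for command in commands:
    print(command)
```

Quoting through `shlex.join` keeps each prompt as a single argument, even when it contains spaces or URL characters such as `?` and `&`.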

Other plugins

Frontend Design

Frontend design skill for UI/UX implementation

Superpowers

Core skills library for Claude Code: TDD, debugging, collaboration patterns, and proven techniques

Code Review

Automated code review for pull requests using multiple specialized agents with confidence-based scoring

Context7

Upstash Context7 MCP server for up-to-date documentation lookup. Connects to Context7's hosted remote MCP server (https://mcp.context7.com/mcp) to pull version-specific documentation and code examples directly from source repositories into your LLM context. No local Node.js or npx is required. Authenticate with Context7 when prompted.

Code Simplifier

Agent that simplifies and refines code for clarity, consistency, and maintainability while preserving functionality

Playwright

Microsoft's MCP server for browser automation and end-to-end testing. Enables Claude to interact with web pages, take screenshots, fill forms, click elements, and run automated browser tests.
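
The Context7 entry above needs no local Node.js or npx because it connects to Context7's hosted remote MCP server. As a rough sketch, assuming Claude Code's `.mcp.json` layout (an `mcpServers` object with `type` and `url` fields) and an HTTP transport, a remote server entry might look like the one generated here. The key name `context7` is an assumption, and this may differ from the configuration the plugin actually ships.

```python
import json

# Assumed layout and transport; only the URL comes from the listing.
config = {
    "mcpServers": {
        "context7": {  # hypothetical server name
            "type": "http",  # remote endpoint, so no local command to launch
            "url": "https://mcp.context7.com/mcp",
        }
    }
}

# Render the entry as JSON text without writing any files.
rendered = json.dumps(config, indent=2)
print(rendered)
```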