Miro

Access and create new content on Miro boards

Connect Claude to Miro to summarize existing boards or build new ones from scratch. Run more focused workshops, sprint planning meetings, and product strategy sessions with Claude-generated layouts, frames, sticky notes, images, docs, diagrams, tables, and more.

Key use cases:

• Summarize and search boards: Drop a board URL into Claude to pull out themes, decisions, and open questions from retros, planning sessions, and strategy maps. Search across every board you have access to.

• Build new boards from scratch: Generate ready-to-run layouts for retros, sprint planning, and product strategy with frames, sticky notes, cards, tables, docs, and images.

• Bring research onto the canvas: Have Claude research a topic (competitors, user feedback, market trends, prior art) and lay the findings out on a fresh board as diagrams, sticky notes, tables, docs, and images, ready to share with your team.

• Visualize complex ideas: Turn a prompt, pull request (PR), or spec into architecture, sequence-flow, entity-relationship (ERD), or user-journey diagrams directly on the canvas.

• Act on feedback: Have Claude read and resolve comments, reply in-thread, and convert scattered team discussion into a clear list of action items right on the board.

Tools

  • board_list_items
  • context_explore
  • context_get
  • diagram_create
  • diagram_get_dsl
  • doc_create
  • doc_get
  • doc_update
  • image_get_data
  • image_get_upload_url
  • image_get_url
  • table_create
  • table_list_rows
  • table_sync_rows
  • board_create
  • board_search_boards
  • code_widget_create
  • code_widget_delete
  • code_widget_get
  • code_widget_list_items
  • code_widget_update
  • comment_list_comments
  • comment_reply
  • comment_resolve

Only use plugins from developers you trust. Anthropic does not control which tools developers make available and cannot verify that they will work as intended or that they won’t change.
