Mitratech Legal

Work with your Mitratech TeamConnect matters, invoices, approvals, and records in Claude, powered by ARIES™.

Connect Claude to the Mitratech Legal Platform with ARIES™ to find information, summarize matters, and take action across your legal work in TeamConnect.

With Mitratech Legal, Claude can:

• Find and summarize matters, contacts, and other TeamConnect records.

• Review invoices and their line items, and look up timekeeper rates and hours.

• List approval requests waiting on you.

• Prepare a new matter from a document such as a complaint or demand letter, create records, and update fields.

Most tools only read data. Claude asks for your approval before running any tool that creates, changes, or deletes a record in TeamConnect. You sign in with your own TeamConnect account, so Claude can see and change only what your TeamConnect permissions allow.

Requires TeamConnect with the ARIES™ module and an MCP server set up by your ARIES administrator. Setup steps: docs.aries.ai/claude.

Tools

  • change_project_phase
  • create_matter_involved
  • create_record
  • delete_record
  • find_contact_identity
  • get_approval_request
  • get_category_definition
  • get_custom_field_definitions
  • get_custom_fields
  • get_document_content
  • get_invoice_line_items
  • get_lookup_items
  • get_project_field_catalog
  • get_record
  • get_record_categories
  • get_record_subresource
  • get_rule
  • get_search_view
  • get_timekeeper_rates
  • invoice_review_bundle
  • list_approval_requests
  • list_lookup_tables
  • list_object_types
  • list_project_types
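
These tools are reached through an MCP server, and MCP messages use JSON-RPC 2.0. The sketch below shows roughly what a client sends to discover the tools (tools/list) and to invoke one (tools/call). It only builds the messages and leaves out connection setup and sign-in. The build_request helper is hypothetical, and the tool name and arguments in the call are placeholders.

```python
import json
from typing import Any, Optional


def build_request(
    request_id: int, method: str, params: Optional[dict[str, Any]] = None
) -> str:
    """Hypothetical helper: serialize one JSON-RPC 2.0 request."""
    message: dict[str, Any] = {"jsonrpc": "2.0", "id": request_id, "method": method}
    if params is not None:
        message["params"] = params
    return json.dumps(message)


# Ask the server which tools it offers.
list_request = build_request(1, "tools/list")

# Invoke one tool by name.
# Placeholders: replace the name and arguments with ones from tools/list.
call_request = build_request(
    2, "tools/call", {"name": "your_tool", "arguments": {"your_argument": "value"}}
)

print(list_request)
print(call_request)
```

The tools/list response describes each tool's accepted arguments in an inputSchema field, so that response is the place to check real argument names.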

Only use plugins from developers you trust. Anthropic does not control which tools developers make available and cannot verify that they will work as intended or that they won’t change.
