Mixpanel
Anthropic verified
Mixpanel skills for AI coding agents: analytics, dashboards, experiments, lexicon, and tracking implementation. Works with the Mixpanel MCP server or the mixpanel-headless SDK.
Other plugins
Frontend Design
Anthropic verified
Frontend design skill for UI/UX implementation.
Superpowers
Anthropic verified
Core skills library for Claude Code: TDD, debugging, collaboration patterns, and proven techniques.
Code Review
Anthropic verified
Automated code review for pull requests using multiple specialized agents with confidence-based scoring.
Context7
Anthropic verified
Upstash Context7 MCP server for up-to-date documentation lookup. Connects to Context7's hosted remote MCP server (https://mcp.context7.com/mcp) to pull version-specific documentation and code examples directly from source repositories into your LLM context. No local Node.js or npx is required. Authenticate with Context7 when prompted.
Code Simplifier
Anthropic verified
Agent that simplifies and refines code for clarity, consistency, and maintainability while preserving functionality.
Playwright
Anthropic verified
Browser automation and end-to-end testing MCP server by Microsoft. Enables Claude to interact with web pages, take screenshots, fill forms, click elements, and run automated browser tests.
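Two of the plugins above, Context7 and Playwright, are MCP servers. The following minimal sketch shows how a hosted server and a locally launched one might be declared in a client's JSON config. Only the Context7 URL comes from the listing. The mcpServers layout, the type, url, command, and args keys, the entry names, and the @playwright/mcp package launched via npx are assumptions, and build_mcp_config is a hypothetical helper. This is not necessarily how either plugin configures itself.

```python
import json

# Hosted endpoint given in the Context7 listing.
CONTEXT7_URL = "https://mcp.context7.com/mcp"


def build_mcp_config():
    """Hypothetical helper: return an MCP client config as a dict.

    Assumption: the client reads a top-level "mcpServers" mapping
    with the keys used below.
    """
    return {
        "mcpServers": {
            # Remote server: only a URL, so nothing runs locally.
            "context7": {"type": "http", "url": CONTEXT7_URL},
            # Assumption: Playwright runs as a local process started by
            # npx from the @playwright/mcp package.
            "playwright": {
                "command": "npx",
                "args": ["@playwright/mcp@latest"],
            },
        }
    }


if __name__ == "__main__":
    # Print the config as JSON, ready to paste into a client config file.
    print(json.dumps(build_mcp_config(), indent=2))
```

The Context7 entry has no command, which matches the listing's note that it needs no local Node.js or npx. It also holds no credentials, since the listing says authentication happens when prompted.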