Mixpanel

Analyze, query, and manage your Mixpanel data

Query and analyze your Mixpanel data directly in Claude. Run segmentation, funnel, and retention analyses, explore your event taxonomy, manage Lexicon metadata, analyze session replays, and resolve data quality issues. With Mixpanel as persistent context, Claude can reason about your product data alongside your code, documents, and decisions, across any conversation.
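
To make "funnel analysis" concrete, here is a minimal sketch of the idea: count how many users complete each step of a sequence, in order. The event names, the (user, event, timestamp) layout, and the funnel_counts helper are all hypothetical. This is not Mixpanel's query engine or data format, and it ignores details such as conversion windows.

```python
from collections import defaultdict

# Hypothetical event log: (user_id, event_name, timestamp).
# Assumed layout for illustration only, not Mixpanel's data format.
EVENTS = [
    ("u1", "Sign Up", 1), ("u1", "Create Project", 2), ("u1", "Invite Teammate", 3),
    ("u2", "Sign Up", 1), ("u2", "Create Project", 5),
    ("u3", "Create Project", 1), ("u3", "Sign Up", 2),
]


def funnel_counts(events, steps):
    """Hypothetical helper: number of users reaching each step, in order."""
    # Group each user's events so they can be replayed chronologically.
    by_user = defaultdict(list)
    for user, name, ts in events:
        by_user[user].append((ts, name))

    counts = [0] * len(steps)
    for history in by_user.values():
        reached = 0  # index of the next step this user must complete
        for _, name in sorted(history):
            # Only the next expected step advances the user through the funnel.
            if reached < len(steps) and name == steps[reached]:
                counts[reached] += 1
                reached += 1
    return counts


print(funnel_counts(EVENTS, ["Sign Up", "Create Project", "Invite Teammate"]))
# prints [3, 2, 1]
```

Order matters in this sketch: u3 created a project before signing up, so u3 counts toward the first step only.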

Tools

  • Get-Projects
  • Get-Events
  • Get-Event-Details
  • Get-Property-Names
  • Get-Property-Values
  • Edit-Event
  • Edit-Property
  • Create-Tag
  • Rename-Tag
  • Delete-Tag
  • Dismiss-Issues
  • Get-Issues
  • Get-Lexicon-URL
  • Get-Query-Schema
  • Run-Query
  • Get-Report
  • List-Dashboards
  • Get-Dashboard
  • Create-Dashboard
  • Get-User-Replays-Data
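
The tool names above all start with a verb, which hints at which ones may change data in your project. A minimal sketch of that split, assuming Edit, Create, Rename, Delete, and Dismiss are the modifying verbs. That grouping is inferred from the names alone, and the may_modify helper is hypothetical.

```python
# Tool names copied from the list above.
TOOLS = [
    "Get-Projects", "Get-Events", "Get-Event-Details", "Get-Property-Names",
    "Get-Property-Values", "Edit-Event", "Edit-Property", "Create-Tag",
    "Rename-Tag", "Delete-Tag", "Dismiss-Issues", "Get-Issues",
    "Get-Lexicon-URL", "Get-Query-Schema", "Run-Query", "Get-Report",
    "List-Dashboards", "Get-Dashboard", "Create-Dashboard",
    "Get-User-Replays-Data",
]

# Assumption: these verbs modify data. Inferred from the names, not documented here.
MODIFYING_VERBS = {"Edit", "Create", "Rename", "Delete", "Dismiss"}


def may_modify(tool):
    """Hypothetical helper: True if the tool's leading verb suggests a write."""
    return tool.split("-", 1)[0] in MODIFYING_VERBS


modifying = [tool for tool in TOOLS if may_modify(tool)]
read_only = [tool for tool in TOOLS if not may_modify(tool)]

print(len(modifying), len(read_only))
# prints 7 13
```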

Only use plugins from developers you trust. Anthropic does not control which tools developers make available and cannot verify that they will work as intended or that they won’t change.

PostHog

Auto-connect

Query, analyze, and manage your PostHog insights

By PostHog

Amplitude

Auto-connect

Search, access, and get insights from your Amplitude data

By Amplitude

Pendo

Auto-connect

Connect to Pendo for product and user insights

By Pendo

Fullstory

Product analytics with receipts. Build segments, compute metrics, and analyze conversions from your Fullstory behavioral data. Then pull the real sessions to back up the results.

By Fullstory

Enterpret

Get answers from your unified customer feedback.

By Enterpret Inc

Craft.io

Manage your end-to-end product lifecycle (backlog, PRDs, customer feedback, roadmaps, and strategic OKRs) with Claude connected directly to your Craft.io data.

By Craft.io
