MLflow Skills

Skills for tracing, evaluating, and improving AI agents with MLflow. Supports the full agent improvement loop: instrument → trace → evaluate → iterate → validate.

  • Installs: 60

Instrument, trace, evaluate, and improve AI agents directly from Claude Code using MLflow's open-source observability and evaluation platform. This plugin provides 11 specialized skills that cover the full agent improvement loop: adding tracing to your code, evaluating the agent systematically, and fixing specific issues with regression tests.
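To make the loop concrete, here is a minimal sketch in plain Python with no MLflow dependency. Everything in it (`Trace`, `run_traced`, `find_failures`, the two toy agents, and the lookup data) is hypothetical and only illustrates how the stages feed into each other. It is not how the plugin or MLflow implements them.

```python
from collections.abc import Callable
from dataclasses import dataclass

Agent = Callable[[str], str]

# Hypothetical toy data: the agent's knowledge and the expected answers.
CAPITALS = {"france": "Paris", "japan": "Tokyo"}
EXPECTED = {"france": "Paris", " Japan ": "Tokyo"}


@dataclass(frozen=True)
class Trace:
    """Hypothetical record of one call; not MLflow's trace object."""
    question: str
    answer: str


def run_traced(agent: Agent, questions: list[str]) -> list[Trace]:
    """Instrument and trace: record the input and output of each call."""
    return [Trace(q, agent(q)) for q in questions]


def find_failures(agent: Agent, cases: dict[str, str]) -> list[Trace]:
    """Evaluate: keep the traces whose answer differs from the expected one."""
    traces = run_traced(agent, list(cases))
    return [t for t in traces if t.answer != cases[t.question]]


def agent_v1(question: str) -> str:
    # Bug: the lookup is sensitive to letter case and surrounding spaces.
    return CAPITALS.get(question, "unknown")


def agent_v2(question: str) -> str:
    # Iterate: normalize the input before the lookup.
    return CAPITALS.get(question.strip().lower(), "unknown")


# Turn each observed failure into a regression case.
baseline_failures = find_failures(agent_v1, EXPECTED)
regression_suite = {t.question: EXPECTED[t.question] for t in baseline_failures}

# Validate: the fix passes the regression cases and the full case set.
fixed = not find_failures(agent_v2, regression_suite)
no_regressions = not find_failures(agent_v2, EXPECTED)

print([t.question for t in baseline_failures])  # [' Japan ']
print(fixed, no_regressions)  # True True
```

Rerunning the full case set matters because a fix can pass its own regression case while breaking an input that used to work.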

Key capabilities:

  • Automatic tracing instrumentation for Python and TypeScript across popular frameworks (LangGraph, LangChain, OpenAI, CrewAI, and more)
  • Trace analysis and debugging to find the root cause of agent failures
  • Structured agent evaluation with custom and built-in scorers
  • A disciplined fix workflow that writes regression tests before making changes

A dispatcher skill automatically routes each MLflow request to the matching specialist skill.
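As a rough picture of tracing combined with a custom scorer, the sketch below wraps a toy agent with `mlflow.trace` and scores it with `mlflow.genai.evaluate`. It assumes the MLflow 3 GenAI evaluation API, so check the signatures against the docs for your version. The names `answer`, `contains_expected`, `run_evaluation`, and the sample data are hypothetical, and the code the plugin generates for your project may look different.

```python
# Hypothetical evaluation data. Assumption: MLflow passes each "inputs" dict
# to predict_fn as keyword arguments and "expectations" to the scorers.
EVAL_DATA = [
    {
        "inputs": {"question": "What does MLflow tracing record?"},
        "expectations": {"expected_response": "spans"},
    },
]


def answer(question: str) -> str:
    """Hypothetical agent; a real one would call a model or tools here."""
    return f"You asked: {question} Tracing records spans."


def contains_expected(outputs: str, expectations: dict) -> bool:
    """Hypothetical scorer: case-insensitive substring match."""
    return expectations["expected_response"].lower() in outputs.lower()


def run_evaluation():
    """Trace the agent and score it. Requires MLflow to be installed."""
    # Imported here so the functions above stay testable without MLflow.
    import mlflow
    from mlflow.genai import evaluate
    from mlflow.genai.scorers import scorer

    return evaluate(
        data=EVAL_DATA,
        predict_fn=mlflow.trace(answer),  # record a trace for each call
        scorers=[scorer(contains_expected)],  # wrap as a custom scorer
    )
```

Call `run_evaluation()` in an environment where MLflow is installed. Keeping the scorer a plain function lets you reuse the same check in a regression test.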

How to use: Describe your MLflow task to Claude in plain language, and the plugin routes the request to the appropriate skill. Try prompts like:

  • "instrument my agent with MLflow tracing"
  • "evaluate my agent's response quality"
  • "analyze this trace: why did it fail?"
  • "fix this agent issue"
  • "set up MLflow for my project"

You can also use "search MLflow docs for [topic]" to query the official documentation, or "query my MLflow metrics" to fetch aggregated performance data. Requires MLflow 3.8+.
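One way to confirm the version requirement before you start is a small check like this sketch. The helpers `meets_minimum` and `mlflow_is_supported` are hypothetical and not part of the plugin. The check assumes MLflow is installed under the distribution name `mlflow`.

```python
import re
from importlib.metadata import PackageNotFoundError, version

MINIMUM = (3, 8)  # the listing requires MLflow 3.8+


def meets_minimum(installed: str, minimum: tuple[int, int] = MINIMUM) -> bool:
    """Hypothetical helper: compare the major and minor parts as integers."""
    match = re.match(r"(\d+)\.(\d+)", installed)
    if match is None:
        return False  # unrecognized version string
    return (int(match.group(1)), int(match.group(2))) >= minimum


def mlflow_is_supported() -> bool:
    """Hypothetical helper: False if MLflow is missing or too old."""
    try:
        # Assumption: the installed distribution is named "mlflow".
        return meets_minimum(version("mlflow"))
    except PackageNotFoundError:
        return False


print("MLflow 3.8+ available:", mlflow_is_supported())
```

The comparison uses integers because a string comparison would rank "3.10" below "3.8". Only the major and minor parts are read, so a 3.8 pre-release also passes.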

Other plugins

Frontend Design

Frontend design skill for UI/UX implementation

Superpowers

Core skills library for Claude Code: TDD, debugging, collaboration patterns, and proven techniques

Code Review

Automated code review for pull requests using multiple specialized agents with confidence-based scoring

Context7

Upstash Context7 MCP server for up-to-date documentation lookup. Connects to Context7's hosted remote MCP server (https://mcp.context7.com/mcp) to pull version-specific documentation and code examples directly from source repositories into your LLM context. No local Node.js or npx is required. Authenticate with Context7 when prompted.

Code Simplifier

Agent that simplifies and refines code for clarity, consistency, and maintainability while preserving functionality

Playwright

Microsoft's MCP server for browser automation and end-to-end testing. Enables Claude to interact with web pages, take screenshots, fill forms, click elements, and run automated browser testing workflows.