Mobbin

Give your AI agent 600,000+ real app screens and the skills to use them. Includes the Mobbin MCP server and a skill that redesigns your screen in your own design system, using patterns that real apps ship and citing the references behind every change.

Other plugins

Frontend Design

Frontend design skill for UI/UX implementation.

Superpowers

Core skills library for Claude Code: TDD, debugging, collaboration patterns, and proven techniques.

Code Review

Automated code review for pull requests, using multiple specialized agents and confidence-based scoring.
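
As a rough illustration of confidence-based scoring, here is a minimal sketch that merges findings from several agents and keeps only the confident ones. It is not the plugin's own code: the Finding type, the select_findings helper, the agent names, and the sample findings are all hypothetical. The 0 to 100 scale and the default threshold of 80 match the plugin's.

```python
from dataclasses import dataclass


@dataclass(frozen=True)
class Finding:
    """Hypothetical record for one issue reported by one review agent."""
    agent: str
    location: str
    message: str
    confidence: int  # scale: 0 (not confident, false positive) to 100 (absolutely certain)


def select_findings(findings, threshold=80):
    """Hypothetical helper; 80 is the plugin's default threshold."""
    best = {}
    for finding in findings:
        # Treat the same message at the same location as one issue and
        # keep the report with the highest confidence.
        key = (finding.location, finding.message)
        if key not in best or finding.confidence > best[key].confidence:
            best[key] = finding
    # Drop low-confidence issues, then list the strongest first.
    kept = [f for f in best.values() if f.confidence >= threshold]
    return sorted(kept, key=lambda f: f.confidence, reverse=True)


# Made-up sample input for illustration only.
reports = [
    Finding("bugs", "app.py:10", "possible None access", 70),
    Finding("history", "app.py:10", "possible None access", 85),
    Finding("style", "app.py:22", "unclear name", 40),
    Finding("bugs", "db.py:5", "connection never closed", 95),
]

for finding in select_findings(reports):
    print(finding.location, finding.message, finding.confidence)
```

A higher threshold means fewer false alarms, at the cost of hiding some real issues.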

Context7

Upstash Context7 MCP server for up-to-date documentation lookup. Connects to Context7's hosted remote MCP server (https://mcp.context7.com/mcp) to pull version-specific documentation and code examples directly from source repositories into your LLM context. No local Node.js or npx required. Authenticate with Context7 when prompted.
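
To show what a remote connection amounts to, this minimal sketch builds a client config entry that points at the hosted endpoint instead of launching a local process. Only the URL comes from the listing. The mcpServers/type/url layout is an assumption about the client's config format, and the remote_server_config helper and the "context7" entry name are hypothetical.

```python
import json


def remote_server_config(name, url):
    """Hypothetical helper that describes one remote MCP server."""
    # Assumed layout: check your client's documentation for the exact keys.
    # There is no command to run, so no local Node.js or npx is involved.
    return {"mcpServers": {name: {"type": "http", "url": url}}}


# "context7" is an arbitrary entry name chosen for this example.
config = remote_server_config("context7", "https://mcp.context7.com/mcp")
config_text = json.dumps(config, indent=2)
print(config_text)
```

The entry holds no credentials, on the assumption that authentication happens at the prompt.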

Code Simplifier

Agent that simplifies and refines code for clarity, consistency, and maintainability while preserving functionality.

Playwright

Browser automation and end-to-end testing MCP server by Microsoft. Lets Claude interact with web pages, take screenshots, fill forms, click elements, and run automated browser testing workflows.
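
An MCP client triggers actions like these by sending JSON-RPC 2.0 tools/call requests. This minimal sketch only builds two such messages (open a page, then capture it) and sends nothing. The tool names browser_navigate and browser_take_screenshot and their arguments are assumptions to check against the server's tool list, and the tool_call helper and the URL are hypothetical.

```python
import itertools
import json

# Each JSON-RPC request needs its own id so replies can be matched to it.
request_ids = itertools.count(1)


def tool_call(name, arguments):
    """Hypothetical helper that builds one MCP tools/call request."""
    return {
        "jsonrpc": "2.0",
        "id": next(request_ids),
        "method": "tools/call",
        "params": {"name": name, "arguments": arguments},
    }


# Assumed tool names and arguments; the URL is a placeholder.
workflow = [
    tool_call("browser_navigate", {"url": "https://example.com"}),
    tool_call("browser_take_screenshot", {}),
]

# Print each request as one line of JSON.
for request in workflow:
    print(json.dumps(request))
```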