Mobbin

Find UI & UX design references

Mobbin is the industry standard for UI & UX design references, covering mobile apps, web apps, and websites. Millions of product builders and designers worldwide use the platform to design better digital experiences. Connect Mobbin to Claude to research and explore UI & UX design ideas.

Tools

  • search_flows
  • search_screens
  • search_sections

Only use plugins from developers you trust. Anthropic does not control which tools developers make available and cannot verify that they will work as intended or that they won’t change.

Other plugins

Canva

Auto-connect

Search, create, autofill, and export Canva designs

By Canva

Figma

Auto-connect

Generate diagrams and better code from Figma context

By Figma

Frontend Design

Frontend design skill for UI/UX implementation

Skills · anthropics/claude-plugins-official

Adobe

Design, combine, and edit with Adobe pro tools

By Adobe Inc.

Design

Accelerate design workflows: critique, design system management, UX writing, accessibility audits, research synthesis, and dev handoff. From exploration to pixel-perfect specs.

Skills · anthropics/knowledge-work-plugins

vidIQ

Research and create for YouTube, Instagram & TikTok

By vidIQ
