Moda - Slides and Designs

Fully editable PowerPoint decks, Meta ads, motion graphics, and social posts.

Moda gives Claude a real design canvas for presentations, sales collateral, and marketing assets.

Create polished, on-brand work with fully editable text and layers, not flat images or HTML.

Connect Moda, add your brand, and create:

- Presentations that export natively to PowerPoint or Google Slides

- Sales one-pagers, ebooks, reports, and proposals as PDFs

- Meta ads, social posts, carousels, images, and banners

- Print-ready flyers, posters, and event collateral

- Websites and landing pages you can edit and publish

- Animated posts, motion graphics, and video overlays

Edit any element directly, or ask Claude to revise the whole design. Every layer stays under your control, as in Figma or Canva. No design skills needed.

Try: "Turn this sales call into a follow-up deck," "Make three Meta ad concepts in our brand," or "Create a one-page PDF from this brief."

Trusted by thousands of teams, from small businesses to large enterprises. Organize your work with team templates, sharing and permissions, and real-time collaboration.

Tools

  • ask_expert
  • brand_create
  • brand_list
  • brand_show
  • brand_update
  • canvas_apply_markup
  • canvas_create
  • canvas_delete
  • canvas_edit
  • canvas_edit_image
  • canvas_import_pages
  • canvas_list
  • canvas_read
  • canvas_screenshot
  • canvas_search
  • canvas_share
  • canvas_update
  • drive_delete
  • drive_organize
  • drive_tree
  • edit_apply
  • edit_read
  • export
  • file_list

Only use plugins from developers you trust. Anthropic does not control which tools developers make available and cannot verify that they will work as intended or that they won’t change.
