Modal

Train models, build agents, and serve AI applications at scale on Modal

The Modal connector lets Claude work with your Modal workspace directly.

Claude can run code on GPUs and CPUs, deploy and update apps, start Sandboxes, build images, and move files in and out of Volumes. It can also list your apps, check on running function calls and Sandboxes, and search the Modal docs while it works.

Everything is scoped to the workspace and environments you authorize when you sign in, and usage is billed to that workspace.
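
The scoping rule can be pictured as a check made before each action. This is a minimal sketch, not the connector's actual authorization code: Grant, billed_workspace, and the workspace and environment names are all hypothetical, introduced only to illustrate the rule.

```python
from dataclasses import dataclass


@dataclass(frozen=True)
class Grant:
    """Hypothetical record of what you authorized at sign-in."""

    workspace: str
    environments: frozenset


def billed_workspace(grant: Grant, workspace: str, environment: str) -> str:
    """Hypothetical helper: return the workspace to bill, or refuse the action."""
    # Refuse anything outside the authorized workspace or environments.
    if workspace != grant.workspace or environment not in grant.environments:
        raise PermissionError(f"{workspace}/{environment} is not authorized")
    # Allowed usage is billed to the authorized workspace.
    return grant.workspace


# Placeholder names, assumed for illustration.
grant = Grant(workspace="my-team", environments=frozenset({"dev", "staging"}))
print(billed_workspace(grant, "my-team", "dev"))  # prints my-team
```

In this sketch, an action in an environment you did not authorize is refused even when it targets the right workspace.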

Tools

  • modal_docs_fetch
  • modal_docs_list
  • modal_docs_search
  • modal_environment_info
  • modal_exec_bash
  • modal_exec_python
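
To show how one of these tools might be invoked, here is a minimal sketch, assuming the connector speaks the Model Context Protocol (MCP), where a tool is called with a JSON-RPC 2.0 "tools/call" request. The tool names come from the list above. The tool_call helper is hypothetical and the arguments are a placeholder, since each tool's real input schema is not given here.

```python
import json

# Tool names as listed for the connector.
MODAL_TOOLS = frozenset({
    "modal_docs_fetch",
    "modal_docs_list",
    "modal_docs_search",
    "modal_environment_info",
    "modal_exec_bash",
    "modal_exec_python",
})


def tool_call(request_id: int, name: str, arguments: dict) -> str:
    """Hypothetical helper: serialize an MCP tools/call request (assumed protocol)."""
    # Reject names that are not in the listed tool set.
    if name not in MODAL_TOOLS:
        raise ValueError(f"unknown tool: {name}")
    return json.dumps({
        "jsonrpc": "2.0",
        "id": request_id,
        "method": "tools/call",
        "params": {"name": name, "arguments": arguments},
    })


# Placeholder arguments: replace them with the ones in the tool's input schema.
request = tool_call(1, "modal_docs_search", {"<argument_name>": "<value>"})
print(request)
```

The sketch only builds the message and does not send it. An MCP client would normally read each tool's actual arguments from the server's "tools/list" response.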

Only use plugins from developers you trust. Anthropic does not control which tools developers make available and cannot verify that they will work as intended or that they won’t change.

PubMed

Search biomedical literature from PubMed

By Anthropic

athletedata

Connect Garmin, WHOOP, Oura, Apple Health and 40+ apps so Claude can analyse your training, sleep and heart rate variability (HRV), and send workouts straight to your watch.

By HealthspanOS AG

Clinical Trials

Access ClinicalTrials.gov data

By Anthropic

OpenAlex

Search 250M+ research papers, citations and authors

By OurResearch

Hevy

Hevy is a mobile app for tracking gym workouts. Analyse your workouts, build programs and save them to Hevy.

By Hevy Studios S.L.

bioRxiv

Access bioRxiv and medRxiv preprint data

By Anthropic
