Model Builder

DCF, LBO, 3-statement, and comps models, live in Excel

What’s included

  • 3-statement-model: Completes and populates 3-statement financial model templates (Income Statement, Balance Sheet, Cash Flow Statement). Use when asked to fill out model templates, complete existing model frame…
  • audit-xls: Audits a spreadsheet for formula accuracy, errors, and common mistakes. Scopes to a selected range, a single sheet, or the entire model (including financial-model integrity checks like BS balance, cash…
  • comps-analysis: Builds institutional-grade comparable company analyses with operating metrics, valuation multiples, and statistical benchmarking in Excel/spreadsheet format. Perfect for: public company valuation…
  • dcf-model: Creates DCF (Discounted Cash Flow) models for equity valuation. Retrieves financial data from SEC filings and analyst reports, builds comprehensive cash flow projections with proper WACC calculat…
  • lbo-model: Completes LBO (Leveraged Buyout) model templates in Excel for private equity transactions, deal materials, or investment committee presentations. The skill fills in for…
  • xlsx-author: Produces an .xlsx file on disk (headless) instead of driving a live Excel workbook, for managed-agent sessions with no open Office app.
  • model-builder: Builds DCF, LBO, three-statement, and trading-comps models live in Excel from a ticker and assumption set. Use when you need a clean model from scratch, not for updating an existing coverage model (u…
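
To illustrate the arithmetic a DCF model rests on, here is a minimal sketch of the textbook calculation: compute WACC, discount projected free cash flows, and subtract net debt to reach equity value. It is not the plugin's implementation. The function names, the Gordon growth terminal value, end-of-year discounting, and every input number are assumptions chosen for illustration.

```python
def wacc(equity, debt, cost_equity, cost_debt, tax_rate):
    """Hypothetical helper: weighted average cost of capital."""
    total = equity + debt
    # Interest is tax-deductible, so debt is weighted at its after-tax cost.
    return (equity / total) * cost_equity + (debt / total) * cost_debt * (1 - tax_rate)


def dcf_equity_value(fcfs, rate, growth, net_debt):
    """Hypothetical helper: equity value from unlevered free cash flows."""
    if rate <= growth:
        raise ValueError("discount rate must exceed terminal growth")
    # Assumption: each cash flow arrives at the end of year t.
    pv_fcfs = sum(cf / (1 + rate) ** t for t, cf in enumerate(fcfs, start=1))
    # Assumption: Gordon growth terminal value, measured at the final forecast year.
    terminal = fcfs[-1] * (1 + growth) / (rate - growth)
    enterprise_value = pv_fcfs + terminal / (1 + rate) ** len(fcfs)
    return enterprise_value - net_debt


# Made-up inputs, not data for any real company.
rate = wacc(equity=800, debt=200, cost_equity=0.10, cost_debt=0.05, tax_rate=0.20)
equity_value = dcf_equity_value([100, 102, 104.04], rate, growth=0.02, net_debt=150)
print(f"WACC {rate:.1%}, equity value {equity_value:.2f}")
# prints: WACC 8.8%, equity value 1320.59
```

The sample cash flows grow at exactly the terminal rate, so enterprise value collapses to 100 / (0.088 - 0.02). A closed-form case like this is a handy check on the same formulas in a spreadsheet.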

Small Business

Pre-built small business workflows to help you run and grow your business. Supports most of the tools you already use. You approve every step that touches money or customers. Install it, then ask Claude to help you get onboarded.

Stripe

Payment processing and financial infrastructure tools

Google Drive

Search, read, and upload files instantly

Microsoft 365

Access SharePoint, OneDrive, Outlook, and Teams directly in Claude

Slack

Auto-connect

Send messages, create canvases, and fetch Slack data

Notion

Auto-connect

Connect your Notion workspace to search, update, and power workflows across tools
