ModelMancer

Picks the right Claude model and effort level for every task and helper agent, aiming for the best quality at the lowest cost and learning from your outcomes.

What’s included

register.ts (Hook)

Other plugins

Superpowers

Core skills library for Claude Code: test-driven development (TDD), debugging, collaboration patterns, and proven techniques.

Atlassian (Auto-connect)

Search, read, and update Jira, Confluence, Bitbucket, Loom, and other Atlassian apps with your existing Atlassian permissions.

Supabase (Auto-connect)

Manage databases, authentication, and storage.

ElevenLabs

Manage your ElevenAgents voice agents from chat.

Vercel (Auto-connect)

Analyze, debug, and manage projects and deployments.

Linear (Auto-connect)

Manage issues, projects, and team workflows in Linear.
