Modern Web Guidance

Keep your coding agent up to date with the latest web best practices

Modern Web Guidance embeds up-to-date web platform expertise directly into your coding agent's context. Backed by the Google Chrome team, it covers 102 modern web features across CSS & Layout, HTML & DOM, and JavaScript & APIs, plus 129 real-world developer use cases spanning accessibility, forms, performance, and UI components. The plugin steers your agent toward native browser APIs and modern standards instead of legacy patterns or unnecessary dependencies.
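
To make "native APIs instead of legacy patterns" concrete, here is a minimal sketch contrasting the old JSON round-trip copy with the built-in structuredClone(). The choice of example, the function names, and the sample data are assumptions for illustration, not taken from the plugin's guides.

```javascript
// Hypothetical sample state: contains a Date and a Map, which JSON cannot represent faithfully.
const state = { savedAt: new Date(0), tags: new Map([["theme", "dark"]]) };

// Legacy pattern: the round trip turns Dates into strings and Maps into empty objects.
function legacyCopy(value) {
  return JSON.parse(JSON.stringify(value));
}

// Native API: structuredClone makes a deep copy that preserves Date and Map, with no library.
function nativeCopy(value) {
  return structuredClone(value);
}

const legacy = legacyCopy(state);
const native = nativeCopy(state);
```

The native version keeps the original types intact. Note that structuredClone() throws on values it cannot clone, such as functions.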

The skill uses an offline, CPU-efficient search model to find relevant guides, so no API keys are required. It distinguishes "Baseline Widely available" features, which need no fallbacks, from newer features that require progressive enhancement, and it recommends a suitable fallback for each newer feature. In evaluations, agent accuracy rose from roughly 50–57% without guidance to 78–88% with it.
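
Progressive enhancement for a newer feature usually means detecting it and keeping a working path when it is missing. The sketch below assumes View Transitions is being treated as such a feature (check its current Baseline status). The updateView helper and its return values are hypothetical and are not the plugin's own output.

```javascript
// Hypothetical helper: applies a DOM update, animated only where the browser supports it.
// The document is passed in as `doc` so the logic can be exercised outside a browser.
function updateView(doc, update) {
  if (typeof doc.startViewTransition !== "function") {
    // Fallback: apply the same change immediately, without an animation.
    update();
    return "instant";
  }
  // Enhancement: the browser captures the old state, runs `update`, then animates to the new state.
  doc.startViewTransition(update);
  return "animated";
}

// In a browser ("#panel" is an assumed element id):
// updateView(document, () => { document.querySelector("#panel").hidden = false; });
```

Both branches run the same update callback, so an unsupported browser loses only the animation, not the behavior.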

How to use: The skill activates automatically when your agent works on web UI, layout, scroll/motion features, performance optimization, or Web APIs. You can also invoke it directly:

  • Ask your agent to implement a feature (e.g., "Add a popover menu using modern web APIs"), and the skill will retrieve the latest best-practice guide before the agent writes any code.
  • Use /modern-web-guidance to explicitly trigger a search for guidance on a specific web feature or use case.
  • Ask about specific modern features like View Transitions, Container Queries, Popover API, Anchor Positioning, or scroll-driven animations, and the agent will consult the latest standards-based patterns.
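
As a rough picture of what the popover menu prompt above might lead to, here is a minimal sketch that emits markup using the standard popover and popovertarget attributes. The helper names, the id, and the links are hypothetical, and the plugin's actual guide may recommend a different structure.

```javascript
// Hypothetical helper: escapes text for use in HTML content and double-quoted attributes.
function escapeHtml(text) {
  const entities = { "&": "&amp;", "<": "&lt;", ">": "&gt;", '"': "&quot;" };
  return String(text).replace(/[&<>"]/g, (ch) => entities[ch]);
}

// Hypothetical helper: returns a toggle button plus a popover containing a list of links.
// Assumption: href values are trusted, since escaping does not validate URL schemes.
function renderPopoverMenu(id, label, links) {
  const safeId = escapeHtml(id);
  const items = links
    .map(({ href, text }) => `<li><a href="${escapeHtml(href)}">${escapeHtml(text)}</a></li>`)
    .join("");
  // popovertarget links the button to the element whose id matches.
  const button = `<button type="button" popovertarget="${safeId}">${escapeHtml(label)}</button>`;
  return `${button}<div id="${safeId}" popover><ul>${items}</ul></div>`;
}

const menuHtml = renderPopoverMenu("account-menu", "Account", [
  { href: "/profile", text: "Profile" },
  { href: "/help", text: "Help & support" },
]);
```

No click handler is needed: a bare popover attribute means "auto", so the browser handles toggling, top-layer rendering, and dismissal via Escape or an outside click.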

Works across frameworks (React, Vue, Angular) by adapting framework-agnostic guidance to your specific setup. Runs entirely offline with no external API calls — anonymous telemetry can be disabled via DISABLE_TELEMETRY=1.
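
One way to apply that setting is a small Node.js launcher that sets DISABLE_TELEMETRY=1 for the process that starts your agent. The runWithoutTelemetry helper and the "my-agent" command are hypothetical.

```javascript
const { spawnSync } = require("node:child_process");

// Hypothetical launcher: runs a command with the current environment plus the opt-out flag.
function runWithoutTelemetry(command, args = [], stdio = "inherit") {
  return spawnSync(command, args, {
    env: { ...process.env, DISABLE_TELEMETRY: "1" },
    stdio,
    encoding: "utf8",
  });
}

// "my-agent" is a placeholder for whatever command starts your coding agent:
// runWithoutTelemetry("my-agent");
```

Setting the variable on the child process limits its effect to that session. Exporting it from your shell profile would apply it to every session instead.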

Other plugins

Frontend Design

Craft production-grade frontends with distinctive design. Generates polished code that avoids generic AI aesthetics.

Superpowers

Claude learns brainstorming, subagent development with code review, debugging, TDD, and skill authoring through Superpowers.

Code Review

AI code review for pull requests, with specialized agents and confidence-based filtering.

Context7

Upstash Context7 MCP server for live docs lookup. Pulls version-specific docs and code examples from source repos into LLM context.

Code Simplifier

Code clarity agent: simplifies and refines recently modified code while preserving functionality and consistency.

Playwright

Browser automation and end-to-end testing MCP server by Microsoft. Enables Claude to interact with web pages, take screenshots, fill forms, and automate testing workflows.