Modify Your Claude Code Desktop by MakeBox

Customize how Claude Code looks in the Claude desktop app: choose from 39 themes with moving backgrounds, or build your own design with your colors, logo, sound, buttons and links. This plugin is a mod: it loads its own code inside Claude Code.

  • Developer tier: Verified (verified plugins come from developers whose identity Anthropic has verified)
  • Made by: MakeBox AI
  • Categories: Claude settings

What’s included

  • personalize: Guides a person step by step through Modify Your Claude Code Desktop by MakeBox, from connecting this computer to choosing a ready design and building their own theme, moving background, buttons and l…
  • register.tsx

Other plugins

Desktop Commander

MCP server for terminal commands, process management, and file operations across text, code, PDF, DOCX, Excel, images, and structured data.

Plugin Management

Create, customize, and manage plugins tailored to your organization's tools and workflows. Configure MCP servers, adjust plugin behavior, and adapt templates to match how your team works.

Hookify

Easily create hooks that prevent unwanted behaviors, based on an analysis of conversation patterns.

Lawve AI

Discover expert-written skills for legal work.

Claude for Microsoft 365 Install

Provision direct cloud access (Vertex AI, Bedrock, Azure AI Foundry, or LLM gateway) for the Claude Office add-in. Generates the customized add-in manifest, walks through Azure admin consent, and writes per-user config via Microsoft Graph extension attributes.

pg-aiguide

Search PostgreSQL (pg) and Tiger docs, and learn database skills.
