Mollie

Online and in-person payments, subscriptions, funding, reconciliation, and fraud prevention, so growth never means adding more providers.

The Mollie MCP server exposes the Mollie API as a set of tools that AI agents can call. Agents can handle payments, subscriptions, and account data, and can search Mollie's documentation and support library for accurate answers on demand.

Tools

  • AggregatePaymentLinks
  • AggregatePayments
  • CancelSubscription
  • CreateCapture
  • CreateCustomer
  • CreateMandate
  • CreatePayment
  • CreatePaymentForCustomer
  • CreatePaymentLink
  • CreateSalesInvoice
  • CreateSubscription
  • CreateWebhook
  • GetBalance
  • GetBalanceReport
  • GetCapture
  • GetClientDocs
  • GetInvoice
  • GetMandate
  • GetNextSettlement
  • GetOpenSettlement
  • GetOrganizationDetails
  • GetPayment
  • GetPaymentLink
  • GetPaymentMethod
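
To show how an agent reaches one of these tools, here is a minimal sketch of the JSON-RPC 2.0 `tools/call` message an MCP client would send to invoke GetPayment. The helper `build_tool_call` is the example's own, and `ARGUMENT_NAME` and `ARGUMENT_VALUE` are placeholders.

```python
import json


def build_tool_call(request_id: int, tool_name: str, arguments: dict) -> str:
    """Hypothetical helper: serialize an MCP tools/call request as JSON."""
    message = {
        "jsonrpc": "2.0",        # MCP messages use JSON-RPC 2.0
        "id": request_id,        # lets the client match the response
        "method": "tools/call",  # MCP method for invoking a tool
        "params": {"name": tool_name, "arguments": arguments},
    }
    return json.dumps(message)


# Replace the placeholders with an argument name from the tool's
# input schema and your own value.
request = build_tool_call(1, "GetPayment", {"ARGUMENT_NAME": "ARGUMENT_VALUE"})
print(request)
```

In practice, a client would first send a `tools/list` request and read each tool's input schema to learn the real argument names.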

Only use plugins from developers you trust. Anthropic does not control which tools developers make available and cannot verify that they will work as intended or that they won’t change.

Intuit QuickBooks

Categorize bank transactions, reconcile accounts, send invoices, and run reports with QuickBooks in Claude.

By Intuit QuickBooks

Intuit Accountant Suite

Beta

Categorize, reconcile, close, and report on QuickBooks client books. Built for accounting and bookkeeping firms.

By Intuit QuickBooks

Pennylane

Ask Claude about your Pennylane data (read-only): invoices, bank transactions, ledger, financial statements, and VAT.

By Pennylane

AnythingMCP

Connect Claude to SAP, weclapp, DATEV, Odoo, Etsy, Shopware, Billbee, Sendcloud, Deutsche Bahn, Telegram, Bundesbank, and 180+ business APIs, or turn any REST, SOAP, GraphQL, or SQL API into MCP tools.

By helpcode.ai

Gemini

Connect AI assistants to live crypto markets, prediction markets, and your trading accounts, all through our secure, read-only plugin.

By Gemini Space Station, LLC

etoro

etoro. Where Our Collective Intelligence Meets Your Claude

By etoro
