monday.com

Project management & CRM on monday.com, covering projects, tasks, portfolios, boards, workflows, milestones, dependencies, forms, dashboards, cross-project portfolio status, and critical paths.

The monday.com AI Connector brings core platform capabilities directly to agents and AI assistants. It supports searching boards, creating and updating items and columns, assigning owners, setting timelines, and posting updates. Together, these actions cover work management and CRM use cases across teams and departments.

Teams of people and agents use monday.com as a task tracker and project tracking hub for planning campaigns and events; tracking milestones, dependencies, and workload; managing approval workflows and request intake; and sharing status updates across projects and portfolios. They also use it as a CRM for managing leads, contacts, and deals.

Beyond day-to-day work management, the connector lets agents answer questions using monday.com's official knowledge base, plan and build automations and multi-step workflows, run and save reusable code actions, and configure other monday.com agents.

Agents can turn meeting content into tasks, create campaign briefs, produce sprint summaries, triage requests, and monitor SLA performance. They can also surface overdue work, at-risk work, and deadline risk across monday.com boards, items, owners, projects, and portfolios.
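
To make "overdue" and "at-risk" concrete, here is a minimal sketch of one way to sort board items once they have been retrieved. It does not call the connector and is not monday.com's own logic. The Item fields, the "Done" and "Stuck" status labels, the three-day risk window, the function names, and the sample data are all hypothetical.

```python
from dataclasses import dataclass
from datetime import date, timedelta


# Hypothetical item shape; real boards define their own columns.
@dataclass(frozen=True)
class Item:
    name: str
    owner: str
    status: str
    due: date


# Assumed threshold: open work due within 3 days counts as at risk.
RISK_WINDOW = timedelta(days=3)


def classify(item: Item, today: date) -> str:
    """Hypothetical rule: label an item done, overdue, at-risk, or on-track."""
    if item.status == "Done":  # assumed status label
        return "done"
    if item.due < today:
        return "overdue"
    # "Stuck" is an assumed label; such items are flagged whatever the due date.
    if item.status == "Stuck" or item.due - today <= RISK_WINDOW:
        return "at-risk"
    return "on-track"


def flag_by_owner(items: list[Item], today: date) -> dict[str, list[tuple[str, str]]]:
    """Group overdue and at-risk items by owner, keeping input order."""
    report: dict[str, list[tuple[str, str]]] = {}
    for item in items:
        label = classify(item, today)
        if label in ("overdue", "at-risk"):
            report.setdefault(item.owner, []).append((item.name, label))
    return report


# Made-up sample data for illustration only.
today = date(2025, 3, 10)
items = [
    Item("Draft brief", "Ana", "Working on it", date(2025, 3, 7)),
    Item("Approve budget", "Ben", "Stuck", date(2025, 3, 20)),
    Item("Book venue", "Ana", "Done", date(2025, 3, 1)),
    Item("Send invites", "Ben", "Working on it", date(2025, 3, 28)),
    Item("Review copy", "Ana", "Working on it", date(2025, 3, 12)),
]
report = flag_by_owner(items, today)
print(report)
```

The completed check runs first so that finished work with a past due date, such as "Book venue", is never reported as overdue.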

Tools

  • create_items_and_tasks
  • create_workflows_and_approvals
  • create_dashboards_and_portfolios
  • create_notifications_and_updates
  • create_forms_and_intake
  • get_board_and_project_status_insights
  • update_items_owners_and_status
  • create_boards_and_projects
  • get_board_items
  • list_users_and_teams
  • get_updates
  • create_update
  • list_automations
  • move_object
  • create_workspace
  • create_folder
  • list_workspaces
  • get_user_context
  • search
  • create-sequence
  • get-timeline-items
  • create-timeline-item
  • manage_agent
  • get_monday_knowledge

Only use plugins from developers you trust. Anthropic does not control which tools developers make available and cannot verify that they will work as intended or that they won’t change.

Atlassian

Auto-connect

Search, read and update Jira, Confluence, Bitbucket, Loom and other Atlassian apps with your existing Atlassian permissions.

By Atlassian

HubSpot

Auto-connect

CRM context for every answer, insight, and action

By HubSpot

Linear

Auto-connect

Manage issues, projects & team workflows in Linear

By Linear (Linear Orbit, Inc.)

ClickUp

Auto-connect

Project management & collaboration for teams & agents

By ClickUp

Google Drive

Search, read, and upload files instantly

By Google

Microsoft 365

Access SharePoint, OneDrive, Outlook, and Teams directly in Claude

By Anthropic
