monday.com

The official monday.com plugin for Claude Cowork. Manage boards, items, docs, and forms across work management, CRM, dev, service, and campaigns. Full read and write access via OAuth.

Bring your monday.com work into every Cowork conversation. Manage tasks, surface project status, collaborate on docs with live data, and build forms across work management, CRM, dev, and service, all through natural language and secured with OAuth.

How to use: ask in plain language. Try prompts like these:

  • "What's overdue on my sprint board? Show a status breakdown and flag any blockers"
  • "Create a project tracker for the product launch with groups for Planning, In Progress, Review, and Done"
  • "Add a high-priority task to the tracker, assign it to me, and move it to In Progress"
  • "Summarize this week's activity on the Product board and flag anything that's stuck"
  • "Build a request form for the design team - project name, deadline, and type of asset needed"

Other plugins

Slack

Slack AI tools for users and developers: interact with your workspace via the Slack MCP server and use skills to develop Slack apps.

Data

Write SQL, explore datasets, and generate insights faster. Build visualizations and dashboards, and turn raw data into clear stories for stakeholders.

Adobe

Brings together Adobe Creative Cloud tools for images, vectors, design, and video. Edit multiple assets at once, adapt them for different platforms, and complete multi-step creative workflows for polished results.

ZoomInfo

Search companies and contacts, enrich leads, find lookalikes, and get AI-ranked contact recommendations. Pre-built skills chain multiple ZoomInfo tools into complete B2B sales workflows.

Apollo

Prospect, enrich leads, load outreach sequences, and query sales analytics with Apollo.io through a one-click MCP server integration for Claude Code and Cowork.

Dropbox

The Dropbox plugin connects your Dropbox files directly to Claude, so you can search and organize them, save generated content, and create sharing links without switching tools. It respects your existing Dropbox permissions, and Claude works only with files you already have access to.