monday CRM

Run your monday CRM in plain language. Build a pipeline from scratch, start the day with a ranked deal briefing, spin up a forecast dashboard, audit board health, clean up messy data in bulk, and turn meeting notes into deal updates. Every skill writes its results back to monday as a real update, doc, or dashboard. Built on the official monday MCP connector.

  • Installs: 247

Other plugins

Frontend Design

Frontend design skill for UI/UX implementation

Superpowers

Core skills library for Claude Code: TDD, debugging, collaboration patterns, and proven techniques

Code Review

Automated code review for pull requests using multiple specialized agents with confidence-based scoring

Context7

Upstash Context7 MCP server for up-to-date documentation lookup. Connects to Context7's hosted remote MCP server (https://mcp.context7.com/mcp) to pull version-specific documentation and code examples directly from source repositories into your LLM context. No local Node.js or npx is required. Authenticate with Context7 when prompted.

Code Simplifier

Agent that simplifies and refines code for clarity, consistency, and maintainability while preserving functionality

Playwright

Browser automation and end-to-end testing MCP server by Microsoft. Enables Claude to interact with web pages, take screenshots, fill forms, click elements, and perform automated browser testing workflows.