Moneytree

Explore your financial data through conversation

Connect Moneytree to Claude to bring all your finances into one place, then explore them by asking questions.

- Track spending and save: See exactly where your money goes across every account, and cut back on what you don't need.

- Plan ahead with confidence: Know whether you're on track to stay financially healthy, and prepare for the milestones that matter, from marriage to kids to retirement.

- Make the most of your investments: See how your portfolio is performing, then explore how rebalancing could change your risk and return.

- Keep sight of the whole picture: Never miss the small things, like a subscription that quietly gets more expensive over time.

Tools

  • list-accounts
  • list-balances
  • list-categories
  • list-institutions
  • list-investments
  • list-transactions
  • list-unusual-transactions
  • list-utilities-insights

Only use plugins from developers you trust. Anthropic does not control which tools developers make available and cannot verify that they will work as intended or that they won’t change.

Intuit QuickBooks

Categorize bank transactions, reconcile accounts, send invoices, and run reports with QuickBooks in Claude.

Intuit Accountant Suite (Beta)

Categorize, reconcile, close, and report on QuickBooks client books. Built for accounting and bookkeeping firms.

Pennylane

Ask Claude about your Pennylane data with read-only access: invoices, bank transactions, ledger, financial statements, and VAT.

AnythingMCP

Connect Claude to SAP, weclapp, DATEV, Odoo, Etsy, Shopware, Billbee, Sendcloud, Deutsche Bahn, Telegram, Bundesbank, and 180+ business APIs, or turn any REST, SOAP, GraphQL, or SQL API into MCP tools.

Gemini

Connect AI assistants to live crypto markets, prediction markets, and your trading accounts, all through our secure, read-only plugin.

etoro

etoro. Where Our Collective Intelligence Meets Your Claude
