MongoDB

  • Installs: 8,702

Official Claude plugin for MongoDB (MCP Server + Skills). Connect to databases, explore data, manage collections, optimize queries, generate reliable code, implement best practices, develop advanced features, and more.

Google Drive

Search, read, and upload files instantly

Gmail

Draft replies, summarize threads, and search your inbox

Google Calendar

Manage your schedule and coordinate meetings effortlessly

Microsoft 365

Access SharePoint, OneDrive, Outlook, and Teams directly in Claude

Canva

Auto-connect

Search, create, autofill, and export Canva designs

Slack

Auto-connect

Send messages, create canvases, and fetch Slack data
