MongoDB Atlas

Manage MongoDB Atlas resources, and read and write cluster data

Manage MongoDB Atlas and query your data directly through Claude. Connect to any MongoDB cluster or Atlas project to run queries and aggregations, inspect schemas and indexes, and read or write documents, all through natural language.

Key features:

* Query and manage data - Run find queries, aggregations, and counts; insert, update, or delete documents; create collections and indexes.

* Manage Atlas infrastructure - Create and upgrade clusters, manage database users and IP access lists, and inspect cluster metadata across your projects and organizations.

* Optimize performance - Get index suggestions, schema recommendations, and slow query analysis from the Atlas Performance Advisor.

* Build streaming pipelines - Create, monitor, and manage Atlas Stream Processing workspaces, connections, and processors.

* Search MongoDB knowledge - Query official MongoDB documentation and expert guidance directly from the assistant knowledge base.
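To make the first feature concrete, here is a minimal sketch of the kind of aggregation pipeline that could answer a request like "total shipped order value per customer, highest first". The `$match`, `$group`, `$sum`, and `$sort` operators are standard MongoDB. The `orders` data, its field names, and the `run_pipeline` helper are hypothetical. The helper is a simplified in-memory stand-in for a cluster, not the plugin's implementation, and the pipeline Claude actually produces may differ.

```python
# Hypothetical sample documents (assumed field names and values).
orders = [
    {"customer": "ada", "status": "shipped", "total": 30},
    {"customer": "lin", "status": "shipped", "total": 25},
    {"customer": "ada", "status": "shipped", "total": 15},
    {"customer": "lin", "status": "pending", "total": 90},
]

# One possible pipeline for the request: filter, group and sum, then sort.
pipeline = [
    {"$match": {"status": "shipped"}},
    {"$group": {"_id": "$customer", "spent": {"$sum": "$total"}}},
    {"$sort": {"spent": -1}},
]


def run_pipeline(docs, stages):
    """Hypothetical stand-in: supports only equality $match, $group with
    $sum over a field, and single-field $sort."""
    for stage in stages:
        (op, spec), = stage.items()  # each stage holds exactly one operator
        if op == "$match":
            docs = [d for d in docs
                    if all(d.get(k) == v for k, v in spec.items())]
        elif op == "$group":
            key = spec["_id"].lstrip("$")  # "$customer" refers to a field
            groups = {}
            for d in docs:
                row = groups.setdefault(d[key], {"_id": d[key]})
                for name, acc in spec.items():
                    if name != "_id":
                        field = acc["$sum"].lstrip("$")
                        row[name] = row.get(name, 0) + d[field]
            docs = list(groups.values())
        elif op == "$sort":
            (field, direction), = spec.items()  # -1 means descending
            docs = sorted(docs, key=lambda d: d[field],
                          reverse=(direction == -1))
        else:
            raise ValueError(f"unsupported stage: {op}")
    return docs


result = run_pipeline(orders, pipeline)
print(result)  # [{'_id': 'ada', 'spent': 45}, {'_id': 'lin', 'spent': 25}]
```

Placing `$match` first means the pending order never reaches the `$group` stage, so it is left out of the totals.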

Tools

  • aggregate
  • aggregate-db
  • atlas-create-access-list
  • atlas-create-cluster
  • atlas-create-db-user
  • atlas-create-free-cluster
  • atlas-create-project
  • atlas-get-performance-advisor
  • atlas-inspect-access-list
  • atlas-inspect-cluster
  • atlas-list-alerts
  • atlas-list-clusters
  • atlas-list-db-users
  • atlas-list-orgs
  • atlas-list-projects
  • atlas-load-sample-dataset
  • atlas-pause-resume-cluster
  • atlas-streams-build
  • atlas-streams-discover
  • atlas-streams-manage
  • atlas-streams-teardown
  • atlas-upgrade-cluster
  • collection-indexes
  • collection-schema
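
MongoDB collections do not require a fixed schema, so describing one generally means looking at the documents themselves. The sketch below shows one simple way to do that: walk a sample and count the types seen at each field path. The `sample` data and the `infer_schema` helper are hypothetical, and it reports Python type names rather than BSON types.

```python
from collections import Counter, defaultdict

# Hypothetical sample documents (assumed field names and values).
sample = [
    {"name": "ada", "age": 36, "address": {"city": "London"}},
    {"name": "lin", "age": "41"},
]


def infer_schema(docs):
    """Hypothetical helper: map each dotted field path to its type counts."""
    seen = defaultdict(Counter)

    def walk(doc, prefix):
        for key, value in doc.items():
            path = prefix + key
            seen[path][type(value).__name__] += 1
            if isinstance(value, dict):  # descend into embedded documents
                walk(value, path + ".")

    for doc in docs:
        walk(doc, "")
    return {path: dict(types) for path, types in seen.items()}


schema = infer_schema(sample)
print(schema["age"])           # {'int': 1, 'str': 1}
print(schema["address.city"])  # {'str': 1}
```

Keeping counts, rather than just a set of types, surfaces both mixed types (`age`) and fields present in only some documents (`address.city`).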

Only use plugins from developers you trust. Anthropic does not control which tools developers make available and cannot verify that they will work as intended or that they won’t change.
