MongoDB Atlas (Managed MCP)

This plugin connects only to MongoDB Atlas clusters, through the Atlas Managed MCP Server. Sign in with your Atlas account to explore data, manage collections, optimize queries, generate reliable code that follows MongoDB best practices, and manage Atlas resources such as clusters, projects, database users, and network access. If you run a different MongoDB deployment, or want to run a local MongoDB MCP Server, install the MongoDB (Self-Managed MCP) plugin instead.

What’s included

  • mongodb: Official skill for MongoDB and Atlas. Use it before choosing a database or tech stack, including when starting an app or service or adding storage to an existing one, and before answering which MongoDB depl…
  • mongodb-atlas-stream-processing: Manages MongoDB Atlas Stream Processing (ASP) workflows. Handles workspace provisioning, data source/sink connections, processor lifecycle operations, debugging diagnostics, and tier sizing. Supports…
  • mongodb-connection: Optimizes MongoDB client connection configuration (pools, timeouts, patterns) for any supported driver language. Use this skill when working on, updating, or reviewing functions that instantiate or configur…
  • mongodb-natural-language-querying: Generates read-only MongoDB queries (find) or aggregation pipelines from natural language, using collection schema context and sample documents. Use this skill whenever the user asks to write, create,…
  • mongodb-qe-size-estimation: Estimates the storage and memory impact of encrypting fields in collections with Queryable Encryption (QE) enabled. Do NOT use for collections that use Client-Side Field Level Encryption (CSFLE) inste…
  • mongodb-query-optimizer: Helps with MongoDB query optimization and indexing. Use only when the user asks about optimization or performance: "How do I optimize this query?", "How do I index this?", "Why is this query slow?", "Can…
  • mongodb-schema-design: Covers MongoDB schema design patterns and anti-patterns. Use when designing data models, reviewing schemas, migrating from SQL, or troubleshooting performance issues caused by schema problems. Triggers on "d…
  • mongodb-search-and-ai: Covers search in MongoDB: Atlas Search (full-text), Vector Search (semantic), and Hybrid Search. Use this skill for ANY question about MongoDB search, including open-ended and explana…
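
The pool and timeout settings that mongodb-connection deals with can be set as standard connection string options, which work across driver languages. This minimal sketch builds such a string. The helper name, credentials, hostname, and option values are hypothetical, and they are not the skill's output or recommendations.

```python
from urllib.parse import quote, urlencode


def build_atlas_uri(user: str, password: str, host: str, **options: object) -> str:
    """Hypothetical helper: assemble an SRV connection string with options."""
    # Percent-encode credentials so characters like '@' and '/' do not break the URI.
    credentials = f"{quote(user, safe='')}:{quote(password, safe='')}"
    return f"mongodb+srv://{credentials}@{host}/?{urlencode(options)}"


# Assumption: placeholder credentials, host, and tuning values.
uri = build_atlas_uri(
    "app_user",
    "p@ss/word",
    "cluster0.example.mongodb.net",
    maxPoolSize=50,                 # upper bound on pooled connections per server
    serverSelectionTimeoutMS=5000,  # how long to wait for a suitable server
)
print(uri)
```

A common pattern is to create one client from this string and reuse it across the application, because each client keeps its own connection pools.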
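
To illustrate what a read-only pipeline from mongodb-natural-language-querying could look like, this sketch expresses the request "top 5 customers by spend on shipped orders" and checks it for the stages that write data, $out and $merge. The field names and the is_read_only helper are assumptions for illustration, not how the skill validates its queries.

```python
# Aggregation stages that write their results to a collection.
WRITE_STAGES = {"$out", "$merge"}


def is_read_only(pipeline: list) -> bool:
    """Hypothetical helper: True if no top-level stage writes data."""
    return not any(op in WRITE_STAGES for stage in pipeline for op in stage)


# Assumption: order documents have status, customerId, and amount fields.
top_customers = [
    {"$match": {"status": "shipped"}},
    {"$group": {"_id": "$customerId", "total": {"$sum": "$amount"}}},
    {"$sort": {"total": -1}},
    {"$limit": 5},
]

print(is_read_only(top_customers))                      # True
print(is_read_only(top_customers + [{"$out": "top"}]))  # False
```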
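
For a question like "How do I index this?", one common starting point is the Equality, Sort, Range (ESR) guideline for ordering compound index keys. This sketch applies it to a flat filter with no $and or $or. The esr_index helper, the operator list, and the field names are assumptions, and mongodb-query-optimizer may reason differently.

```python
# Assumption: a simplified set of operators treated as range conditions.
RANGE_OPS = {"$gt", "$gte", "$lt", "$lte", "$ne", "$nin"}


def esr_index(query: dict, sort: list) -> list:
    """Hypothetical helper: order index keys as equality, then sort, then range."""
    equality, ranges = [], []
    for field, condition in query.items():
        is_range = isinstance(condition, dict) and any(op in RANGE_OPS for op in condition)
        (ranges if is_range else equality).append(field)

    keys = {field: 1 for field in equality}  # dicts preserve insertion order
    for field, direction in sort:
        keys.setdefault(field, direction)    # skip fields already placed
    for field in ranges:
        keys.setdefault(field, 1)
    return list(keys.items())


# Assumption: placeholder filter and sort on an orders collection.
index = esr_index({"amount": {"$gt": 100}, "status": "shipped"}, [("createdAt", -1)])
print(index)  # [('status', 1), ('createdAt', -1), ('amount', 1)]
```

Placing the sort key before the range key lets the index return results in order instead of sorting in memory. Confirm any candidate index with explain() on real data.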
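
Hybrid Search combines full-text and semantic results into one ranking. One common way to do that is reciprocal rank fusion, sketched here in plain Python. The function name, document IDs, and the constant k = 60 are assumptions, and this is not presented as the method mongodb-search-and-ai uses.

```python
from collections import defaultdict


def reciprocal_rank_fusion(rankings: list, k: int = 60) -> list:
    """Hypothetical helper: merge ranked lists by summing 1 / (k + rank)."""
    scores = defaultdict(float)
    for ranking in rankings:
        for rank, doc_id in enumerate(ranking, start=1):
            scores[doc_id] += 1.0 / (k + rank)
    # Highest fused score first.
    return sorted(scores, key=scores.get, reverse=True)


# Assumption: placeholder result IDs, best match first.
text_hits = ["a", "b", "c"]
vector_hits = ["b", "d", "a"]
fused = reciprocal_rank_fusion([text_hits, vector_hits])
print(fused)  # ['b', 'a', 'd', 'c']
```

Fusing on rank rather than raw score avoids comparing text relevance scores with vector similarity scores, which use different scales.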
