MongoDB (Self-Managed MCP)

Connect to any MongoDB deployment (Community, Enterprise Advanced, a local dev container via the Atlas CLI, or an Atlas cluster) through a self-managed MongoDB MCP Server using your connection string. Explore data, manage collections, optimize queries, and generate reliable code that follows MongoDB best practices.
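
As a minimal sketch of how a connection string might reach a self-managed server, the snippet below builds a URI and wraps it in an MCP client configuration entry. The credentials, host, and helper names are hypothetical. The mcpServers layout, the mongodb-mcp-server package name, and the MDB_MCP_CONNECTION_STRING variable are assumptions that this page does not state, so check them against the server's documentation.

```python
import json
from urllib.parse import quote


def build_connection_string(user: str, password: str, host: str, port: int = 27017) -> str:
    """Hypothetical helper: build a standard mongodb:// URI."""
    # Reserved characters such as '@' and '/' in credentials must be percent-encoded.
    return f"mongodb://{quote(user, safe='')}:{quote(password, safe='')}@{host}:{port}/"


def build_mcp_config(connection_string: str) -> dict:
    """Hypothetical helper: describe a locally launched MCP server."""
    return {
        "mcpServers": {  # Assumption: client config layout.
            "MongoDB": {
                "command": "npx",
                "args": ["-y", "mongodb-mcp-server"],  # Assumption: package name.
                # Assumption: environment variable name read by the server.
                "env": {"MDB_MCP_CONNECTION_STRING": connection_string},
            }
        }
    }


# Hypothetical credentials for a local deployment.
uri = build_connection_string("app_user", "p@ss/word", "localhost")
config = build_mcp_config(uri)
print(json.dumps(config, indent=2))
```

Passing the URI through an environment variable rather than a command-line argument keeps the password out of the server's argument list.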

What’s included

  • MongoDB: Runs on your computer

  • mongodb-atlas-stream-processing: Manages MongoDB Atlas Stream Processing (ASP) workflows. Handles workspace provisioning, data source/sink connections, processor lifecycle operations, debugging diagnostics, and tier sizing. Supports…
  • mongodb-connection: Optimizes MongoDB client connection configuration (pools, timeouts, patterns) for any supported driver language. Use this skill when working on, updating, or reviewing functions that instantiate or configur…
  • mongodb-mcp-setup: Guides users through configuring key MongoDB MCP server options. Use this skill when a user has the MongoDB MCP server installed but hasn't configured the required environment variables, or when they a…
  • mongodb-natural-language-querying: Generates read-only MongoDB queries (find) or aggregation pipelines from natural language, using collection schema context and sample documents. Use this skill whenever the user asks to write, create,…
  • mongodb-query-optimizer: Helps with MongoDB query optimization and indexing. Use only when the user asks about optimization or performance: "How do I optimize this query?", "How do I index this?", "Why is this query slow?", "Can…
  • mongodb-schema-design: Covers MongoDB schema design patterns and anti-patterns. Use when designing data models, reviewing schemas, migrating from SQL, or troubleshooting performance issues caused by schema problems. Triggers on "d…
  • mongodb-search-and-ai: Guides MongoDB users through implementing and optimizing Atlas Search (full-text), Vector Search (semantic), and Hybrid Search solutions. Use this skill when users need to build search functionality f…
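
To make three of the skills above concrete (connection tuning, read-only querying, and indexing), here is a rough sketch of the kind of output they deal with. It is not how the skills are implemented. The helper names, the order fields, and the option values are hypothetical, and the index ordering uses the general Equality, Sort, Range (ESR) guideline, which this page does not name.

```python
from urllib.parse import urlencode

WRITE_STAGES = {"$out", "$merge"}  # Aggregation stages that write results.
RANGE_OPS = {"$gt", "$gte", "$lt", "$lte", "$ne", "$nin"}


def with_options(uri: str, **options: int) -> str:
    """Hypothetical helper: append options to a URI that already ends in '/' or has a query."""
    separator = "&" if "?" in uri else "?"
    return uri + separator + urlencode(options)


def is_read_only(pipeline: list) -> bool:
    """Hypothetical helper: True if no top-level stage writes data."""
    return all(WRITE_STAGES.isdisjoint(stage) for stage in pipeline)


def esr_index(query: dict, sort: list) -> list:
    """Hypothetical helper: order index keys as equality, then sort, then range."""
    equality, ranges = [], []
    for field, condition in query.items():
        is_range = isinstance(condition, dict) and not RANGE_OPS.isdisjoint(condition)
        (ranges if is_range else equality).append(field)
    sort_keys = [(f, d) for f, d in sort if f not in equality]
    sorted_fields = {f for f, _ in sort_keys}
    return (
        [(f, 1) for f in equality]
        + sort_keys
        + [(f, 1) for f in ranges if f not in sorted_fields]
    )


# Illustrative pool size and timeout, not recommendations.
tuned_uri = with_options(
    "mongodb://localhost:27017/", maxPoolSize=20, serverSelectionTimeoutMS=5000
)

# "Shipped orders over 100, newest first" on hypothetical fields.
query = {"status": "shipped", "total": {"$gt": 100}}
sort = [("created_at", -1)]
pipeline = [{"$match": query}, {"$sort": dict(sort)}]

print(tuned_uri)
print(is_read_only(pipeline))  # True
print(esr_index(query, sort))  # [('status', 1), ('created_at', -1), ('total', 1)]
```

Placing the sort key before the range key lets the index return documents already in order. ESR is only a starting point, so confirm any candidate index against the query's explain plan.
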

Supabase

Auto-connect

Manage databases, authentication, and storage

Cloudflare

Build websites and applications, and manage your Cloudflare account

Superpowers

Core skills library for Claude Code: TDD, debugging, collaboration patterns, and proven techniques

Playwright

Browser automation and end-to-end testing MCP server by Microsoft. Enables Claude to interact with web pages, take screenshots, fill forms, click elements, and perform automated browser testing workflows.

Lovable

Auto-connect

Build, iterate, inspect, and deploy Lovable apps

Notion

Auto-connect

Connect your Notion workspace to search, update, and power workflows across tools
