Monk

MCP server for interacting with the Monk Finance Platform

The Monk MCP server lets AI assistants connect directly to your Monk instance so you can get work done in natural language, such as checking balances, verifying collections, and more. It provides configurable tools for querying and interacting with your data, with permissions enforced by security roles.

The server maintains control through authentication, authorization, and risk mitigation features.

Tools

  • get_customer
  • get_invoice
  • get_invoice_conversation
  • list_ar_conversations
  • list_customer_balances
  • list_customers
  • list_invoices
  • list_organizations
  • get_customer_by_stripe_id
  • get_customer_activity
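
MCP clients invoke tools like these with a JSON-RPC 2.0 tools/call request. The sketch below only builds that message; it does not connect or authenticate. The build_tool_call helper is hypothetical, and the arguments are left empty, since this listing does not give the tools' input schemas.

```python
import json

# Tool names as listed for the Monk MCP server.
MONK_TOOLS = {
    "get_customer", "get_invoice", "get_invoice_conversation",
    "list_ar_conversations", "list_customer_balances", "list_customers",
    "list_invoices", "list_organizations", "get_customer_by_stripe_id",
    "get_customer_activity",
}


def build_tool_call(request_id: int, name: str, arguments: dict) -> str:
    """Hypothetical helper: serialize an MCP tools/call request as JSON."""
    if name not in MONK_TOOLS:
        raise ValueError(f"unknown tool: {name}")
    return json.dumps({
        "jsonrpc": "2.0",
        "id": request_id,  # echoed in the response so it can be matched
        "method": "tools/call",
        "params": {"name": name, "arguments": arguments},
    })


# Arguments are left empty here; fill them in from the tool's input schema.
message = build_tool_call(1, "get_invoice", {})
print(message)
```

In practice, a client would first send tools/list to learn each tool's real input schema rather than hard-coding names and arguments.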

Only use plugins from developers you trust. Anthropic does not control which tools developers make available and cannot verify that they will work as intended or that they won’t change.

Stripe

Payment processing and financial infrastructure tools

[Retiring] Intuit QuickBooks

Retiring January 2027. Send QuickBooks invoices, estimates, and payment links; get reports, bills, customers, leads, payroll, benchmarks, and loans. Move to Intuit QuickBooks to keep working in Claude.

Small Business

Pre-built small business workflows to help you run and grow your business. Supports a majority of the tools you already use. You approve every step that touches money or customers. Install and then ask Claude to help you get onboarded.

Xero

Access your Xero financials from any conversation

NetSuite

Connect Claude to NetSuite data for analysis & insights

freee

Create data drafts, register data automatically, and analyze registered data across freee products
