Monta

Operate EV charging infrastructure through the Monta API. Connects Claude to Monta's hosted MCP server so you can list sites and charge points, inspect charges and their cost breakdowns, pull charger and utilisation reports, investigate failed or stuck sessions, and manage teams, price groups, and webhooks. Requires Monta API credentials (Client ID and Client Secret) created in Monta Hub. Run /monta:setup after installing.

What’s included

  • Monta API: Connects to partner-api-mcp.monta.app

  • monta-api: Core knowledge for working with the Monta API through the Monta MCP tools. Use whenever the user asks about Monta, EV charge points, chargers, charging sessions, sites, teams, wallets, price groups, c…
  • monta-charger-troubleshooting: Find out why a Monta charge point is failing by asking Monta AI about it. Use when the user asks why a charger, charge point or charging station fails, won't charge, keeps stopping, delivers no energy…
  • monta-charging-operations: Step-by-step workflows for EV charging operators using Monta. Use when the user wants to investigate a failed, stuck, or zero-kWh charge, check why a charger is offline or in error, pull site or charg…
  • setup: Connect Claude to the Monta API and verify the connection. Use when the user installs the Monta plugin, runs /monta:setup, asks how to get Monta API credentials, or when Monta tools are missing, retur…
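
The operations skill distinguishes failed, stuck, and zero-kWh charges. Here is a minimal sketch of one way to tell them apart. The Charge record, its field names, the state strings, the triage helper, and the two-hour threshold are all hypothetical, not Monta's schema or the plugin's logic. The sample charges are made up.

```python
from dataclasses import dataclass
from datetime import datetime, timedelta, timezone


# Hypothetical record: fields and state strings are assumptions, not Monta's schema.
@dataclass(frozen=True)
class Charge:
    state: str             # assumed values: "charging", "completed", "failed"
    kwh: float             # energy delivered so far
    last_update: datetime  # last time the charge point reported progress


# Assumed threshold: an open session silent for longer than this counts as stuck.
STUCK_AFTER = timedelta(hours=2)


def triage(charge: Charge, now: datetime) -> str:
    """Hypothetical helper: label a charge for follow-up."""
    if charge.state == "failed":
        return "failed"
    if charge.state == "completed":
        # A finished session that delivered nothing is still worth investigating.
        return "zero-kWh" if charge.kwh == 0 else "ok"
    # Any other state is treated as open, so only staleness matters.
    if now - charge.last_update > STUCK_AFTER:
        return "stuck"
    return "in progress"


# Made-up sample charges, for illustration only.
now = datetime(2024, 1, 1, 12, 0, tzinfo=timezone.utc)
samples = [
    Charge("failed", 0.0, now),
    Charge("completed", 0.0, now),
    Charge("charging", 3.0, now - timedelta(hours=5)),
    Charge("charging", 3.0, now - timedelta(minutes=10)),
    Charge("completed", 18.0, now),
]
labels = [triage(c, now) for c in samples]
print(labels)  # ['failed', 'zero-kWh', 'stuck', 'in progress', 'ok']
```

Checking the explicit failure state first keeps the labels mutually exclusive, so a failed charge with no energy is counted once rather than twice.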

  • /charge-point: Deep dive on one Monta charge point (status, connectors, recent charges, statistics, and logs)
  • /charge-points: List Monta charge points with their current state, optionally filtered by site, team, or state
  • /charger-report: Pull the Monta charger report (sessions and kWh per charge point) for a team and period and summarise it
  • /charges: Show recent Monta charging sessions for a period with a summary of energy, revenue, and failures
  • /diagnose: Ask Monta AI why a charge point is failing, from its recent failed and zero-energy charges
  • /help: Show what the Monta plugin can do, grouped by area, with example prompts
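
To make the summaries above concrete, here is a minimal sketch of the kind of aggregation that /charger-report (sessions and kWh per charge point) and /charges (energy, revenue, and failures) describe. It assumes the charges for one team and period are already fetched. The field names, charge point IDs, helper functions, and sample values are hypothetical, and the plugin may compute its figures differently.

```python
from collections import defaultdict

# Made-up input: keys, IDs, and values are assumptions, not Monta's API response.
# Revenue is assumed to be in minor currency units (e.g. cents) to avoid rounding drift.
charges = [
    {"charge_point": "cp-a", "kwh": 12.5, "revenue_minor": 500, "failed": False},
    {"charge_point": "cp-a", "kwh": 7.5, "revenue_minor": 300, "failed": False},
    {"charge_point": "cp-b", "kwh": 0.0, "revenue_minor": 0, "failed": True},
    {"charge_point": "cp-b", "kwh": 20.0, "revenue_minor": 800, "failed": False},
]


def per_charge_point(rows):
    """Hypothetical helper: count sessions and sum kWh for each charge point."""
    report = defaultdict(lambda: {"sessions": 0, "kwh": 0.0})
    for row in rows:
        entry = report[row["charge_point"]]
        entry["sessions"] += 1  # failed sessions are counted too (an assumption)
        entry["kwh"] += row["kwh"]
    return dict(report)


def period_summary(rows):
    """Hypothetical helper: total energy, revenue, and failures for the period."""
    return {
        "kwh": sum(row["kwh"] for row in rows),
        "revenue_minor": sum(row["revenue_minor"] for row in rows),
        "failures": sum(1 for row in rows if row["failed"]),
    }


report = per_charge_point(charges)
summary = period_summary(charges)
print(report["cp-a"])  # {'sessions': 2, 'kwh': 20.0}
print(summary)         # {'kwh': 40.0, 'revenue_minor': 1600, 'failures': 1}
```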