Monte Carlo

Data & AI observability

The Monte Carlo MCP server gives Claude direct access to your data & AI observability platform. Query alerts, explore lineage, create monitors, and evaluate AI agent performance across your entire data stack.

Tools

  • getAlerts
  • updateAlert
  • setAlertOwner
  • createOrUpdateAlertComment
  • search
  • getTable
  • getQueriesForTable
  • getQueryData
  • getAssetLineage
  • getDownstreamBiReports
  • getMonitors
  • getAudiences
  • createValidationMonitorMac
  • createMetricMonitorMac
  • createComparisonMonitorMac
  • createCustomSqlMonitorMac
  • getUseCases
  • getUseCaseTableSummary
  • getUseCaseTables
  • createCustomDashboardWidget
  • testConnection
  • getDomains
  • getUser
  • getCurrentTime
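
MCP clients reach tools like these through JSON-RPC 2.0 messages: tools/list discovers the tools and their input schemas, and tools/call invokes one by name. The following is a minimal sketch of how those requests could be built, not Monte Carlo's client code. The tool name comes from the list above. The helpers mcp_request and call_tool are hypothetical, and the argument name and value are placeholders.

```python
import itertools
import json

# Counter that gives each request in the session a unique id.
_ids = itertools.count(1)


def mcp_request(method, params=None):
    """Hypothetical helper: serialize one JSON-RPC 2.0 request."""
    message = {"jsonrpc": "2.0", "id": next(_ids), "method": method}
    if params is not None:
        message["params"] = params
    return json.dumps(message)


def call_tool(name, arguments=None):
    """Hypothetical helper: build a tools/call request for the named tool."""
    return mcp_request("tools/call", {"name": name, "arguments": arguments or {}})


# Ask the server which tools it exposes and which inputs each one expects.
list_request = mcp_request("tools/list")

# Placeholder: replace with the arguments from the search tool's inputSchema.
search_request = call_tool("search", {"<argument_name>": "<value>"})

for request in (list_request, search_request):
    print(request)
```

The sketch only builds the messages and leaves out transport, session initialization, and authentication. The real argument names should come from the inputSchema that tools/list returns for each tool.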

Only use plugins from developers you trust. Anthropic does not control which tools developers make available and cannot verify that they will work as intended or that they won’t change.

Other plugins

Supabase

Auto-connect

Manage databases, authentication, and storage

By Supabase

Google Cloud BigQuery

BigQuery: Advanced analytical insights for agents

By Google

Notion

Auto-connect

Connect your Notion workspace to search, update, and power workflows across tools

By Notion

ElevenLabs

Manage your ElevenAgents voice agents in your chat

By ElevenLabs

Vercel

Auto-connect

Analyze, debug, and manage projects and deployments

By Vercel

monday.com

Auto-connect

monday.com project management & CRM for projects, tasks, portfolios, boards, workflows, milestones, dependencies, forms, dashboards, cross-project portfolio status, and critical paths.

By monday.com
