Month End Closer

Accruals, roll-forwards, variance commentary

What’s included

  • accrual-schedule: Build the period-end accrual schedule. For each accrual, compute the entry, cite the support, and draft the journal entry (JE). Use during month-end close; the JE is a draft for controller approval, not a posting.
  • audit-xls: Audit a spreadsheet for formula accuracy, errors, and common mistakes. Scopes to a selected range, a single sheet, or the entire model (including financial-model integrity checks like balance-sheet balance, cash…
  • roll-forward: Build a roll-forward schedule for a balance-sheet account: beginning balance plus activity less reversals equals ending balance, with each component tied to the general ledger (GL). Use for month-end close packages and a…
  • variance-commentary: Write flux commentary for every P&L and balance-sheet line over threshold, comparing the current period with the prior period and with budget, and explaining the driver from underlying activity. Use for the month-end close packa…
  • xlsx-author: Produce an .xlsx file on disk (headless) instead of driving a live Excel workbook. Intended for managed-agent sessions with no open Office app.

  • month-end-closer: Runs the month-end close for an entity (accruals, roll-forwards, and variance commentary) and stages the close package for controller sign-off. Use for period-end close; not for daily reconciliation…
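
The arithmetic behind the accrual, roll-forward, and variance steps listed above can be sketched as follows. This is a minimal illustration, not the plugin's implementation: every function, field, account name, and amount is hypothetical, and the straight-line proration, half-up rounding, and two-part threshold rule are assumptions.

```python
from dataclasses import dataclass
from decimal import Decimal, ROUND_HALF_UP


@dataclass(frozen=True)
class DraftJE:
    """Hypothetical journal-entry draft; nothing here posts to a ledger."""
    debit_account: str
    credit_account: str
    amount: Decimal
    support: str
    status: str = "draft"  # stays a draft until a controller approves it


def draft_accrual(expense, liability, total, days_incurred, days_in_term, support):
    """Draft an expense accrual. Assumption: straight-line daily proration."""
    amount = total * days_incurred / days_in_term
    # Assumption: round half-up to whole cents.
    amount = amount.quantize(Decimal("0.01"), rounding=ROUND_HALF_UP)
    return DraftJE(expense, liability, amount, support)


def roll_forward(beginning, activity, reversals, gl_ending):
    """Return (computed ending balance, unexplained difference vs the GL)."""
    ending = beginning + activity - reversals
    return ending, gl_ending - ending


def over_threshold(current, base, abs_limit, pct_limit):
    """Assumption: a change must exceed both the amount and percent limits."""
    change = abs(current - base)
    if base == 0:
        # Percent change is undefined, so only the amount limit applies.
        return change > abs_limit
    return change > abs_limit and change / abs(base) > pct_limit


def flag_variances(lines, abs_limit, pct_limit):
    """Map each line needing commentary to the comparisons it breaches."""
    flagged = {}
    for name, (current, prior, budget) in lines.items():
        breaches = [
            label
            for label, base in (("prior", prior), ("budget", budget))
            if over_threshold(current, base, abs_limit, pct_limit)
        ]
        if breaches:
            flagged[name] = breaches
    return flagged


if __name__ == "__main__":
    # Hypothetical inputs: 30 days incurred of a 90-day, 9,000.00 service term.
    je = draft_accrual("Consulting expense", "Accrued liabilities",
                       Decimal("9000.00"), 30, 90, "hypothetical contract")
    print(je.amount, je.status)  # 3000.00 draft

    ending, diff = roll_forward(Decimal("5000.00"), je.amount,
                                Decimal("4000.00"), Decimal("4000.00"))
    print(ending, diff)  # 4000.00 0.00

    # Each tuple is (current, prior period, budget).
    lines = {
        "Rent": (Decimal(12000), Decimal(12000), Decimal(12000)),
        "Travel": (Decimal(9000), Decimal(6000), Decimal(8800)),
    }
    print(flag_variances(lines, Decimal(1000), Decimal("0.10")))  # {'Travel': ['prior']}
```

`Decimal` avoids binary floating-point drift, so a nonzero difference signals a real gap against the ledger. The sketch ties out only the ending balance and only selects which lines need commentary; tying each component to the ledger and explaining each driver would require the underlying activity.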

Small Business

Pre-built workflows to help you run and grow your small business. Supports most of the tools you already use. You approve every step that touches money or customers. Install it, then ask Claude to help you get onboarded.

Stripe

Payment processing and financial infrastructure tools

Google Drive

Search, read, and upload files instantly

Microsoft 365

Access SharePoint, OneDrive, Outlook, and Teams directly in Claude

Slack

Auto-connect

Send messages, create canvases, and fetch Slack data

Notion

Auto-connect

Connect your Notion workspace to search, update, and power workflows across tools
