Moody's Credit MCP

Risk insights, analytics, and decision intelligence

Moody's Credit MCP powers AI applications and analytics workflows with the GenAI-ready data and research needed for comprehensive credit analysis.

Moody's Credit MCP provides a unified layer across the core credit data categories commonly used in risk assessment, offering financial analysis, default risk metrics, and qualitative insights. It combines comprehensive entity information (such as financials, ownership, and management) with proprietary ratings and research from Moody's Ratings and with probability of default metrics. Unstructured data, such as company filings, earnings transcripts, news, and macroeconomic trends, adds further context.

By bringing structured and unstructured credit inputs together in a single interface, Moody's Credit MCP shortens the path from data to insight. It supports more rigorous, consistent credit assessment and continuous monitoring of entities, markets, and portfolios.

Data includes:

- Global entity firmographics and identifiers

- Entity hierarchies and ownership structures

- Detailed global entity financials

- Moody's Ratings credit ratings and research

- Expected default frequency

- Economic data and research

- News and media

- Annual reports

Use Moody's Credit MCP for:

- Credit Analysis – access comprehensive credit risk data and research to assess creditworthiness and compare risk across issuers and instruments

- Risk Management – monitor credit risk through forward-looking measures and scenario analysis

- Relationship Management – quickly evaluate credit health to support informed engagement and credit structuring

- Ratings Advisory – align issuer details with ratings methodologies and peer benchmarks

- Investment Research – get data-driven assessments to evaluate relative value and risk

- Market Analysis – analyze sector trends and credit risk signals to assess broader market conditions
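
As one illustration of the Risk Management use case, here is a minimal sketch of how a forward-looking measure such as expected default frequency could drive a watchlist under a baseline and a stressed scenario. The `Exposure` record, the helper functions, the threshold, the issuer names, and all numbers are hypothetical. The flat multiplier is a deliberately simple stand-in for scenario analysis, not Moody's methodology.

```python
from dataclasses import dataclass


@dataclass(frozen=True)
class Exposure:
    """Hypothetical record; field names are not taken from Moody's schema."""
    entity: str
    edf: float  # assumed one-year expected default frequency, in [0, 1]


def stress(edf: float, multiplier: float) -> float:
    """Scale a default frequency by a flat scenario multiplier, capped at 100%."""
    return min(edf * multiplier, 1.0)


def watchlist(portfolio: list, threshold: float, multiplier: float = 1.0) -> list:
    """Return entities at or above the threshold, riskiest first."""
    flagged = [e for e in portfolio if stress(e.edf, multiplier) >= threshold]
    flagged.sort(key=lambda e: e.edf, reverse=True)
    return [e.entity for e in flagged]


# Placeholder values for illustration only, not real credit data.
portfolio = [
    Exposure("Issuer A", 0.004),
    Exposure("Issuer B", 0.015),
    Exposure("Issuer C", 0.030),
]

baseline = watchlist(portfolio, threshold=0.02)
stressed = watchlist(portfolio, threshold=0.02, multiplier=2.0)
print(baseline)  # ['Issuer C']
print(stressed)  # ['Issuer C', 'Issuer B']
```

Comparing the two lists shows which issuers look acceptable today but would breach the threshold if conditions deteriorated.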

Tools

- findEntity
- getEntityPeers
- getEntityCreditOpinionSummary
- getEntityCreditUpgradeDowngradeFactors
- getEntitySectorOutlook
- searchAllDocuments
- getEntityCountryProfile
- searchEntityEarningsCall
- getEntityRatings
- searchEntityDocuments
- getEntityCreditOpinionOutlook
- getEntitySwot
- getEntityEsg
- getEntityScorecard
- searchNews

Only use plugins from developers you trust. Anthropic does not control which tools developers make available and cannot verify that they will work as intended or that they won’t change.
