Morning Consult

Global market intelligence: brands, economy & politics

Put Morning Consult intelligence to work in the AI tools your teams already use. Ask questions across syndicated brand, audience, industry, and economic data, as well as the custom research you conduct with Morning Consult.

Get direct, on-demand answers without waiting for manual data pulls. Analyze trends, compare markets and consumer groups, and combine Morning Consult insights with the internal data available in your AI environment.

Every answer is grounded in real survey data and includes sample sizes and methodology, so your teams can make faster decisions and get more value from the data and research you already trust.

Tools

  • morningconsult_active_tenant
  • morningconsult_data
  • morningconsult_datasources
  • morningconsult_list_tenants
  • morningconsult_query
  • morningconsult_search_metrics
  • morningconsult_search_questions
  • morningconsult_set_active_tenant

Only use plugins from developers you trust. Anthropic does not control which tools developers make available and cannot verify that they will work as intended or that they won’t change.

Notion

Auto-connect

Connect your Notion workspace to search, update, and power workflows across tools

By Notion

HubSpot

Auto-connect

CRM context for every answer, insight, and action

By HubSpot

ClickUp

Auto-connect

Project management & collaboration for teams & agents

By ClickUp

Wispr Flow

Auto-connect

Your meetings, notes, and tasks from Wispr Flow, now available as native context for Claude

By Wispr Flow

Google Cloud BigQuery

BigQuery: Advanced analytical insights for agents

By Google

Gmail

Draft replies, summarize threads, and search your inbox

By Google
