Morningstar

The Morningstar plugin enables financial analysis using Morningstar's proprietary data and research through the Morningstar MCP server.

What’s included

  • datapoint-finder: Finds official Morningstar datapoint names using topic-organized buckets. Use when the user asks to find, browse, or name a datapoint, e.g. "what's the datapoint for expense ratio", "find the datapoi…
  • fund-comparison: Compares exactly two funds or ETFs using a structural-first Morningstar analysis. Starts with a Markdown structural snapshot, supports targeted follow-up analysis, and can generate a self-contained HTML…
  • fund-screener: Use when screening funds or ETFs by Morningstar category, ratings, fees, assets, returns, or risk.
  • fund-summarizer: Use when summarizing a fund or ETF with Morningstar ratings, returns, risk, holdings, fees, and caveats.
  • medalist-rating-analyzer: Analyzes a fund's Morningstar Medalist Rating using live Morningstar MCP data. Use when asked to rate, analyze, or look up a specific fund by ticker, name, or Morningstar ID, including pillar scores, r…

Small Business

Pre-built small business workflows to help you run and grow your business. Supports most of the tools you already use. You approve every step that touches money or customers. Install it, then ask Claude to help you get onboarded.

Stripe

Payment processing and financial infrastructure tools

Interactive Brokers (IBKR)

Trade, invest, analyze, and manage global markets

Era Context

Manage your personal finances using Claude

PocketSmith Complete Access

Search and categorise transactions, track your budgets, analyse spending trends, forecast your net worth and monitor your cash flow! Work with your live PocketSmith data in plain language.

Intuit Credit Karma

Credit score factors & insights
