Morningstar

Up-to-date investment and market insights

The Morningstar connector brings Morningstar’s trusted content into your AI apps and tools. It provides access to a growing library of AI-ready capabilities, including global analyst research, market analysis, and key investment data.

Tools

  • morningstar-id-lookup-tool
  • morningstar-data-tool
  • morningstar-analyst-research-tool
  • morningstar-articles-tool
  • morningstar-screener-tool
  • morningstar-fund-holdings-tool
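
A client invokes each of these tools by name. The following is a minimal sketch of such a request, assuming the connector is exposed over the Model Context Protocol (MCP), which uses JSON-RPC 2.0 messages with a `tools/call` method. The tool names come from the list above. The helper `build_tool_call` is hypothetical, and the arguments are placeholders, since the listing does not give the tools' input parameters.

```python
import json

# Tool names copied from the connector listing.
MORNINGSTAR_TOOLS = {
    "morningstar-id-lookup-tool",
    "morningstar-data-tool",
    "morningstar-analyst-research-tool",
    "morningstar-articles-tool",
    "morningstar-screener-tool",
    "morningstar-fund-holdings-tool",
}


def build_tool_call(request_id: int, tool_name: str, arguments: dict) -> str:
    """Hypothetical helper: serialize an MCP-style tools/call request."""
    # Reject names that are not in the listing to catch typos early.
    if tool_name not in MORNINGSTAR_TOOLS:
        raise ValueError(f"unknown tool: {tool_name}")
    # Assumption: the connector speaks MCP (JSON-RPC 2.0).
    return json.dumps({
        "jsonrpc": "2.0",
        "id": request_id,
        "method": "tools/call",
        "params": {"name": tool_name, "arguments": arguments},
    })


# Placeholders: replace with the tool's real argument name and value.
request = build_tool_call(
    1, "morningstar-id-lookup-tool", {"<argument name>": "<value>"}
)
print(request)
```

Under the same assumption, the real argument names would come from each tool's `inputSchema`, which an MCP server returns in response to `tools/list`.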

Only use plugins from developers you trust. Anthropic does not control which tools developers make available and cannot verify that they will work as intended or that they won’t change.
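
Because a developer can change its tools after you review them, one possible safeguard is to record a fingerprint of each tool definition and compare it later. This is a minimal sketch, assuming each definition is a JSON-serializable object with a `name` field. The helpers `fingerprint` and `diff_tools` and the sample descriptions are hypothetical.

```python
import hashlib
import json


def fingerprint(tools: list) -> dict:
    """Hypothetical helper: map each tool name to a hash of its definition."""
    # sort_keys makes the hash independent of dictionary key order.
    return {
        tool["name"]: hashlib.sha256(
            json.dumps(tool, sort_keys=True).encode("utf-8")
        ).hexdigest()
        for tool in tools
    }


def diff_tools(reviewed: dict, current: dict) -> dict:
    """Hypothetical helper: list tools that were added, removed, or changed."""
    shared = reviewed.keys() & current.keys()
    return {
        "added": sorted(current.keys() - reviewed.keys()),
        "removed": sorted(reviewed.keys() - current.keys()),
        "changed": sorted(n for n in shared if reviewed[n] != current[n]),
    }


# The descriptions below are placeholders, not real tool definitions.
reviewed = fingerprint([
    {"name": "morningstar-data-tool", "description": "placeholder v1"},
    {"name": "morningstar-articles-tool", "description": "placeholder v1"},
])
current = fingerprint([
    {"name": "morningstar-data-tool", "description": "placeholder v2"},
    {"name": "morningstar-screener-tool", "description": "placeholder v1"},
])
report = diff_tools(reviewed, current)
print(report)
```

Hashing the whole definition catches edits to a description or schema, not just new or missing names. It cannot detect a change in server-side behavior that leaves the definition untouched.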

Other plugins

PubMed

Search biomedical literature from PubMed

Firecrawl

Search and extract web data

Bigdata.com

Financial news, SEC filings, earnings call transcripts, fundamentals, sentiment, market data and stock research for AI, with every answer cited. The sources that move markets.

Moody's Credit MCP

Risk insights, analytics, and decision intelligence

Fitch Solutions

Fitch credit intelligence, inside your AI workflow

MT Newswires

Trusted real-time global financial news provider
