Morningstar Credit Analytics

Structured credit insights and analytics

Integrate Morningstar's comprehensive investment data and independent research directly into your AI workflows. Through our MCP-powered connector, clients can explore cross-asset coverage of funds, equities, and more, enhanced by forward-looking insights from our global analyst teams. Access trusted, unbiased intelligence to support investment decisions, due diligence, and portfolio strategy in one seamless experience.

Tools

  • DealSearch
  • DealDetail
  • DealLoans
  • DealBonds
  • DealTopLoansSummary
  • DealLossForecast
  • DealCommentary
  • DealNoteworthyMetrics
  • DealBreakdowns
  • DealSurveillanceDashboardUi
  • LoanSearch
  • LoanDetails
  • LoanModeUi
  • get_newsflash_for_loan
  • newsflash_search
  • explorer_filters_get
  • explorer_filter_options_get
  • explorer_search
  • Portfolios
  • PortfolioIntelligenceData
  • PortfolioIntelligenceUi
  • Morningstar-portfolio-analysis-tool
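
An MCP client reaches tools like these through JSON-RPC 2.0 messages: tools/list to discover them and tools/call to invoke one by name. The following is a minimal sketch of how those two messages could be built, assuming a session has already been initialized. Only the tool name DealSearch comes from the list above. The helper functions are hypothetical, and the arguments are left empty, since the listing does not give the tools' input schemas.

```python
import json
from itertools import count

# Each JSON-RPC request needs an id so its response can be matched to it.
_ids = count(1)


def mcp_request(method, params=None):
    """Hypothetical helper: build a JSON-RPC 2.0 request as a dict."""
    message = {"jsonrpc": "2.0", "id": next(_ids), "method": method}
    if params is not None:
        message["params"] = params
    return message


def tool_call(name, arguments):
    """Hypothetical helper: build a tools/call request for a named tool."""
    return mcp_request("tools/call", {"name": name, "arguments": arguments})


# Ask the server which tools it exposes and what input each one accepts.
list_request = mcp_request("tools/list")

# Arguments are left empty; fill them in from the tool's input schema.
search_request = tool_call("DealSearch", {})

# The messages are only printed here; sending them is left to the transport.
print(json.dumps(list_request))
print(json.dumps(search_request))
```

In practice the tools/list response carries each tool's input schema, so a client would read the real argument names from there instead of hard-coding them.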

Only use plugins from developers you trust. Anthropic does not control which tools developers make available and cannot verify that they will work as intended or that they won’t change.

Small Business

Pre-built workflows to help you run and grow your small business. Supports most of the tools you already use. You approve every step that touches money or customers. Install it, then ask Claude to help you get onboarded.

Stripe

Payment processing and financial infrastructure tools

[Retiring] Intuit QuickBooks

Retiring January 2027. Send QuickBooks invoices, estimates and payment links; get reports, bills, customers, leads, payroll, benchmarks and loans. Move to Intuit QuickBooks to keep working in Claude.

Bigdata.com

Financial news, SEC filings, earnings call transcripts, fundamentals, sentiment, market data and stock research for AI, with every answer cited. The sources that move markets.

Intuit QuickBooks

Do your QuickBooks Online bookkeeping in Claude. New to QuickBooks? Create your company right in Claude and connect your bank to get started. Categorize and match transactions, reconcile accounts, and run reports like P&L, balance sheet, cash flow, and A/R and A/P aging. Create and send invoices, estimates and payment links, and record bills, expenses and payments, always with a preview and your confirmation first. Switch between companies in one conversation.

PitchBook Premium

PitchBook data, embedded in the way you work.
