MoSPI

India's official statistics via natural language

Access India's official government statistics through natural language. This Model Context Protocol (MCP) server from the Ministry of Statistics and Programme Implementation (MoSPI), Government of India, connects AI assistants to national datasets covering GDP, inflation, employment, industrial production, higher education, health, energy, environment, trade, and more. All data comes directly from MoSPI via the eSankhyiki portal.

Tools

  • step1_know_about_mospi_api
  • step2_get_indicators
  • step3_get_metadata
  • step4_get_data
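
The step1 to step4 prefixes suggest the tools are meant to be called in order, with each result informing the next request. A minimal sketch of that flow, assuming this ordering and using MCP's JSON-RPC 2.0 tools/call request shape. The names run_workflow, send, choose_arguments, and fake_send are hypothetical, and the arguments are left empty because this page does not list each tool's parameters.

```python
import json

# Tool names as listed on this page. Calling them in numeric order is an
# assumption inferred from the step1..step4 prefixes.
TOOLS = [
    "step1_know_about_mospi_api",
    "step2_get_indicators",
    "step3_get_metadata",
    "step4_get_data",
]


def run_workflow(send, choose_arguments):
    """Hypothetical helper: call each tool in order and collect the results.

    send: delivers one JSON-RPC request to the server and returns its reply.
    choose_arguments: builds a tool's arguments from the earlier results.
    """
    results = {}
    for request_id, name in enumerate(TOOLS, start=1):
        request = {
            "jsonrpc": "2.0",
            "id": request_id,
            "method": "tools/call",
            "params": {
                "name": name,
                "arguments": choose_arguments(name, results),
            },
        }
        results[name] = send(request)
    return results


def fake_send(request):
    """Hypothetical stand-in transport: prints the request and echoes its id."""
    print(json.dumps(request))
    return {"jsonrpc": "2.0", "id": request["id"], "result": {}}


# Empty arguments are placeholders, not the server's real parameters.
results = run_workflow(fake_send, lambda name, earlier: {})
```

In practice the assistant plays the role of choose_arguments: it reads each tool's input schema from the server's tools/list response and fills in values based on the question and the earlier results.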

Only use plugins from developers you trust. Anthropic does not control which tools developers make available and cannot verify that they will work as intended or that they won’t change.

Notion

Auto-connect

Connect your Notion workspace to search, update, and power workflows across tools

Supabase

Auto-connect

Manage databases, authentication, and storage

Small Business

Pre-built workflows to help you run and grow your small business. Supports most of the tools you already use. You approve every step that touches money or customers. Install it, then ask Claude to help you get onboarded.

Airtable

Bring your structured data to Claude

Cloudflare

Build websites and applications, and manage your Cloudflare account

Lovable

Auto-connect

Build, iterate, inspect, and deploy Lovable apps
