Motherboard

Read your company's service tickets, equipment records, standard operating procedures (SOPs) and service manuals in Claude, using your existing Motherboard permissions.

Motherboard is the service knowledge platform for field service teams that maintain complex equipment and robotic fleets. This connector gives Claude read-only access to your company's Motherboard workspace, so you can ask questions about your own operation and get answers grounded in your records.

With it, Claude can:

  • look up and search service tickets, equipment, parts and assemblies
  • follow relationships, such as which parts go into an assembly and how many
  • read your company's SOPs and the exact pages of service manuals and source documents, including their page images
  • search service knowledge across all of them

Every answer can cite the exact record, SOP or document page it came from, with a link back to Motherboard.
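
To make "which parts go into an assembly and how many" concrete, here is a minimal sketch that follows assembly-to-part links and multiplies quantities along the way. The LINKS data, the part names and the total_parts helper are hypothetical and are not Motherboard's data model or tool interface. The sketch also assumes that no assembly contains itself.

```python
from collections import Counter

# Hypothetical data: each assembly maps to a list of (child, quantity) links.
# Anything that is not a key here is treated as a leaf part.
LINKS = {
    "gripper": [("finger", 2), ("motor", 1)],
    "finger": [("bolt", 3), ("pad", 1)],
}


def total_parts(item, links):
    """Hypothetical helper: count the leaf parts needed for one unit of item.

    Assumes the links are acyclic; a cycle would recurse without terminating.
    """
    children = links.get(item)
    if not children:
        # A leaf part contributes exactly one of itself.
        return Counter({item: 1})

    totals = Counter()
    for child, quantity in children:
        # Scale the child's own parts by how many copies of the child are used.
        for part, count in total_parts(child, links).items():
            totals[part] += quantity * count
    return totals


print(dict(total_parts("gripper", LINKS)))
# {'bolt': 6, 'pad': 2, 'motor': 1}
```

Quantities multiply down each path: two fingers with three bolts each give six bolts per gripper.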

The connector is strictly read-only: it cannot create, change or delete anything, take actions, or post messages. Claude sees only what you are allowed to see in Motherboard, because every request runs under your own account and role.
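
The two guarantees above (no writes, and visibility limited to your role) can be pictured as two separate checks. This is a minimal sketch assuming a simple role-per-record model; the roles, records, action names and handle_request function are hypothetical and are not Motherboard's actual permission logic.

```python
from dataclasses import dataclass


@dataclass(frozen=True)
class Record:
    """Hypothetical record, tagged with the roles allowed to see it."""
    record_id: str
    visible_to: frozenset


# Hypothetical sample data.
RECORDS = [
    Record("ticket-1", frozenset({"technician", "manager"})),
    Record("ticket-2", frozenset({"manager"})),
]

# Hypothetical allowlist: any action not named here is refused.
READ_ACTIONS = {"list"}


def handle_request(action, role, records):
    """Return the IDs of the records that the caller's role may see."""
    # Check 1: refuse anything that is not a known read action.
    if action not in READ_ACTIONS:
        raise PermissionError(f"read-only connector: {action!r} is not allowed")
    # Check 2: filter the results by the caller's own role.
    return [r.record_id for r in records if role in r.visible_to]


print(handle_request("list", "technician", RECORDS))  # ['ticket-1']
print(handle_request("list", "manager", RECORDS))     # ['ticket-1', 'ticket-2']
```

In this sketch the checks are independent: a role that can see every record still cannot write, and the same read request returns different results for different roles.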

You need a Motherboard account provided by your company. To connect, enter your company's Motherboard workspace name (the first part of your Motherboard web address) and sign in with that account. You can disconnect at any time from Settings > Connected agents in Motherboard.
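
If you are unsure which part of the address to enter, this minimal sketch shows one reading, assuming "the first part" means the first label of the hostname. The address acme.example.com and the workspace_name helper are hypothetical; check the result against your own Motherboard web address.

```python
from urllib.parse import urlsplit


def workspace_name(address):
    """Hypothetical helper: return the first hostname label of a web address.

    Assumption: the workspace name is the text before the first dot in the host.
    """
    # urlsplit only finds the host after "//", so add a scheme if it is missing.
    if "://" not in address:
        address = "https://" + address

    host = urlsplit(address).hostname  # lowercased, without port or path
    if not host or "." not in host:
        raise ValueError(f"no workspace name found in {address!r}")
    return host.split(".")[0]


# Hypothetical address, not a real Motherboard URL.
print(workspace_name("https://acme.example.com/tickets"))  # acme
```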

Tools

  • count_linked
  • describe
  • get_motherboard_guide
  • get_object
  • list_objects
  • query_ontology
  • read_cited_page
  • read_sop
  • read_source_page
  • search_objects
  • search_service_knowledge
  • traverse_link

Only use plugins from developers you trust. Anthropic does not control which tools developers make available and cannot verify that they will work as intended or that they won’t change.
