MotherDuck

Get answers from your data

Connect AI assistants to your MotherDuck data warehouse. Explore, visualize, and manage data in natural language, with no SQL skills required. Create Dives: interactive visualizations that stay up to date with your latest data and let you save and share answers with your team. The plugin works with real-world data and needs no semantic models or pre-configuration. Your AI assistant acts like a data analyst, iteratively exploring, validating, analyzing, and visualizing data to answer your questions.

Tools

  • list_databases
  • list_shares
  • list_tables
  • list_columns
  • search_catalog
  • query
  • ask_docs_question
  • query_rw
  • get_dive_guide
  • save_dive
  • read_dive
  • update_dive
  • delete_dive
  • list_dives
  • share_dive_data

Only use plugins from developers you trust. Anthropic does not control which tools developers make available and cannot verify that they will work as intended or that they won’t change.
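
One way to act on this warning, sketched under assumptions: let tools that appear to be read-only run freely and ask for approval on everything else. The read-only grouping is inferred from the tool names alone, and needs_approval is a hypothetical helper, not part of the plugin or of Claude.

```python
# Assumption: these tools only read data, judging by their names.
ASSUMED_READ_ONLY = frozenset({
    "list_databases", "list_shares", "list_tables", "list_columns",
    "search_catalog", "query", "ask_docs_question",
    "get_dive_guide", "read_dive", "list_dives",
})


def needs_approval(tool_name):
    """Hypothetical helper: True for any tool outside the allowlist."""
    return tool_name not in ASSUMED_READ_ONLY


print(needs_approval("query"))        # False
print(needs_approval("query_rw"))     # True
print(needs_approval("delete_dive"))  # True
```

Because this is an allowlist, a tool the developer adds later requires approval by default. It does not detect a change in the behavior of a tool already on the list.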

Other plugins

Google Cloud BigQuery

BigQuery: Advanced analytical insights for agents

By Google

Notion

Auto-connect

Connect your Notion workspace to search, update, and power workflows across tools

By Notion

Supabase

Auto-connect

Manage databases, authentication, and storage

By Supabase

Airtable

Bring your structured data to Claude

By Airtable

Cloudflare

Build websites and applications, and manage your Cloudflare account

By Cloudflare

Lovable

Auto-connect

Build, iterate, inspect, and deploy Lovable apps

By Lovable
