Motion Creative Analytics

Analyze your Meta ad creative & competitor ad libraries

Motion connects Claude to your Meta ad data. Analyze creative performance across campaigns: surface top performers, spot declining creatives, and understand what's working and why. Research competitor ad libraries for trends and inspiration. Access demographic breakdowns, creative transcripts, and performance reports. Motion helps marketers make faster, data-driven decisions about what to create next.

Tools

  • get_auth_context
  • get_creative_insights
  • get_demographic_breakdown
  • get_workspace_brand
  • get_workspace_competitors
  • search_brands
  • get_brand_by_domain
  • get_inspo_brand_context
  • get_inspo_creatives
  • get_creative_summary
  • get_creative_transcript
  • get_glossary_values
  • get_reports
  • submit_feedback
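
To show how a client might address one of these tools by name, here is a minimal sketch, assuming they are exposed over the Model Context Protocol (MCP), where a tool is invoked with a JSON-RPC 2.0 "tools/call" request. The MCP transport is an assumption, and MOTION_TOOLS and build_tool_call are hypothetical names. Only the tool names come from the list above; their parameters are not documented here, so the example sends no arguments.

```python
import json

# Tool names copied from the listing; the constant name is hypothetical.
MOTION_TOOLS = {
    "get_auth_context", "get_creative_insights", "get_demographic_breakdown",
    "get_workspace_brand", "get_workspace_competitors", "search_brands",
    "get_brand_by_domain", "get_inspo_brand_context", "get_inspo_creatives",
    "get_creative_summary", "get_creative_transcript", "get_glossary_values",
    "get_reports", "submit_feedback",
}


def build_tool_call(name, arguments=None, request_id=1):
    """Hypothetical helper: serialize a JSON-RPC 2.0 "tools/call" request.

    Assumption: the tools are served over MCP. Nothing is sent over the network.
    """
    # Reject names that are not in the published tool list.
    if name not in MOTION_TOOLS:
        raise ValueError(f"unknown tool: {name}")
    return json.dumps({
        "jsonrpc": "2.0",
        "id": request_id,
        "method": "tools/call",
        # Argument schemas are not given in the listing, so default to empty.
        "params": {"name": name, "arguments": arguments or {}},
    })


print(build_tool_call("get_auth_context"))
```

Under the same assumption, a client would normally read each tool's input schema from an MCP "tools/list" response rather than hard-coding names or guessing arguments.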

Only use plugins from developers you trust. Anthropic does not control which tools developers make available and cannot verify that they will work as intended or that they won’t change.

Other plugins

Canva

Search, create, autofill, and export Canva designs

By Canva

Figma

Generate diagrams and better code from Figma context

By Figma

vidIQ

Research and create for YouTube, Instagram & TikTok

By vidIQ

Metricool Social Media Management

Schedule posts, analyze, and manage social media with AI

By Metricool

Adobe

Design, combine, and edit with Adobe pro tools

By Adobe Inc.

Windsor.ai

Report on Instagram, Meta Ads, Google Ads, Google Analytics, Google Search Console, Google Business Profile, YouTube, TikTok, LinkedIn & 350+ sources, and manage ads and posts

By Windsor.ai
