Motion

Browse existing Motion chats, messages, job status, and saved exports.

Browse existing Motion chats, read their messages, check the status of existing jobs, and retrieve saved video exports with fresh download links. Videos can be created and edited only in the Motion app at https://motion.so.

Tools

  • get_chat
  • get_chat_export
  • get_motion_features
  • get_session_status
  • job_status
  • list_chat_exports
  • list_chat_messages
  • list_chats

Only use plugins from developers you trust. Anthropic does not control which tools developers make available and cannot verify that they will work as intended or that they won’t change.
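
Because a plugin's tools can change, one way to notice a change is to compare the tool names currently on offer with the eight listed on this page. The minimal sketch here assumes you can already obtain the current tool names as a list of strings. The helper diff_tools, the constant LISTED_TOOLS, and the tool name example_new_tool are hypothetical and are not part of Motion or Claude.

```python
# Hypothetical constant: the tool names published on this listing.
LISTED_TOOLS = frozenset({
    "get_chat",
    "get_chat_export",
    "get_motion_features",
    "get_session_status",
    "job_status",
    "list_chat_exports",
    "list_chat_messages",
    "list_chats",
})


def diff_tools(advertised):
    """Hypothetical helper: return (added, removed) tool names, each sorted."""
    # Assumption: `advertised` is an iterable of tool-name strings.
    current = set(advertised)
    added = sorted(current - LISTED_TOOLS)    # offered now, not on this page
    removed = sorted(LISTED_TOOLS - current)  # on this page, no longer offered
    return added, removed


# Made-up scenario: job_status disappears and a hypothetical tool appears.
sample = (LISTED_TOOLS - {"job_status"}) | {"example_new_tool"}
print(diff_tools(sample))  # (['example_new_tool'], ['job_status'])
```

This compares names only, so a tool that keeps its name but changes its behavior would go unnoticed.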

Other plugins

Canva

Auto-connect

Search, create, autofill, and export Canva designs

By Canva

Figma

Auto-connect

Generate diagrams and better code from Figma context

By Figma

vidIQ

Research and create for YouTube, Instagram & TikTok

By vidIQ

Adobe

Design, combine, and edit with Adobe pro tools

By Adobe Inc.

Miro

Access existing content and create new content on Miro boards

By Miro

HyperFrames by HeyGen

Edit videos and build motion effects, hooks, and captions with Claude

By HeyGen Technologies
