Motley
Anthropic verified
Query your business data through a semantic layer of shared metric definitions, and power reports, dashboards, and automations with live data.
- Made by Motley Stories AG
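
To illustrate the general idea of a semantic layer, here is a minimal sketch in which each metric is defined once and every consumer asks for it by name. It is not Motley's API or implementation: the `orders` table, its sample rows, the metric and dimension names, the `build_query` helper, and the use of SQLite are all hypothetical.

```python
import sqlite3

# Hypothetical shared definitions: each metric name maps to one SQL expression.
METRICS = {
    "revenue": "SUM(amount)",
    "order_count": "COUNT(*)",
}
# Hypothetical allow-list of columns that a query may group by.
DIMENSIONS = {"region"}


def build_query(metric, group_by=None):
    """Hypothetical helper: turn a metric name into SQL over the orders table."""
    expr = METRICS[metric]  # raises KeyError for an undefined metric
    if group_by is None:
        return f"SELECT {expr} FROM orders"
    if group_by not in DIMENSIONS:
        raise ValueError(f"unknown dimension: {group_by}")
    return (
        f"SELECT {group_by}, {expr} FROM orders "
        f"GROUP BY {group_by} ORDER BY {group_by}"
    )


# Made-up sample rows standing in for a live business database.
conn = sqlite3.connect(":memory:")
conn.execute("CREATE TABLE orders (region TEXT, amount INTEGER)")
conn.executemany(
    "INSERT INTO orders VALUES (?, ?)",
    [("EU", 100), ("EU", 50), ("US", 70)],
)

# A report and a dashboard both resolve "revenue" through the same definition.
report_total = conn.execute(build_query("revenue")).fetchone()[0]
dashboard_rows = conn.execute(build_query("revenue", "region")).fetchall()
print(report_total)    # 220
print(dashboard_rows)  # [('EU', 150), ('US', 70)]
```

Because both queries read the same entry in `METRICS`, changing the definition of `revenue` in one place changes it for every consumer.
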
Other plugins
Frontend Design
Anthropic verified
Frontend design skill for UI/UX implementation.
Superpowers
Anthropic verified
Core skills library for Claude Code: TDD, debugging, collaboration patterns, and proven techniques.
Code Review
Anthropic verified
Automated code review for pull requests using multiple specialized agents with confidence-based scoring.
Context7
Anthropic verified
Upstash Context7 MCP server for up-to-date documentation lookup. Connects to Context7's hosted remote MCP server (https://mcp.context7.com/mcp) to pull version-specific documentation and code examples directly from source repositories into your LLM context. No local Node.js or npx is required. Authenticate with Context7 when prompted.
Code Simplifier
Anthropic verified
Agent that simplifies and refines code for clarity, consistency, and maintainability while preserving functionality.
Playwright
Anthropic verified
Browser automation and end-to-end testing MCP server by Microsoft. Enables Claude to interact with web pages, take screenshots, fill forms, click elements, and perform automated browser testing workflows.