Motley AI

Query your business data through a semantic layer of shared metric definitions, and build dashboards, reports, and automations from live data.

Motley gives Claude a governed semantic layer over your connected business database: shared metric definitions, dimensions, and table relationships. Claude answers questions with those definitions instead of writing one-off SQL, so numbers stay consistent and you can see how each one was calculated.
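
To show the general idea, here is a minimal sketch of a semantic layer that builds SQL from shared definitions. It is not Motley's or SLayer's actual API or model format: the `METRICS`, `DIMENSIONS`, `RELATIONSHIP`, and `compile_query` names, the table schema, and the sample rows are all hypothetical, and SQLite stands in for the connected database.

```python
import sqlite3

# Hypothetical semantic model: these names are assumptions, not Motley's schema.
METRICS = {
    "revenue": "SUM(orders.amount)",
    "active_customers": "COUNT(DISTINCT orders.customer_id)",
}
DIMENSIONS = {"region": "customers.region"}
RELATIONSHIP = "orders JOIN customers ON orders.customer_id = customers.id"


def compile_query(metric, dimension):
    """Build SQL from the shared definitions; unknown names raise KeyError."""
    column = DIMENSIONS[dimension]
    return (
        f"SELECT {column}, {METRICS[metric]} FROM {RELATIONSHIP} "
        f"GROUP BY {column} ORDER BY {column}"
    )


# Made-up sample data standing in for a connected business database.
conn = sqlite3.connect(":memory:")
conn.executescript("""
CREATE TABLE customers (id INTEGER PRIMARY KEY, region TEXT);
CREATE TABLE orders (customer_id INTEGER, amount INTEGER);
INSERT INTO customers VALUES (1, 'EU'), (2, 'US'), (3, 'EU');
INSERT INTO orders VALUES (1, 100), (1, 50), (2, 70), (3, 30);
""")

sql = compile_query("revenue", "region")
rows = conn.execute(sql).fetchall()
print(sql)   # The generated SQL shows how the number was calculated.
print(rows)  # [('EU', 180), ('US', 70)]
```

Because every question about revenue resolves to the same stored expression, two people asking in different words get the same number.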

With Motley you can:

- Ask about KPIs, trends, comparisons, rankings, and breakdowns, computed from your governed definitions.

- Build documents with text, tables, and charts that run on live data and stay up to date.

- Set up and curate the semantic layer: describe tables, define metrics such as revenue or active customers, and verify them against real questions.

- Save business context once, so later analyses reuse the same definitions.
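
One way to picture the define, verify, and save steps is a check that keeps a metric only if it reproduces an answer you already trust. This is a sketch under assumptions, not how Motley implements verification: `save_if_verified`, `saved_metrics`, the `orders` table, and the rule that revenue excludes refunds are all hypothetical.

```python
import sqlite3

# Made-up sample data; the schema is an assumption for illustration.
conn = sqlite3.connect(":memory:")
conn.executescript("""
CREATE TABLE orders (customer_id INTEGER, amount INTEGER, status TEXT);
INSERT INTO orders VALUES (1, 100, 'paid'), (2, 70, 'paid'), (2, 40, 'refunded');
""")

# Hypothetical store of definitions that later analyses would reuse.
saved_metrics = {}


def save_if_verified(name, expression, expected):
    """Save a metric definition only if it matches a known answer."""
    actual = conn.execute(f"SELECT {expression} FROM orders").fetchone()[0]
    if actual != expected:
        return False
    saved_metrics[name] = expression
    return True


# Assumed business rule: revenue excludes refunded orders, so 100 + 70.
KNOWN_REVENUE = 170

draft = "SUM(amount)"  # Also counts the refunded order, giving 210.
revised = "SUM(CASE WHEN status = 'paid' THEN amount ELSE 0 END)"

draft_ok = save_if_verified("revenue", draft, KNOWN_REVENUE)
revised_ok = save_if_verified("revenue", revised, KNOWN_REVENUE)
print(draft_ok, revised_ok)  # False True
```

Checking against a known answer catches a definition that runs without error but measures the wrong thing.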

Motley reads only the data sources your organization connects. It does not change the data in your databases. Editing semantic definitions requires the editor role. A Motley account is required: connect your own database or try Motley with demo data.
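
These two limits are separate: business data is read-only, while semantic definitions are editable by one role. A minimal sketch of that split follows, assuming SQLite's `query_only` pragma as a stand-in for read-only access. The `edit_definition` helper, the `viewer` role name, and the sample data are hypothetical and do not describe how Motley enforces access.

```python
import sqlite3

# Made-up sample data standing in for a connected data source.
conn = sqlite3.connect(":memory:")
conn.executescript("""
CREATE TABLE orders (amount INTEGER);
INSERT INTO orders VALUES (100), (70);
""")
# From here on, SQLite rejects statements that would change the data.
conn.execute("PRAGMA query_only = ON")

# Hypothetical definition store, kept apart from the business data.
definitions = {"revenue": "SUM(amount)"}


def edit_definition(role, name, expression):
    """Hypothetical role check: only editors may change definitions."""
    if role != "editor":
        raise PermissionError("editing definitions requires the editor role")
    definitions[name] = expression


# Writing to the data fails regardless of role.
try:
    conn.execute("DELETE FROM orders")
    write_blocked = False
except sqlite3.OperationalError:
    write_blocked = True

# A non-editor role (the name "viewer" is an assumption) cannot edit definitions.
try:
    edit_definition("viewer", "order_count", "COUNT(*)")
    viewer_blocked = False
except PermissionError:
    viewer_blocked = True

# An editor can add a definition, and reads still work.
edit_definition("editor", "order_count", "COUNT(*)")
order_count = conn.execute(
    f"SELECT {definitions['order_count']} FROM orders"
).fetchone()[0]
print(write_blocked, viewer_blocked, order_count)  # True True 2
```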

Motley is built on SLayer, its open-source semantic engine.

Tools

- create_model
- delete
- edit_model
- get_identity
- inspect
- list_resources
- query
- report_feedback
- resolve_feedback
- save_memory
- search
- show_feedback
- show_session

Only use plugins from developers you trust. Anthropic does not control which tools developers make available and cannot verify that they will work as intended or that they won’t change.
