Movena

Connect Claude to Movena. Gym owners and staff can ask about leads, member check-ins, bookings, and their gym; members can ask about their own training. Access is read-only and requires your approval in Movena.
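
The access rules described here can be sketched as a small permission check. This is only an illustration of the stated policy, not Movena's implementation: the role and topic strings, `ALLOWED_TOPICS`, `may_answer`, and its parameters are all hypothetical names, and it assumes owners and staff share the same topics.

```python
# Hypothetical model of the stated access rules; not Movena's actual API.
STAFF_TOPICS = {"leads", "check-ins", "bookings", "gym"}
ALLOWED_TOPICS = {
    "owner": STAFF_TOPICS,   # assumption: owners and staff see the same topics
    "staff": STAFF_TOPICS,
    "member": {"training"},
}


def may_answer(role: str, topic: str, *, approved: bool,
               writes: bool = False, own_data: bool = True) -> bool:
    """Return True if a request fits the read-only, approval-gated policy."""
    # Deny anything the user has not approved, and deny every write.
    if not approved or writes:
        return False
    # Deny topics outside the role's set; unknown roles get no topics.
    if topic not in ALLOWED_TOPICS.get(role, set()):
        return False
    # Members are further limited to their own data.
    return role != "member" or own_data


print(may_answer("staff", "bookings", approved=True))  # True
print(may_answer("member", "leads", approved=True))    # False
```

Checking approval and read-only status first means those two conditions apply to every role before any topic rule is consulted.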

Other plugins

Frontend Design

Frontend design skill for UI/UX implementation

Superpowers

Core skills library for Claude Code: test-driven development (TDD), debugging, collaboration patterns, and proven techniques

Code Review

Automated code review for pull requests using multiple specialized agents with confidence-based scoring

Context7

Upstash Context7 MCP server for up-to-date documentation lookup. Connects to Context7's hosted remote MCP server (https://mcp.context7.com/mcp) to pull version-specific documentation and code examples directly from source repositories into your LLM context. No local Node.js or npx is required. Authenticate with Context7 when prompted.

Code Simplifier

Agent that simplifies and refines code for clarity, consistency, and maintainability while preserving functionality

Playwright

Browser automation and end-to-end testing MCP server by Microsoft. Lets Claude interact with web pages, take screenshots, fill forms, click elements, and run automated browser testing workflows.
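
To show why the Context7 entry needs no local Node.js or npx, here is a minimal sketch of a client configuration for a remote MCP server. Only the URL comes from the listing; the `mcpServers`, `type`, and `url` keys and the `context7` label are assumptions modeled on a Claude Code style `.mcp.json` file, and the plugin's own configuration may differ.

```python
import json

# Assumption: a .mcp.json style layout with "mcpServers", "type", and "url" keys.
config = {
    "mcpServers": {
        "context7": {  # hypothetical label for this server entry
            "type": "http",  # remote transport, so no local process is launched
            "url": "https://mcp.context7.com/mcp",
        }
    }
}

# Serialize the entry as it might appear in a config file.
config_json = json.dumps(config, indent=2)
print(config_json)
```

The entry holds a URL rather than a command to execute, so the client connects over the network. No credentials are stored in this sketch, since authentication happens when Context7 prompts for it.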