MRPeasy

Read-only access to your MRPeasy manufacturing ERP account through MRPeasy's MCP (Model Context Protocol) server: customer orders, inventory and low stock, purchase orders, manufacturing orders, bills of materials (BOMs) and routings, shipments, invoices and reports. Sign in with your MRPeasy account; you see only what your MRPeasy user rights allow.
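
The two access rules (read-only, and limited by your user rights) can be pictured with a minimal sketch. Everything in it is hypothetical and for illustration only: the `User` class, the `handle` function, the resource names and the sample records are assumptions, not MRPeasy's API or its actual permission model.

```python
from dataclasses import dataclass

# Hypothetical resource names and sample records; not real MRPeasy data.
RECORDS = {
    "customer_orders": [{"id": "CO-1"}],
    "invoices": [{"id": "INV-1"}],
}


@dataclass(frozen=True)
class User:
    """Hypothetical signed-in user and the resources they may view."""
    readable: frozenset


def handle(user, action, resource):
    """Hypothetical request handler that enforces both access rules."""
    # Rule 1: the connection is read-only, whatever rights the user holds.
    if action != "read":
        raise PermissionError("connection is read-only")
    # Rule 2: reads are limited to what the user's rights allow.
    if resource not in user.readable:
        raise PermissionError(f"no right to view {resource}")
    # Return copies so callers cannot change the stored records.
    return [dict(record) for record in RECORDS[resource]]


sales_user = User(readable=frozenset({"customer_orders"}))
orders = handle(sales_user, "read", "customer_orders")
```

In this sketch, `sales_user` can read customer orders, while reading invoices or attempting any write raises `PermissionError`.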

What’s included

  • Mrpeasy: Connects to app.mrpeasy.com

  • mrpeasy-data: Use for any question, analysis or report that draws on data from a connected MRPeasy account, including customer, manufacturing and purchase orders, inventory, low stock, shortages, costs, shipments, traceability,…

Small Business

Pre-built workflows to help you run and grow your small business. Supports most of the tools you already use. You approve every step that touches money or customers. Install it, then ask Claude to help you get started.

Notion

Auto-connect

Connect your Notion workspace to search it, update it, and power workflows across tools.

Atlassian

Auto-connect

Search, read and update Jira, Confluence, Bitbucket, Loom and other Atlassian apps with your existing Atlassian permissions.

Linear

Auto-connect

Manage issues, projects and team workflows in Linear.

ClickUp

Auto-connect

Project management and collaboration for teams and agents.

monday.com

Auto-connect

monday.com project management and CRM, covering projects, tasks, portfolios, boards, workflows, milestones, dependencies, forms, dashboards, cross-project portfolio status, and critical paths.
