MSApps Agents MD Optimizer

Audit bloated agent-instruction files (CLAUDE.md, AGENTS.md, and their variants) and rewrite them lean, or author a new one from scratch following the 200-line recipe-book principle. Detects anti-patterns like embedded API docs, negative rules, tutorials, and preemptive file preloads.
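
As a rough illustration of what such an audit might check, here is a minimal sketch that flags a file over the 200-line budget and matches lines against the four anti-patterns named above. This is not the plugin's implementation: the `audit` function, the finding labels, the regular expressions, and the sample file are all hypothetical, and simple pattern matching is an assumed stand-in for however the skill actually detects these problems.

```python
import re

MAX_LINES = 200  # line budget from the recipe-book principle

# Hypothetical heuristics (assumptions), one pattern per anti-pattern.
CHECKS = {
    # A line that starts with an HTTP verb and a path looks like pasted API docs.
    "embedded-api-doc": re.compile(
        r"^\s*(?:[-*]\s+)?`?(?:GET|POST|PUT|PATCH|DELETE)\s+/"
    ),
    # A rule phrased as a prohibition instead of the desired behavior.
    "negative-rule": re.compile(
        r"^\s*(?:[-*]\s+)?(?:never|don't|do not|avoid)\b", re.IGNORECASE
    ),
    # A heading or line that opens a step-by-step walkthrough.
    "tutorial": re.compile(
        r"^\s*(?:#+\s*)?(?:step \d+|how to|tutorial)\b", re.IGNORECASE
    ),
    # An instruction to load a file up front, whether or not the task needs it.
    "preemptive-preload": re.compile(r"\b(?:always|first) read\b", re.IGNORECASE),
}


def audit(text):
    """Return (line_number, label) findings; line 0 refers to the whole file."""
    lines = text.splitlines()
    findings = []
    if len(lines) > MAX_LINES:
        findings.append((0, "over-budget"))
    for number, line in enumerate(lines, start=1):
        for label, pattern in CHECKS.items():
            if pattern.search(line):
                findings.append((number, label))
    return findings


# Hypothetical AGENTS.md content, used only to exercise the checks.
SAMPLE = """# Project notes
- Never edit generated files.
- Always read docs/architecture.md before starting.
## Step 1: install the toolchain
GET /v1/users returns a list of users.
- Run tests with make test.
"""

if __name__ == "__main__":
    for number, label in audit(SAMPLE):
        print(number, label)
```

On the sample, lines 2 through 5 each trigger one finding, while the heading and the positively phrased test rule pass. Patterns this simple will miss cases and raise false positives, so treat the findings as candidates for review, not automatic rewrites.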

What’s included

agents-md-optimizer (Skill): Audit bloated agent-instruction files (CLAUDE.md, AGENTS.md, and their local/user-level variants) and rewrite them lean, or author a new one from scratch following the 200-line "recipe book" principle…

Other plugins

Atlassian

Auto-connect

Search, read, and update Jira, Confluence, Bitbucket, Loom, and other Atlassian apps with your existing Atlassian permissions.

Superpowers

Core skills library for Claude Code: TDD, debugging, collaboration patterns, and proven techniques

Linear

Auto-connect

Manage issues, projects & team workflows in Linear

monday.com

Auto-connect

Project management and CRM in monday.com, covering projects, tasks, portfolios, boards, workflows, milestones, dependencies, forms, dashboards, cross-project portfolio status, and critical paths.

Google Drive

Search, read, and upload files instantly

Microsoft 365

Access SharePoint, OneDrive, Outlook, and Teams directly in Claude
