MSApps Java LSP

Real-time Java code intelligence for Claude: compile errors, go-to-definition, find references, and type info via the Eclipse JDT Language Server (jdtls).
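
A language server such as jdtls exposes these features as Language Server Protocol (LSP) messages: JSON-RPC bodies preceded by a Content-Length header. The minimal sketch here shows how a client might build go-to-definition, find-references, and type-info (hover) requests. It illustrates the generic protocol and is not this plugin's implementation. The class name, helper methods, file URI, and cursor position are all hypothetical.

```java
import java.nio.charset.StandardCharsets;
import java.util.Locale;

// Hypothetical helper class, not part of the plugin or of jdtls.
final class LspRequest {

    // Builds a JSON-RPC request aimed at a zero-based line/character position.
    // Assumption: uri needs no JSON escaping; a real client would use a JSON library.
    static String atPosition(int id, String method, String uri,
                             int line, int character, String extraParams) {
        return String.format(Locale.ROOT,
            "{\"jsonrpc\":\"2.0\",\"id\":%d,\"method\":\"%s\",\"params\":{"
                + "\"textDocument\":{\"uri\":\"%s\"},"
                + "\"position\":{\"line\":%d,\"character\":%d}%s}}",
            id, method, uri, line, character, extraParams);
    }

    // Prepends the LSP header. Content-Length counts UTF-8 bytes, not chars.
    static String frame(String body) {
        int length = body.getBytes(StandardCharsets.UTF_8).length;
        return "Content-Length: " + length + "\r\n\r\n" + body;
    }

    public static void main(String[] args) {
        // Hypothetical file and cursor position.
        String uri = "file:///project/src/App.java";

        // Go-to-definition.
        System.out.println(frame(
            atPosition(1, "textDocument/definition", uri, 9, 14, "")));

        // Find references; this method also takes a context object.
        System.out.println(frame(
            atPosition(2, "textDocument/references", uri, 9, 14,
                ",\"context\":{\"includeDeclaration\":true}")));

        // Hover, which typically carries type information for the symbol.
        System.out.println(frame(
            atPosition(3, "textDocument/hover", uri, 9, 14, "")));
    }
}
```

The sketch only prints the framed messages. A real session would first complete the `initialize` handshake, and compile errors would typically arrive from the server as `textDocument/publishDiagnostics` notifications.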

  • Developer tier: Verified (verified plugins come from developers whose identity Anthropic has verified)
  • Made by: MSApps
  • Categories: Engineering, Code

What’s included

  • java-lsp: Use this skill whenever Claude needs semantic intelligence on Java source (compile errors, type info, go-to-definition, find-references, or call-graph context). Trigger on: "Java LSP", "jdtls", "Eclip…

  • java: Runs on your computer

Superpowers

Core skills library for Claude Code: TDD, debugging, collaboration patterns, and proven techniques

Supabase

Auto-connect

Manage databases, authentication, and storage

Cloudflare

Build websites and applications, and manage your Cloudflare account

Playwright

Browser automation and end-to-end testing MCP server by Microsoft. Enables Claude to interact with web pages, take screenshots, fill forms, click elements, and perform automated browser testing workflows.

Atlassian

Auto-connect

Search, read and update Jira, Confluence, Bitbucket, Loom and other Atlassian apps with your existing Atlassian permissions.

Figma

Auto-connect

Generate diagrams and better code from Figma context
