MSApps Mac Agent Hygiene

Keeps a Mac that runs Claude Code agents from filling its disk. A daily LaunchAgent and an MCP server clear regenerable caches (Xcode DerivedData, leftover plugin clones, browser-profile caches) and reap stale git worktrees that are clean and already pushed. It shows a plan first and applies it only after you confirm.
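
The worktree rule and the plan-then-confirm flow can be pictured with a minimal sketch, which is not the plugin's own code. All function names are hypothetical, and so are the definitions used here: "stale" is assumed to mean the worktree folder has not been modified for 7 days, "clean" that `git status --porcelain` prints nothing, and "already pushed" that HEAD is contained in some remote-tracking branch.

```python
import os
import subprocess
import time

MAX_AGE_DAYS = 7  # Assumption: the staleness threshold is illustrative.


def git(path, *args):
    """Run git inside `path` and return stdout; raise on a non-zero exit."""
    result = subprocess.run(["git", "-C", path, *args],
                            capture_output=True, text=True, check=True)
    return result.stdout


def parse_worktrees(porcelain):
    """Turn `git worktree list --porcelain` output into one dict per worktree."""
    trees = []
    for block in porcelain.strip().split("\n\n"):
        entry = {}
        for line in block.splitlines():
            key, _, value = line.partition(" ")
            entry[key] = value
        if entry:
            trees.append(entry)
    return trees


def is_reapable(path, run=git):
    """Hypothetical rule: stale, clean, and already pushed."""
    # Assumption: the folder's mtime is a rough proxy for last activity.
    if time.time() - os.path.getmtime(path) < MAX_AGE_DAYS * 86400:
        return False
    if run(path, "status", "--porcelain").strip():
        return False  # Uncommitted changes or untracked files.
    # Non-empty output means a remote-tracking branch contains HEAD.
    return bool(run(path, "branch", "-r", "--contains", "HEAD").strip())


def plan(repo, run=git):
    """Read-only step: list the worktrees that would be removed."""
    trees = parse_worktrees(run(repo, "worktree", "list", "--porcelain"))
    # Skip the first entry (the main worktree), locked ones, and missing folders.
    return [t["worktree"] for t in trees[1:]
            if "locked" not in t
            and os.path.isdir(t["worktree"])
            and is_reapable(t["worktree"], run)]


def apply(repo, paths, confirmed, run=git):
    """Destructive step: remove the planned worktrees only when confirmed."""
    if not confirmed:
        return []
    for path in paths:
        # No --force, so git refuses if the tree became dirty after planning.
        run(repo, "worktree", "remove", path)
    return list(paths)
```

Call `plan(repo)`, review the list, then pass it to `apply(repo, paths, confirmed=True)`. Note that `git status --porcelain` does not list ignored files, so ignored files inside a removed worktree are deleted along with it.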

What’s included

  • Mac Agent Hygiene: Runs on your computer

  • mac-agent-hygiene: This skill should be used when the user asks to "clean up the Mac", "the disk is full", "free disk space", "why is my Mac full", "stale worktrees", "remove old worktrees", "install the hygiene agent",…

  • /hygiene-status: Disk hygiene snapshot for this Mac (free space, caches, stale worktrees, LaunchAgent state)
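
A snapshot like the one /hygiene-status describes might be gathered as in this read-only sketch, which is not the command's actual implementation. It covers free space, cache size, and a simple LaunchAgent check, and leaves out the worktree scan. The function names, the cache list, and the plist name `com.example.hygiene.plist` are assumptions.

```python
import os
import shutil
from pathlib import Path

# Assumption: only Xcode's default DerivedData location is measured here.
CACHE_DIRS = ["Library/Developer/Xcode/DerivedData"]
# Hypothetical plist name; the plugin's real label may differ.
AGENT_PLIST = "Library/LaunchAgents/com.example.hygiene.plist"


def dir_size(path):
    """Sum file sizes under `path`; a missing folder counts as 0 bytes."""
    total = 0
    for root, _dirs, files in os.walk(path):
        for name in files:
            try:
                # lstat measures a symlink itself, not the file it points to.
                total += os.lstat(os.path.join(root, name)).st_size
            except OSError:
                pass  # The file vanished or is unreadable; skip it.
    return total


def snapshot(home):
    """Collect a read-only disk hygiene summary for one home folder."""
    home = Path(home)
    return {
        "free_bytes": shutil.disk_usage(home).free,
        "cache_bytes": {d: dir_size(home / d) for d in CACHE_DIRS},
        "agent_installed": (home / AGENT_PLIST).is_file(),
    }
```

Call it as `snapshot(Path.home())`. The plist check shows only that the agent file exists; whether the job is actually loaded would need a separate `launchctl` query.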

Supabase

Auto-connect

Manage databases, authentication, and storage

Vercel

Auto-connect

Analyze, debug, and manage projects and deployments

Cloudflare

Build websites and applications, and manage your Cloudflare account

Netlify

Create, deploy, manage, and secure websites on Netlify

Superpowers

Core skills library for Claude Code: TDD, debugging, collaboration patterns, and proven techniques

Playwright

Browser automation and end-to-end testing MCP server by Microsoft. Enables Claude to interact with web pages, take screenshots, fill forms, click elements, and perform automated browser testing workflows.
