MSApps Python LSP

Real-time Python code intelligence for Claude: type errors, go-to-definition, find references, and hover information via the Pyright language server.
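
As a rough illustration of what these features act on, here is a minimal sketch of a file that runs without complaint but disagrees with its own annotations. The function and variable names are hypothetical, and it assumes Python 3.9+ and Pyright with type checking enabled.

```python
# Hypothetical example file; the names are for illustration only.


def total_length(words: list[str]) -> int:
    """Return the combined length of all strings in `words`."""
    return sum(len(word) for word in words)


# Type error: the parameter is annotated list[str], but a tuple is passed.
# Python does not enforce annotations at runtime, so the call still works;
# a static checker such as Pyright should flag the argument.
count = total_length(("lsp", "pyright"))

print(count)  # prints 10
```

On a file like this, hovering over count would be expected to show int, go-to-definition on the call would jump to the def line, and find references on total_length would list the call site.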

  • Developer tier: Verified (verified plugins come from developers whose identity Anthropic has verified)
  • Made by: MSApps
  • Categories: Engineering, Code

What’s included

  • python-lsp: Use this skill whenever Claude needs semantic intelligence on Python source: type errors, import resolution, go-to-definition, find-references, or hover type information. Trigger on: "Python LSP", "p…

  • python: Runs on your computer
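
Hover, go-to-definition, and find-references each correspond to a standard Language Server Protocol (LSP) request. The sketch below builds those messages and frames them as a client would before sending them to a language server. It follows the general LSP message format and is not this plugin's own code; the helper names, file URI, and cursor position are hypothetical.

```python
import json


def frame(message: dict) -> bytes:
    """Hypothetical helper: prefix a JSON-RPC message with the LSP header."""
    body = json.dumps(message).encode("utf-8")
    # Content-Length counts bytes of the encoded body, not characters.
    header = f"Content-Length: {len(body)}\r\n\r\n".encode("ascii")
    return header + body


def position_request(request_id, method, uri, line, character, **extra):
    """Hypothetical helper: build a request about one cursor position."""
    params = {
        "textDocument": {"uri": uri},
        # LSP positions are zero-based for both line and character.
        "position": {"line": line, "character": character},
        **extra,
    }
    return {"jsonrpc": "2.0", "id": request_id, "method": method, "params": params}


# Assumption: a made-up file URI and cursor position.
URI = "file:///project/example.py"

hover = position_request(1, "textDocument/hover", URI, 10, 4)
definition = position_request(2, "textDocument/definition", URI, 10, 4)
# The references request also takes a context field.
references = position_request(
    3, "textDocument/references", URI, 10, 4,
    context={"includeDeclaration": True},
)

# Byte strings ready to be written to the server's input stream.
frames = [frame(message) for message in (hover, definition, references)]
```

A real session would first send an initialize request and open the file with textDocument/didOpen. Type errors commonly travel in the other direction, as textDocument/publishDiagnostics notifications from the server.
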

Other plugins

Superpowers

Core skills library for Claude Code: TDD, debugging, collaboration patterns, and proven techniques

Supabase

Auto-connect

Manage databases, authentication, and storage

Cloudflare

Build websites and applications, and manage your Cloudflare account

Playwright

Browser automation and end-to-end testing MCP server by Microsoft. Enables Claude to interact with web pages, take screenshots, fill forms, click elements, and perform automated browser testing workflows.

Atlassian

Auto-connect

Search, read and update Jira, Confluence, Bitbucket, Loom and other Atlassian apps with your existing Atlassian permissions.

Figma

Auto-connect

Generate diagrams and better code from Figma context
