MSCI Connector

Data you can build on

Entitlement-based access to MSCI's proprietary data and analytics, spanning index, portfolio risk, sustainability, climate and private assets research.

Tools

  • calculate_metrics
  • get_index_dashboard
  • list_index_methodologies
  • search_index_methodology
  • search_index_methodology_stack
  • search_index_indexes
  • search_index_datapoints
  • fetch_index_data
  • search_index_securities
  • fetch_index_timeseries
  • get_pa_help
  • get_pci_user_profiles
  • get_pci_analysis_context
  • get_pci_measure_detail
  • get_tpm_logins
  • get_tpm_context
  • get_tpm_transparency_analysis
  • get_rai_catalog
  • get_rai_metadata
  • get_rai_results
  • get_rai_reference_docs
  • read_at_instruction_guidance
  • get_at_server_info
  • get_at_server_auth
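
To show how these tool names might be used, here is a minimal sketch of a request that invokes one of them. It assumes the connector is exposed over the Model Context Protocol (MCP), where a tool is invoked with a JSON-RPC 2.0 "tools/call" request. The helper build_tool_call and the set LISTED_TOOLS are hypothetical. This page does not document any tool's parameters, so the empty arguments object is only a placeholder.

```python
import json

# A subset of the tool names listed above, used as a local allowlist.
LISTED_TOOLS = {
    "search_index_indexes",
    "fetch_index_data",
    "get_pa_help",
    "get_rai_catalog",
}


def build_tool_call(name, arguments, request_id=1):
    """Hypothetical helper: build a JSON-RPC 2.0 tools/call request.

    Assumption: the connector speaks MCP. Nothing is sent over the network.
    """
    if name not in LISTED_TOOLS:
        raise ValueError(f"tool is not in the allowlist: {name}")
    return {
        "jsonrpc": "2.0",
        "id": request_id,
        "method": "tools/call",
        "params": {"name": name, "arguments": arguments},
    }


# Placeholder arguments: the real input schema is not given on this page.
request = build_tool_call("get_pa_help", {})
print(json.dumps(request))
```

Under the same MCP assumption, the arguments each tool accepts would come from the input schema the server returns for "tools/list".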

Only use plugins from developers you trust. Anthropic does not control which tools developers make available and cannot verify that they will work as intended or that they won’t change.
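
Because the available tools can change, one way to notice a change is to compare a reviewed snapshot of the tool definitions with the current ones. The sketch below assumes each definition is a dictionary with a "name" key. The helper diff_tools, the placeholder descriptions and the name hypothetical_new_tool are all invented for illustration and are not MSCI's actual definitions.

```python
def diff_tools(reviewed, current):
    """Hypothetical helper: report tools added, removed or changed.

    Assumption: each tool definition is a dict with a unique "name" key.
    """
    old = {tool["name"]: tool for tool in reviewed}
    new = {tool["name"]: tool for tool in current}
    return {
        "added": sorted(new.keys() - old.keys()),
        "removed": sorted(old.keys() - new.keys()),
        # Same name in both snapshots, but some other field differs.
        "changed": sorted(n for n in old.keys() & new.keys() if old[n] != new[n]),
    }


# Placeholder data: the descriptions and hypothetical_new_tool are made up.
reviewed = [
    {"name": "fetch_index_data", "description": "placeholder v1"},
    {"name": "get_pa_help", "description": "placeholder v1"},
]
current = [
    {"name": "fetch_index_data", "description": "placeholder v2"},
    {"name": "hypothetical_new_tool", "description": "placeholder v1"},
]

report = diff_tools(reviewed, current)
print(report)
```

This check only catches changes to the published definitions; a tool whose behavior changes behind an unchanged definition would not be flagged.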

Other plugins

Intuit QuickBooks

Categorize bank transactions, reconcile accounts, send invoices, and run reports with QuickBooks in Claude.

By Intuit QuickBooks

Intuit Accountant Suite

Beta

Categorize, reconcile, close and report on QuickBooks client books. Built for accounting and bookkeeping firms.

By Intuit QuickBooks

Bigdata.com

Financial news, SEC filings, earnings call transcripts, fundamentals, sentiment, market data and stock research for AI, with every answer cited. The sources that move markets.

By RavenPack

PitchBook Premium

PitchBook data, embedded in the way you work.

By PitchBook

Pennylane

Ask Claude about your Pennylane data (read-only): invoices, bank transactions, ledger, financial statements and VAT.

By Pennylane

AnythingMCP

Connect Claude to SAP, weclapp, DATEV, Odoo, Etsy, Shopware, Billbee, Sendcloud, Deutsche Bahn, Telegram, Bundesbank and 180+ business APIs, or turn any REST, SOAP, GraphQL or SQL API into MCP tools.

By helpcode.ai
