MT Newswires

Trusted real-time global financial news provider

MT Newswires' MCP server delivers real-time, low-latency financial news covering equities, fixed income, commodities, FX, and macroeconomics. The news is structured and machine-readable, so it integrates into AI, trading, and analytics systems as scalable, reliable, event-driven intelligence. It comes from MT Newswires' global newsroom, which is trusted by leading banks, brokerages, and data providers.

Tools

  • fetch_news_by_security
  • fetch_news_batch
  • search_news
  • search_news_by_metacode
  • list_metacodes
  • format_news
  • onboarding
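
As a rough illustration of how a client might reach these tools, the sketch below builds the JSON-RPC 2.0 messages that MCP uses to discover tools (tools/list) and invoke one (tools/call). Only the tool names come from this listing. The helpers rpc and call_tool are hypothetical; the real argument names would come from the input schemas the server returns. Transport, authentication, and the MCP initialization handshake are left out.

```python
import json
from itertools import count

# Tool names as they appear in this listing.
TOOLS = {
    "fetch_news_by_security",
    "fetch_news_batch",
    "search_news",
    "search_news_by_metacode",
    "list_metacodes",
    "format_news",
    "onboarding",
}

# Each JSON-RPC request needs its own id so responses can be matched to it.
_ids = count(1)


def rpc(method, params=None):
    """Hypothetical helper: wrap a method call in a JSON-RPC 2.0 request."""
    message = {"jsonrpc": "2.0", "id": next(_ids), "method": method}
    if params is not None:
        message["params"] = params
    return message


def call_tool(name, arguments):
    """Hypothetical helper: build a tools/call request for a listed tool."""
    if name not in TOOLS:
        raise ValueError(f"unknown tool: {name}")
    return rpc("tools/call", {"name": name, "arguments": arguments})


# Request the server's tool list, which includes each tool's input schema.
discover = rpc("tools/list")

# Fill in the arguments from the input schema that tools/list returns.
search = call_tool("search_news", {"<argument_name>": "<value>"})

print(json.dumps(discover))
print(json.dumps(search))
```

Sending tools/list first lets a client read the current schemas instead of hard-coding argument names.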

Only use plugins from developers you trust. Anthropic does not control which tools developers make available and cannot verify that they will work as intended or that they won’t change.

Intuit QuickBooks

Categorize bank transactions, reconcile accounts, send invoices, and run reports with QuickBooks in Claude.

By Intuit QuickBooks

Intuit Accountant Suite (Beta)

Categorize, reconcile, close, and report on QuickBooks client books. Built for accounting and bookkeeping firms.

By Intuit QuickBooks

Polywhaler

Whale trades, trade scores, and Smart Money rankings for Polymarket and Kalshi, so Claude can research prediction market flow for you.

By Polywhaler

Pennylane

Ask Claude about your Pennylane data with read-only access: invoices, bank transactions, ledger, financial statements, and VAT.

By Pennylane

AnythingMCP

Connect Claude to SAP, weclapp, DATEV, Odoo, Etsy, Shopware, Billbee, Sendcloud, Deutsche Bahn, Telegram, Bundesbank, and 180+ business APIs, or turn any REST, SOAP, GraphQL, or SQL API into MCP tools.

By helpcode.ai

Gemini

Connect AI assistants to live crypto markets, prediction markets, and your trading accounts, all through our secure, read-only plugin.

By Gemini Space Station, LLC
