MuleSoft

Govern, manage, and observe your entire agent ecosystem

The MuleSoft MCP server provides governed access to your entire IT landscape (APIs, agents, MCP servers, and LLMs) to accelerate production-ready AI at scale.

Key features:

Scan - Automatically surface services across AWS Bedrock, Kong, Apigee, Google Vertex, and more, without manual cataloging.

Discover - Search and browse APIs, agents, MCP servers, and LLMs in one place.

Govern - Apply and enforce policies, including PII detection, semantic routing, and token controls, across all the infrastructure you already run.

Monitor - Track traffic, cost, and performance across every service in a consolidated view.

The MuleSoft MCP server helps you scan, discover, govern, and manage your entire ecosystem of APIs, agents, MCP servers, and LLMs.

Tools

  • apply_policy_to_instance
  • check_control_scope_targets
  • check_policy_conformance
  • create_automated_policy_strategy
  • create_control
  • create_omni_gateway
  • create_scanner
  • delete_automated_policy_strategy
  • delete_governance_strategy
  • fetch_automated_policy_template
  • fetch_control_ruleset
  • fetch_cost_instance_timeseries
  • fetch_cost_instances
  • fetch_cost_optimization_recommendations
  • fetch_cost_overview
  • fetch_governance_service_report
  • fetch_governance_services
  • fetch_monitoring_drill_down
  • fetch_monitoring_instance
  • fetch_monitoring_overview
  • fetch_service_facets
  • fetch_services
  • get_business_group
  • get_mcp_server_state
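
An MCP client discovers tools with a tools/list request and invokes one with tools/call, both sent as JSON-RPC 2.0 messages. The minimal sketch below builds those messages for tools in this list and holds back each call until it is approved. The helper names are hypothetical. The transport, authentication, and MCP initialization handshake are omitted.

```python
import itertools
import json

_ids = itertools.count(1)  # each JSON-RPC request gets a unique id


def list_tools_request() -> dict:
    """Hypothetical helper: build an MCP tools/list request."""
    return {"jsonrpc": "2.0", "id": next(_ids), "method": "tools/list"}


def call_tool_request(name: str, arguments: dict, approved: bool = False) -> dict:
    """Hypothetical helper: build a tools/call request once it is approved."""
    if not approved:
        raise PermissionError(f"{name}: approval required")
    return {
        "jsonrpc": "2.0",
        "id": next(_ids),
        "method": "tools/call",
        "params": {"name": name, "arguments": arguments},
    }


listing = list_tools_request()
# Empty arguments are a placeholder; the real ones depend on the tool's schema.
call = call_tool_request("fetch_cost_overview", {}, approved=True)
print(json.dumps(listing))
print(json.dumps(call))
```

Each entry in the tools/list response includes an inputSchema describing the arguments the tool accepts, so read it rather than guessing. In this sketch, a call to delete_governance_strategy raises PermissionError unless approved=True is passed.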

Only use plugins from developers you trust. Anthropic does not control which tools developers make available and cannot verify that they will work as intended or that they won’t change.

Other plugins

Supabase

Auto-connect

Manage databases, authentication, and storage

By Supabase

Vercel

Auto-connect

Analyze, debug, and manage projects and deployments

By Vercel

Datadog

Auto-connect

Debug and resolve issues using Datadog telemetry

By Datadog

ElevenLabs

Manage your ElevenAgents voice agents from your chat

By ElevenLabs

monday.com

Auto-connect

monday.com project management & CRM for projects, tasks, portfolios, boards, workflows, milestones, dependencies, forms, dashboards, cross-project portfolio status, and critical paths.

By monday.com

Cloudflare

Build websites and applications, and manage your Cloudflare account

By Cloudflare
