Music Generator

Chord arranger: turns explicit MIDI notes into an instrumental audio file, played on the instrument you choose and saved in your MegaScenes library. It arranges the notes you supply and does not use a text-to-music model.
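
To show what rendering explicit notes (rather than a text prompt) can look like, here is a minimal sketch that turns chords given as MIDI note numbers into WAV audio. It is not MegaScenes' implementation or API. The function names, the (notes, seconds) input shape, the sample rate, the WAV format, and the sine-wave tone standing in for a real instrument are all assumptions. The pitch formula is standard equal temperament with MIDI note 69 tuned to 440 Hz.

```python
import io
import math
import wave
from array import array

SAMPLE_RATE = 44100  # Assumption: the listing does not state a sample rate.


def midi_to_hz(note: int) -> float:
    """Equal-temperament frequency, with MIDI note 69 (A4) at 440 Hz."""
    return 440.0 * 2 ** ((note - 69) / 12)


def render_chords(chords: list) -> bytes:
    """Hypothetical helper: render (notes, seconds) pairs to mono 16-bit WAV bytes."""
    samples = array("h")
    for notes, seconds in chords:
        freqs = [midi_to_hz(n) for n in notes]
        for i in range(round(seconds * SAMPLE_RATE)):
            t = i / SAMPLE_RATE
            # Assumption: a sine wave stands in for the chosen instrument.
            # Averaging keeps the mix within [-1, 1]; an empty chord is silence.
            mix = sum(math.sin(2 * math.pi * f * t) for f in freqs) / max(len(freqs), 1)
            samples.append(int(mix * 0.8 * 32767))  # scale to 80% of the 16-bit range

    buffer = io.BytesIO()
    with wave.open(buffer, "wb") as wav:
        wav.setnchannels(1)  # mono
        wav.setsampwidth(2)  # 2 bytes per sample
        wav.setframerate(SAMPLE_RATE)
        wav.writeframes(samples.tobytes())
    return buffer.getvalue()


# C major, then G major, half a second each.
progression = [([60, 64, 67], 0.5), ([55, 59, 62], 0.5)]
audio = render_chords(progression)
```

In this sketch every pitch in the output comes from the input list, so the same notes always produce the same audio.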

What’s included

  • Music Generator Megascenes: Connects to megascenes.com

  • midi-arrangement-megascenes: Use when the person wants an instrumental arrangement of supplied MIDI notes: create the finished file with MegaScenes and give them its file link.