Muumuu Domain by GMO Pepabo

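Connect to Muumuu Domain to search for available domains, check prices, and start a purchase through conversation. You complete payment yourself on the Muumuu Domain site. You can also list the domains you own and view their details; view and change nameservers; list, create, update, and delete DNS records; and view or change renewal dates and auto-renewal settings.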

Muumuu Domain is a domain registration service operated by GMO Pepabo, Inc. By connecting via a remote MCP server, users can securely integrate with external AI applications. Through conversation with AI, you can search for available domains and compare pricing, then start a purchase: the connector returns a secure checkout link that you complete yourself on muumuu-domain.com with 3-D Secure, so no card is charged from the conversation. You can also review the domains you already own with their expiration dates, check their details, view and update nameservers, turn auto-renewal on or off, and configure DNS records (create, update, delete), bringing your entire domain management workflow into your AI-powered workspace.

ムームードメインは、GMOペパボ株式会社が運営する独自ドメイン取得サービスです。リモートMCPサーバーを通じて外部AIアプリケーションと安全に接続することができます。AIとの会話を通じて、利用可能なドメインの検索と料金の比較を行い、そのまま購入手続きに進めます。購入はコネクタが決済リンクを返す方式で、3Dセキュアを含む決済はムームードメインのサイト上でお客様ご自身が完了させるため、会話の中でカードに請求が発生することはありません。保有ドメインの一覧と有効期限の確認、詳細の確認、ネームサーバーの確認と変更、自動更新設定のON/OFF、DNSレコードの設定(作成・更新・削除)など、従来は管理画面で行っていた操作をAIワークフローの中で完結させることができます。

Tools

  • create-me-dns-record
  • delete-me-dns-record
  • get-domain-purchase-status
  • get-me-domain
  • get-me-domain-nameservers
  • list-me-dns-records
  • list-me-dns-records-by-fqdn
  • list-me-domains
  • purchase-domain
  • quote-domain-purchase
  • search-domains
  • update-me-dns-record
  • update-me-domain
  • update-me-domain-nameservers

Only use plugins from developers you trust. Anthropic does not control which tools developers make available and cannot verify that they will work as intended or that they won’t change.
