Subtotal: For Shoppers

Link your retail accounts, ask about your own purchases at Walmart, Target, Amazon and more, and choose which brands receive them.

Subtotal: For Shoppers connects Claude to your purchase history from the retail accounts you link through Subtotal, such as Walmart, Target and Amazon. It also lets you control which brands receive your purchases.

What you can do:

- Link a retail account: Claude gives you a secure Subtotal Link and you sign in to the retailer yourself. Claude never sees your retailer password and can't place orders.

- Ask about your purchases in plain English: what you spent at a retailer last month, what you bought in a category, or which items were in an order.

- See your linked accounts and which brands receive purchases from each.

- Stop a brand from receiving an account's purchases, or disconnect an account. Claude asks you to confirm either action before carrying it out.
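The confirm-first behavior for the disconnect actions can be pictured as a small gate in front of the tool call. This is a minimal sketch, not how Claude or Subtotal actually implements it. It assumes, from their names alone, that `disconnect_account` and `disconnect_brand_access` are the tools that need confirmation. The `run_tool` helper, its parameters and its return values are hypothetical.

```python
from typing import Callable

# Assumption: these two tools need confirmation (inferred from their names).
NEEDS_CONFIRMATION = {"disconnect_account", "disconnect_brand_access"}


def run_tool(name: str, call: Callable[[], str], confirm: Callable[[str], bool]) -> str:
    """Hypothetical dispatcher: ask before a disconnect tool, otherwise just run it."""
    if name in NEEDS_CONFIRMATION and not confirm(f"Run {name}?"):
        return "cancelled"  # the user declined, so call() never runs
    return call()


# The lambdas stand in for a real tool call and a real yes/no prompt.
declined = run_tool("disconnect_account", lambda: "done", lambda prompt: False)
listed = run_tool("list_accounts", lambda: "done", lambda prompt: False)
print(declined, listed)  # cancelled done
```

In this sketch, tools that only read data skip the prompt, while a declined disconnect changes nothing.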

If a brand linked an account under your email, that account shows only the purchases the brand received. Items marked sensitive are never included.
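These two visibility rules combine roughly like a filter. The sketch below is an illustration only: the `Item` record, its fields, the `visible_items` function, the brand name "BrandA" and the sample items are all hypothetical, and treating the rules item by item is an assumption rather than Subtotal's actual data model.

```python
from dataclasses import dataclass
from typing import FrozenSet, List, Optional


@dataclass(frozen=True)
class Item:
    """Hypothetical purchased item; the field names are assumptions."""
    name: str
    sensitive: bool = False
    received_by: FrozenSet[str] = frozenset()  # brands that received this purchase


def visible_items(items: List[Item], linked_by_brand: Optional[str] = None) -> List[Item]:
    """Drop sensitive items; for a brand-linked account, keep only what that brand received."""
    return [
        item
        for item in items
        if not item.sensitive
        and (linked_by_brand is None or linked_by_brand in item.received_by)
    ]


# Made-up sample data.
items = [
    Item("coffee", received_by=frozenset({"BrandA"})),
    Item("paper towels"),
    Item("private item", sensitive=True),
]

self_linked = [item.name for item in visible_items(items)]
brand_linked = [item.name for item in visible_items(items, linked_by_brand="BrandA")]
print(self_linked)   # ['coffee', 'paper towels']
print(brand_linked)  # ['coffee']
```

The sensitive check applies to every account, whoever linked it, while the brand check applies only to accounts a brand linked.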

Sign in to Subtotal with your email. Alternatively, sign in with a retail account to get read-only access to that one store.
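The retail-account sign-in option can be sketched as a permission check. The `Session` class and `is_allowed` function are hypothetical names.

```python
from dataclasses import dataclass


@dataclass(frozen=True)
class Session:
    """Hypothetical session: store is the retailer used to sign in."""
    store: str


def is_allowed(session: Session, store: str, changes_data: bool) -> bool:
    # Retail-account sign-in: read-only, and only for that one store.
    return store == session.store and not changes_data


target_only = Session(store="Target")

print(is_allowed(target_only, "Target", changes_data=False))   # True
print(is_allowed(target_only, "Target", changes_data=True))    # False
print(is_allowed(target_only, "Walmart", changes_data=False))  # False
```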

Tools

- disconnect_account
- disconnect_brand_access
- get_purchases
- link_retailer_account
- list_accounts
- list_retailers

Only use plugins from developers you trust. Anthropic does not control which tools developers make available and cannot verify that they will work as intended or that they won’t change.
