MyBiils AI

Check your electricity, water, gas, mobile postpaid and broadband bills in chat. See the amount and due date, then pay on recip.to.

MyBills AI checks your household bills in India, right in the chat: electricity, water, piped gas, mobile postpaid and broadband.

Enter the bill type or the company name (like Electricity, Water, Gas or Airtel Postpaid), or attach a photo or PDF of the bill. Then pick your company from the numbered list and send the number printed on your bill.

MyBills AI fetches the bill from the company and shows the amount, the due date and the name on the bill. Search covers 300+ billers across India.

Bills you check are saved for next time. Every bill you pay stays in your history with its amount, date and time.

Nothing is paid inside Claude. When a bill is due, the reply ends with a link that opens the bill on recip.to, where you pay. The amount always comes from the company and is never typed in or changed. You sign in with your own mobile number and see only your own bills.

Tools

  • choose_option
  • clear_chat
  • open_agent
  • send_message

Only use plugins from developers you trust. Anthropic does not control which tools developers make available and cannot verify that they will work as intended or that they won’t change.

Other plugins

Wispr Flow

Auto-connect

Your meetings, notes, and tasks from Wispr Flow — now native context for Claude.

By Wispr Flow

Notion

Auto-connect

Connect your Notion workspace to search, update, and power workflows across tools.

By Notion

Atlassian

Auto-connect

Search, read and update Jira, Confluence, Bitbucket, Loom and other Atlassian apps with your existing Atlassian permissions.

By Atlassian

HubSpot

Auto-connect

CRM context for every answer, insight, and action.

By HubSpot

Linear

Auto-connect

Manage issues, projects & team workflows in Linear.

By Linear (Linear Orbit, Inc.)

Granola

Auto-connect

The AI notepad for meetings, now in Claude. Ask about your notes, transcripts and meeting context.

By Granola
