MyChatBot

Build and run an AI sales agent for your business

MyChatBot gives your business an AI sales agent that talks to customers on your website, Telegram, WhatsApp, and Instagram. It answers questions, recommends products, captures leads, and takes orders around the clock.

This connector lets you build and run that agent from your Claude chat, in plain English, without opening a dashboard.

Set it up. Point Claude at your website and it drafts the agent (name, greeting, and how it should sell), then shows you one card to approve. Nothing is created until you say so. Add a chat widget to your site, or connect Telegram, WhatsApp, and Instagram with one setup link per channel.

Teach it your business. Tell Claude your shipping rules and returns policy, and it writes the FAQ your agent quotes from. Point it at a product feed and it imports the whole catalog: indexed, searchable, and filterable by the attributes your customers actually ask about.
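
To make "indexed, searchable, and filterable" concrete, here is a minimal sketch using a simple inverted index. It is not MyChatBot's implementation: the product fields, sample items, and function names are all hypothetical.

```python
from collections import defaultdict

# Hypothetical catalog rows; the field names are assumptions, not a real feed schema.
PRODUCTS = [
    {"id": "p1", "name": "Trail running shoe", "attrs": {"color": "blue", "size": "42"}},
    {"id": "p2", "name": "Road running shoe", "attrs": {"color": "black", "size": "42"}},
    {"id": "p3", "name": "Trail backpack", "attrs": {"color": "blue"}},
]


def build_index(products):
    """Map each name word and each (attribute, value) pair to a set of product ids."""
    words, attrs = defaultdict(set), defaultdict(set)
    for product in products:
        for word in product["name"].lower().split():
            words[word].add(product["id"])
        for pair in product["attrs"].items():
            attrs[pair].add(product["id"])
    return words, attrs


def search(products, index, query="", **filters):
    """Return the ids that match every query word and every attribute filter."""
    words, attrs = index
    hits = {product["id"] for product in products}
    for word in query.lower().split():
        hits &= words.get(word, set())
    for pair in filters.items():
        hits &= attrs.get(pair, set())
    return sorted(hits)


INDEX = build_index(PRODUCTS)
print(search(PRODUCTS, INDEX, "shoe", color="blue"))  # ['p1']
```

In this sketch, a question like "do you have a shoe in blue?" becomes one search word plus one attribute filter.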

Sell, don't just answer. Turn on order taking and the agent collects what it needs (name, phone, delivery address) and records the order within the conversation instead of handing the customer to a human.
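
One common way to structure this kind of flow is slot filling: ask for the first missing detail, and record the order once nothing is missing. The sketch below assumes that approach for illustration only; the field keys, function name, and sample values are hypothetical, not MyChatBot's API.

```python
# The three details named above; the exact keys are assumptions.
REQUIRED = ("name", "phone", "delivery_address")


def next_step(draft, orders):
    """Ask for the first missing field, or record the order when all are present."""
    for field in REQUIRED:
        if not draft.get(field):
            return f"ask:{field}"
    orders.append(dict(draft))  # store a copy so later edits to the draft don't leak in
    return "recorded"


orders = []
draft = {"name": "Sam"}  # made-up sample customer
print(next_step(draft, orders))  # ask:phone
draft.update(phone="555-0100", delivery_address="1 Example St")
print(next_step(draft, orders))  # recorded
```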

Run it day to day. Ask how the shop did this week and get orders, revenue, and the channels they came from. Read any customer conversation, see your newest leads, and check what your agent has learned.
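
A weekly answer like that amounts to a date filter and a few totals. Here is a minimal sketch over made-up orders; the record fields and the summary layout are assumptions, not the actual output of get_order_stats.

```python
from collections import Counter
from datetime import date

# Made-up sample orders; amounts are in cents to avoid float rounding.
ORDERS = [
    {"day": date(2024, 1, 2), "channel": "website", "cents": 2500},
    {"day": date(2024, 1, 3), "channel": "telegram", "cents": 4000},
    {"day": date(2024, 1, 5), "channel": "website", "cents": 1500},
    {"day": date(2024, 1, 9), "channel": "whatsapp", "cents": 9900},
]


def summarize(orders, start, end):
    """Hypothetical helper: order count, revenue, and orders per channel in [start, end]."""
    window = [order for order in orders if start <= order["day"] <= end]
    return {
        "orders": len(window),
        "revenue_cents": sum(order["cents"] for order in window),
        "by_channel": dict(Counter(order["channel"] for order in window)),
    }


week = summarize(ORDERS, date(2024, 1, 1), date(2024, 1, 7))
print(week)
```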

Reach out. Send one customer a message on their channel, or launch an outreach campaign to a whole audience. Claude previews exactly who the campaign will reach and waits for your approval before anything is sent.
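
The preview-then-approve pattern can be sketched as follows. Every name here (Preview, preview, launch, the client fields) is hypothetical and does not reflect the parameters of the connector's outreach tools.

```python
from dataclasses import dataclass


@dataclass(frozen=True)
class Preview:
    """Hypothetical snapshot of a campaign: the message and its exact recipients."""
    message: str
    recipients: tuple


def preview(clients, message, matches):
    """Resolve the audience once, without sending anything."""
    chosen = tuple((c["name"], c["channel"]) for c in clients if matches(c))
    return Preview(message, chosen)


def launch(plan, approved, send):
    """Send only after approval, and only to the previewed recipients."""
    if not approved:
        return 0
    for name, channel in plan.recipients:
        send(name, channel, plan.message)
    return len(plan.recipients)


# Made-up sample clients; the field names are assumptions.
CLIENTS = [
    {"name": "Ana", "channel": "telegram", "ordered": True},
    {"name": "Ben", "channel": "whatsapp", "ordered": False},
]
sent = []
plan = preview(CLIENTS, "Thanks for your order!", lambda c: c["ordered"])
launch(plan, approved=True, send=lambda *args: sent.append(args))
```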

Improve it safely. Rehearse changes in a private test chat, and approve every change to your agent's instructions on a before/after card before a customer ever sees it.
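
A before/after review is essentially a diff plus an approval check. This minimal sketch uses Python's standard difflib as a stand-in for the card; the function names and sample instructions are hypothetical, and the real card may look quite different.

```python
import difflib


def review_card(before, after):
    """Hypothetical helper: render the proposed change as unified diff lines."""
    return list(difflib.unified_diff(
        before.splitlines(), after.splitlines(),
        fromfile="before", tofile="after", lineterm="",
    ))


def apply_change(before, after, approved):
    """Keep the live instructions unless the change was approved."""
    return after if approved else before


# Made-up sample instructions.
LIVE = "Greet the customer.\nOffer free shipping over $50."
PROPOSED = "Greet the customer.\nOffer free shipping over $75."
print("\n".join(review_card(LIVE, PROPOSED)))
```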

You need a MyChatBot account; connecting from Claude signs you in and can create one on the spot. No API keys are required.

Tools

  • build_assistant
  • create_faq_knowledge_base
  • create_product_feed_integration
  • create_products_integration
  • create_website_widget
  • disable_order_taking
  • enable_order_taking
  • get_channel_setup_link_instagram
  • get_channel_setup_link_telegram
  • get_channel_setup_link_whatsapp
  • get_chat
  • get_chat_messages
  • get_client
  • get_follow_up
  • get_integration
  • get_order_stats
  • get_usage_summary
  • immediate_outreach_create
  • immediate_outreach_preview_audience
  • immediate_outreach_update_status
  • list_assistants
  • list_channels
  • list_chats
  • list_clients

Only use plugins from developers you trust. Anthropic does not control which tools developers make available and cannot verify that they will work as intended or that they won’t change.
