MyGeotab MCP

Bring your fleet into Claude: analyze, manage, and act

Monitor vehicles, analyze trips and driver behavior, and track safety exceptions, diagnostics, maintenance, EV charging, and compliance across your MyGeotab fleet. Bring that live data into Claude, then act on it: set up zones and rules, acknowledge faults, and generate reports without leaving the conversation. Surface speeding and utilization trends, get answers to fleet questions in plain language, and turn those insights into action as part of your AI workflow.

Tools

  • Add
  • AskDataAgent
  • DecodeVins
  • DismissFaults
  • DownloadMediaFile
  • EmissionEnrollDevices
  • Get
  • GetCountOf
  • GetDashBoard
  • GetDashboardJson
  • GetDevicesInformation
  • GetEmissionComplianceDeadline
  • GetEntity
  • GetExcel
  • GetHosRuleSets
  • GetMediaUrl
  • GetPostedRoadSpeedsForDevice
  • GetReportData
  • GetReportSchedules
  • GetReportStorageFile
  • GetReportStorageFileFromCloud
  • GetReportTemplateWithoutDetails
  • GetSkill
  • ListEntities

Only use plugins from developers you trust. Anthropic does not control which tools developers make available and cannot verify that they will work as intended or that they won’t change.

Small Business

Pre-built workflows to help you run and grow your small business. Supports most of the tools you already use. You approve every step that touches money or customers. Install it, then ask Claude to help you get onboarded.

Terminal49

Track ocean shipments and containers

CargoAi

Instant air cargo rates, quotes & tracking

Operations

Optimize business operations: vendor management, process documentation, change management, capacity planning, and compliance tracking. Keep your organization running efficiently.

Plugin Management

Create, customize, and manage plugins tailored to your organization's tools and workflows. Configure MCP servers, adjust plugin behavior, and adapt templates to match how your team works.

Enterprise Search

Search across all of your company's tools in one place. Find anything across email, chat, documents, and wikis without switching between apps.
