myiDecide Builder

Build and edit interactive myiDecide presentations directly in the myiDecide Builder: script, bespoke slide design, stock video, narration, and menu wiring.

  • Developer tier: Verified (verified plugins come from developers whose identity Anthropic has verified)
  • Made by iDecide Interactive

What’s included

idecide-presentation-builder (Skill): Build or edit interactive myiDecide presentations directly in the myiDecide Builder (my.idecide.com). Runs the full intake: asks whether you are building new or editing, creates the new presentation…

Other plugins

Canva (Auto-connect)

Search, create, autofill, and export Canva designs

Figma (Auto-connect)

Generate diagrams and better code from Figma context

Frontend Design

Frontend design skill for UI/UX implementation

vidIQ

Research and create for YouTube, Instagram & TikTok

Adobe

Design, combine, and edit with Adobe pro tools

Design

Accelerate design workflows: critique, design system management, UX writing, accessibility audits, research synthesis, and dev handoff. From exploration to pixel-perfect specs.
