MYOB

Understand your MYOB business finances with Claude.

See how your business is performing, directly from your conversation. MYOB MCP (Model Context Protocol) gives you a fast, read-only view of your MYOB Business numbers, including profit and loss, sales, receivables and payables, with plain-language summaries and clear tables. Make MYOB a native part of your AI workflow.

Note: This feature is currently in beta.

Tools

  • myob_get_business_info
  • myob_get_financial_year_dates
  • myob_get_outstanding_customer_balances
  • myob_get_outstanding_payables
  • myob_get_profit_loss
  • myob_get_sales_invoice_totals
  • myob_get_standard_payment_terms
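
Claude invokes these tools on your behalf, but it can help to see what a request might look like. The following is a minimal sketch, assuming the tools are called through the standard MCP JSON-RPC 2.0 method tools/call. The tool names come from the list above. The helper build_tool_call is hypothetical, and the empty arguments object is an assumption, because this page does not list each tool's parameters.

```python
import json

# Tool names copied from the listing above.
MYOB_TOOLS = frozenset({
    "myob_get_business_info",
    "myob_get_financial_year_dates",
    "myob_get_outstanding_customer_balances",
    "myob_get_outstanding_payables",
    "myob_get_profit_loss",
    "myob_get_sales_invoice_totals",
    "myob_get_standard_payment_terms",
})


def build_tool_call(name, arguments=None, request_id=1):
    """Hypothetical helper: serialize an MCP tools/call request to JSON."""
    # Reject any name that is not one of the listed tools.
    if name not in MYOB_TOOLS:
        raise ValueError(f"unknown MYOB tool: {name}")
    return json.dumps({
        "jsonrpc": "2.0",
        "id": request_id,
        "method": "tools/call",
        # Assumption: no arguments by default; real parameters are not listed here.
        "params": {"name": name, "arguments": arguments or {}},
    })


request = build_tool_call("myob_get_business_info")
print(request)
```

The sketch only builds the message and does not send it. In MCP, a client would normally call tools/list first to get each tool's input schema, then fill in the arguments to match.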

Only use plugins from developers you trust. Anthropic does not control which tools developers make available and cannot verify that they will work as intended or that they won’t change.

Stripe

Payment processing and financial infrastructure tools

By Stripe

[Retiring] Intuit QuickBooks

Retiring January 2027. Send QuickBooks invoices, estimates and payment links; get reports, bills, customers, leads, payroll, benchmarks and loans. Move to Intuit QuickBooks to keep working in Claude.

By Intuit QuickBooks

Xero

Access your Xero financials from any conversation

By Xero Limited

NetSuite

Connect Claude to NetSuite data for analysis and insights

By Oracle NetSuite

freee

Draft data, register it automatically, and analyze registered data across freee products

By freee K.K.

Ramp

Auto-connect

Analyze spend and handle expenses, bills and approvals in Ramp

By Ramp
