n8n

Access and run your n8n workflows

Talk to your n8n instance directly from Claude: create and test automations, and search and manage resources such as workflows, data tables, and projects.

Tools

  • search_workflows
  • execute_workflow
  • get_execution
  • search_executions
  • get_workflow_details
  • publish_workflow
  • unpublish_workflow
  • prepare_test_pin_data
  • test_workflow
  • list_credentials
  • search_data_tables
  • create_data_table
  • rename_data_table
  • add_data_table_column
  • delete_data_table_column
  • rename_data_table_column
  • add_data_table_rows
  • search_nodes
  • get_node_types
  • get_suggested_nodes
  • validate_workflow
  • create_workflow_from_code
  • search_projects
  • search_folders

Only use plugins from developers you trust. Anthropic does not control which tools developers make available and cannot verify that they will work as intended or that they won’t change.

Other plugins

Supabase

Auto-connect

Manage databases, authentication, and storage

By Supabase

Lovable

Auto-connect

Build, iterate, inspect, and deploy Lovable apps

By Lovable

Notion

Auto-connect

Connect your Notion workspace to search, update, and power workflows across tools

By Notion

Vercel

Auto-connect

Analyze, debug, and manage projects and deployments

By Vercel

Zapier

Automate workflows across 10k+ apps. Run one-off actions or build automations with triggers and actions for Facebook Lead Ads, Typeform, LinkedIn, Instagram, YouTube, Google Ads, Telegram, and webhooks.

By Zapier

Airtable

Bring your structured data to Claude

By Airtable
