Nansen

Crypto and blockchain analytics for tokens, wallets, and Smart Money across Ethereum, Solana, Base, Hyperliquid, and more.

Nansen brings crypto and blockchain intelligence into Claude. Ask about a token, a wallet, or what Smart Money is doing, and Claude answers with live Nansen onchain data across major chains, including Ethereum, Solana, Base, Arbitrum, BNB Chain, Hyperliquid, and Bitcoin.

What you can do:

- Look up any token: price, market cap, supply, holders, volume, liquidity, and Nansen's quantitative momentum and risk scores.

- Follow the flows: see who bought or sold a token recently, and how Smart Money, whales, exchanges, and fresh wallets are moving it.

- Screen for opportunities: discover tokens using market, flow, sector, age, and trader filters, or screen Hyperliquid perpetual futures (perps) by open interest, funding, and netflow.

- Understand wallets: view a full portfolio with DeFi and perp positions, realized and unrealized profit and loss (PnL), top counterparties, and related addresses such as first funders and deployers.

- Resolve names: find a token, entity, address label, or .eth/.sol domain before digging in.

To get started, sign in with your Nansen account. The 13 data tools are read-only and consume Nansen API credits. The three feedback tools are free and cannot trade or move funds.

Tools

  • address_counterparties
  • address_portfolio
  • address_related_addresses
  • general_search
  • smart_traders_and_funds_token_balances
  • token_current_top_holders
  • token_discovery_screener
  • token_info
  • token_ohlcv
  • token_quant_scores
  • token_recent_flows_summary
  • token_who_bought_sold
  • wallet_pnl_summary
  • get_feedback_preferences
  • get_feedback
  • submit_feedback
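
To see which calls draw on API credits, the tools above can be split into the 13 data tools and the three feedback tools. This is a minimal sketch, assuming the feedback tools are the three with "feedback" in their names. It counts calls rather than credits because the per-call cost is not given here. The tool names come from the list; the helper function and the example sequence of calls are hypothetical.

```python
TOOLS = [
    "address_counterparties",
    "address_portfolio",
    "address_related_addresses",
    "general_search",
    "smart_traders_and_funds_token_balances",
    "token_current_top_holders",
    "token_discovery_screener",
    "token_info",
    "token_ohlcv",
    "token_quant_scores",
    "token_recent_flows_summary",
    "token_who_bought_sold",
    "wallet_pnl_summary",
    "get_feedback_preferences",
    "get_feedback",
    "submit_feedback",
]

# Assumption: the free feedback tools are the ones with "feedback" in the name.
FEEDBACK_TOOLS = {name for name in TOOLS if "feedback" in name}
DATA_TOOLS = set(TOOLS) - FEEDBACK_TOOLS


def count_credit_calls(plan: list[str]) -> int:
    """Hypothetical helper: count the calls in a plan that use API credits."""
    unknown = set(plan) - set(TOOLS)
    if unknown:
        raise ValueError(f"unknown tools: {sorted(unknown)}")
    return sum(name in DATA_TOOLS for name in plan)


# Hypothetical sequence: resolve a name, look up the token, check flows, leave feedback.
plan = ["general_search", "token_info", "token_recent_flows_summary", "submit_feedback"]

print(len(DATA_TOOLS), len(FEEDBACK_TOOLS))  # 13 3
print(count_credit_calls(plan))              # 3
```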

Only use plugins from developers you trust. Anthropic does not control which tools developers make available and cannot verify that they will work as intended or that they won’t change.
