Natoma

Access all your internal tools, enterprise apps & data.

Supercharge Claude by connecting it to all your internal tools, enterprise apps, and data. From a single interface, search knowledge and take real-world actions like updating CRMs, approving PRs, and resolving IT tickets.

Tools

  • atlassianUserInfo
  • getJiraIssue
  • editJiraIssue
  • lookupJiraAccountId
  • addCommentToJiraIssue
  • list-collections
  • list-databases
  • collection-indexes
  • Collection-schema
  • find
  • insert-many
  • collection-storage-size
  • aggregate
  • Get_user
  • find_users_by_attribute
  • list_users
  • get_user_last_location
  • list_groups
  • get_group
  • list_group_users

Only use plugins from developers you trust. Anthropic does not control which tools developers make available and cannot verify that they will work as intended or that they won’t change.

Atlassian

Auto-connect

Search, read and update Jira, Confluence, Bitbucket, Loom and other Atlassian apps with your existing Atlassian permissions.

By Atlassian

HubSpot

Auto-connect

CRM context for every answer, insight, and action.

By HubSpot

Linear

Auto-connect

Manage issues, projects & team workflows in Linear.

By Linear (Linear Orbit, Inc.)

Asana

Auto-connect

Connect to Asana to coordinate tasks, projects, and goals.

By Asana

ClickUp

Auto-connect

Project management & collaboration for teams & agents.

By ClickUp

monday.com

Auto-connect

monday.com project management & CRM for projects, tasks, portfolios, boards, workflows, milestones, dependencies, forms, dashboards, cross-project portfolio status, and critical paths.

By monday.com
