Navan

Access and analyze your Navan financial and travel data

Book and manage travel. Query and analyze transactions, reimbursements, cards, receipts, policies, bookings, and more. Take action on expenses by approving them, rejecting them, or requesting more information. Do it all from within Claude.

Tools

  • company___user_getHrAttributeValues
  • company___user_getHrAttributes
  • expense___admin_getTransactionActivity
  • expense___admin_getTransactionDetails
  • expense___admin_getTransactionReceiptDownloadUrl
  • expense___admin_getTransactionReceiptOcr
  • expense___admin_listCreditLineFundInformation
  • expense___admin_listSpendAnalysisOptions
  • expense___admin_readCard
  • expense___admin_readPurchaseCard
  • expense___admin_readPurchaseCardRequest
  • expense___admin_readUser
  • expense___admin_readUserPolicy
  • expense___admin_readUsers
  • expense___admin_searchCards
  • expense___admin_searchPurchaseCardRequests
  • expense___admin_searchPurchaseCards
  • expense___admin_searchTransactions
  • expense___admin_summarizeSpend
  • expense___admin_updateTransaction
  • expense___manager_getTransactionDetails
  • expense___manager_searchTransactions
  • expense___manager_updateTransaction
  • expense___user_attachReceiptToTransaction

Only use plugins from developers you trust. Anthropic does not control which tools developers make available and cannot verify that they will work as intended or that they won’t change.

AccuWeather®

Hyper-local forecasts & alerts

SlickTrip

Search flights, hotels and seats, then get alerted the moment a price drops.

eDreams

Find flights and hotels

Mapbox

Location infrastructure for AI. Build maps, dashboards, and apps with live location data.

LetsFG | Book the best flights or hotels

Don't book before checking here: the same hotels (often 20% cheaper), every airline in the world, and real trip costs. Then we book it for you.

Tineo

Connect Tineo to Claude to review trips, flights, hotels and activities, and add or update itinerary details. Organize and share plans with friends in Tineo.
