nCino MCP

Manage and troubleshoot your nCino configuration with Claude.

The nCino MCP connects Claude to your nCino environment so administrators can work through conversation instead of clicking through the console. You can:

  • Ask which sandbox orgs you can access
  • Search nCino help documentation and known issues
  • Review release contents and package dependencies
  • Inspect configuration such as Apex classes, flows, FlexiPages, validation rules, feature flags, and system properties
  • Change feature flags or system properties in a registered sandbox

The connector exposes two tools: search discovers the underlying nCino capabilities, and execute invokes them. New capabilities therefore become available without reinstalling the connector. It authenticates with your nCino identity through OAuth 2.0 with dynamic client registration and PKCE.
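
To make the sign-in step concrete, here is a minimal sketch of what a generic OAuth client prepares for dynamic client registration (RFC 7591) and PKCE (RFC 7636). It is not nCino's implementation. The S256 challenge method is an assumption, and the endpoint URL, redirect URI, client name, client ID, and function names are hypothetical placeholders.

```python
import base64
import hashlib
import secrets
from urllib.parse import urlencode


def b64url(data: bytes) -> str:
    """Base64url-encode without padding, as PKCE requires."""
    return base64.urlsafe_b64encode(data).rstrip(b"=").decode("ascii")


def new_code_verifier() -> str:
    # 32 random bytes encode to 43 characters, the minimum verifier length.
    return b64url(secrets.token_bytes(32))


def code_challenge(verifier: str) -> str:
    # S256 method (assumed): base64url(SHA-256(verifier)).
    return b64url(hashlib.sha256(verifier.encode("ascii")).digest())


def registration_body(redirect_uri: str) -> dict:
    """JSON body a public client could POST to a registration endpoint."""
    return {
        "client_name": "example-mcp-client",  # hypothetical name
        "redirect_uris": [redirect_uri],
        "grant_types": ["authorization_code"],
        "response_types": ["code"],
        "token_endpoint_auth_method": "none",  # public client, no secret
    }


def authorization_url(endpoint: str, client_id: str, redirect_uri: str,
                      verifier: str, state: str) -> str:
    """Build the browser URL. It carries the challenge, never the verifier."""
    query = urlencode({
        "response_type": "code",
        "client_id": client_id,
        "redirect_uri": redirect_uri,
        "state": state,
        "code_challenge": code_challenge(verifier),
        "code_challenge_method": "S256",
    })
    return f"{endpoint}?{query}"


# Hypothetical values: a real client_id comes from the registration response.
verifier = new_code_verifier()
url = authorization_url(
    "https://auth.example.com/authorize",
    "example-client-id",
    "http://localhost:8080/callback",
    verifier,
    secrets.token_urlsafe(16),
)
print(url)
```

The client keeps the verifier and sends it only when it exchanges the authorization code for a token, so an intercepted code is not usable on its own.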

Configuration changes are limited to registered sandbox orgs, and the tool that runs them is annotated as destructive so your AI client can require approval first. Because the connector is built on the open Model Context Protocol, it needs no custom integration code.
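
One way a client might turn that annotation into an approval prompt is sketched here, using the readOnlyHint and destructiveHint tool annotations from the MCP specification. Here execute, which invokes the underlying capabilities, is the destructive tool; the helper names are illustrative, not taken from the connector.

```python
from typing import Callable


def needs_approval(tool: dict) -> bool:
    """Return True if the tool may make destructive changes."""
    hints = tool.get("annotations", {})
    # readOnlyHint defaults to False; a read-only tool changes nothing.
    if hints.get("readOnlyHint", False):
        return False
    # destructiveHint defaults to True, so unannotated tools are gated too.
    return hints.get("destructiveHint", True)


def guarded_call(tool: dict, run: Callable[[], str],
                 approve: Callable[[str], bool]) -> str:
    """Run the tool, asking the user first when approval is needed."""
    if needs_approval(tool) and not approve(tool["name"]):
        return "declined"
    return run()


# The tool that runs configuration changes is annotated as destructive.
execute = {"name": "execute", "annotations": {"destructiveHint": True}}

# Stand-in for a user who rejects every prompt.
def reject(name: str) -> bool:
    return False


print(guarded_call(execute, lambda: "ran", reject))  # prints "declined"
```

Annotations are hints supplied by the server, so the decision to prompt rests with the client.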

Tools

  • execute
  • search

Only use plugins from developers you trust. Anthropic does not control which tools developers make available and cannot verify that they will work as intended or that they won’t change.

Other plugins

Wispr Flow

Auto-connect

Your meetings, notes, and tasks from Wispr Flow, now available as native context for Claude.

By Wispr Flow

Notion

Auto-connect

Connect your Notion workspace to search, update, and power workflows across tools.

By Notion

Atlassian

Auto-connect

Search, read and update Jira, Confluence, Bitbucket, Loom and other Atlassian apps with your existing Atlassian permissions.

By Atlassian

HubSpot

Auto-connect

CRM context for every answer, insight, and action.

By HubSpot

Linear

Auto-connect

Manage issues, projects, and team workflows in Linear.

By Linear (Linear Orbit, Inc.)

Granola

Auto-connect

The AI notepad for meetings, now in Claude. Ask about your notes, transcripts and meeting context.

By Granola
