nCino Mortgage Admin MCP

Manage nCino Mortgage users with Claude

Manage nCino Mortgage users and org structure directly from Claude. Instead of clicking through the console, administrators can onboard loan officers and team members, add and update state licenses, assign people to branches and regions, and restructure the org through conversation.

Every action runs against your existing permissions and is written to the audit trail. Destructive actions are flagged so that Claude prompts for confirmation before running them. The plugin is built on the open Model Context Protocol (MCP), so it connects with no custom integration code, and access is secured with OAuth 2.0 and PKCE.
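
To show what PKCE adds to the OAuth 2.0 flow, here is a minimal sketch of the verifier and challenge exchange from RFC 7636. It assumes the S256 challenge method, which the listing does not name, and all function names are hypothetical. It illustrates the standard mechanism rather than nCino's own code.

```python
import base64
import hashlib
import secrets


def b64url(data: bytes) -> str:
    """Base64url-encode without '=' padding, as RFC 7636 requires."""
    return base64.urlsafe_b64encode(data).rstrip(b"=").decode("ascii")


def make_verifier() -> str:
    """Client side: 32 random bytes encode to a 43-character verifier."""
    return b64url(secrets.token_bytes(32))


def s256_challenge(verifier: str) -> str:
    """Assumption: S256 method, i.e. BASE64URL(SHA256(verifier))."""
    return b64url(hashlib.sha256(verifier.encode("ascii")).digest())


def server_accepts(verifier: str, stored_challenge: str) -> bool:
    """Server side (hypothetical): recompute the challenge and compare."""
    return secrets.compare_digest(s256_challenge(verifier), stored_challenge)


verifier = make_verifier()            # kept private by the client
challenge = s256_challenge(verifier)  # sent with the authorization request
accepted = server_accepts(verifier, challenge)  # checked at token exchange
```

Only the challenge travels with the authorization request, so an attacker who intercepts the authorization code still cannot redeem it without the verifier.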

Tools

  • ncino_mortgage_change_loan_officer_org
  • ncino_mortgage_change_team_member_org
  • ncino_mortgage_create_loan_officer
  • ncino_mortgage_create_loan_officer_state_license
  • ncino_mortgage_create_organization
  • ncino_mortgage_create_organization_state_license
  • ncino_mortgage_create_partner
  • ncino_mortgage_create_team_member
  • ncino_mortgage_demote_loan_officer
  • ncino_mortgage_disable_loan_officer
  • ncino_mortgage_disable_partner
  • ncino_mortgage_disable_team_member
  • ncino_mortgage_enable_loan_officer
  • ncino_mortgage_enable_partner
  • ncino_mortgage_enable_team_member
  • ncino_mortgage_get_job
  • ncino_mortgage_get_loan_officer
  • ncino_mortgage_get_loan_officer_state_license
  • ncino_mortgage_get_my_company
  • ncino_mortgage_get_organization
  • ncino_mortgage_get_organization_state_license
  • ncino_mortgage_get_partner
  • ncino_mortgage_get_team_member
  • ncino_mortgage_list_loan_officer_state_licenses
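
As a rough sketch of how a client could gate these tools behind a confirmation prompt, the example below builds an MCP tools/call request only after checking the tool's annotations. It uses the standard MCP readOnlyHint and destructiveHint annotations: Claude's connector review criteria require readOnlyHint: true for read-only tools and destructiveHint: true for tools that modify or delete data. The annotation values below are sample data that follow that rule, and the helper names are the example's own; the real schemas come from the server's tools/list response.

```python
from typing import Callable, Optional

# Sample annotation values; read the real ones from tools/list.
ANNOTATIONS = {
    "ncino_mortgage_get_loan_officer": {"readOnlyHint": True},
    "ncino_mortgage_disable_loan_officer": {
        "readOnlyHint": False,
        "destructiveHint": True,
    },
}


def needs_confirmation(tool: str) -> bool:
    """Read-only tools skip the prompt; otherwise use destructiveHint."""
    hints = ANNOTATIONS.get(tool, {})
    if hints.get("readOnlyHint", False):
        return False
    # MCP defaults destructiveHint to true when it is absent.
    return hints.get("destructiveHint", True)


def build_call(
    request_id: int,
    tool: str,
    arguments: dict,
    confirm: Callable[[str], bool],
) -> Optional[dict]:
    """Return a JSON-RPC tools/call request, or None if the user declines."""
    if needs_confirmation(tool) and not confirm(f"Run {tool}?"):
        return None
    return {
        "jsonrpc": "2.0",
        "id": request_id,
        "method": "tools/call",
        "params": {"name": tool, "arguments": arguments},
    }


args = {}  # fill in from the tool's input schema in tools/list


def decline(prompt: str) -> bool:
    """Stand-in for a user who rejects every prompt."""
    return False


lookup = build_call(1, "ncino_mortgage_get_loan_officer", args, decline)
disable = build_call(2, "ncino_mortgage_disable_loan_officer", args, decline)
```

In this sketch the lookup goes through without a prompt and the declined disable call is never built. A tool with no annotations is treated as destructive, so a missing flag leads to an extra prompt rather than an unconfirmed change.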

Only use plugins from developers you trust. Anthropic does not control which tools developers make available and cannot verify that they will work as intended or that they won’t change.
