nCino Mortgage LO MCP

Manage your nCino Mortgage pipeline with Claude

Manage your nCino Mortgage pipeline directly from Claude. Instead of clicking through the pipeline, loan officers can search and triage loans, view loan status and details, reassign loans, update borrowers, and check verification status through conversation.

Every action runs under your existing permissions and is written to the audit trail. Destructive actions are flagged so that Claude asks for confirmation before running them, which keeps your compliance controls intact. The connector is built on the open Model Context Protocol, needs no custom integration code, and is secured with OAuth 2.0 and PKCE.
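
You do not need to write this yourself, but a minimal sketch shows what PKCE adds to OAuth 2.0: the client keeps a random verifier secret, sends only its hash when requesting authorization, and reveals the verifier when exchanging the code for a token. The sketch assumes the standard S256 method from RFC 7636. The endpoint, client ID, redirect URI, and function names are hypothetical placeholders, not nCino values.

```python
import base64
import hashlib
import secrets
from urllib.parse import urlencode

# Hypothetical placeholders, not real nCino values.
AUTH_ENDPOINT = "https://auth.example.com/authorize"
CLIENT_ID = "example-client"
REDIRECT_URI = "https://client.example.com/callback"


def make_verifier() -> str:
    # 32 random bytes encode to 43 URL-safe characters, the RFC 7636 minimum.
    return secrets.token_urlsafe(32)


def s256_challenge(verifier: str) -> str:
    # S256 (assumed method): unpadded base64url of SHA-256(verifier).
    digest = hashlib.sha256(verifier.encode("ascii")).digest()
    return base64.urlsafe_b64encode(digest).rstrip(b"=").decode("ascii")


def authorization_url(challenge: str, state: str) -> str:
    # Only the challenge travels in the browser redirect, never the verifier.
    query = urlencode({
        "response_type": "code",
        "client_id": CLIENT_ID,
        "redirect_uri": REDIRECT_URI,
        "state": state,
        "code_challenge": challenge,
        "code_challenge_method": "S256",
    })
    return f"{AUTH_ENDPOINT}?{query}"


def verifier_matches(verifier: str, stored_challenge: str) -> bool:
    # Server-side check at token exchange, using a constant-time comparison.
    return secrets.compare_digest(s256_challenge(verifier), stored_challenge)


verifier = make_verifier()
challenge = s256_challenge(verifier)
url = authorization_url(challenge, state=secrets.token_urlsafe(16))
```

An attacker who intercepts the authorization code cannot redeem it without the verifier, which never appears in the redirect URL.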

Tools

  • ncino_mortgage_create_loan
  • ncino_mortgage_create_loan_application
  • ncino_mortgage_create_loan_borrower
  • ncino_mortgage_create_partner
  • ncino_mortgage_disable_partner
  • ncino_mortgage_enable_partner
  • ncino_mortgage_fetch_aus_history
  • ncino_mortgage_get_loan
  • ncino_mortgage_get_loan_application
  • ncino_mortgage_get_loan_borrower
  • ncino_mortgage_get_partner
  • ncino_mortgage_list_loan_applications
  • ncino_mortgage_list_loan_borrowers
  • ncino_mortgage_list_loans
  • ncino_mortgage_list_partners
  • ncino_mortgage_run_aus
  • ncino_mortgage_send_borrower_welcome_email
  • ncino_mortgage_send_partner_invite
  • ncino_mortgage_update_loan
  • ncino_mortgage_update_loan_application
  • ncino_mortgage_update_loan_borrower
  • ncino_mortgage_update_partner
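
As a rough sketch of how an MCP client could invoke tools and pause on destructive ones, the example below builds a JSON-RPC tools/call request and asks for confirmation first when needed. It reads the MCP readOnlyHint and destructiveHint annotations. The tool names, annotation values, arguments, and helper functions are placeholders, not nCino's published schema or Claude's actual logic.

```python
from typing import Any, Callable, Optional

# Placeholder tools and annotations: a real client reads these from tools/list.
ANNOTATIONS = {
    "example_get_record": {"readOnlyHint": True},
    "example_disable_record": {
        "readOnlyHint": False,
        "destructiveHint": True,
    },
}


def needs_confirmation(annotations: dict) -> bool:
    # Read-only tools run without a prompt.
    if annotations.get("readOnlyHint", False):
        return False
    # A missing destructiveHint is treated as True, the cautious default.
    return annotations.get("destructiveHint", True)


def prepare_call(
    request_id: int,
    name: str,
    arguments: dict,
    confirm: Callable[[str, dict], bool],
) -> Optional[dict[str, Any]]:
    # Returns None when the user declines, so no request is produced.
    if needs_confirmation(ANNOTATIONS.get(name, {})) and not confirm(name, arguments):
        return None
    return {
        "jsonrpc": "2.0",
        "id": request_id,
        "method": "tools/call",
        "params": {"name": name, "arguments": arguments},
    }


def decline(name: str, arguments: dict) -> bool:
    # Stand-in for a user who rejects every prompt.
    return False


# Tool names and arguments below are placeholders.
lookup = prepare_call(1, "example_get_record", {"id": "example-1"}, decline)
blocked = prepare_call(2, "example_disable_record", {"id": "example-2"}, decline)
```

Here the read-only lookup yields a request, while the declined disable call yields None. Tools with no annotations also trigger a prompt, so an unlabeled tool does not run silently.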

Only use plugins from developers you trust. Anthropic does not control which tools developers make available and cannot verify that they will work as intended or that they won’t change.
