neimo.

Answer any kids' privacy or age-assurance question for 200+ markets, with the law cited.

neimo. is k-ID's regulatory research assistant for children's digital safety. It answers questions about age thresholds, parental consent, data protection, advertising limits, and enforcement across 200+ markets. Its answers are grounded in a structured knowledge base maintained by k-ID's legal team rather than generated from model memory.

Tools

  • compare_regulations
  • discover_sections
  • fetch_source_content
  • get_metric_glossary
  • lookup_legal_horizons
  • lookup_market_insights
  • lookup_online_safety_resources
  • lookup_recent_updates
  • lookup_regulation
  • lookup_regulation_events
  • lookup_state_laws
  • market_profile
  • search_kb_semantic
  • search_primary_sources
  • submit_feedback

Only use plugins from developers you trust. Anthropic does not control which tools developers make available and cannot verify that they will work as intended or that they won’t change.

Wispr Flow

Auto-connect

Your meetings, notes, and tasks from Wispr Flow, now available as native context for Claude.

By Wispr Flow

Notion

Auto-connect

Connect your Notion workspace to search, update, and power workflows across tools.

By Notion

Atlassian

Auto-connect

Search, read, and update Jira, Confluence, Bitbucket, Loom, and other Atlassian apps with your existing Atlassian permissions.

By Atlassian

HubSpot

Auto-connect

CRM context for every answer, insight, and action.

By HubSpot

Linear

Auto-connect

Manage issues, projects, and team workflows in Linear.

By Linear (Linear Orbit, Inc.)

Granola

Auto-connect

The AI notepad for meetings, now in Claude. Ask about your notes, transcripts, and meeting context.

By Granola
