Neon

Use the Neon agent skills and the Neon MCP Server to manage your Neon backend, including Lakebase Postgres, Managed Better Auth, Realtime, Object Storage, Functions, the Data API, and AI Gateway.

  • Installs: 4,049

Manage your Neon projects and databases with the neon-postgres agent skill and the Neon MCP Server.

Other plugins

Frontend Design

Frontend design skill for UI/UX implementation

Superpowers

Core skills library for Claude Code: TDD, debugging, collaboration patterns, and proven techniques

Code Review

Automated code review for pull requests using multiple specialized agents with confidence-based scoring
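
A minimal sketch of one way confidence-based scoring could work. As in the plugin, each finding is scored on a 0 to 100 scale and only high-scoring ones (default threshold: 80) are kept. The Finding type, the agent names, the file locations, and the one-finding-per-location step are all hypothetical and are not taken from the plugin.

```python
from dataclasses import dataclass


@dataclass(frozen=True)
class Finding:
    """Hypothetical record for one issue reported by one agent."""
    agent: str
    location: str
    confidence: int  # Scale: 0 to 100


def confident_findings(findings, threshold=80):
    """Keep the top-scoring finding per location, then drop any below threshold.

    The default threshold of 80 matches the plugin's default.
    """
    best = {}
    for finding in findings:
        current = best.get(finding.location)
        if current is None or finding.confidence > current.confidence:
            best[finding.location] = finding
    kept = [f for f in best.values() if f.confidence >= threshold]
    # Most confident findings come first.
    return sorted(kept, key=lambda f: f.confidence, reverse=True)


# Hypothetical agents, locations, and scores.
reports = [
    Finding("bugs", "app.py:10", 92),
    Finding("style", "app.py:10", 60),
    Finding("style", "util.py:3", 40),
    Finding("security", "db.py:7", 85),
]
print([f.location for f in confident_findings(reports)])  # ['app.py:10', 'db.py:7']
```

Raising the threshold trades recall for fewer low-confidence comments on the pull request.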

Context7

Upstash Context7 MCP server for up-to-date documentation lookup. Connects to Context7's hosted remote MCP server (https://mcp.context7.com/mcp) to pull version-specific documentation and code examples directly from source repositories into your LLM context. No local Node.js or npx installation is required. Authenticate with Context7 when prompted.
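
A rough sketch of why no local runtime is needed: a remote server entry only has to name a URL rather than a command to launch. Only the URL comes from the listing. The mcpServers, type, and url keys, the server name context7, and the remote_server helper are assumptions about a typical MCP client config, so check them against your client's documentation.

```python
import json


def remote_server(name, url):
    """Hypothetical helper: build a config entry for a remote MCP server."""
    # Assumed schema: the "mcpServers", "type", and "url" keys may differ by client.
    return {"mcpServers": {name: {"type": "http", "url": url}}}


# The entry holds a URL only; there is no command (such as npx) to spawn locally.
config = remote_server("context7", "https://mcp.context7.com/mcp")
print(json.dumps(config, indent=2))
```

No credentials appear in the entry, on the assumption that authentication happens when the client prompts for it.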

Code Simplifier

Agent that simplifies and refines code for clarity, consistency, and maintainability while preserving functionality

Playwright

Browser automation and end-to-end testing MCP server by Microsoft. Lets Claude interact with web pages, take screenshots, fill forms, click elements, and run automated browser testing workflows.
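
To illustrate these kinds of actions, here is a minimal sketch that uses Playwright's Python library directly rather than the MCP server's tools. The HTML snippet, the selectors, the form.png path, and both function names are hypothetical, and it assumes the playwright package and its Chromium build are installed.

```python
# Hypothetical page: clicking the button copies the input value into the title.
FORM_HTML = """
<input id="query">
<button id="go"
        onclick="document.title = document.getElementById('query').value">Go</button>
"""


def fill_and_capture(page, value, path):
    """Load the form, fill it, click the button, save a screenshot, return the title."""
    page.set_content(FORM_HTML)
    page.fill("#query", value)
    page.click("#go")
    page.screenshot(path=path)
    return page.title()


def run():
    """Hypothetical entry point; assumes Playwright and Chromium are installed."""
    # Imported here so the rest of the module loads without Playwright present.
    from playwright.sync_api import sync_playwright

    with sync_playwright() as p:
        browser = p.chromium.launch()
        try:
            return fill_and_capture(browser.new_page(), "hello", "form.png")
        finally:
            browser.close()
```

Calling run() drives a headless browser through the steps, and an end-to-end test could assert on the returned title.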