Neon

Postgres, Object Storage, Managed Better Auth, and more

Manage Neon projects directly through Claude using natural language commands. Run SQL and transactions on Lakebase Postgres, inspect and diff table schemas, apply migrations on a temporary branch before committing them, and provision Auth and the Data API. Create copy-on-write branches for isolated work, query logs from Serverless Functions and Object Storage for debugging, tune slow queries, and search the Neon docs.

Connect with OAuth and choose read-only or full access during authorization. Always review and authorize actions before they are executed.
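
The branch-then-commit migration flow can be pictured with a small in-memory sketch: fork a copy-on-write branch, apply the migration there, diff the schemas, and change the main branch only after approval. This is a toy model, not Neon's storage engine or the plugin's API. `Branch`, `diff_schema`, `migrate`, and the `users` table are hypothetical names, and a schema is assumed to be just a mapping from table names to column names.

```python
from collections import ChainMap


class Branch:
    """Hypothetical branch: maps table name -> tuple of column names."""

    def __init__(self, tables):
        self.tables = tables  # a ChainMap; writes go to its top layer only

    def fork(self):
        # Freeze the current layers and give each side its own empty top layer.
        # Nothing is copied up front, and later writes stay private to one side.
        shared = self.tables
        self.tables = shared.new_child()
        return Branch(shared.new_child())

    def add_column(self, table, column):
        # Copy on write: store a new tuple instead of mutating the shared one.
        self.tables[table] = self.tables.get(table, ()) + (column,)


def diff_schema(base, other):
    """Hypothetical helper: list added and removed columns per table."""
    changes = {}
    for table in sorted(set(base.tables) | set(other.tables)):
        before = base.tables.get(table, ())
        after = other.tables.get(table, ())
        added = [c for c in after if c not in before]
        removed = [c for c in before if c not in after]
        if added or removed:
            changes[table] = {"added": added, "removed": removed}
    return changes


def migrate(main, migration, approve):
    """Hypothetical flow: try on a temporary branch, commit only if approved."""
    temp = main.fork()
    migration(temp)
    changes = diff_schema(main, temp)
    if approve(changes):
        migration(main)  # replay the reviewed migration on the main branch
    return changes


def add_created_at(branch):
    branch.add_column("users", "created_at")


main = Branch(ChainMap({"users": ("id", "email")}))

# Rejected: the diff is reported, but main is left unchanged.
preview = migrate(main, add_created_at, approve=lambda changes: False)
print(preview)  # {'users': {'added': ['created_at'], 'removed': []}}
print(main.tables["users"])  # ('id', 'email')

# Approved: the same migration is applied to main.
migrate(main, add_created_at, approve=lambda changes: True)
print(main.tables["users"])  # ('id', 'email', 'created_at')
```

The `approve` callback stands in for the review step: a rejected migration only ever touches the temporary branch, so there is nothing to roll back.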

Tools

  • compare_database_schema
  • complete_database_migration
  • complete_query_tuning
  • configure_neon_auth
  • create_branch
  • create_project
  • delete_branch
  • delete_project
  • describe_branch
  • describe_project
  • describe_table_schema
  • explain_sql_statement
  • fetch
  • get_connection_string
  • get_database_tables
  • get_doc_resource
  • get_neon_auth_config
  • inspect_database
  • list_branch_computes
  • list_docs_resources
  • list_log_field_values
  • list_log_fields
  • list_organizations
  • list_projects

Only use plugins from developers you trust. Anthropic does not control which tools developers make available and cannot verify that they will work as intended or that they won’t change.

Supabase

Auto-connect

Manage databases, authentication, and storage

By Supabase

Vercel

Auto-connect

Analyze, debug, and manage projects and deployments

By Vercel

Cloudflare

Build websites and applications, and manage your Cloudflare account

By Cloudflare

Datadog

Auto-connect

Debug and resolve issues using Datadog telemetry

By Datadog

Netlify

Create, deploy, manage, and secure websites on Netlify

By Netlify

Sentry

Search, query, and debug errors intelligently

By Sentry.io
