NetDocuments

Securely access your documents in NetDocuments

Search and retrieve documents in your NetDocuments repository directly from Claude. Ask questions, generate playbooks, and draft new documents based on your precedents, all while respecting your organization's permissions and governance policies.

Tools

  • search
  • fetch

Only use plugins from developers you trust. Anthropic does not control which tools developers make available and cannot verify that they will work as intended or that they won’t change.

Google Drive

Search, read, and upload files instantly

By Google

Microsoft 365

Access SharePoint, OneDrive, Outlook, and Teams directly in Claude

By Anthropic

Slack

Auto-connect

Send messages, create canvases, and fetch Slack data

By Slack

Notion

Auto-connect

Connect your Notion workspace to search, update, and power workflows across tools

By Notion

Atlassian

Auto-connect

Search, read, and update content in Jira, Confluence, Bitbucket, Loom, and other Atlassian apps with your existing Atlassian permissions

By Atlassian

Linear

Auto-connect

Manage issues, projects, and team workflows in Linear

By Linear (Linear Orbit, Inc.)
