Netlify

Create, deploy, manage, and secure websites on Netlify.

Create, deploy, and manage websites on Netlify. You can control every aspect of your site, from creating secrets to enforcing access controls to aggregating form submissions. The full power of the Netlify platform is available from your AI agent.

Tools

  • netlify-coding-rules
  • netlify-user-services
  • netlify-deploy-services
  • netlify-team-services
  • netlify-project-services
  • netlify-extension-services

Only use plugins from developers you trust. Anthropic does not control which tools developers make available and cannot verify that they will work as intended or that they won’t change.

Supabase

Auto-connect

Manage databases, authentication, and storage

By Supabase

Vercel

Auto-connect

Analyze, debug, and manage projects and deployments

By Vercel

Cloudflare

Build websites and applications, and manage your Cloudflare account

By Cloudflare

Datadog

Auto-connect

Debug and resolve issues using Datadog telemetry

By Datadog

Lovable

Auto-connect

Build, iterate, inspect, and deploy Lovable apps

By Lovable

Atlassian

Auto-connect

Search, read, and update Jira, Confluence, Bitbucket, Loom, and other Atlassian apps with your existing Atlassian permissions

By Atlassian
