Netlify Skills

Netlify platform skills for Claude Code — functions, edge functions, blobs, database, image CDN, forms, config, CLI, ...

Brings Netlify platform knowledge directly into Claude Code. This plugin bundles 12 factual, up-to-date skill references covering the Netlify ecosystem: serverless functions, edge functions, Blobs object storage, managed Postgres (Netlify DB), Image CDN, forms, caching, configuration, CLI and deployment, framework adapters, and AI Gateway. Each skill loads on demand when it is relevant to the task, giving Claude precise guidance on modern Netlify patterns, APIs, and best practices.

The skills cover practical details such as the modern function syntax (export default async (req, context)), Drizzle ORM setup for Netlify DB, edge function middleware on the Deno runtime, CDN cache control, image transformation URLs, netlify.toml configuration, and deployment workflows. The plugin emphasizes current Netlify conventions: v2 functions, Netlify.env.get() for environment variables, and framework-aware adapters for Vite, Astro, Next.js, and TanStack.
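
To make those conventions concrete, here is a minimal sketch of a v2-style function that reads an environment variable with Netlify.env.get() and sets a CDN cache header. It is an illustration, not text taken from the skills. The file name, the /api/greet/:name route, the GREETING variable, and the cache lifetimes are assumptions, and the Netlify and Context declarations are simplified local stand-ins for the types Netlify provides.

```typescript
// Hypothetical file: netlify/functions/greet.mts

// Assumption: simplified stand-ins for Netlify's own types, so the sketch is
// self-contained. At runtime the platform supplies the Netlify global.
declare const Netlify: { env: { get(name: string): string | undefined } };
type Context = { params: Record<string, string> };

const handler = async (req: Request, context: Context): Promise<Response> => {
  // Reject anything other than GET and advertise the allowed method.
  if (req.method !== "GET") {
    return new Response("Method not allowed", {
      status: 405,
      headers: { Allow: "GET" },
    });
  }

  // GREETING is a hypothetical variable; fall back when it is not set.
  const greeting = Netlify.env.get("GREETING") ?? "Hello";
  const body = JSON.stringify({ message: `${greeting}, ${context.params.name}` });

  return new Response(body, {
    headers: {
      "Content-Type": "application/json",
      // Browsers revalidate on every request.
      "Cache-Control": "public, max-age=0, must-revalidate",
      // The CDN may reuse the response for 60 seconds (illustrative values).
      "Netlify-CDN-Cache-Control": "public, s-maxage=60, stale-while-revalidate=300",
    },
  });
};

export default handler;

// Hypothetical route; ":name" is read back from context.params.name.
export const config = { path: "/api/greet/:name" };
```

Keeping the browser and CDN directives in separate headers lets the CDN serve repeat requests from its cache while browsers still check back on each load.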

How to use: Once installed, the skills activate automatically when you're working on Netlify projects. Ask Claude to help with any Netlify feature and it will draw on the relevant skill. Example prompts:

  • "Create a serverless function that handles POST requests at /api/submit"
  • "Set up Netlify DB with Drizzle ORM and create a users table"
  • "Add an edge function for geolocation-based redirects"
  • "Configure image CDN transforms for responsive thumbnails"
  • "Set up caching headers and CDN purging for my API routes"
  • "Deploy my site with the Netlify CLI and set up environment variables"
  • "Route AI requests through the Netlify AI Gateway"

Other plugins

Frontend Design

Frontend design skill for UI/UX implementation

Superpowers

Core skills library for Claude Code: TDD, debugging, collaboration patterns, and proven techniques

Code Review

Automated code review for pull requests using multiple specialized agents with confidence-based scoring

Context7

Upstash Context7 MCP server for up-to-date documentation lookup. Connects to Context7's hosted remote MCP server (https://mcp.context7.com/mcp) to pull version-specific documentation and code examples directly from source repositories into your LLM context. No local Node.js or npx is required. Authenticate with Context7 when prompted.

Code Simplifier

Agent that simplifies and refines code for clarity, consistency, and maintainability while preserving functionality

Playwright

Browser automation and end-to-end testing MCP server by Microsoft. Enables Claude to interact with web pages, take screenshots, fill forms, click elements, and perform automated browser testing workflows.