NetSuite AI Companion

Guides AI assistants that use NetSuite AI Connector.

This Claude-compatible plug-in includes the netsuite-ai-connector-instructions skill and requires the NetSuite AI Connector Service to access NetSuite data. It guides AI assistants that use NetSuite AI Connector on the correct tool-selection order, output formatting, NetSuite domain knowledge, multi-subsidiary and currency handling, and SuiteQL safety guardrails.
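
To give a sense of what a SuiteQL safety guardrail might look like, here is a minimal sketch that accepts only a single SELECT statement and caps the number of rows returned. It is not the plug-in's own logic. The function guard_suiteql, the MAX_ROWS limit of 1000, the specific checks, the Oracle-style ROWNUM wrapper, and the table and column names in the sample query are all assumptions made for illustration.

```python
import re

# Assumption: an illustrative row cap, not a value taken from the plug-in.
MAX_ROWS = 1000


def guard_suiteql(query: str, max_rows: int = MAX_ROWS) -> str:
    """Hypothetical guardrail: validate a query and wrap it with a row limit."""
    # Drop surrounding whitespace and any trailing semicolons.
    q = query.strip().rstrip(";").strip()

    # Blank out string literals so their contents do not trigger the checks.
    masked = re.sub(r"'(?:[^']|'')*'", "''", q)

    if ";" in masked:
        raise ValueError("only one statement is allowed")
    # A trailing comment could swallow the wrapper's closing parenthesis.
    if "--" in masked or "/*" in masked:
        raise ValueError("comments are not allowed")
    if not re.match(r"select\b", masked, re.IGNORECASE):
        raise ValueError("only SELECT queries are allowed")

    # Assumption: the target accepts Oracle-style ROWNUM filtering.
    return f"SELECT * FROM ({q}) WHERE ROWNUM <= {int(max_rows)}"


# Hypothetical table and column names.
print(guard_suiteql("SELECT id, tranid FROM transaction;"))
# SELECT * FROM (SELECT id, tranid FROM transaction) WHERE ROWNUM <= 1000
```

Wrapping the query in an outer SELECT applies the cap without parsing or rewriting the original WHERE clause.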

Other plug-ins

Frontend Design

Frontend design skill for UI/UX implementation

Superpowers

Core skills library for Claude Code: TDD, debugging, collaboration patterns, and proven techniques

Code Review

Automated code review for pull requests using multiple specialized agents with confidence-based scoring

Context7

Upstash Context7 MCP server for up-to-date documentation lookup. Connects to Context7's hosted remote MCP server (https://mcp.context7.com/mcp) to pull version-specific documentation and code examples directly from source repositories into your LLM context. No local Node.js or npx is required. Authenticate with Context7 when prompted.

Code Simplifier

Agent that simplifies and refines code for clarity, consistency, and maintainability while preserving functionality

Playwright

Browser automation and end-to-end testing MCP server by Microsoft. Enables Claude to interact with web pages, take screenshots, fill forms, click elements, and perform automated browser testing workflows.