NetSuite Finance Analyst

Deliver Director-level finance analysis on live NetSuite data.

The NetSuite Finance Analyst plugin provides Director-level finance analysis on live NetSuite data. It covers financial reporting; period-close activities; variance, aging, and reconciliation reviews; cash reporting; and board-ready financial narratives with clear next actions. Requires the NetSuite AI Connector Service.
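
To illustrate what an aging review computes, here is a minimal sketch that groups open balances by days past due. It is not the plugin's code and makes no NetSuite calls; the function name, bucket boundaries, and sample invoices are all hypothetical.

```python
from datetime import date
from decimal import Decimal

# Assumption: hypothetical buckets as (label, maximum days past due).
BUCKETS = [("current", 0), ("1-30", 30), ("31-60", 60), ("61-90", 90)]
OVERFLOW = "over 90"


def aging_summary(invoices, as_of):
    """Hypothetical helper: total open balances per aging bucket.

    invoices is an iterable of (due_date, open_balance) pairs.
    """
    totals = {label: Decimal("0") for label, _ in BUCKETS}
    totals[OVERFLOW] = Decimal("0")
    for due_date, balance in invoices:
        days_past_due = (as_of - due_date).days  # negative when not yet due
        # Pick the first bucket whose limit covers the invoice, else overflow.
        label = next(
            (name for name, limit in BUCKETS if days_past_due <= limit),
            OVERFLOW,
        )
        totals[label] += balance
    return totals


# Made-up sample data, for illustration only.
sample_invoices = [
    (date(2024, 7, 15), Decimal("100.00")),  # not yet due
    (date(2024, 6, 10), Decimal("250.00")),  # 20 days past due
    (date(2024, 3, 1), Decimal("75.50")),    # 121 days past due
]
summary = aging_summary(sample_invoices, as_of=date(2024, 6, 30))
for bucket, total in summary.items():
    print(f"{bucket}: {total}")
```

Using Decimal rather than float keeps the bucket totals exact, so they sum to the same figure as the underlying invoices.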

Other plugins

Frontend Design

Frontend design skill for UI/UX implementation

Superpowers

Core skills library for Claude Code: TDD, debugging, collaboration patterns, and proven techniques

Code Review

Automated code review for pull requests using multiple specialized agents with confidence-based scoring
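
Confidence-based scoring is sketched here: findings come from several agents, and only those at or above a confidence threshold are reported. The plugin's threshold is 80; the Finding type and the sample findings are hypothetical.

```python
from dataclasses import dataclass


@dataclass(frozen=True)
class Finding:
    """Hypothetical review finding reported by one agent."""
    path: str
    line: int
    issue: str
    confidence: int  # 0 to 100 scale


def select_findings(findings, threshold=80):
    """Keep the findings at or above the threshold."""
    return [f for f in findings if f.confidence >= threshold]


# Made-up output from several agents.
reported = select_findings([
    Finding("app.py", 10, "unclosed file", 90),
    Finding("app.py", 22, "unclear name", 40),
    Finding("db.py", 5, "unparameterized query", 95),
])
for finding in reported:
    print(finding)
```

A higher threshold trades recall for fewer false positives in the pull request.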

Context7

Upstash Context7 MCP server for up-to-date documentation lookup. Connects to Context7's hosted remote MCP server (https://mcp.context7.com/mcp) to pull version-specific documentation and code examples directly from source repositories into your LLM context. No local Node.js or npx is required. Authenticate with Context7 when prompted.
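
To show why no local runtime is needed, this minimal sketch builds a client configuration entry that holds only a URL instead of a command to launch. The URL comes from the description; the helper name, the server key, and the mcpServers, type, and url fields are assumptions about the client's JSON layout, which varies by MCP client.

```python
import json


def with_remote_server(config, name, url):
    """Hypothetical helper: return a copy of config with a remote server added."""
    # Assumption: the client lists servers under an "mcpServers" object.
    servers = dict(config.get("mcpServers", {}))
    # Assumption: remote servers use "type" and "url"; no local command is set.
    servers[name] = {"type": "http", "url": url}
    return {**config, "mcpServers": servers}


config = with_remote_server({}, "context7", "https://mcp.context7.com/mcp")
print(json.dumps(config, indent=2))
```

The entry stores no credentials, since authentication happens when Context7 prompts for it.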

Code Simplifier

Agent that simplifies and refines code for clarity, consistency, and maintainability while preserving functionality

Playwright

Browser automation and end-to-end testing MCP server by Microsoft. Enables Claude to interact with web pages, take screenshots, fill forms, click elements, and perform automated browser testing workflows.