NetSuite SuiteCloud

Develop NetSuite SuiteCloud solutions with SuiteScript and SDF, following best practices.

  • Installs: 1,102

This plugin is compatible with Claude. Its skills cover key areas of SuiteCloud development, including SuiteScript, the SuiteCloud Development Framework (SDF), UIF single-page applications (SPAs), security, permissions, documentation, modernization, and SAFE Guide best practices. It helps SuiteCloud developers and SuiteApp teams produce accurate, secure, and maintainable code and project artifacts.

Other plugins

Frontend Design

Frontend design skill for UI/UX implementation.

Superpowers

Core skills library for Claude Code: test-driven development (TDD), debugging, collaboration patterns, and proven techniques.

Code Review

Automated code review for pull requests, using multiple specialized agents with confidence-based scoring.
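
One way to picture confidence-based scoring is the minimal sketch below: several agents report findings, and only high-confidence issues survive. The 0 to 100 scale and the default threshold of 80 are the plugin's own; the Finding type and the filter_findings helper are for illustration, not the plugin's actual implementation.

```python
from dataclasses import dataclass


@dataclass(frozen=True)
class Finding:
    """Hypothetical record of one issue reported by one review agent."""
    agent: str
    issue: str
    confidence: int  # scale: 0 to 100


def filter_findings(findings, threshold=80):
    """Hypothetical filter using the plugin's default threshold of 80."""
    # Drop low-confidence issues and list the strongest ones first.
    kept = [f for f in findings if f.confidence >= threshold]
    return sorted(kept, key=lambda f: f.confidence, reverse=True)


# Made-up findings from three hypothetical agents.
reports = [
    Finding("bugs", "missing null check", 85),
    Finding("history", "reverts an earlier fix", 92),
    Finding("style", "long variable name", 40),
]
results = filter_findings(reports)
```

A higher threshold trades missed issues for fewer false positives in the review.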

Context7

Upstash Context7 MCP server for up-to-date documentation lookup. Connects to Context7's hosted remote MCP server (https://mcp.context7.com/mcp) to pull version-specific documentation and code examples directly from source repositories into your LLM context. No local Node.js or npx is required. Authenticate with Context7 when prompted.
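
To show why no local runtime is needed, here is a minimal sketch that builds a client configuration entry for the remote server. Only the URL comes from the listing; the mcpServers, type, and url keys and the context7 entry name are assumptions about the client's configuration format, so check your MCP client's documentation for the exact schema.

```python
import json

# Assumed schema: the key names below may differ between MCP clients.
config = {
    "mcpServers": {
        "context7": {  # hypothetical entry name
            "type": "http",  # remote transport, so no local command is launched
            "url": "https://mcp.context7.com/mcp",
        }
    }
}

# Serialize the entry as JSON for use in a client configuration file.
config_text = json.dumps(config, indent=2)
print(config_text)
```

The entry holds a URL rather than a command to run, and it contains no credentials because authentication happens when the client prompts for it.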

Code Simplifier

Agent that simplifies and refines code for clarity, consistency, and maintainability while preserving functionality.
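
As a rough illustration of simplifying code while preserving functionality, the sketch below flattens nested conditionals and then checks that both versions agree. Both functions are hypothetical and are not output from the agent.

```python
from itertools import product


def can_approve_before(is_active, is_manager, is_author):
    """Hypothetical original version with nested branches."""
    if is_active:
        if is_manager:
            if not is_author:
                return True
            else:
                return False
        else:
            return False
    else:
        return False


def can_approve_after(is_active, is_manager, is_author):
    """Hypothetical simplified version: the same rule as one expression."""
    return is_active and is_manager and not is_author


# Compare the two versions on every combination of boolean inputs.
equivalent = all(
    can_approve_before(*args) == can_approve_after(*args)
    for args in product([True, False], repeat=3)
)
```

An exhaustive comparison works here because the input space is tiny; larger functions would rely on an existing test suite instead.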

Playwright

Browser automation and end-to-end testing MCP server by Microsoft. Enables Claude to interact with web pages, take screenshots, fill forms, click elements, and perform automated browser testing workflows.