NetSuite SuiteSkills

NetSuite skills for insights and workflows across your business.

What’s included

  • netsuite-suiteskills-customers-sales: Use for Customers & Sales: Advanced Pricing Price Rule Review, Customer Service Order Triage, Customer Support Assistant, Knowledge Base Quality Assistant, Lead Management Assistant, Marketing Campaig…
  • netsuite-suiteskills-finance: Use for Finance and Accounting: Expense Close Assistant, Match Vendor Credits to Bills, Cash and Liquidity, Executive Financial Reporting, Finance Controls Review, Financial Statement Review, Invoice…
  • netsuite-suiteskills-onboardingUse for SuiteSkills or connected NetSuite orientation when the user asks to get started, what can I do, I just connected, which skills are available, or where to start; also explore available workflow…
  • netsuite-suiteskills-operations: Use for Inventory and Operations: Fulfillment performance insights, Inventory Exceptions Review, Transaction Inventory Impact, Inventory movement insights, NetSuite Inventory Availability Lookup, Retu…
  • netsuite-suiteskills-workforce: Use for Workforce: Payroll Clarity Readiness, Absence Management Advisor, Benefits Portfolio Monitor, Time Approval Review, Time Entry Creation. Select the matching runbook; supported actions require…

Small Business

Pre-built workflows to help you run and grow your small business. Supports most of the tools you already use. You approve every step that touches money or customers. Install it, then ask Claude to help you get onboarded.

HubSpot

Auto-connect

CRM context for every answer, insight, and action

monday.com

Auto-connect

monday.com project management & CRM for projects, tasks, portfolios, boards, workflows, milestones, dependencies, forms, dashboards, cross-project portfolio status, and critical paths.

Atlassian

Auto-connect

Search, read and update Jira, Confluence, Bitbucket, Loom and other Atlassian apps with your existing Atlassian permissions.

Supabase

Auto-connect

Manage databases, authentication, and storage

Shopify

Build, manage, and analyze your Shopify store
