Nevis

The AI platform for wealth management

The Nevis MCP (Model Context Protocol) connector lets you work with Nevis from Claude. Once it is connected, you can ask Claude to look up your clients, review and update your tasks, and capture notes without leaving the conversation. You need an active Nevis account to use it.

Tools

  • nevis_create_client
  • nevis_create_note
  • nevis_create_note_comment
  • nevis_create_task
  • nevis_create_task_comment
  • nevis_delete_comment
  • nevis_delete_note
  • nevis_delete_task
  • nevis_get_client
  • nevis_get_current_user
  • nevis_get_note
  • nevis_get_task
  • nevis_list_client_summaries
  • nevis_list_clients
  • nevis_list_notes
  • nevis_list_tasks
  • nevis_list_users
  • nevis_update_client
  • nevis_update_comment
  • nevis_update_note
  • nevis_update_task
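
Claude invokes these tools for you, but it can help to see roughly what such a request looks like. MCP messages use JSON-RPC 2.0, with `tools/list` to discover tools and `tools/call` to invoke one. This minimal sketch only builds the messages and does not send them. The tool name comes from the list above. The helper functions are hypothetical, and the arguments are left empty, since this page does not give the Nevis input schemas.

```python
import json
from itertools import count

# Each JSON-RPC request needs its own id so responses can be matched to it.
_request_ids = count(1)


def rpc_request(method, params=None):
    """Hypothetical helper: build a JSON-RPC 2.0 request as a dict."""
    message = {"jsonrpc": "2.0", "id": next(_request_ids), "method": method}
    if params is not None:
        message["params"] = params
    return message


def tool_call_request(name, arguments):
    """Hypothetical helper: wrap a tool name and arguments in tools/call."""
    return rpc_request("tools/call", {"name": name, "arguments": arguments})


# Ask the server which tools it offers and what inputs they accept.
list_request = rpc_request("tools/list")

# The arguments are left empty here; fill them in from the tool's inputSchema.
task_request = tool_call_request(
    "nevis_create_task",
    {},
)

print(json.dumps(list_request))
print(json.dumps(task_request, indent=2))
```

The real argument names should be read from the `inputSchema` that the server returns for each tool in its `tools/list` response.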

Only use plugins from developers you trust. Anthropic does not control which tools developers make available and cannot verify that those tools will work as intended or that they won’t change.
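
Because a plugin's tools can change, one possible precaution is to save the tool definitions you reviewed and compare them with what the server advertises later. This is a minimal sketch, assuming you can obtain both lists as dicts with a `name` field. It is not a feature of Nevis or Claude. The tool names come from this page, while the descriptions, the two snapshots, and the `diff_tools` helper are hypothetical.

```python
def diff_tools(approved, current):
    """Hypothetical helper: report added, removed, and changed definitions."""
    old = {tool["name"]: tool for tool in approved}
    new = {tool["name"]: tool for tool in current}
    return {
        "added": sorted(new.keys() - old.keys()),
        "removed": sorted(old.keys() - new.keys()),
        # Same name in both lists, but some field of the definition differs.
        "changed": sorted(
            name for name in old.keys() & new.keys() if old[name] != new[name]
        ),
    }


# ASSUMPTION: both snapshots and all descriptions are made up for illustration.
approved_tools = [
    {"name": "nevis_get_client", "description": "Fetch one client."},
    {"name": "nevis_create_note", "description": "Create a note."},
]
current_tools = [
    {"name": "nevis_get_client", "description": "Fetch one client."},
    {"name": "nevis_create_note", "description": "Create or overwrite a note."},
    {"name": "nevis_delete_note", "description": "Delete a note."},
]

report = diff_tools(approved_tools, current_tools)
for kind, names in report.items():
    print(kind, names)
```

A check like this only catches changes to the advertised definitions. It cannot detect a tool whose behavior changes while its definition stays the same, so it does not replace trust in the developer.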

Other plugins

Notion

Auto-connect

Connect your Notion workspace to search, update, and power workflows across tools

By Notion

Wispr Flow

Auto-connect

Your meetings, notes, and tasks from Wispr Flow, now native context for Claude.

By Wispr Flow

Google Cloud BigQuery

BigQuery: Advanced analytical insights for agents

By Google

Atlassian

Auto-connect

Search, read, and update Jira, Confluence, Bitbucket, Loom, and other Atlassian apps with your existing Atlassian permissions.

By Atlassian

Supabase

Auto-connect

Manage databases, authentication, and storage

By Supabase

HubSpot

Auto-connect

CRM context for every answer, insight, and action

By HubSpot
