New Relic

New Relic observability intelligence for Claude Code. Investigate application performance with APM data, analyze cloud costs, debug Kubernetes, write NRQL (New Relic Query Language) queries, and respond to alerts, all from your terminal using New Relic telemetry data.

  • Installs: 522
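
To give a sense of the NRQL queries mentioned in the description, here is a minimal sketch that builds one for an APM investigation: the slowest transactions in a single application. It assumes the standard APM Transaction event with its duration, appName, and name attributes. The helper slow_transactions_query and the application name checkout-service are hypothetical and are not part of the plugin.

```python
def slow_transactions_query(app_name: str, minutes: int = 30) -> str:
    """Hypothetical helper: build an NRQL string for slow transactions."""
    # Assumption: backslash-escaping keeps quotes in the name from ending the literal.
    safe_name = app_name.replace("\\", "\\\\").replace("'", "\\'")
    # Assumption: APM data is reported as Transaction events with these attributes.
    return (
        "SELECT average(duration), percentile(duration, 95) "
        "FROM Transaction "
        f"WHERE appName = '{safe_name}' "
        f"FACET name SINCE {minutes} minutes ago LIMIT 10"
    )


# "checkout-service" is a hypothetical application name.
query = slow_transactions_query("checkout-service")
print(query)
```

The 95th percentile sits next to the average because a healthy average can hide a slow tail of requests.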

Other plugins

Frontend Design

Frontend design skill for UI/UX implementation

Superpowers

Core skills library for Claude Code: test-driven development (TDD), debugging, collaboration patterns, and proven techniques

Code Review

Automated code review for pull requests using multiple specialized agents with confidence-based scoring

Context7

Upstash Context7 MCP server for up-to-date documentation lookup. Connects to Context7's hosted remote MCP server (https://mcp.context7.com/mcp) to pull version-specific documentation and code examples directly from source repositories into your LLM context. No local Node.js or npx is required. Authenticate with Context7 when prompted.
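
A rough sketch of why no local runtime is needed: a remote server entry only has to name a URL, not a command to launch. The URL comes from the description; the mcpServers/type/url layout is assumed from Claude Code's .mcp.json format, the server key context7 and the helper remote_mcp_config are hypothetical, and the plugin's own configuration may differ.

```python
import json


def remote_mcp_config(name: str, url: str) -> dict:
    """Hypothetical helper: describe one remote MCP server reached over HTTP."""
    # Assumption: .mcp.json layout. There is no "command" key, so nothing runs locally.
    return {"mcpServers": {name: {"type": "http", "url": url}}}


# "context7" is an assumed server key; the URL is the hosted endpoint.
config = remote_mcp_config("context7", "https://mcp.context7.com/mcp")
print(json.dumps(config, indent=2))
```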

Code Simplifier

Agent that simplifies and refines code for clarity, consistency, and maintainability while preserving functionality

Playwright

Browser automation and end-to-end testing MCP server by Microsoft. Enables Claude to interact with web pages, take screenshots, fill forms, click elements, and run automated browser tests.