New Relic

Query observability data, triage incidents, and analyze telemetry in Claude.

Connect Claude to New Relic and investigate your production systems in plain English, using your live observability data.

What you can do

• Run NRQL (New Relic Query Language) queries, or ask a question in plain language and let Claude translate it into NRQL

• Find entities, dashboards and related services

• Review alert policies, open issues and incidents

• Analyze errors, logs, transactions, golden metrics and deployment impact

• Generate alert insights reports and user impact reports
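
To give a feel for the plain-language-to-NRQL step, here is a minimal sketch of the kind of query a question like "What was the checkout error rate over the last hour?" could map to. It assumes APM data in the standard Transaction event type. The helper error_rate_nrql and the app name checkout-service are hypothetical, and the query Claude actually writes may differ.

```python
def error_rate_nrql(app_name: str, minutes: int) -> str:
    """Hypothetical helper (not part of the connector): build an error-rate query."""
    # Reject quotes and backslashes so the name cannot break out of the string literal.
    if "'" in app_name or "\\" in app_name:
        raise ValueError("app_name must not contain quotes or backslashes")
    if minutes <= 0:
        raise ValueError("minutes must be positive")

    # Assumption: APM Transaction events with appName and error attributes.
    return (
        "SELECT percentage(count(*), WHERE error IS true) "  # share of failed transactions
        "FROM Transaction "
        f"WHERE appName = '{app_name}' "                     # limit to one application
        f"SINCE {minutes} minutes ago TIMESERIES"            # bucket the result over time
    )


# "checkout-service" is a hypothetical application name.
print(error_rate_nrql("checkout-service", 60))
```

Asking for TIMESERIES rather than a single number makes it easier to see when the error rate changed, which is usually the first question in incident triage.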

Before you connect

You need:

• A New Relic account

• MCP access enabled in your organization's feature control manager (on by default), and a user role with MCP read permission

• The Advanced Compute add-on for the AI analysis tools

Note: This connector is read-only. Claude sees only the accounts and data your New Relic user can access.

Tools

  • analyze_deployment_impact
  • analyze_entity_logs
  • analyze_errors
  • analyze_github_newrelic_gaps
  • analyze_golden_metrics
  • analyze_kafka_metrics
  • analyze_service_dependencies
  • analyze_threads
  • analyze_trace_anomaly
  • analyze_transactions
  • convert_time_period_to_epoch_ms
  • execute_nrql_query
  • generate_alert_insights_report
  • generate_user_impact_report
  • get_dashboard
  • get_distributed_trace_details
  • get_entity
  • get_log_statistics
  • get_metric_statistics
  • get_synthetic_check_statistics
  • list_alert_conditions
  • list_alert_policies
  • list_available_new_relic_accounts
  • list_change_events
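
Judging by its name, convert_time_period_to_epoch_ms turns a time period into Unix epoch milliseconds, a format NRQL accepts in SINCE and UNTIL clauses. This is a minimal sketch of that arithmetic, assuming a window defined by an end time and a length. The functions to_epoch_ms and window_ms are hypothetical and do not reflect the tool's real inputs or outputs.

```python
from datetime import datetime, timedelta, timezone

EPOCH = datetime(1970, 1, 1, tzinfo=timezone.utc)


def to_epoch_ms(moment: datetime) -> int:
    """Hypothetical helper: whole milliseconds since the Unix epoch."""
    # A naive datetime has no defined offset from UTC, so refuse it.
    if moment.tzinfo is None:
        raise ValueError("moment must be timezone-aware")
    # Floor-dividing timedeltas yields an exact int, with no float rounding.
    return (moment - EPOCH) // timedelta(milliseconds=1)


def window_ms(end: datetime, length: timedelta) -> tuple:
    """Hypothetical helper: (start, end) of a window that finishes at `end`."""
    return to_epoch_ms(end - length), to_epoch_ms(end)


# Assumed example: the hour before noon UTC on 1 January 2024.
start, end = window_ms(
    datetime(2024, 1, 1, 12, 0, tzinfo=timezone.utc), timedelta(hours=1)
)
print(f"SINCE {start} UNTIL {end}")  # SINCE 1704106800000 UNTIL 1704110400000
```

Fixed timestamps keep the window stable across several queries, whereas a relative phrase like "1 hour ago" shifts each time it is evaluated.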

Only use plugins from developers you trust. Anthropic does not control which tools developers make available and cannot verify that they will work as intended or that they won’t change.
