Nextflow
Anthropic verified
Build, migrate, test, debug, and run Nextflow pipelines with Nextflow Platform, Wave, and nf-core.
- Made by Seqera
Other plugins
Frontend Design
Anthropic verified
Frontend design skill for UI/UX implementation.
Superpowers
Anthropic verified
Core skills library for Claude Code: TDD, debugging, collaboration patterns, and proven techniques.
Code Review
Anthropic verified
Automated code review for pull requests using multiple specialized agents with confidence-based scoring.
Context7
Anthropic verified
Upstash Context7 MCP server for up-to-date documentation lookup. Connects to Context7's hosted remote MCP server (https://mcp.context7.com/mcp) to pull version-specific documentation and code examples directly from source repositories into your LLM context. No local Node.js or npx is required. Authenticate with Context7 when prompted.
Code Simplifier
Anthropic verified
Agent that simplifies and refines code for clarity, consistency, and maintainability while preserving functionality.
Playwright
Anthropic verified
Browser automation and end-to-end testing MCP server by Microsoft. Enables Claude to interact with web pages, take screenshots, fill forms, click elements, and perform automated browser testing workflows.
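
The Context7 entry above needs no local Node.js or npx because the client connects to a URL instead of launching a local process. The following is a minimal sketch of what such a client entry might look like, not the plugin's actual configuration. Only the URL comes from the listing. The "mcpServers", "type", and "url" keys and the "http" transport value are assumptions about the client's config format, and the server name "context7" and the helper remote_server_config are hypothetical.

```python
import json

# Hosted endpoint taken from the Context7 listing.
CONTEXT7_URL = "https://mcp.context7.com/mcp"


def remote_server_config(name: str, url: str) -> dict:
    """Hypothetical helper: build a config entry for one remote MCP server."""
    # Assumed layout: servers keyed by name under "mcpServers",
    # each with a transport type and an endpoint URL.
    return {"mcpServers": {name: {"type": "http", "url": url}}}


# "context7" is a hypothetical server name chosen for illustration.
config = remote_server_config("context7", CONTEXT7_URL)

# Serialize the entry as indented JSON and print it.
config_json = json.dumps(config, indent=2)
print(config_json)
```

The entry names no command to run and stores no credentials, which matches the listing's note that you authenticate with Context7 when prompted.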