Ngrok Agent Skills

Expose local services, route and secure traffic, receive webhooks, and more.

What’s included

  • expose-localhost: Expose a local service to the public internet using ngrok. Starts a tunnel and optionally adds OAuth or a WAF via Traffic Policy. Handles HTTP services and raw TCP (SSH, RDP, databases). Use when asked to…
  • ngrok-engine: Reference for ngrok's traffic model - what an endpoint is and what happens to traffic at the edge. Covers endpoint types (agent, cloud, internal), bindings and protocols (HTTP, TLS, TCP), and Traffic…
  • ngrok-setup: Get authenticated and ready to use ngrok on whatever surface the task needs - the agent CLI, an SDK, or infrastructure-as-code. Detects what is already installed, walks through the one-time authtoken step, and ro…
  • ngrok-surfaces: How to apply an ngrok endpoint and Traffic Policy on whichever surface the user is working in - the agent CLI and ngrok.yml, the ngrok SDKs (Go, JavaScript, Python, Rust), and the framework li…
  • provision-sandbox-access: Give every sandbox, container, device, or tenant its own isolated ngrok endpoint, provisioned programmatically at runtime from a control plane. Covers the per-workload resource set - service user, rese…
  • receive-webhooks: Receive and verify inbound webhooks from providers like Stripe, GitHub, Twilio, Slack, or Shopify, and deliver them to a local or private service without exposing that service to the public internet. V…
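
To make ngrok-setup and expose-localhost concrete, here is a minimal sketch of the agent CLI commands such a workflow might assemble: the one-time authtoken step, then an HTTP or raw TCP tunnel with an optional Traffic Policy. It assumes the ngrok v3 agent CLI (including the --traffic-policy-file flag, worth checking against your installed version). The helper names, ports, token placeholder, and policy.yml are hypothetical, and this is not the skills' own code.

```python
import shlex
from typing import List, Optional


def authtoken_command(token: str) -> List[str]:
    """Hypothetical helper: argv for the one-time authtoken step."""
    # Assumption: ngrok v3 agent syntax.
    return ["ngrok", "config", "add-authtoken", token]


def tunnel_command(protocol: str, port: int,
                   policy_file: Optional[str] = None) -> List[str]:
    """Hypothetical helper: argv that exposes a local port."""
    if protocol not in ("http", "tcp"):
        raise ValueError(f"unsupported protocol: {protocol}")
    if not 1 <= port <= 65535:
        raise ValueError(f"invalid port: {port}")
    cmd = ["ngrok", protocol, str(port)]
    if policy_file is not None:
        # Assumption: the v3 agent loads a Traffic Policy with this flag.
        cmd += ["--traffic-policy-file", policy_file]
    return cmd


if __name__ == "__main__":
    # Print the commands instead of running them; all values are placeholders.
    print(shlex.join(authtoken_command("YOUR_AUTHTOKEN")))
    print(shlex.join(tunnel_command("http", 8080, "policy.yml")))
    print(shlex.join(tunnel_command("tcp", 22)))  # raw TCP, e.g. SSH
```

Building each command as a list means it can be handed to subprocess.run without a shell, so the token and file path need no quoting.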
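
The "verify" step in receive-webhooks generally means checking that a request really came from the provider. As a rough illustration, this sketch assumes GitHub's scheme (an HMAC-SHA256 of the raw request body, sent as "sha256=<hex digest>" in the X-Hub-Signature-256 header). Other providers sign differently, the skill may perform this check elsewhere, and the function names, secret, and payload are hypothetical.

```python
import hashlib
import hmac


def sign(secret: bytes, body: bytes) -> str:
    """Hypothetical helper: compute a GitHub-style signature header value."""
    digest = hmac.new(secret, body, hashlib.sha256).hexdigest()
    return f"sha256={digest}"


def verify(secret: bytes, body: bytes, header: str) -> bool:
    """Hypothetical helper: True only if the header matches the raw body."""
    expected = sign(secret, body)
    # Constant-time comparison avoids leaking the signature through timing.
    return hmac.compare_digest(expected.encode(), header.encode())


if __name__ == "__main__":
    secret = b"example-shared-secret"      # placeholder secret (assumption)
    body = b'{"action": "opened"}'         # placeholder payload (assumption)
    header = sign(secret, body)            # what the provider would send
    print(verify(secret, body, header))         # True
    print(verify(secret, body + b" ", header))  # False: body was altered
```

The check runs on the raw bytes, before any JSON parsing, because re-serializing the payload can change whitespace or key order and break the signature.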

Supabase

Auto-connect

Manage databases, authentication, and storage.

Vercel

Auto-connect

Analyze, debug, and manage projects and deployments.

Cloudflare

Build websites and applications, and manage your Cloudflare account.

Netlify

Create, deploy, manage, and secure websites on Netlify.

Datadog

Auto-connect

Debug and resolve issues using Datadog telemetry.

Atlassian

Auto-connect

Search, read, and update Jira, Confluence, Bitbucket, Loom, and other Atlassian apps with your existing Atlassian permissions.
