ngrok

Put your apps, APIs, agents and devices online securely: add login, block bad traffic, debug every request.

ngrok is developer infrastructure that routes and secures traffic to your apps, APIs, and AI models. It manages connectivity between all of the tools and platforms you use to put your services online, no matter where they’re deployed or what network they’re on.

Ask Claude to:

- put Google/Microsoft login or an IP allowlist in front of any app
- give a webhook or n8n workflow a stable, free public URL
- route two services on one domain
- see exactly which request failed and why
- connect to devices or APIs in customer networks
- route AI prompts between local LLMs and frontier models
- fail over prompts between frontier and open-weight models

The plugin can also tell you what your plan includes and what you're using. It works with endpoints on your laptop, servers, Kubernetes and device fleets. In Claude Code, it can also start tunnels from your machine.
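
To give a feel for what a login, an IP allowlist and two services on one domain might add up to, here is a minimal sketch that builds one policy document covering all three. It assumes ngrok's Traffic Policy format (the on_http_request phase, the restrict-ips, oauth and forward-internal actions, and the path expression syntax), so check those names against the ngrok docs. The build_policy helper, the /api prefix, the address range and the two internal URLs are hypothetical, and the plugin may produce something different.

```python
import ipaddress
import json


def build_policy(provider, allowed_cidrs, api_url, web_url):
    """Hypothetical helper: allowlist, then login, then path-based routing."""
    # Normalize each range; a malformed CIDR raises ValueError here.
    cidrs = [str(ipaddress.ip_network(cidr)) for cidr in allowed_cidrs]

    def forward(url):
        # Assumption: forward-internal sends the request to an internal endpoint.
        return {"type": "forward-internal", "config": {"url": url}}

    # Assumption: phase, action and config names follow ngrok Traffic Policy,
    # and rules are evaluated in the order listed.
    return {
        "on_http_request": [
            # Reject callers outside the allowlist before anything else runs.
            {"actions": [{"type": "restrict-ips",
                          "config": {"enforce": True, "allow": cidrs}}]},
            # Require a login with the chosen identity provider.
            {"actions": [{"type": "oauth", "config": {"provider": provider}}]},
            # Paths under the hypothetical /api prefix go to the first service.
            {"expressions": ["req.url.path.startsWith('/api')"],
             "actions": [forward(api_url)]},
            # Everything else goes to the second service.
            {"actions": [forward(web_url)]},
        ]
    }


# Hypothetical values: a documentation IP range and two internal URLs.
policy = build_policy(
    "google", ["203.0.113.0/24"], "https://api.internal", "https://web.internal"
)
print(json.dumps(policy, indent=2))
```

The catch-all rule comes last so that the more specific /api rule gets the first chance to match. This sketch only requires that a user log in; limiting access to particular accounts would need a further rule.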

Tools

  • delete_resource
  • docs_get_error
  • docs_get_page
  • docs_search
  • get_resource
  • gw_create_cloud_endpoint
  • gw_create_ip_policy
  • gw_create_ip_policy_rule
  • gw_create_secret
  • gw_create_vault
  • gw_get_connection
  • gw_get_traffic_inspector_request
  • gw_list_agents
  • gw_list_app_users
  • gw_list_certificate_authorities
  • gw_list_domains
  • gw_list_endpoints
  • gw_list_event_destinations
  • gw_list_event_subscriptions
  • gw_list_ip_policies
  • gw_list_ip_policy_rules
  • gw_list_kubernetes_operators
  • gw_list_secrets
  • gw_list_tcp_addresses

Only use plugins from developers you trust. Anthropic does not control which tools developers make available and cannot verify that they will work as intended or that they won’t change.
