NightVision

NightVision: DAST and API Discovery platform that finds exploitable vulnerabilities in web applications and APIs

NightVision is a white-box-assisted DAST (Dynamic Application Security Testing) and API Discovery platform that finds exploitable vulnerabilities in web applications and REST APIs. This plugin brings NightVision's security scanning capabilities directly into your development workflow, letting you configure scans, triage findings, discover APIs, and set up CI/CD integrations through natural language.

The plugin provides four core skills.

Scan Configuration helps you set up DAST scans by creating targets, configuring authentication (Playwright, headers, or cookies), managing projects, recording HTTP traffic for complex workflows, and defining scope exclusions.

Scan Triage interprets scan results from the ZAP and Nuclei engines in SARIF or CSV format, pinpoints vulnerable code using Code Traceback annotations, constructs curl commands to validate findings, and suggests remediations for issues such as SQL injection, XSS, and SSRF.

API Discovery extracts OpenAPI specifications from source code through static analysis of Python, Java, JavaScript, C#, Go, and Ruby frameworks, so no running application is required. It can also diff specs to detect breaking API changes.

CI/CD Integration generates pipeline configurations for GitHub Actions, GitLab CI, Azure DevOps, Jenkins, Bitbucket, and JFrog.
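
To make "diff specs to detect breaking API changes" concrete, here is a minimal sketch of the idea, not NightVision's own diff logic. It checks two common kinds of breakage: removed operations and parameters that become required. The function names and sample endpoints are hypothetical, and the sketch assumes the specs are already parsed into dictionaries, with `$ref` entries resolved and parameters declared on each operation.

```python
from typing import Any

# Path-item keys that OpenAPI 3.0 treats as operations.
HTTP_METHODS = {"get", "put", "post", "delete", "options", "head", "patch", "trace"}


def operations(spec: dict[str, Any]) -> dict[tuple[str, str], dict[str, Any]]:
    """Hypothetical helper: index every operation by (path, method)."""
    return {
        (path, method): op
        for path, item in spec.get("paths", {}).items()
        for method, op in item.items()
        if method in HTTP_METHODS
    }


def required_params(op: dict[str, Any]) -> set[tuple[str, str]]:
    """Hypothetical helper: (location, name) of each required parameter."""
    # Assumption: no $ref entries and no path-level parameters.
    return {(p["in"], p["name"]) for p in op.get("parameters", []) if p.get("required")}


def breaking_changes(old: dict[str, Any], new: dict[str, Any]) -> list[str]:
    """Hypothetical helper: list changes that could break existing clients."""
    old_ops, new_ops = operations(old), operations(new)
    changes = []
    for path, method in sorted(old_ops):
        label = f"{method.upper()} {path}"
        if (path, method) not in new_ops:
            changes.append(f"{label}: operation removed")
            continue
        # Required now but not before: either newly added or previously optional.
        added = required_params(new_ops[path, method]) - required_params(old_ops[path, method])
        for location, name in sorted(added):
            changes.append(f"{label}: {location} parameter '{name}' is now required")
    return changes


# Hypothetical spec fragments, trimmed to the fields used above.
old_spec = {"paths": {
    "/users": {"get": {"parameters": [{"name": "limit", "in": "query"}]}},
    "/sessions": {"delete": {}},
}}
new_spec = {"paths": {
    "/users": {"get": {"parameters": [{"name": "limit", "in": "query", "required": True}]}},
}}

for change in breaking_changes(old_spec, new_spec):
    print(change)
# DELETE /sessions: operation removed
# GET /users: query parameter 'limit' is now required
```

New operations and new optional parameters are deliberately ignored, because existing clients keep working when an API only gains options.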

How to use: Install the NightVision CLI and authenticate with your API token, then try prompts like: "Set up a NightVision scan for my web app at https://myapp.com", "Triage the results from my latest NightVision scan", "Extract an OpenAPI spec from this codebase", or "Add NightVision scanning to my GitHub Actions pipeline". You can also invoke skills directly with /scan-configuration, /scan-triage, /api-discovery, or /ci-cd-integration.
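
For a sense of what the triage prompt works from, the following minimal sketch reads a SARIF 2.1.0 report and orders its findings by severity. It is an illustration rather than the plugin's implementation. The function names, rule IDs, and file path are hypothetical, and it is an assumption that a source location appears in the standard `physicalLocation` field; NightVision's Code Traceback annotations may be stored differently.

```python
from typing import Any

# SARIF 2.1.0 result levels, most severe first.
LEVEL_RANK = {"error": 0, "warning": 1, "note": 2, "none": 3}


def source_location(result: dict[str, Any]) -> str:
    """Hypothetical helper: first file[:line] location, if the result has one."""
    # Assumption: source positions use the standard physicalLocation field.
    for loc in result.get("locations", []):
        physical = loc.get("physicalLocation", {})
        uri = physical.get("artifactLocation", {}).get("uri")
        if uri:
            line = physical.get("region", {}).get("startLine")
            return f"{uri}:{line}" if line else uri
    return "(no source location)"


def triage(sarif: dict[str, Any]) -> list[tuple[str, str, str]]:
    """Hypothetical helper: (level, rule, location) tuples, most severe first."""
    findings = [
        # Simplification: a missing level is treated as "warning" without
        # consulting the rule's default configuration.
        (r.get("level", "warning"), r.get("ruleId", "unknown"), source_location(r))
        for run in sarif.get("runs", [])
        for r in run.get("results", [])
    ]
    return sorted(findings, key=lambda f: LEVEL_RANK.get(f[0], len(LEVEL_RANK)))


# Hypothetical report, trimmed to the fields used above.
report = {"runs": [{"results": [
    {"ruleId": "missing-header", "level": "note"},
    {"ruleId": "sql-injection", "level": "error", "locations": [{
        "physicalLocation": {
            "artifactLocation": {"uri": "app/views.py"},
            "region": {"startLine": 42},
        },
    }]},
]}]}

for level, rule, where in triage(report):
    print(f"{level}: {rule} at {where}")
# error: sql-injection at app/views.py:42
# note: missing-header at (no source location)
```

A SARIF file is JSON, so a real report can be loaded with `json.load` and passed to `triage` in place of the sample dictionary.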

Other plugins

Frontend Design

Frontend design skill for UI/UX implementation

Superpowers

Core skills library for Claude Code: TDD, debugging, collaboration patterns, and proven techniques

Code Review

Automated code review for pull requests using multiple specialized agents with confidence-based scoring

Context7

Upstash Context7 MCP server for up-to-date documentation lookup. Connects to Context7's hosted remote MCP server (https://mcp.context7.com/mcp) to pull version-specific documentation and code examples directly from source repositories into your LLM context. No local Node.js or npx is required. Authenticate with Context7 when prompted.

Code Simplifier

Agent that simplifies and refines code for clarity, consistency, and maintainability while preserving functionality

Playwright

Browser automation and end-to-end testing MCP server by Microsoft. Enables Claude to interact with web pages, take screenshots, fill forms, click elements, and perform automated browser testing workflows.