Nimble

Nimble web data toolkit: search, extract, map, and crawl the web, and work with structured data agents

  • Installs: 2,851

Nimble lets Claude fetch, search, scrape, and crawl the live web. It provides two complementary skills: a Web Expert for immediate data retrieval and an Agent Builder for creating reusable, structured extraction workflows that run at scale. The toolkit connects to Nimble's cloud infrastructure via MCP and the Nimble CLI, and it ships with pre-built agents that extract structured data from 50+ popular websites out of the box.

The Web Expert skill handles one-off fetches, real-time lookups, and live research. It can extract content from any URL, run web searches across eight focus modes (general, coding, news, academic, shopping, social, geo, and location), discover URLs with site mapping, and bulk-crawl entire website sections. It returns results as structured data tables and automatically escalates to a higher render tier for difficult pages.

The Agent Builder skill lets you create, refine, and publish reusable extraction agents for recurring data needs. It searches existing agents before building a new one, supports interactive testing with schema previews, and can generate batch scripts for large-scale runs (50+ items). Agents you build automatically become available to the Web Expert, forming a feedback loop between ad-hoc extraction and repeatable pipelines.

How to use: Ask Claude to do any of the following.

  • Fetch or scrape a webpage (e.g., "scrape the product listings from this URL")
  • Search the web (e.g., "search for recent funding rounds in AI startups")
  • Discover URLs on a site (e.g., "map all blog post URLs on example.com")
  • Build a reusable extractor (e.g., "build an agent to extract job listings from LinkedIn")

You can also use the /search command for quick web lookups (e.g., /search latest Python release notes).
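
To make a request like "map all blog post URLs on example.com" concrete, here is a rough sketch of the filtering it implies once links have been discovered. It uses only the Python standard library and does not call Nimble; filter_mapped_urls, the sample links, and the assumption that posts live under /blog/ are hypothetical.

```python
from typing import Iterable, List
from urllib.parse import urldefrag, urljoin, urlparse


def filter_mapped_urls(base: str, links: Iterable[str], prefix: str) -> List[str]:
    """Hypothetical helper: keep unique same-host URLs below a path prefix."""
    host = urlparse(base).netloc
    seen = set()
    result = []
    for link in links:
        # Resolve relative links and drop fragments such as #comments.
        url = urldefrag(urljoin(base, link)).url
        parts = urlparse(url)
        if parts.netloc != host:
            continue  # Skip links to other sites.
        if not parts.path.startswith(prefix) or parts.path == prefix:
            continue  # Skip other sections and the section index itself.
        if url not in seen:
            seen.add(url)
            result.append(url)
    return result


# Hypothetical links, as a site-mapping step might discover them.
discovered = [
    "/blog/",
    "/blog/launch",
    "/blog/launch#comments",
    "https://example.com/blog/roadmap",
    "/about",
    "https://other.example.org/blog/post",
]
posts = filter_mapped_urls("https://example.com/", discovered, "/blog/")
print(posts)
# ['https://example.com/blog/launch', 'https://example.com/blog/roadmap']
```

A list like this is a natural input for a follow-up crawl or extraction request over the same section.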

Other plugins

Frontend Design

Frontend design skill for UI/UX implementation

Superpowers

Core skills library for Claude Code: TDD, debugging, collaboration patterns, and proven techniques

Code Review

Automated code review for pull requests using multiple specialized agents with confidence-based scoring

Context7

Upstash Context7 MCP server for up-to-date documentation lookup. Connects to Context7's hosted remote MCP server (https://mcp.context7.com/mcp) to pull version-specific documentation and code examples directly from source repositories into your LLM context. No local Node.js or npx is required. Authenticate with Context7 when prompted.

Code Simplifier

Agent that simplifies and refines code for clarity, consistency, and maintainability while preserving functionality

Playwright

Browser automation and end-to-end testing MCP server by Microsoft. Lets Claude interact with web pages, take screenshots, fill forms, click elements, and run automated browser testing workflows.