Nimbus Land

Say "Deploy this to Nimbus Land" and Claude puts your artifact, page or project online, then checks, debugs and configures it. The plugin includes the Nimbus Land connector, a skill that tells Claude how to use it, and, in Claude Code, a card that shows each deploy as it happens.

Other plugins

Frontend Design

Frontend design skill for UI/UX implementation

Superpowers

Core skills library for Claude Code: TDD, debugging, collaboration patterns, and proven techniques

Code Review

Automated code review for pull requests using multiple specialized agents with confidence-based scoring

Context7

Upstash Context7 MCP server for up-to-date documentation lookup. Connects to Context7's hosted remote MCP server (https://mcp.context7.com/mcp) to pull version-specific documentation and code examples directly from source repositories into your LLM context. No local Node.js or npx is required. Authenticate with Context7 when prompted.

Code Simplifier

Agent that simplifies and refines code for clarity, consistency, and maintainability while preserving functionality

Playwright

Browser automation and end-to-end testing MCP server by Microsoft. Enables Claude to interact with web pages, take screenshots, fill forms, click elements, and perform automated browser testing workflows.
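Context7 and Playwright are both MCP servers, but only Context7 is described as hosted. The sketch below shows how that difference might look in an MCP client configuration. Only the Context7 URL comes from the listing. The mcpServers layout, the entry names, the npx launch command for Playwright and the needs_local_runtime helper are assumptions for illustration, not either plugin's actual configuration.

```python
import json

# Assumed layout: a top-level "mcpServers" map, one entry per server.
mcp_config = {
    "mcpServers": {
        # Hosted server: the client only needs a URL (taken from the listing).
        "context7": {
            "type": "http",
            "url": "https://mcp.context7.com/mcp",
        },
        # Local server: the client starts a process. The command and
        # package name are assumptions.
        "playwright": {
            "command": "npx",
            "args": ["@playwright/mcp@latest"],
        },
    }
}


def needs_local_runtime(server: dict) -> bool:
    """Hypothetical helper: True if the entry launches a local command."""
    return "command" in server


# Print the configuration as JSON, then report which entries run locally.
print(json.dumps(mcp_config, indent=2))
for name, server in mcp_config["mcpServers"].items():
    print(name, "local" if needs_local_runtime(server) else "remote")
```

Under these assumptions the Context7 entry has no command to launch, which matches the listing's note that it needs no local Node.js or npx.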