Nimbus Land
Deploy what you build in Claude to the web, then run it: hosting in Canada, with access to logs, errors, and builds.
Nimbus Land is app hosting on servers in Canada, priced in CAD. Say "Deploy this to Nimbus Land" and Claude puts your artifact, page, app, or project online and gives you the link. No Git repository or command line needed.
After that, Claude keeps the app running: it checks status; reads logs, errors, and build logs; sets environment variables (secret values stay masked); rebuilds; and runs one-off commands such as migrations.
New to Nimbus Land? Create an account when you connect. New accounts start with a 14-day free trial that includes $10 CAD of usage, no card needed.
Every call is checked against the access you approved and your role in your organization. Read-only tools are marked as such; tools that make changes ask for your confirmation first.
Tools
- add_sqlite_database
- add_volume
- connect_repo
- create_source_upload
- deploy_app
- deploy_source
- detect_source
- get_analytics
- get_app
- get_app_health
- get_app_logs
- get_browser_vitals
- get_build
- get_build_logs
- get_env
- get_error
- get_trace
- get_traffic
- list_apps
- list_builds
- list_databases
- list_errors
- list_incidents
- list_traces
Only use plugins from developers you trust. Anthropic does not control which tools developers make available and cannot verify that they will work as intended or that they won’t change.

