Ninout

Design, publish, and analyze forms entirely in chat

The official connector for Ninout, the platform behind Ask One, CREATIVE SURVEY, and Fan Fan Fan. Design, build, publish, and analyze forms entirely through conversation with Claude, without opening an admin screen.

What you can do:

- Design a form's structure, questions, choices, and branching logic interactively

- Create and publish forms for a wide range of use cases, from surveys to inquiry forms

- Analyze the structure and branching of existing forms

- Aggregate and analyze collected responses

- Configure AI-assisted input support, external data lookups, webhook notifications, and external service integrations

Claude can build anything from a simple contact form to a complex questionnaire with conditional branching and validation through conversation. Once responses come in, it can analyze them right in the chat.
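
To make conditional branching, validation, and response aggregation concrete, here is a minimal sketch of how the three can fit together. The Question class, its fields, the walk and aggregate helpers, and the sample form are all hypothetical; they are not Ninout's schema or the connector's tool parameters. The sketch assumes single-choice questions, where each answer either triggers a branch or falls through to a default next question.

```python
from collections import Counter
from dataclasses import dataclass, field
from typing import Optional


# Hypothetical data model for illustration only; not Ninout's schema or API.
@dataclass
class Question:
    choices: list[str]                  # allowed answers (validation)
    default_next: Optional[str] = None  # None ends the form
    branches: dict[str, str] = field(default_factory=dict)  # answer -> next id


def walk(form: dict[str, Question], start: str, answers: dict[str, str]) -> list[str]:
    """Return the ids of the questions one respondent sees, validating each answer."""
    path: list[str] = []
    current: Optional[str] = start
    while current is not None:
        if current in path:
            raise ValueError(f"branching loop at {current}")
        question = form[current]
        answer = answers.get(current)
        if answer not in question.choices:
            raise ValueError(f"invalid answer for {current}: {answer!r}")
        path.append(current)
        # A matching branch rule overrides the default next question.
        current = question.branches.get(answer, question.default_next)
    return path


def aggregate(
    form: dict[str, Question], start: str, responses: list[dict[str, str]]
) -> dict[str, Counter]:
    """Count answers per question, only for questions on each respondent's path."""
    counts: dict[str, Counter] = {qid: Counter() for qid in form}
    for answers in responses:
        for qid in walk(form, start, answers):
            counts[qid][answers[qid]] += 1
    return counts


# Hypothetical form: only unsatisfied respondents are asked for a reason.
form = {
    "satisfied": Question(["yes", "no"], "recommend", {"no": "reason"}),
    "reason": Question(["price", "support"], "recommend"),
    "recommend": Question(["yes", "no"]),
}
responses = [
    {"satisfied": "yes", "recommend": "yes"},
    {"satisfied": "no", "reason": "price", "recommend": "no"},
]
counts = aggregate(form, "satisfied", responses)
```

Counting along each respondent's path matters for branched forms: a question that was skipped by a branch has fewer respondents than the form as a whole, so its totals should be read against its own count.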

Using this connector requires an Ask One, CREATIVE SURVEY, or Fan Fan Fan account and a contract for the Ninout MCP option.

Tools

  • add_answer_item
  • create_ai_lookup
  • create_collector
  • create_complete_action
  • create_logic
  • create_lookup
  • create_question
  • create_questionnaire_variable
  • create_service_integration
  • create_sub_item
  • create_survey
  • create_variable
  • delete_ai_lookup
  • delete_answer_item
  • delete_complete_action
  • delete_creative
  • delete_lookup
  • delete_question
  • delete_questionnaire_variable
  • delete_service_integration
  • delete_sub_item
  • delete_variable
  • get_ai_lookup_request
  • get_ai_lookup_response

Only use plugins from developers you trust. Anthropic does not control which tools developers make available and cannot verify that they will work as intended or that they won’t change.

Other plugins

Notion

Auto-connect

Connect your Notion workspace to search, update, and power workflows across tools

HubSpot

Auto-connect

CRM context for every answer, insight, and action

Small Business

Pre-built workflows to help you run and grow your small business. Supports most of the tools you already use. You approve every step that touches money or customers. Install it, then ask Claude to help you get onboarded.

Wispr Flow

Auto-connect

Your meetings, notes, and tasks from Wispr Flow, now available as native context for Claude.

Atlassian

Auto-connect

Search, read, and update Jira, Confluence, Bitbucket, Loom, and other Atlassian apps with your existing Atlassian permissions.

Supabase

Auto-connect

Manage databases, authentication, and storage
