No Cows

Use the no-cows board in Claude through the no-cows MCP connector: see what is next; view cards, goals, the Story, and Jev's lessons; file items; and manage the board (claim, move, comment, label, propose, open a PR). Your admin installs it once, and then everyone has it. Some of its tools post, publish, close, delete, or change access on the no-cows board and in Forgejo, but none of them moves money; the README section "What this server's tools can do" lists each one.

Other plugins

Frontend Design

Frontend design skill for UI/UX implementation.

Superpowers

Core skills library for Claude Code: test-driven development (TDD), debugging, collaboration patterns, and proven techniques.

Code Review

Automated code review for pull requests, using multiple specialized agents with confidence-based scoring.

Context7

Upstash Context7 MCP server for up-to-date documentation lookup. Connects to Context7's hosted remote MCP server (https://mcp.context7.com/mcp) to pull version-specific documentation and code examples directly from source repositories into your LLM context. No local Node.js or npx is required. Authenticate with Context7 when prompted.

Code Simplifier

Agent that simplifies and refines code for clarity, consistency, and maintainability while preserving functionality.

Playwright

Microsoft's MCP server for browser automation and end-to-end testing. Lets Claude interact with web pages, take screenshots, fill forms, click elements, and run automated browser testing workflows.
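To illustrate why a hosted server such as Context7 needs no local Node.js or npx, here is a minimal sketch contrasting a remote MCP server entry with a locally launched one. Only the Context7 URL comes from the listing. The "mcpServers" layout, the "type", "url", "command", and "args" keys, the entry names, and the package name "example-mcp-server" are assumptions for illustration, and the two helper functions are hypothetical; the plugins may configure their servers differently.

```python
import json


def remote_server(url: str) -> dict:
    """Hypothetical helper: the client only needs a URL, nothing runs locally."""
    return {"type": "http", "url": url}  # assumed key names


def local_server(command: str, args: list) -> dict:
    """Hypothetical helper: the client must start this command on your machine."""
    return {"command": command, "args": args}  # assumed key names


# Assumed config layout: one named entry per server.
config = {
    "mcpServers": {
        # Hosted server; the URL is the one given in the Context7 listing.
        "context7": remote_server("https://mcp.context7.com/mcp"),
        # Hypothetical package launched through npx, so Node.js must be installed.
        "local-example": local_server("npx", ["example-mcp-server"]),
    }
}

# Names of entries that require a local process.
needs_local_runtime = [
    name for name, entry in config["mcpServers"].items() if "command" in entry
]

print(json.dumps(config, indent=2))
print(needs_local_runtime)
```

Under these assumptions, only the entry with a "command" key depends on software installed on your machine; the remote entry depends on network access and, for Context7, on authenticating when prompted.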