Noibu

Built for ecommerce, the Noibu plugin links customer experience to revenue. It connects Claude directly to your store's session, error, and conversion data through Noibu, and to the marketing, support, and commerce platforms where you act on those insights. Go beyond analysis: surface what's costing you revenue, take action across your stack, and build workflows that automate work end to end.

Other plugins

Frontend Design

Frontend design skill for UI/UX implementation

Superpowers

Core skills library for Claude Code: TDD, debugging, collaboration patterns, and proven techniques

Code Review

Automated code review for pull requests using multiple specialized agents with confidence-based scoring

Context7

Upstash Context7 MCP server for up-to-date documentation lookup. Connects to Context7's hosted remote MCP server (https://mcp.context7.com/mcp) to pull version-specific documentation and code examples directly from source repositories into your LLM context. No local Node.js or npx is required. Authenticate with Context7 when prompted.

Code Simplifier

Agent that simplifies and refines code for clarity, consistency, and maintainability while preserving functionality

Playwright

Browser automation and end-to-end testing MCP server by Microsoft. Enables Claude to interact with web pages, take screenshots, fill forms, click elements, and perform automated browser testing workflows.
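
Context7 and Playwright are both MCP servers, but Context7 is reached at a hosted URL, while a browser automation server typically runs as a local process. The minimal sketch here shows how a client configuration might express that difference. Only the Context7 URL comes from its listing; the helper name, the server keys, the "mcpServers" layout, and the Playwright launch command are assumptions, and the plugins may configure their servers differently.

```python
import json


def build_mcp_config() -> dict:
    """Hypothetical helper: return one remote and one local MCP server entry."""
    return {
        # Assumed layout: a top-level map of server name to connection settings.
        "mcpServers": {
            # Remote server: only an endpoint is given, so nothing is launched locally.
            "context7": {
                "type": "http",  # assumed transport key and value
                "url": "https://mcp.context7.com/mcp",
            },
            # Local server: the client starts a process (assumed command and package).
            "playwright": {
                "command": "npx",
                "args": ["@playwright/mcp@latest"],
            },
        }
    }


if __name__ == "__main__":
    # Print the configuration as indented JSON.
    print(json.dumps(build_mcp_config(), indent=2))
```

Under these assumptions, the remote entry has no launch command, which is why it needs no local Node.js or npx. It also carries no credentials, since Context7 prompts for authentication.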