Nooks

Nooks is the Revenue Agent Platform where human sellers and AI agents work together to drive pipeline and win more deals.

Ask about your deals, calls and pipeline in Claude, with answers grounded in your Nooks data.

HubSpot

Auto-connect

CRM context for every answer, insight, and action

By HubSpot

monday.com

Auto-connect

Project management & CRM in monday.com, covering projects, tasks, portfolios, boards, workflows, milestones, dependencies, forms, dashboards, cross-project portfolio status, and critical paths.

By monday.com

Apollo.io

Auto-connect

Find leads by hiring and funding signals, enrich contacts, and manage outreach sequences

By Apollo.io

Atlassian

Auto-connect

Search, read and update Jira, Confluence, Bitbucket, Loom and other Atlassian apps with your existing Atlassian permissions.

By Atlassian

Shopify

Build, manage, and analyze your Shopify store

By Shopify

Linear

Auto-connect

Manage issues, projects & team workflows in Linear

By Linear (Linear Orbit, Inc.)
