Norton

Check web and email content for scams

Stay protected while you chat with Claude. Norton brings real-time, AI-powered scam detection, backed by the Norton Genie AI assistant, directly into your conversations. Share a suspicious email, text, message, image, or link to get instant analysis and clear cyber safety guidance, so you can spot phishing, scams, and malicious content before you click. You can also ask everyday questions about security, privacy, identity protection, and device performance, and get trusted answers without leaving the chat.

Tools

  • cybersafety_scam_check
  • cybersafety_threat_advisor
  • product_kb_support
  • message
  • email
  • troubleshooting
  • recommendations

Only use plugins from developers you trust. Anthropic does not control which tools developers make available and cannot verify that they will work as intended or that they won’t change.

Gmail

Draft replies, summarize threads, and search your inbox

By Google

Microsoft 365

Access SharePoint, OneDrive, Outlook, and Teams directly in Claude

By Anthropic

Slack

Auto-connect

Send messages, create canvases, and fetch Slack data

By Slack

Shopify

Build, manage, and analyze your Shopify store

By Shopify

HubSpot

Auto-connect

CRM context for every answer, insight, and action

By HubSpot

Firecrawl

Search and extract web data

By Firecrawl
