NOS

View the latest news

Stay up to date with the NOS connector in Claude. Ask questions about the news and get answers based on the best of nos.nl.

Tools

  • latest_articles
  • search_articles

Only use plugins from developers you trust. Anthropic does not control which tools developers make available and cannot verify that they will work as intended or that they won’t change.

Other plugins

vidIQ

Research and create content for YouTube, Instagram & TikTok

Picsart Media Studio

Turn your clips and photos into finished videos

Zillow

Search homes, rentals, neighborhoods, and affordability

Motion

Browse existing Motion chats, messages, job status, and saved exports.

Eddie AI

Turn hours of footage into a story you can share. Multicam? Synced. Separate audio? Handled. A-roll and B-roll? Logged. Everything else? Eddie's got your back.

Taplio

Run your LinkedIn by talking to Claude. Schedule content, pull inspiration from 5M+ viral posts, and get your analytics as plain answers.
