NotePlan

MCP server for interacting with the NotePlan app on macOS

Read, create, and edit notes and tasks in NotePlan. Manage calendar events and reminders via native macOS integration. Search across all notes with full-text and property filters. Control plugins, themes, and templates. Organize folders, spaces, and tags. All operations run locally on your device.

Tools

  • noteplan_get_notes
  • noteplan_manage_note
  • noteplan_edit_content
  • noteplan_paragraphs
  • noteplan_search
  • noteplan_folders
  • noteplan_filters
  • noteplan_eventkit
  • noteplan_memory
  • noteplan_ui
  • noteplan_plugins
  • noteplan_themes
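
An MCP client invokes tools like these by name through JSON-RPC 2.0 messages. The following is a minimal sketch of how such requests might be built, omitting the initialization handshake. The helper names (build_list_tools, build_tool_call) are hypothetical, and this listing does not give the tools' input schemas.

```python
import json

# Tool names as listed for the NotePlan MCP server.
NOTEPLAN_TOOLS = {
    "noteplan_get_notes", "noteplan_manage_note", "noteplan_edit_content",
    "noteplan_paragraphs", "noteplan_search", "noteplan_folders",
    "noteplan_filters", "noteplan_eventkit", "noteplan_memory",
    "noteplan_ui", "noteplan_plugins", "noteplan_themes",
}


def build_list_tools(request_id: int) -> str:
    """Hypothetical helper: ask the server for its tools and input schemas."""
    message = {"jsonrpc": "2.0", "id": request_id, "method": "tools/list"}
    return json.dumps(message)


def build_tool_call(request_id: int, name: str, arguments: dict) -> str:
    """Hypothetical helper: serialize a tools/call request for a listed tool."""
    if name not in NOTEPLAN_TOOLS:
        raise ValueError(f"unknown NotePlan tool: {name}")
    message = {
        "jsonrpc": "2.0",
        "id": request_id,
        "method": "tools/call",
        "params": {"name": name, "arguments": arguments},
    }
    return json.dumps(message)


list_request = build_list_tools(1)
print(list_request)
```

Sending tools/list first is the safer order, because the response describes the arguments each tool actually accepts.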

Only use plugins from developers you trust. Anthropic does not control which tools developers make available and cannot verify that they will work as intended or that they won’t change.

Google Drive

Search, read, and upload files instantly

By Google

Gmail

Draft replies, summarize threads, and search your inbox

By Google

Google Calendar

Manage your schedule and coordinate meetings effortlessly

By Google

Microsoft 365

Access SharePoint, OneDrive, Outlook, and Teams directly in Claude

By Anthropic

Canva

Auto-connect

Search, create, autofill, and export Canva designs

By Canva

Slack

Auto-connect

Send messages, create canvases, and fetch Slack data

By Slack
