Notion

Notion Skills + Notion MCP server packaged as a Claude Code plugin.

The Notion plugin brings your team's workspace directly into Claude Code. You can search your entire Notion workspace, retrieve pages and databases, create documents, update existing content, and manage database rows, all without leaving your development environment.

The plugin includes four specialized skills from the Notion Cookbook: Knowledge Capture for organizing information, Meeting Intelligence for processing meeting notes, Research Documentation for structuring research findings, and Spec to Implementation for turning specifications into actionable tasks.

How to use: After installation, run slash commands such as /notion-search to find content across your workspace, /notion-create-page to draft new documents, or /notion-query-database to pull data from your databases. You can also ask Claude in plain language to search your Notion workspace, create documentation, set up task tracking, or document code changes in your team's knowledge base.
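
To give a sense of what pulling data from a database involves, here is a minimal sketch of a request like "show in-progress tasks, soonest due date first" written as a filter-and-sort body in the style of Notion's public REST API. It is only an illustration: the plugin works through the Notion MCP server and may shape its requests differently. The helper build_query and the property names "Status" and "Due" are hypothetical, and "Status" is assumed to be a status-type property.

```python
import json


def build_query(status_property, status_value, sort_property, page_size=25):
    """Hypothetical helper: build a filter-and-sort body for a database query."""
    # Notion's public API caps page_size at 100 results per request.
    if not 1 <= page_size <= 100:
        raise ValueError("page_size must be between 1 and 100")
    return {
        # Assumption: the filtered column is a status-type property.
        "filter": {"property": status_property, "status": {"equals": status_value}},
        # Ascending order on a date column puts the earliest date first.
        "sorts": [{"property": sort_property, "direction": "ascending"}],
        "page_size": page_size,
    }


# "Status", "In progress", and "Due" are hypothetical; use your database's own names.
body = build_query("Status", "In progress", "Due")
print(json.dumps(body, indent=2))
```

Because a query like this refers to columns by name, it likely helps to mention the exact column names and values when you ask Claude for database rows.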

Other plugins

Frontend Design

Frontend design skill for UI/UX implementation.

Superpowers

Core skills library for Claude Code: TDD, debugging, collaboration patterns, and proven techniques.

Code Review

Automated code review for pull requests, using multiple specialized agents and confidence-based scoring.

Context7

Upstash Context7 MCP server for up-to-date documentation lookup. Connects to Context7's hosted remote MCP server (https://mcp.context7.com/mcp) to pull version-specific documentation and code examples directly from source repositories into your LLM context. No local Node.js or npx is required. Authenticate with Context7 when prompted.
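
A minimal sketch of why nothing has to run locally: a remote server entry needs only a URL, with no command to launch. It assumes a .mcp.json-style layout with an "mcpServers" key and an "http" transport type; the helper add_remote_server and the entry name "context7" are hypothetical, and the plugin's actual configuration may differ.

```python
import json


def add_remote_server(config, name, url):
    """Hypothetical helper: return a copy of config with one remote MCP server added."""
    # Copy the existing entries so the caller's config is left unmodified.
    servers = dict(config.get("mcpServers", {}))
    # Assumption: remote servers are declared with a transport type and a URL,
    # with no "command" or "args" keys because no local process is started.
    servers[name] = {"type": "http", "url": url}
    return {**config, "mcpServers": servers}


# "context7" is a hypothetical entry name; the URL is the hosted endpoint.
config = add_remote_server({}, "context7", "https://mcp.context7.com/mcp")
print(json.dumps(config, indent=2))
```

The sketch stores no credentials, on the assumption that authentication happens when Context7 prompts for it.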

Code Simplifier

Agent that simplifies and refines code for clarity, consistency, and maintainability while preserving functionality.

Playwright

Browser automation and end-to-end testing MCP server by Microsoft. Enables Claude to interact with web pages, take screenshots, fill forms, click elements, and run automated browser tests.