Notion

Connect your Notion workspace to search, update, and power workflows across tools

Connect Notion to your agent so it works from the same context as your team and other agents. Search your workspace, create and update pages, and save your work back to Notion.

**Key features**

• **Find answers in your workspace:** Search your pages and databases for answers grounded in your team’s knowledge.

• **Turn chats into docs:** Save research, plans, specs, and notes as pages your team can review and edit.

• **Keep projects moving:** Create tasks, update statuses, and add notes to your databases directly from chat.

• **Share one brain across agents:** Store memories and skills in Notion so your agents follow your preferences and ways of working.

**Tools**

  • notion-search
  • notion-fetch
  • notion-create-pages
  • notion-update-page
  • notion-query-data-sources
  • notion-memory-search
  • notion-create-comment
  • notion-get-comments
  • notion-query-meeting-notes
  • notion-create-database
  • notion-update-data-source
  • notion-duplicate-page
  • notion-get-enabled-skills
  • notion-update-enabled-skills
  • notion-convert-page-to-skill
  • notion-upload-skill
  • notion-download-skill
  • notion-list-recent-pages
  • notion-list-favorite-pages
  • notion-list-shared-pages
  • notion-list-private-pages
  • notion-query-multiple-data-sources
  • notion-create-view
  • notion-update-view
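
To show how an agent might address these tools by name, here is a minimal sketch, assuming the plugin exposes them over the Model Context Protocol (MCP), where a tool is invoked with a JSON-RPC 2.0 `tools/call` request. The tool names come from the list above. The helper `build_tool_call` is hypothetical and the arguments are left empty, so check each tool's actual input schema before filling them in.

```python
import json

# A subset of the tool names from the list above.
KNOWN_TOOLS = {"notion-search", "notion-fetch", "notion-create-pages"}


def build_tool_call(request_id, name, arguments):
    """Hypothetical helper: serialize one tool call as a JSON string.

    Assumption: the tools are served over MCP (JSON-RPC 2.0 "tools/call").
    This only builds the message; it does not send anything.
    """
    if name not in KNOWN_TOOLS:
        # Fail early on a typo instead of sending a bad request.
        raise ValueError(f"unknown tool: {name}")
    return json.dumps({
        "jsonrpc": "2.0",
        "id": request_id,
        "method": "tools/call",
        "params": {"name": name, "arguments": arguments},
    })


# Fill in the arguments from the tool's input schema.
search_request = build_tool_call(1, "notion-search", {})
print(search_request)
```

When you use the plugin from chat, you would not normally write these messages yourself; the sketch only shows where a tool name fits in a request.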

Only use plugins from developers you trust. Anthropic does not control which tools developers make available and cannot verify that they will work as intended or that they won’t change.

Zoom for Claude

Auto-connect

Search, recap, and act on your Zoom meetings

By Zoom

Google Drive

Search, read, and upload files instantly

By Google

Microsoft 365

Access SharePoint, OneDrive, Outlook, and Teams directly in Claude

By Anthropic

Slack

Auto-connect

Send messages, create canvases, and fetch Slack data

By Slack

Atlassian

Auto-connect

Search, read, and update Jira, Confluence, Bitbucket, Loom, and other Atlassian apps with your existing Atlassian permissions

By Atlassian

Supabase

Auto-connect

Manage databases, authentication, and storage

By Supabase
