Notion Memory

Long-term memory for Claude across sessions via Notion, bundled with the four official Anthropic Notion skills (knowledge-capture, meeting-intelligence, research-documentation, spec-to-implementation).

What’s included

  • notion-knowledge-capture: Transforms conversations and discussions into structured documentation pages in Notion. Captures insights, decisions, and knowledge from chat context, formats them appropriately, and saves to wikis or data…
  • notion-meeting-intelligence: Prepares meeting materials by gathering context from Notion, enriching it with Claude research, and creating both an internal pre-read and an external agenda saved to Notion. Helps you arrive prepared with…
  • notion-memory
  • notion-research-documentation: Searches across your Notion workspace, synthesizes findings from multiple pages, and creates comprehensive research documentation saved as new Notion pages. Turns scattered information into structured…
  • notion-spec-to-implementation: Turns product or tech specs into concrete Notion tasks that Claude Code can implement. Breaks down spec pages into detailed implementation plans with clear tasks, acceptance criteria, and progress tra…

Atlassian

Auto-connect

Search, read, and update Jira, Confluence, Bitbucket, Loom, and other Atlassian apps with your existing Atlassian permissions.

Vercel

Auto-connect

Analyze, debug, and manage projects and deployments.

Linear

Auto-connect

Manage issues, projects, and team workflows in Linear.

Context7

Up-to-date docs for LLMs and AI code editors.

Wispr Flow

Auto-connect

Your meetings, notes, and tasks from Wispr Flow, now available as native context for Claude.

Notion

Auto-connect

Connect your Notion workspace to search, update, and power workflows across tools.
