Notra

Track AI search visibility

Notra helps teams understand and improve how their brand appears in AI search. Create buyer personas, test the conversations they have with AI assistants, and see who gets cited instead of you. Then produce content and get backlink suggestions to change the outcome.
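As a rough illustration of the "who gets cited instead of you" step, here is a minimal sketch. It assumes each AI answer has already been reduced to a list of the domains it cites. The function names, the data shape, and the .example domains are hypothetical; this is not Notra's API or scoring method.

```python
from collections import Counter


def visibility(answers, brand):
    """Hypothetical helper: fraction of answers that cite `brand`."""
    if not answers:
        return 0.0
    return sum(brand in cited for cited in answers) / len(answers)


def cited_instead(answers, brand):
    """Hypothetical helper: rank domains cited in answers that omit `brand`."""
    counts = Counter()
    for cited in answers:
        if brand not in cited:
            counts.update(set(cited))  # count each domain once per answer
    # Most frequent first; ties broken alphabetically for stable output.
    return sorted(counts.items(), key=lambda item: (-item[1], item[0]))


# Assumed input: one list of cited domains per AI answer (placeholder data).
answers = [
    ["ourbrand.example", "rival-a.example"],
    ["rival-a.example", "rival-b.example"],
    ["rival-a.example"],
    ["ourbrand.example"],
]

print(visibility(answers, "ourbrand.example"))     # 0.5
print(cited_instead(answers, "ourbrand.example"))  # [('rival-a.example', 2), ('rival-b.example', 1)]
```

Counting each domain once per answer keeps a single citation-heavy response from dominating the ranking.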

Tools

  • approve_geo_content_brief
  • create_chat
  • create_event_trigger
  • create_geo_prompt
  • create_geo_scan
  • create_geo_sequence
  • create_github_integration
  • create_post
  • create_project
  • create_schedule
  • create_skill
  • delete_brand_identity
  • delete_event_trigger
  • delete_geo_competitor
  • delete_geo_prompt
  • delete_geo_sequence
  • delete_integration
  • delete_post
  • delete_project
  • delete_schedule
  • delete_skill
  • generate_brand_identity
  • generate_post
  • get_brand_identity

Only use plugins from developers you trust. Anthropic does not control which tools developers make available and cannot verify that they will work as intended or that they won’t change.

HubSpot

Auto-connect

CRM context for every answer, insight, and action

By HubSpot

Metricool Social Media Management

Schedule posts, analyze, and manage social media with AI

By Metricool

Windsor.ai

Report on Instagram, Meta Ads, Google Ads, Google Analytics, Google Search Console, Google Business Profile, YouTube, TikTok, LinkedIn, and 350+ sources, and manage ads and posts.

By Windsor.ai

Windsor.ai for Social Media

Analyze and post organic social content across Instagram, Facebook, TikTok, YouTube, LinkedIn, Threads, and Google Business Profile. Reply to comments and reviews, and update videos and listings.

By Windsor.ai

Apollo.io

Auto-connect

Find leads by hiring and funding signals, enrich contacts, and manage outreach sequences

By Apollo.io

Jotform

Create forms, surveys, and quizzes, and analyze submissions

By Jotform
