Novasol

Search holiday homes across Europe

NOVASOL helps travelers discover holiday homes, holiday apartments, and vacation destinations across Europe.

Search thousands of bookable holiday properties across 18 European countries, all within a conversation.

Tell Claude where and when you want to go, how many guests are coming, your budget, and any must-have features. It will surface a ranked carousel of matching homes with names, locations, prices, review scores, bedroom counts, and pet policies.

Refine on the fly: change dates, shift your destination, tighten your budget, or add amenities, and the results update instantly. Standout properties are highlighted so you can go straight to a property's card to see photos, full amenity lists, and booking options.

This app covers self-catering holiday rental search only. It does not cover hotels, flights, car hire, package holidays, city apartments for short-term urban stays, aggregate price statistics, or any booking or payment action.
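The search-then-refine flow can be pictured with a minimal sketch. Everything in it is hypothetical: the `Home` and `Criteria` types, their fields, the `search` function, and the sample listings are illustrative, not NOVASOL's actual schema or data. Ranking and date availability are left out for brevity.

```python
from __future__ import annotations

from dataclasses import dataclass, replace


# Hypothetical types: these names and fields are not NOVASOL's real schema.
@dataclass(frozen=True)
class Home:
    name: str
    country: str
    price: float
    review_score: float
    sleeps: int
    amenities: frozenset[str]


@dataclass(frozen=True)
class Criteria:
    country: str
    guests: int
    max_price: float
    must_have: frozenset[str] = frozenset()


def search(homes: list[Home], c: Criteria) -> list[Home]:
    """Keep homes that meet every criterion."""
    return [
        h for h in homes
        if h.country == c.country
        and h.sleeps >= c.guests
        and h.price <= c.max_price
        and c.must_have <= h.amenities  # every must-have feature is present
    ]


# Made-up sample listings, for illustration only.
HOMES = [
    Home("Home A", "Denmark", 900, 8.6, 6, frozenset({"sauna", "pets"})),
    Home("Home B", "Denmark", 1200, 9.1, 8, frozenset({"pool"})),
    Home("Home C", "Croatia", 700, 9.4, 4, frozenset({"pets"})),
    Home("Home D", "Denmark", 650, 7.9, 4, frozenset({"pets"})),
]

first = Criteria(country="Denmark", guests=4, max_price=1300)
print([h.name for h in search(HOMES, first)])    # ['Home A', 'Home B', 'Home D']

# Refinement: tighten the budget and require pets, keeping the other criteria.
refined = replace(first, max_price=1000, must_have=frozenset({"pets"}))
print([h.name for h in search(HOMES, refined)])  # ['Home A', 'Home D']
```

In this sketch, a refinement changes only the fields the traveler mentions, so the destination and guest count carry over from the first request.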

Tools

  • search-properties

Only use plugins from developers you trust. Anthropic does not control which tools developers make available and cannot verify that they will work as intended or that they won’t change.

Booking.com

Find hotels, homes and more

By Booking BV

Expedia

Plan travel: search flights and hotels with real-time prices and maps

By Expedia Group

Kiwi.com

Search flights in Claude

By Kiwi.com

AccuWeather®

Hyper-local forecasts & alerts

By AccuWeather Inc.

lastminute.com

Search, compare and book flights, dynamic packages (flight + hotel) and hotels across global airlines and hotel suppliers.

By lastminute.com

SlickTrip

Search flights, hotels and seats, then get alerted the moment a price drops.

By SlickTrip
