Novu

Skills for building multi-channel notifications with Novu: design workflows, author Dashboard step content, trigger notifications, manage subscribers and preferences, add the in-app Inbox, define workflows in code with @novu/framework, and connect a Novu managed agent to a channel.
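
To make the "trigger notifications" step concrete, here is a minimal sketch that builds (but does not send) an HTTP request to start a workflow for one subscriber. The endpoint URL, the ApiKey authorization scheme, and the name/to/payload body fields are assumptions about Novu's REST API and should be checked against its current documentation. The helper function, workflow ID, subscriber ID, and payload are hypothetical.

```python
import json
import urllib.request

# Assumption: Novu's hosted trigger endpoint; verify against current docs.
NOVU_TRIGGER_URL = "https://api.novu.co/v1/events/trigger"


def build_trigger_request(
    api_key: str, workflow_id: str, subscriber_id: str, payload: dict
) -> urllib.request.Request:
    """Hypothetical helper: build a POST request that triggers one workflow."""
    # Assumption: these body field names match the trigger API.
    body = {
        "name": workflow_id,                    # which workflow to run
        "to": {"subscriberId": subscriber_id},  # who receives it
        "payload": payload,                     # data for the step content
    }
    return urllib.request.Request(
        NOVU_TRIGGER_URL,
        data=json.dumps(body).encode("utf-8"),
        headers={
            # Assumption: API keys are sent with the "ApiKey" scheme.
            "Authorization": f"ApiKey {api_key}",
            "Content-Type": "application/json",
        },
        method="POST",
    )


# Hypothetical values; nothing is sent until urllib.request.urlopen(request).
request = build_trigger_request(
    "YOUR_API_KEY", "order-shipped", "user-123", {"orderId": "A-1001"}
)
```

The request names a workflow and a subscriber but no channel, so under these assumptions the choice of channels is left to the workflow definition and the subscriber's preferences.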

Other plugins

Frontend Design

Frontend design skill for UI/UX implementation.

Superpowers

Core skills library for Claude Code: test-driven development (TDD), debugging, collaboration patterns, and proven techniques.

Code Review

Automated code review for pull requests, using multiple specialized agents and confidence-based scoring.
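
One way confidence-based scoring across several agents could work is sketched here: merge duplicate findings, keep the highest score for each, and report only those at or above a cutoff. This illustrates the general idea and is not the plugin's actual logic. The 0 to 100 scale and the cutoff of 80 match the plugin's confidence scale and default threshold; the Finding type, the merge rule, and the sample findings are hypothetical.

```python
from dataclasses import dataclass


@dataclass(frozen=True)
class Finding:
    """Hypothetical record of one issue reported by one review agent."""
    agent: str
    location: str    # e.g. "file.py:10"
    issue: str
    confidence: int  # scale: 0 to 100


def select_findings(findings: list, cutoff: int = 80) -> list:
    """Hypothetical filter; the default cutoff of 80 matches the plugin's default threshold."""
    best = {}
    for finding in findings:
        # Assumed merge rule: same location and issue means a duplicate.
        key = (finding.location, finding.issue)
        if key not in best or finding.confidence > best[key].confidence:
            best[key] = finding
    # Drop low-confidence findings, then list the most confident first.
    kept = [f for f in best.values() if f.confidence >= cutoff]
    return sorted(kept, key=lambda f: f.confidence, reverse=True)


# Hypothetical output from three agents.
reported = select_findings([
    Finding("bugs", "app.py:10", "unchecked None", 70),
    Finding("history", "app.py:10", "unchecked None", 90),
    Finding("style", "app.py:42", "long line", 40),
    Finding("bugs", "db.py:7", "unclosed connection", 85),
])
```

Raising the cutoff trades missed issues for fewer false positives in the posted review.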

Context7

Upstash Context7 MCP server for up-to-date documentation lookup. Connects to Context7's hosted remote MCP server (https://mcp.context7.com/mcp) to pull version-specific documentation and code examples directly from source repositories into your LLM context. No local Node.js or npx is required. Authenticate with Context7 when prompted.

Code Simplifier

Agent that simplifies and refines code for clarity, consistency, and maintainability while preserving its functionality.

Playwright

Browser automation and end-to-end testing MCP server by Microsoft. Lets Claude interact with web pages, take screenshots, fill forms, click elements, and run automated browser testing workflows.
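
Context7 and Playwright are both MCP servers, and a client might register them in different ways: one by URL, the other as a local process. This minimal sketch builds such a configuration as JSON. Only the Context7 URL comes from the listing; the mcpServers layout, the type/url and command/args keys, the server names, and the @playwright/mcp package launched through npx are assumptions, and the plugins themselves may be configured differently.

```python
import json

# Assumption: the client reads an "mcpServers" map keyed by server name.
config = {
    "mcpServers": {
        # Remote server: only a URL is needed, so no local Node.js or npx.
        # The "type" and "url" keys are assumed.
        "context7": {
            "type": "http",
            "url": "https://mcp.context7.com/mcp",
        },
        # Local server: the client starts a process on this machine.
        # The "command"/"args" keys and the package name are assumed.
        "playwright": {
            "command": "npx",
            "args": ["@playwright/mcp@latest"],
        },
    }
}

# Serialize to the JSON text a client configuration file would hold.
config_json = json.dumps(config, indent=2)
print(config_json)
```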