NPI Registry

Access the US National Provider Identifier (NPI) Registry

The NPI Registry Connector gives Claude access to the US National Provider Identifier (NPI) Registry, which contains information about all HIPAA-covered healthcare providers in the United States.

Tools

  • npi_lookup
  • npi_search
  • npi_validate
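
The listing names these tools without describing their parameters or behavior. As a rough illustration of what validating an NPI can involve, here is a minimal sketch of the standard NPI check-digit test: an NPI is 10 digits, and it passes when the Luhn checksum succeeds over the number prefixed with 80840. The function name has_valid_npi_format is hypothetical, and it is an assumption that npi_validate performs a check like this one.

```python
# Hypothetical helper for illustration; not the connector's npi_validate tool.
# Assumption: "validate" here means a format and check-digit test only.

NPI_PREFIX = "80840"  # prepended to the NPI before running the Luhn check


def has_valid_npi_format(npi: str) -> bool:
    """Return True if npi is 10 ASCII digits with a correct Luhn check digit."""
    if len(npi) != 10 or not (npi.isascii() and npi.isdigit()):
        return False

    total = 0
    # Walk right to left; position 0 is the check digit itself.
    for position, char in enumerate(reversed(NPI_PREFIX + npi)):
        digit = int(char)
        if position % 2 == 1:
            # Double every second digit, folding two-digit results to one digit.
            digit *= 2
            if digit > 9:
                digit -= 9
        total += digit
    return total % 10 == 0


print(has_valid_npi_format("1234567893"))  # True
print(has_valid_npi_format("1234567890"))  # False: wrong check digit
```

A passing check digit only shows that the number is well formed. Confirming that it is assigned to a provider requires a lookup in the registry itself.
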

Vercel

Auto-connect

Analyze, debug, and manage projects and deployments

By Vercel

PubMed

Search biomedical literature from PubMed

By Anthropic

Context7

Up-to-date docs for LLMs and AI code editors

By Context7

Stripe

Payment processing and financial infrastructure tools

By Stripe

Microsoft Learn

Search trusted Microsoft docs to power your development

By Microsoft

Clinical Trials

Access ClinicalTrials.gov data

By Anthropic
