NSDAP Archiv - DER SPIEGEL

Search for NSDAP (Nazi Party) members

DER SPIEGEL has made the Nazi Party membership records searchable. Was your grandfather a member of the Nazi Party, the SS, or the Waffen-SS? What does that tell you, and how can you dig deeper into your family’s history?

Tools

  • answer_background_question
  • get_feedback_contact
  • get_membership_record
  • search_membership_records

Only use plugins from developers you trust. Anthropic does not control which tools developers make available and cannot verify that they will work as intended or that they won’t change.

Notion

Auto-connect

Connect your Notion workspace to search, update, and power workflows across tools

Supabase

Auto-connect

Manage databases, authentication, and storage

vidIQ

Research and create for YouTube, Instagram & TikTok

Small Business

Pre-built workflows to help you run and grow your small business. Supports most of the tools you already use. You approve every step that touches money or customers. Install it, then ask Claude to help you get onboarded.

Airtable

Bring your structured data to Claude

Cloudflare

Build websites and applications, and manage your Cloudflare account
