NumbersGame

QuickBooks Online and Xero bookkeeping inside Claude, through the NumbersGame MCP servers and the NumbersGame Wizard skill: month-end close, book reviews, bank feed coding, reconciliations, and client reports.

Other plugins

Frontend Design

Frontend design skill for UI/UX implementation.

Superpowers

Core skills library for Claude Code: TDD, debugging, collaboration patterns, and proven techniques.

Code Review

Automated code review for pull requests, using multiple specialized agents with confidence-based scoring.
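
A minimal sketch of what confidence-based scoring across several agents could look like, not the plugin's actual implementation. The 0 to 100 scale and the default cutoff of 80 match the plugin's. The Finding type, the select_findings helper, and the rule for merging duplicates are all hypothetical.

```python
from dataclasses import dataclass


# Hypothetical record for one issue reported by one review agent.
@dataclass(frozen=True)
class Finding:
    agent: str
    location: str
    message: str
    confidence: int  # scale: 0 to 100


# Hypothetical helper; the default cutoff of 80 matches the plugin's default threshold.
def select_findings(findings, threshold=80):
    # Assumed merge rule: if several agents report the same issue at the
    # same location, keep the report with the highest confidence.
    best = {}
    for finding in findings:
        key = (finding.location, finding.message)
        if key not in best or finding.confidence > best[key].confidence:
            best[key] = finding

    # Drop findings below the cutoff and list the rest, most confident first.
    kept = [f for f in best.values() if f.confidence >= threshold]
    return sorted(kept, key=lambda f: f.confidence, reverse=True)
```

Raising the cutoff trades coverage for fewer low-confidence comments on the pull request.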

Context7

Upstash Context7 MCP server for up-to-date documentation lookup. Connects to Context7's hosted remote MCP server (https://mcp.context7.com/mcp) to pull version-specific documentation and code examples directly from source repositories into your LLM context. No local Node.js or npx is required. Authenticate with Context7 when prompted.
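
A minimal sketch of a client configuration entry for a hosted server like this one, assuming the client reads a JSON file with an "mcpServers" map and accepts "type" and "url" keys. Only the URL comes from the description above; the key names and the entry name "context7" are assumptions, and the plugin's own configuration may differ.

```python
import json

# Assumed layout: an "mcpServers" map keyed by a name you choose.
config = {
    "mcpServers": {
        "context7": {  # hypothetical entry name
            "type": "http",  # assumed key and value for a remote server
            "url": "https://mcp.context7.com/mcp",
        }
    }
}

# Serialize the entry as JSON for a client configuration file.
config_json = json.dumps(config, indent=2)
print(config_json)
```

The entry holds a URL rather than a command to launch, which is why nothing needs to run locally.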

Code Simplifier

Agent that simplifies and refines code for clarity, consistency, and maintainability while preserving functionality.

Playwright

Microsoft's MCP server for browser automation and end-to-end testing. Lets Claude interact with web pages, take screenshots, fill forms, click elements, and run automated browser testing workflows.
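
A minimal sketch of how a client might register this server, assuming it runs as a local process started through npx. The "mcpServers" layout, the "command" and "args" keys, the entry name "playwright", and the package name @playwright/mcp are assumptions not stated above, so check them against the plugin's own configuration.

```python
import json

# Assumed layout: an "mcpServers" map whose entries name a command to launch.
config = {
    "mcpServers": {
        "playwright": {  # hypothetical entry name
            "command": "npx",  # assumes Node.js is installed locally
            "args": ["@playwright/mcp@latest"],  # assumed package name
        }
    }
}

# Serialize the entry as JSON for a client configuration file.
config_json = json.dumps(config, indent=2)
print(config_json)
```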