NumbersGame MCP

Query and update QuickBooks Online and Xero from Claude: invoices, bills, reports, and reconciliations.

Numbers Game connects your QuickBooks Online and Xero books to Claude, so you can ask questions about a client's ledger and act on the answers in the same conversation.

Pull the standard financial reports (P&L, balance sheet, cash flow, trial balance, general ledger, accounts receivable (AR) and accounts payable (AP) aging, and transaction lists) and drill from a total straight into the transactions behind it. Search invoices, bills, journal entries, purchases, deposits, customers, vendors, items, and accounts by any field the ledger can filter on.
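
To show what drilling from a total into its transactions means, here is a minimal sketch of an AR aging report that keeps the invoices behind each total. It is not the connector's code: the function names, the invoice fields (id, due, balance), the 30-day ranges, and the sample invoices are all assumptions for illustration.

```python
from collections import defaultdict
from datetime import date
from decimal import Decimal


def bucket_for(due, as_of):
    """Name the aging range for a due date (30-day ranges are an assumption)."""
    days_overdue = (as_of - due).days
    if days_overdue <= 0:
        return "current"
    if days_overdue <= 30:
        return "1-30"
    if days_overdue <= 60:
        return "31-60"
    if days_overdue <= 90:
        return "61-90"
    return "over 90"


def ar_aging(invoices, as_of):
    """Group open invoices by range, keeping both the total and the rows."""
    grouped = defaultdict(list)
    for invoice in invoices:
        if invoice["balance"] > 0:  # fully paid invoices do not age
            grouped[bucket_for(invoice["due"], as_of)].append(invoice)
    return {
        name: {"total": sum(row["balance"] for row in rows), "invoices": rows}
        for name, rows in grouped.items()
    }


# Hypothetical invoices and field names.
invoices = [
    {"id": "INV-1", "due": date(2024, 7, 10), "balance": Decimal("500.00")},
    {"id": "INV-2", "due": date(2024, 6, 15), "balance": Decimal("250.00")},
    {"id": "INV-3", "due": date(2024, 6, 5), "balance": Decimal("120.50")},
    {"id": "INV-4", "due": date(2024, 5, 1), "balance": Decimal("0.00")},
]
report = ar_aging(invoices, as_of=date(2024, 6, 30))

print(report["1-30"]["total"])  # 370.50
print([row["id"] for row in report["1-30"]["invoices"]])  # ['INV-2', 'INV-3']
```

Storing the rows next to each total is what makes the drill-down possible without a second lookup.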

Then write back: create and update invoices, bills, payments, journal entries, credit memos, estimates, purchase orders, and sales receipts; apply credits, convert a purchase order to a bill, void or delete what shouldn't be there; email invoices, estimates, and purchase orders to the customer; and attach supporting documents to any record.
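
A journal entry in a double-entry ledger needs total debits equal to total credits. As a rough sketch of a check you might run before writing one back, the code below assumes a simple line format (account, debit, credit); the function name, field names, and amounts are hypothetical and do not describe how the connector validates entries.

```python
from decimal import Decimal


def is_balanced(lines):
    """Return True when debits equal credits and the entry is not empty."""
    zero = Decimal("0")
    debits = sum((line.get("debit", zero) for line in lines), zero)
    credits = sum((line.get("credit", zero) for line in lines), zero)
    return debits == credits and debits > zero


# Hypothetical entry: rent paid partly from the bank, partly accrued.
entry = [
    {"account": "Rent Expense", "debit": Decimal("1200.00")},
    {"account": "Checking", "credit": Decimal("1000.00")},
    {"account": "Accrued Liabilities", "credit": Decimal("200.00")},
]

print(is_balanced(entry))  # True
print(is_balanced(entry[:2]))  # False: 200.00 of credits is missing
```

Decimal is used instead of float so that cent amounts compare exactly.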

Built for bookkeepers and accounting firms: connect several client companies under one login, invite your team with per-user access to only the companies they work on, and keep every tool call logged. Claude tells you plainly when a company's ledger or subscription tier can't answer a request, rather than guessing.
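
One way per-user company access and call logging could fit together is sketched below. This is an assumption about the general pattern, not the product's implementation: the users, companies, ACCESS map, AUDIT_LOG list, and call_tool helper are all hypothetical.

```python
from datetime import datetime, timezone

# Hypothetical map of each team member to the companies they work on.
ACCESS = {"dana": {"acme"}, "lee": {"acme", "globex"}}
AUDIT_LOG = []  # stand-in for durable log storage


def call_tool(user, company, tool, handler):
    """Log the attempt, then run the handler only if the user has access."""
    allowed = company in ACCESS.get(user, set())
    AUDIT_LOG.append({
        "at": datetime.now(timezone.utc).isoformat(),
        "user": user,
        "company": company,
        "tool": tool,
        "allowed": allowed,
    })
    if not allowed:
        raise PermissionError(f"{user} has no access to {company}")
    return handler()


result = call_tool("lee", "globex", "create_invoice", lambda: "created")

try:
    call_tool("dana", "globex", "create_invoice", lambda: "created")
except PermissionError as error:
    print(error)  # dana has no access to globex
```

Writing the log entry before the access decision is enforced means refused calls are recorded alongside successful ones.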

Tools

  • apply_credit_memo
  • apply_vendor_credit
  • approve_bank_transactions
  • book_bank_transaction
  • bulk_assign_classification
  • bulk_book_bank_transactions
  • bulk_create_transactions
  • complete_report_run
  • convert_purchase_order_to_bill
  • create_account
  • create_bill
  • create_bill_payment
  • create_class
  • create_credit_memo
  • create_customer
  • create_department
  • create_deposit
  • create_employee
  • create_estimate
  • create_invoice
  • create_item
  • create_journal_entry
  • create_payment
  • create_purchase
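
Claude invokes these tools for you, but it may help to see what a call looks like underneath. In MCP, a client sends a JSON-RPC 2.0 request with the method tools/call, a tool name, and an arguments object. The sketch below builds such a request for create_invoice with its own build_tool_call helper and leaves the arguments object empty, since this page does not list the tools' input schemas.

```python
import json


def build_tool_call(request_id, tool_name, arguments):
    """Serialize an MCP tools/call request as a JSON-RPC 2.0 message."""
    return json.dumps({
        "jsonrpc": "2.0",
        "id": request_id,
        "method": "tools/call",
        "params": {"name": tool_name, "arguments": arguments},
    })


# Arguments left empty: the real field names come from the server's schema.
message = build_tool_call(
    1,
    "create_invoice",
    {},
)
print(message)
```

The actual argument names for each tool would come from the inputSchema the server returns in response to a tools/list request.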

Only use plugins from developers you trust. Anthropic does not control which tools developers make available and cannot verify that they will work as intended or that they won’t change.
