NumbersGame MCP Square

Record your clients' Square sales in their books

Numbers Game – Square lets accounting firms book each client's Square point-of-sale activity into that client's QuickBooks Online or Xero books from Claude, and manage the client's Square invoices and subscriptions.

Ask Claude to:

- Get a new Square account ready to book: one read-only look at its locations, catalog categories with 30 days of sales, payout destinations, and the ledger accounts still to map.

- Book the month's sales: a summary journal per location, covering card and cash takings, gift cards, tips, sales tax, refunds and discounts. Each category goes to the income account the firm chose. Claude shows you the journal first and posts only that journal.

- Book payouts and fees: match each Square payout to the bank and record its processing fees.

- Tie out: compare Square's totals with what was booked, and see what was held back and why.

- Chase what's owed: list Square invoices by days past due, and look up customers, invoices and subscriptions on request.
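
To make the monthly summary journal concrete, here is a minimal sketch of how one location's figures could become a balanced entry. It is not the connector's code: the function, field names, account names and amounts are all hypothetical. It assumes amounts in integer cents, category sales before discounts and refunds, and takings net of refunds.

```python
def build_summary_journal(sales_by_category, totals, income_map):
    """Hypothetical helper: return (account, cents) lines, debit > 0, credit < 0."""
    unmapped = sorted(set(sales_by_category) - set(income_map))
    if unmapped:
        # Assumption: refuse to build a journal while a category has no account.
        raise ValueError(f"unmapped categories: {unmapped}")

    # Account names below are assumed for illustration.
    lines = [
        ("Square clearing", totals["card"]),
        ("Cash on hand", totals["cash"]),
        ("Gift card liability", totals["gift_redeemed"]),
        ("Discounts", totals["discounts"]),
        ("Refunds", totals["refunds"]),
        ("Gift card liability", -totals["gift_sold"]),
        ("Tips payable", -totals["tips"]),
        ("Sales tax payable", -totals["tax"]),
    ]
    # Credit each category to the income account the firm chose.
    lines += [(income_map[c], -amt) for c, amt in sales_by_category.items()]

    if sum(amt for _, amt in lines) != 0:
        raise ValueError("journal does not balance")
    return lines


# Made-up figures for one location and one month.
journal = build_summary_journal(
    {"Coffee": 100_000, "Retail": 50_000},
    {"card": 140_000, "cash": 28_000, "gift_redeemed": 4_000,
     "discounts": 5_000, "refunds": 2_000, "gift_sold": 10_000,
     "tips": 8_000, "tax": 11_000},
    {"Coffee": "Food and drink income", "Retail": "Merchandise income"},
)
print(sum(amt for _, amt in journal if amt > 0))  # total debits: 179000
```

Integer cents avoid floating-point rounding, so the balance check can be an exact comparison with zero.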
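
Payout booking and tie-out can be sketched along these lines. The matching rule (exact net amount within a three-day window), the function names, the account names and the amounts are assumptions for illustration; the connector may match differently.

```python
from datetime import date


def match_payout(payout, bank_lines, window_days=3):
    """Hypothetical rule: same net amount, landing 0 to window_days days later."""
    candidates = [
        line for line in bank_lines
        if line["amount"] == payout["net"]
        and 0 <= (line["date"] - payout["date"]).days <= window_days
    ]
    # Zero or several candidates: leave it unmatched rather than guess.
    return candidates[0] if len(candidates) == 1 else None


def payout_journal(payout):
    """Debit bank and fees, credit clearing for their sum (assumed accounts)."""
    return [
        ("Bank", payout["net"]),
        ("Processing fees", payout["fees"]),
        ("Square clearing", -(payout["net"] + payout["fees"])),
    ]


def tie_out(square_totals, booked_totals):
    """Return Square minus booked for every key where the two differ."""
    keys = sorted(set(square_totals) | set(booked_totals))
    diffs = {k: square_totals.get(k, 0) - booked_totals.get(k, 0) for k in keys}
    return {k: d for k, d in diffs.items() if d != 0}


# Made-up data, amounts in cents.
payout = {"date": date(2024, 6, 3), "net": 9_710, "fees": 290}
bank = [{"date": date(2024, 6, 4), "amount": 9_710},
        {"date": date(2024, 6, 4), "amount": 5_000}]
matched = match_payout(payout, bank)
gaps = tie_out({"card": 140_000, "cash": 28_000},
               {"card": 130_000, "cash": 28_000})
print(gaps)  # {'card': 10000}
```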
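
Grouping invoices by days past due might look like the following sketch. The 30-day bucket boundaries, field names and invoices are assumptions, not the connector's actual report layout.

```python
from datetime import date

# Assumed buckets: (upper bound in days past due, label).
BUCKETS = [(0, "current"), (30, "1-30"), (60, "31-60"), (90, "61-90")]
OVERFLOW = "over 90"


def ar_aging(invoices, as_of):
    """Hypothetical helper: sum open balances (cents) per aging bucket."""
    totals = {label: 0 for _, label in BUCKETS}
    totals[OVERFLOW] = 0
    for inv in invoices:
        days = (as_of - inv["due"]).days  # negative means not yet due
        label = next((name for limit, name in BUCKETS if days <= limit), OVERFLOW)
        totals[label] += inv["balance"]
    return totals


# Made-up invoices.
aging = ar_aging(
    [{"due": date(2024, 7, 5), "balance": 5_000},
     {"due": date(2024, 6, 10), "balance": 12_000},
     {"due": date(2024, 3, 1), "balance": 30_000}],
    as_of=date(2024, 6, 30),
)
print(aging["1-30"])  # 12000
```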

Changes inside Square (creating a customer or invoice; cancelling an invoice; starting, changing or cancelling a subscription) are always shown as a preview first and happen only after you confirm. Nothing can be changed by a firm user with viewer access, or in a company set to read-only.
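
One way to enforce preview-then-confirm is to fingerprint the previewed change and apply it only if the confirmed change has the same fingerprint. This is a minimal sketch of that idea; the hashing approach, the function names, the role names and the sample change are assumptions, not a description of how Numbers Game does it.

```python
import hashlib
import json


def preview(change):
    """Hypothetical helper: return a token identifying exactly this change."""
    canonical = json.dumps(change, sort_keys=True)  # key order does not matter
    return hashlib.sha256(canonical.encode("utf-8")).hexdigest()


def confirm(change, token, role, company_read_only, apply):
    """Call apply(change) only if writes are allowed and the preview still matches."""
    if role == "viewer" or company_read_only:  # role name is assumed
        raise PermissionError("writes are not allowed")
    if preview(change) != token:
        raise ValueError("change differs from the preview")
    return apply(change)


applied = []  # stands in for the real write to Square
change = {"action": "cancel_invoice", "invoice": "example-invoice"}
token = preview(change)
confirm(change, token, "editor", False, applied.append)
print(len(applied))  # 1
```

If anything in the change is edited after the preview, the token no longer matches and the user has to review it again.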

Built for firms with many clients: one Numbers Game login covers every client the firm connects, with each Square location kept separate. Numbers Game does not store Square customers, orders or payments; it reads them when you ask and passes them to Claude. It keeps only the firm's setup and a record of what was booked, so nothing is booked twice.
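
A record of what was booked can prevent double booking with nothing more than a unique key. The sketch below assumes a key of company, location and period in a SQLite table; the storage choice, schema and names are hypothetical.

```python
import sqlite3

db = sqlite3.connect(":memory:")
# Assumed schema: only identifiers, no customer, order or payment data.
db.execute(
    "CREATE TABLE booked (company TEXT, location TEXT, period TEXT, "
    "PRIMARY KEY (company, location, period))"
)


def book_once(company, location, period, post):
    """Hypothetical helper: call post() only if this key was not booked before."""
    with db:  # commits on success, rolls back if post() raises
        cur = db.execute(
            "INSERT OR IGNORE INTO booked VALUES (?, ?, ?)",
            (company, location, period),
        )
        if cur.rowcount == 0:  # key already present
            return False
        post()
        return True


posted = []  # stands in for journals sent to the ledger
first = book_once("client-a", "main-st", "2024-06", lambda: posted.append("main"))
again = book_once("client-a", "main-st", "2024-06", lambda: posted.append("main"))
other = book_once("client-a", "airport", "2024-06", lambda: posted.append("air"))
print(first, again, other)  # True False True
```

Because the location is part of the key, two locations of the same client are booked independently.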

Requires a Numbers Game account with the Square connector switched on, and a Square account connected to a company.

Tools

  • square_ar_aging
  • square_book_payout
  • square_book_period_summary
  • square_cancel_invoice
  • square_cancel_subscription
  • square_create_customer
  • square_create_invoice
  • square_get_payout_breakdown
  • square_get_revenue_mappings
  • square_list_catalog
  • square_list_locations
  • square_list_payouts
  • square_list_subscription_plans
  • square_list_subscriptions
  • square_onboarding_assess
  • square_propose_period_summary
  • square_remove_revenue_mapping
  • square_reverse_period_summary
  • square_search_customers
  • square_search_invoices
  • square_search_orders
  • square_setup_accounts
  • square_status
  • square_tie_out

Only use plugins from developers you trust. Anthropic does not control which tools developers make available and cannot verify that they will work as intended or that they won’t change.

Other plugins

Intuit QuickBooks

Categorize bank transactions, reconcile accounts, send invoices, and run reports with QuickBooks in Claude.

By Intuit QuickBooks

Intuit Accountant Suite

Beta

Categorize, reconcile, close and report on QuickBooks client books, built for accounting and bookkeeping firms.

By Intuit QuickBooks

Pennylane

Ask Claude about your Pennylane data: invoices, bank transactions, ledger, financial statements and VAT, read-only.

By Pennylane

AnythingMCP

Connect Claude to SAP, weclapp, DATEV, Odoo, Etsy, Shopware, Billbee, Sendcloud, Deutsche Bahn, Telegram, Bundesbank and 180+ business APIs, or turn any REST, SOAP, GraphQL or SQL API into MCP tools.

By helpcode.ai

Gemini

Connect AI assistants to live crypto markets, prediction markets and your trading accounts, all through our secure read-only plugin.

By Gemini Space Station, LLC

etoro

etoro. Where Our Collective Intelligence Meets Your Claude

By etoro
