NumbersGame Ramp

Read your clients' Ramp spend next to their books

Numbers Game – Ramp lets accounting firms read each client's Ramp business in Claude, next to that client's QuickBooks Online or Xero books. It is read-only: it never creates, approves, pays or changes anything in Ramp, and Ramp's own accounting sync still handles syncing to the books.

Ask Claude things like:

- What hasn't reached the books yet, and why? Bills not yet synced to QuickBooks or Xero, each with its blocker: missing coding, a pending approval, an unmapped vendor, or Bill Pay accounts not set for the entity.

- Where did the money go? Exact spend totals by department, merchant, person, GL account or month, with amounts in different currencies never added together.

- What looks wrong? A problem sweep for possible duplicates, personal spend, unusual amounts, missing receipts or memos, overdue bills, unapplied vendor credits and stuck reimbursements.

- Show me the detail. Search bills, card transactions, reimbursements and vendors; open a bill with its approval chain; list GL accounts and accounting fields.
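
Two of the questions above, spend totals and the duplicate check, can be sketched in a few lines. This is a minimal illustration, not Numbers Game's implementation: the Txn record, its field names, the sample data and the matching rule (same merchant, amount and currency within three days) are all assumptions.

```python
from collections import defaultdict
from dataclasses import dataclass
from datetime import date
from decimal import Decimal
from itertools import combinations


@dataclass(frozen=True)
class Txn:
    # Hypothetical record shape, not Ramp's or Numbers Game's schema.
    id: str
    merchant: str
    department: str
    amount: Decimal
    currency: str
    day: date


def spend_totals(txns, group_by):
    """Sum amounts per (group, currency) so currencies are never added together."""
    totals = defaultdict(Decimal)  # each new key starts at Decimal("0")
    for t in txns:
        totals[(getattr(t, group_by), t.currency)] += t.amount
    return dict(totals)


def possible_duplicates(txns, window_days=3):
    """Flag pairs with the same merchant, amount and currency close in time.

    The rule and the 3-day default window are assumptions for illustration.
    """
    return [
        (a.id, b.id)
        for a, b in combinations(txns, 2)
        if (a.merchant, a.amount, a.currency) == (b.merchant, b.amount, b.currency)
        and abs((a.day - b.day).days) <= window_days
    ]


# Made-up sample transactions.
sample = [
    Txn("t1", "Example Hosting", "Eng", Decimal("120.00"), "USD", date(2024, 3, 1)),
    Txn("t2", "Example Hosting", "Eng", Decimal("120.00"), "USD", date(2024, 3, 2)),
    Txn("t3", "Example Hosting", "Eng", Decimal("120.00"), "EUR", date(2024, 3, 2)),
    Txn("t4", "Example Travel", "Sales", Decimal("80.50"), "USD", date(2024, 3, 10)),
]

by_department = spend_totals(sample, "department")
duplicates = possible_duplicates(sample)  # [("t1", "t2")]
```

Putting the currency in the grouping key keeps the Eng USD and Eng EUR totals apart, and Decimal avoids the binary rounding error that floats bring to cent amounts. A flagged pair is only a possible duplicate and still needs a human look.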

Built for firms with many clients: one Numbers Game login covers every client business the firm connects, with one Ramp entity per company. Each client's Ramp admin approves read-only access on Ramp's own consent screen, and the firm can disconnect that access at any time. Numbers Game does not store Ramp records; it reads them when you ask and passes them to Claude. Employees' email addresses, phone numbers and bank details are never passed on.
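
One common way to keep contact and bank details out of a response is a field allowlist, sketched here to show the idea. The listing does not say how Numbers Game filters records, so the technique, the function name, the field names and the sample record are all assumptions.

```python
# Hypothetical allowlist: only these fields may be passed on to Claude.
ALLOWED_FIELDS = frozenset({"id", "employee_name", "amount", "currency", "memo", "status"})


def fields_for_claude(record):
    """Return a new dict holding only allowlisted top-level fields."""
    return {key: value for key, value in record.items() if key in ALLOWED_FIELDS}


# Made-up reimbursement record with hypothetical field names.
reimbursement = {
    "id": "r1",
    "employee_name": "A. Example",
    "employee_email": "a@example.com",
    "employee_phone": "555-0100",
    "bank_account": "0000",
    "amount": "42.00",
    "currency": "USD",
    "status": "pending",
}

safe = fields_for_claude(reimbursement)  # email, phone and bank fields are dropped
```

An allowlist fails closed: a sensitive field added upstream stays out until someone explicitly lists it, whereas a blocklist would let it through.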

Requires a Numbers Game account with the Ramp integration switched on, and a Ramp business connected to a company.

Tools

  • list_ramp_businesses
  • list_ramp_entities
  • ramp_explain_unsynced
  • ramp_find_problems
  • ramp_find_unsynced_bills
  • ramp_get_bill
  • ramp_get_bill_approvals
  • ramp_get_vendor
  • ramp_list_accounting_fields
  • ramp_list_gl_accounts
  • ramp_list_vendor_credits
  • ramp_search_bills
  • ramp_search_reimbursements
  • ramp_search_transactions
  • ramp_search_vendors
  • ramp_spend_summary
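
As a rough guide, the tools can be grouped by the example question they seem to serve. The tool names come from the list; the grouping, the "Which client?" label and the question_for helper are assumptions inferred from those names, not documented behavior.

```python
# Assumed grouping, inferred from tool names only.
TOOLS_BY_QUESTION = {
    "Which client?": ["list_ramp_businesses", "list_ramp_entities"],  # hypothetical label
    "What hasn't reached the books yet, and why?": [
        "ramp_find_unsynced_bills",
        "ramp_explain_unsynced",
    ],
    "Where did the money go?": ["ramp_spend_summary"],
    "What looks wrong?": ["ramp_find_problems"],
    "Show me the detail.": [
        "ramp_search_bills",
        "ramp_search_transactions",
        "ramp_search_reimbursements",
        "ramp_search_vendors",
        "ramp_get_bill",
        "ramp_get_bill_approvals",
        "ramp_get_vendor",
        "ramp_list_gl_accounts",
        "ramp_list_accounting_fields",
        "ramp_list_vendor_credits",
    ],
}


def question_for(tool):
    """Hypothetical helper: return the question a tool is grouped under, or None."""
    for question, tools in TOOLS_BY_QUESTION.items():
        if tool in tools:
            return question
    return None


print(question_for("ramp_spend_summary"))  # Where did the money go?
```

The names describe lookups (list, search, get, find, explain, summary), which is consistent with the read-only description.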

Only use plugins from developers you trust. Anthropic does not control which tools developers make available and cannot verify that they will work as intended or that they won’t change.

Other plugins

Intuit QuickBooks

Categorize bank transactions, reconcile accounts, send invoices, and run reports with QuickBooks in Claude.

By Intuit QuickBooks

Intuit Accountant Suite

Beta

Categorize, reconcile, close and report on QuickBooks client books, built for accounting and bookkeeping firms.

By Intuit QuickBooks

Polywhaler

Whale trades, trade scores and Smart Money rankings for Polymarket and Kalshi, so Claude can research prediction market flow for you.

By Polywhaler

Pennylane

Ask Claude about your Pennylane data: invoices, bank transactions, ledger, financial statements and VAT, read-only.

By Pennylane

AnythingMCP

Connect Claude to SAP, weclapp, DATEV, Odoo, Etsy, Shopware, Billbee, Sendcloud, Deutsche Bahn, Telegram, Bundesbank and 180+ business APIs, or turn any REST, SOAP, GraphQL or SQL API into MCP tools.

By helpcode.ai

Gemini

Connect AI assistants to live crypto markets, prediction markets and your trading accounts, all through our secure read-only plugin.

By Gemini Space Station, LLC
