Nutrient DWS

Process, sign, redact, and transform documents from Claude Desktop using Nutrient.

A local Claude Desktop extension for document processing with Nutrient. It runs as a Model Context Protocol (MCP) server over stdio and reads files from a user-selected sandbox directory. On the first request that uses the Nutrient API, it opens a browser for OAuth. Processed results are written back to local output paths.
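
The flow described above (read from the sandbox, authenticate on first API use, write the result locally) can be sketched as follows. This is a minimal illustration, not the extension's actual code. The names SandboxedClient, login, and call_api are hypothetical, and the OAuth step and the Nutrient API call are replaced by stand-in functions. It needs Python 3.9 or later.

```python
import tempfile
from pathlib import Path
from typing import Callable, Optional


class SandboxedClient:
    """Hypothetical sketch: sandboxed file access plus lazy authentication."""

    def __init__(self, sandbox: Path, login: Callable[[], str]) -> None:
        self.sandbox = sandbox.resolve()
        self._login = login  # Stand-in for the browser OAuth flow.
        self._token: Optional[str] = None

    def resolve(self, user_path: str) -> Path:
        # resolve() expands ".." and symlinks before the containment check.
        candidate = (self.sandbox / user_path).resolve()
        if not candidate.is_relative_to(self.sandbox):
            raise PermissionError(f"outside sandbox: {user_path}")
        return candidate

    def token(self) -> str:
        # Log in only when the first API-backed request needs a token.
        if self._token is None:
            self._token = self._login()
        return self._token

    def process(self, src: str, dst: str,
                call_api: Callable[[bytes, str], bytes]) -> Path:
        data = self.resolve(src).read_bytes()
        out = Path(dst)  # Local output path.
        result = call_api(data, self.token())
        out.parent.mkdir(parents=True, exist_ok=True)
        out.write_bytes(result)
        return out


logins = []


def fake_login() -> str:
    # Hypothetical stand-in that records each login instead of opening a browser.
    logins.append("browser opened")
    return "demo-token"


with tempfile.TemporaryDirectory() as tmp:
    (Path(tmp) / "in.txt").write_bytes(b"hello")
    client = SandboxedClient(Path(tmp), fake_login)
    for name in ("a.txt", "b.txt"):
        # The lambda stands in for the remote API call.
        client.process("in.txt", str(Path(tmp) / "out" / name),
                       lambda data, token: data.upper())
    print(len(logins))  # prints 1
```

Two requests trigger only one login because the token is cached after first use. Checking containment on the resolved path rejects inputs such as ../secret.txt as well as absolute paths outside the sandbox.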

Tools

  • document_processor
  • document_signer
  • ai_redactor
  • check_credits
  • sandbox_file_tree
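
To show how a client addresses these tools, here is a minimal sketch that builds the messages it would write to the server's stdin. MCP over stdio uses newline-delimited JSON-RPC 2.0, with tools/list to discover tools and tools/call to invoke one. The helper names encode_request and call_tool are hypothetical, the initialize handshake is omitted, and only the tools/list request is printed, since this listing does not give the tools' input schemas.

```python
import json
from itertools import count
from typing import Any, Optional

# Tool names taken from the list above.
TOOLS = {
    "document_processor",
    "document_signer",
    "ai_redactor",
    "check_credits",
    "sandbox_file_tree",
}

_ids = count(1)  # Each JSON-RPC request needs a unique id.


def encode_request(method: str, params: Optional[dict] = None) -> str:
    """Hypothetical helper: serialize one request as a single line."""
    message: dict = {"jsonrpc": "2.0", "id": next(_ids), "method": method}
    if params is not None:
        message["params"] = params
    # json.dumps escapes newlines inside strings, so the message stays on one line.
    return json.dumps(message) + "\n"


def call_tool(name: str, arguments: Any) -> str:
    """Hypothetical helper: build a tools/call request for a listed tool."""
    if name not in TOOLS:
        raise ValueError(f"unknown tool: {name}")
    return encode_request("tools/call", {"name": name, "arguments": arguments})


list_line = encode_request("tools/list")
print(list_line, end="")
```

Claude Desktop handles this exchange itself. The response to tools/list carries each tool's input schema, which is the place to confirm the real argument names.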

Only use plugins from developers you trust. Anthropic does not control which tools developers make available and cannot verify that they will work as intended or that they won’t change.

Other plugins

Google Drive

Search, read, and upload files instantly

By Google

Gmail

Draft replies, summarize threads, and search your inbox

By Google

Google Calendar

Manage your schedule and coordinate meetings effortlessly

By Google

Microsoft 365

Access SharePoint, OneDrive, Outlook, and Teams directly in Claude

By Anthropic

Canva

Auto-connect

Search, create, autofill, and export Canva designs

By Canva

Slack

Auto-connect

Send messages, create canvases, and fetch Slack data

By Slack
