Nutrient PDF Editor

View, annotate, fill forms, and redact PDFs directly from Claude.

Highlight text, fill forms, redact content, and review PDFs directly from Claude. The Nutrient Web Viewer renders inside your conversation, so you and Claude share the same view. Every edit saves straight back to the file on your machine, and you never have to leave the chat.

Tools

  • open_document
  • close_document
  • get_view_state
  • set_view_state
  • search_exact_text
  • read_document_information
  • read_page_info
  • get_page_image
  • read_text
  • create_annotation
  • read_annotations
  • update_annotation
  • delete_annotation
  • apply_annotations
  • read_form_fields
  • update_form_field_values

Only use plugins from developers you trust. Anthropic does not control which tools developers make available and cannot verify that they will work as intended or that they won’t change.
