Nutshell CRM

Connect Claude to Nutshell CRM to search leads, contacts, and companies, pull sales reports, and review deal timelines, all without leaving chat.

Nutshell brings your CRM into the conversation. Connect your Nutshell account to Claude to ask questions about your pipeline, look up contacts, track leads, and surface sales insights without leaving your AI tool.

Whether you're prepping for a call, checking deal status, or reviewing team performance, your CRM data is always one question away.

Tools

  • fetch
  • get_entity_custom_fields
  • get_individual_entities
  • get_user
  • nutshell_events
  • nutshell_leads_report
  • nutshell_list_entity
  • nutshell_list_entity_field_info
  • nutshell_list_entity_from_saved_filter
  • nutshell_saved_filter
  • search

Only use plugins from developers you trust. Anthropic does not control which tools developers make available and cannot verify that they will work as intended or that they won’t change.

Other plugins

HubSpot

Auto-connect

CRM context for every answer, insight, and action

By HubSpot

Apollo.io

Auto-connect

Find leads by hiring and funding signals, enrich contacts, and manage outreach sequences

By Apollo.io

Shopify

Build, manage, and analyze your Shopify store

By Shopify

monday.com

Auto-connect

monday.com project management & CRM for projects, tasks, portfolios, boards, workflows, milestones, dependencies, forms, dashboards, cross-project portfolio status, and critical paths.

By monday.com

[Retiring] Intuit QuickBooks

Retiring January 2027. Send QuickBooks invoices, estimates, and payment links; get reports, bills, customers, leads, payroll, benchmarks, and loans. Move to Intuit QuickBooks to keep working in Claude.

By Intuit QuickBooks

Salesforce - Beta

Sell, serve, and operate at scale with Salesforce.

By Salesforce
