Nuvemshop Sales & CRO Skills - Automations.app

10 English-language skills for Nuvemshop: product variants, mobile checkout, Pix, installments, Brazilian shipping by CEP (postal code), coupon profitability, popup opt-ins, cart recovery, Shopping feeds, and GA4. Includes optional Poptin guidance.

Other plugins

Frontend Design

Frontend design skill for UI/UX implementation

Superpowers

Core skills library for Claude Code: TDD, debugging, collaboration patterns, and proven techniques

Code Review

Automated code review for pull requests using multiple specialized agents with confidence-based scoring
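
A minimal sketch of one way confidence-based scoring across several agents could work: merge duplicate reports, then keep only findings above a cutoff. This is not the plugin's implementation. The 0 to 100 scale and the default threshold of 80 are the ones the plugin uses; the `Finding` type, the `filter_findings` helper, and the sample data are hypothetical.

```python
from dataclasses import dataclass


@dataclass(frozen=True)
class Finding:
    """Hypothetical record of one issue reported by one review agent."""

    agent: str
    location: str
    message: str
    confidence: int  # scale: 0 (not confident) to 100 (absolutely certain)


def filter_findings(findings, threshold=80):
    """Hypothetical helper; the default threshold of 80 matches the plugin's default."""
    best = {}
    for finding in findings:
        # Treat the same location and message as one issue, and keep
        # the report with the highest confidence.
        key = (finding.location, finding.message)
        if key not in best or finding.confidence > best[key].confidence:
            best[key] = finding

    # Drop low-confidence issues and list the most confident first.
    kept = [f for f in best.values() if f.confidence >= threshold]
    return sorted(kept, key=lambda f: f.confidence, reverse=True)


# Hypothetical sample reports from three agents.
reports = [
    Finding("bugs", "app.py:10", "possible None access", 70),
    Finding("types", "app.py:10", "possible None access", 90),
    Finding("style", "app.py:22", "long function", 40),
    Finding("bugs", "db.py:5", "connection never closed", 85),
]

for item in filter_findings(reports):
    print(item.confidence, item.location, item.message)
```

Raising the threshold yields fewer false positives at the cost of more missed issues.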

Context7

Upstash Context7 MCP server for up-to-date documentation lookup. Connects to Context7's hosted remote MCP server (https://mcp.context7.com/mcp), with no local Node.js or npx required, and pulls version-specific documentation and code examples directly from source repositories into your LLM context. Authenticate with Context7 when prompted.
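
A minimal sketch of what a client entry for a remote MCP server can look like: it holds a URL rather than a local command, which is why nothing has to be launched with npx. Only the URL comes from this listing. The `mcpServers`, `type`, and `url` keys are assumed from a common MCP client config layout, and the `remote_mcp_config` helper and the `context7` entry name are hypothetical.

```python
import json

CONTEXT7_URL = "https://mcp.context7.com/mcp"


def remote_mcp_config(name, url):
    """Hypothetical helper that builds a config entry for a remote server."""
    # Assumed layout: check your MCP client's documentation for exact keys.
    # There is no "command" key because no local process is started.
    return {"mcpServers": {name: {"type": "http", "url": url}}}


# "context7" is a hypothetical entry name.
config = remote_mcp_config("context7", CONTEXT7_URL)
print(json.dumps(config, indent=2))
```

The sketch stores no credentials, since authentication happens when Context7 prompts for it.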

Code Simplifier

Agent that simplifies and refines code for clarity, consistency, and maintainability while preserving functionality

Playwright

Browser automation and end-to-end testing MCP server by Microsoft. Enables Claude to interact with web pages, take screenshots, fill forms, click elements, and perform automated browser testing workflows.