NVIDIA BioNeMo Agent Toolkit
Anthropic verified
40 NVIDIA BioNeMo skills for biomolecular research: structure prediction, docking, genomics, model fine-tuning and inference, simulation, and workflow validation.
- Made by NVIDIA BioNeMo
Other plugins
Frontend Design
Anthropic verified
Frontend design skill for UI/UX implementation.
Superpowers
Anthropic verified
Core skills library for Claude Code: test-driven development (TDD), debugging, collaboration patterns, and proven techniques.
Code Review
Anthropic verified
Automated code review for pull requests using multiple specialized agents with confidence-based scoring.
Context7
Anthropic verified
Upstash Context7 MCP (Model Context Protocol) server for up-to-date documentation lookup. Connects to Context7's hosted remote MCP server (https://mcp.context7.com/mcp) to pull version-specific documentation and code examples directly from source repositories into your LLM context. No local Node.js or npx is required. Authenticate with Context7 when prompted.
Code Simplifier
Anthropic verified
Agent that simplifies and refines code for clarity, consistency, and maintainability while preserving functionality.
Playwright
Anthropic verified
Browser automation and end-to-end testing MCP server by Microsoft. Lets Claude interact with web pages, take screenshots, fill forms, click elements, and run automated browser testing workflows.
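
Two of the entries above, Context7 and Playwright, are MCP servers. The minimal sketch below shows how a hosted server like Context7 might differ from a locally launched one in a client configuration. Only the Context7 URL comes from the listing. The `mcpServers` layout, the `type`, `url`, `command`, and `args` keys, the server names, and the idea of launching Playwright locally through `npx @playwright/mcp@latest` are assumptions about a typical MCP client config, not the plugins' actual configuration. The helper functions are hypothetical.

```python
import json


def remote_server(url: str) -> dict:
    """Hypothetical helper: describe a hosted server reached over HTTP."""
    # Assumed keys: "type" and "url". No local command is launched.
    return {"type": "http", "url": url}


def local_server(command: str, *args: str) -> dict:
    """Hypothetical helper: describe a server started as a local process."""
    # Assumed keys: "command" and "args".
    return {"command": command, "args": list(args)}


def build_mcp_config() -> dict:
    """Hypothetical helper: collect both entries under an assumed top-level key."""
    return {
        "mcpServers": {
            # URL taken from the Context7 entry.
            "context7": remote_server("https://mcp.context7.com/mcp"),
            # Assumption: launched locally via npx with this package name.
            "playwright": local_server("npx", "@playwright/mcp@latest"),
        }
    }


if __name__ == "__main__":
    # Print the config as indented JSON.
    print(json.dumps(build_mcp_config(), indent=2))
```

The hosted entry carries only a URL and no command to run, which is consistent with Context7 needing no local Node.js or npx.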