NVIDIA DOCA

NVIDIA DOCA skills for developing, deploying, operating, and debugging applications on BlueField DPUs and ConnectX networking devices.

What’s included

  • doca-aes-gcm: Use this skill when the user is doing hands-on DOCA AES-GCM work on a BlueField DPU or ConnectX NIC: configuring `doca_aes_gcm_task_encrypt` / `_task_decrypt`, querying `doca_aes_gcm_cap_*` for per-k…
  • doca-argp: Use this skill for hands-on DOCA Arg Parser CLI work on a shipped sample or new DOCA-using app: adding / removing / renaming flags; wiring `doca_argp_init` → register params → `doca_argp_start` → `do…
  • doca-argus: Use this skill when the user is deploying or operating the DOCA Argus Service, the packaged BlueField-side runtime-security container that watches the BlueField and attached host for suspicious activ…
  • doca-bare-metal-deployment: Running a DOCA-linked binary directly on the hardware, with no container or kubelet: on host x86 with a BlueField NIC over PCIe, or bare-metal on BlueField Arm. Use this skill for launching and superv…
  • doca-bench: Run `doca_bench` (DOCA 2.7.0 or newer) to measure throughput, bulk latency, precision latency, or maximum bandwidth for RDMA, Compress, AES-GCM, SHA, DMA, EC, Ethernet, Comch, or GPUNetIO on a host or…
  • doca-bf3-deployment: Use this skill for BlueField-3 (BF3) day-1 platform bring-up via the classic RShim/BFB path: pushing a BlueField bundle (BFB) to the DPU over RShim with bfb-install from the host, the host-to-DPU TMFI…
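
The doca-argp entry describes an ordering: initialize the parser, register parameters, then start parsing. The following is a minimal sketch of that ordering only. It swaps in Python's standard `argparse` for the DOCA Arg Parser and does not call any DOCA API. `AppConfig`, the helper functions, the program name, the `--pci-addr` and `--queue-depth` flags, and their default values are all hypothetical.

```python
import argparse
from dataclasses import dataclass


@dataclass
class AppConfig:
    """Hypothetical application settings; fields and defaults are illustrative."""
    pci_addr: str = "03:00.0"
    queue_depth: int = 16


def positive_int(text: str) -> int:
    """Reject non-positive values while the command line is being parsed."""
    value = int(text)
    if value <= 0:
        raise argparse.ArgumentTypeError("must be a positive integer")
    return value


def init_parser(program_name: str) -> argparse.ArgumentParser:
    """Step 1: create the parser (argparse stand-in, not the DOCA API)."""
    return argparse.ArgumentParser(prog=program_name)


def register_params(parser: argparse.ArgumentParser) -> None:
    """Step 2: declare every flag before parsing. Both flags are hypothetical."""
    parser.add_argument("-p", "--pci-addr", help="device PCI address")
    parser.add_argument("-q", "--queue-depth", type=positive_int,
                        help="number of in-flight tasks")


def start(parser: argparse.ArgumentParser, argv: list) -> AppConfig:
    """Step 3: parse argv into the config; omitted flags keep their defaults."""
    config = AppConfig()
    parser.parse_args(argv, namespace=config)
    return config


if __name__ == "__main__":
    demo_parser = init_parser("sample_app")  # hypothetical program name
    register_params(demo_parser)
    print(start(demo_parser, ["--queue-depth", "64"]))
    # prints AppConfig(pci_addr='03:00.0', queue_depth=64)
```

In this sketch, adding, removing, or renaming a flag on the command line is done in `register_params`. A flag that was never registered is rejected when `start` runs, which is why registration comes first.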