NVIDIA FLARE

NVIDIA FLARE skills for federated learning conversion, job diagnosis, federated statistics, and Auto-FL optimization and reporting.

What’s included

  • nvflare-autofl: Use for agent-assisted Auto-FL optimization of an existing NVFLARE job in simulation, POC, or production. Do not use for code conversion, diagnosis-only work, or deployment setup.
  • nvflare-autofl-report: Generate a reproducible final report, literature-outcome synthesis, JSON summary, and refreshed progress plot for a stopped or interrupted NVFLARE Auto-FL campaign.
  • nvflare-convert-huggingface: Convert existing Hugging Face Transformers Trainer or TRL SFTTrainer training code into an NVFLARE federated job using flare.patch(trainer), local validation, and job export; use when the user names H…
  • nvflare-convert-lightning: Convert existing PyTorch Lightning training code into an NVFLARE federated job using the Lightning Client API patch, local validation, and job export; use only when the request names federated/NVFLARE…
  • nvflare-convert-pytorch: Convert existing plain or manual PyTorch training code into an NVFLARE federated job using Client API model exchange, local validation, and job export; use when the user names plain PyTorch or prelimi…
  • nvflare-diagnose-job: Use when the user asks why a reported NVFLARE job failure signal occurred: the job failed, stalled, timed out, lost clients, ended with EXECUTION_EXCEPTION, or produced suspicious errors. Diagnose in…
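
The three conversion skills name two approaches: explicit model exchange for plain PyTorch code, and patching a trainer object for Hugging Face and Lightning code. This minimal sketch contrasts the two with a one-weight toy model, assuming each round means receive the global model, train locally, and send the result back. Every name in it (FakeChannel, ToyTrainer, manual_round, toy_patch) is hypothetical, the unweighted average is an assumed aggregation rule, and none of it is the NVFLARE API or a description of how flare.patch(trainer) works internally.

```python
class FakeChannel:
    """Hypothetical in-memory stand-in for the client/server link."""

    def __init__(self, global_weight):
        self.global_weight = global_weight
        self.sent = []  # weights returned by clients this round

    def receive(self):
        return self.global_weight

    def send(self, weight):
        self.sent.append(weight)


class ToyTrainer:
    """Hypothetical trainer that fits y = w * x by gradient descent."""

    def __init__(self, data, lr=0.05, steps=100):
        self.data, self.lr, self.steps = data, lr, steps
        self.weight = 0.0

    def fit(self):
        for _ in range(self.steps):
            # Gradient of the mean squared error with respect to w.
            grad = sum(2 * (self.weight * x - y) * x for x, y in self.data)
            self.weight -= self.lr * grad / len(self.data)


def manual_round(trainer, channel):
    """Explicit exchange: the script itself receives and sends the model."""
    trainer.weight = channel.receive()
    trainer.fit()
    channel.send(trainer.weight)


def toy_patch(trainer, channel):
    """Hypothetical patch: wrap fit() so the exchange happens around it."""
    original_fit = trainer.fit

    def federated_fit():
        trainer.weight = channel.receive()
        original_fit()
        channel.send(trainer.weight)

    trainer.fit = federated_fit


channel = FakeChannel(global_weight=1.0)
site_a = ToyTrainer([(1.0, 2.0), (2.0, 4.0)])  # local data follows y = 2x
site_b = ToyTrainer([(1.0, 4.0), (2.0, 8.0)])  # local data follows y = 4x

manual_round(site_a, channel)  # explicit exchange
toy_patch(site_b, channel)
site_b.fit()                   # unchanged call, now exchanges the model

# Assumed aggregation rule: unweighted average of the returned weights.
new_global = sum(channel.sent) / len(channel.sent)
print(round(new_global, 3))  # prints 3.0
```

In this sketch both routes perform the same exchange. The patched route leaves the original fit() call untouched, which suits code where a framework trainer owns the training loop, while the explicit route suits hand-written loops.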

Superpowers

Core skills library for Claude Code: test-driven development (TDD), debugging, collaboration patterns, and proven techniques.

Supabase

Auto-connect

Manage databases, authentication, and storage.

Vercel

Auto-connect

Analyze, debug, and manage projects and deployments.

Playwright

Browser automation and end-to-end testing MCP server by Microsoft. Lets Claude interact with web pages, take screenshots, fill forms, click elements, and run automated browser testing workflows.

Cloudflare

Build websites and applications, and manage your Cloudflare account.

Netlify

Create, deploy, manage, and secure websites on Netlify.
