NVIDIA Skills

  • Made by NVIDIA
  • Installs: 1,654

NVIDIA agent skills for accelerated-computing workflows, starting with vehicle-routing optimization via the cuOpt Python API: the vehicle routing problem (VRP), the traveling salesman problem (TSP), and the pickup and delivery problem (PDP).

Google Drive

Search, read, and upload files instantly

Gmail

Draft replies, summarize threads, and search your inbox

Google Calendar

Manage your schedule and coordinate meetings effortlessly

Microsoft 365

Access SharePoint, OneDrive, Outlook, and Teams directly in Claude

Canva

Auto-connect

Search, create, autofill, and export Canva designs

Slack

Auto-connect

Send messages, create canvases, and fetch Slack data
