Oak National Academy

Free Oak teaching resources aligned to the national curriculum.

What’s included

  • audit-sequence: Check a draft plan against Oak's thread-graph of coherently sequenced units and the prior knowledge statements each unit records. Use when asked to audit, sanity-check, or sequence-check a long-term p…
  • find-misconceptions: Surface the pupil misconceptions Oak has documented for a topic, each paired with where it surfaces in the teaching sequence and a concrete teacher response. Use when asked what pupils get wrong, what…
  • oak-accessibility: Make ANY artefact meet WCAG 2.2 AA (the accessibility floor for everything, Oak-branded or not) and audit existing artefacts against it. Use when creating or reviewing documents, slide decks, web pa…
  • oak-curriculum-principles: Apply Oak National Academy's six curriculum principles (knowledge and vocabulary rich, sequenced and coherent, evidence-informed, flexible, diverse, and accessible) when designing, writing, or revie…
  • oak-curriculum-principles-mcp-enabled: Ground Oak National Academy's six curriculum principles in Oak's *live* curriculum data using the Oak Curriculum MCP server. Use when creating or reviewing a curriculum, unit, lesson, or resource and…

  • misconception-miner: Surfaces the known pupil misconceptions for a topic from Oak's misconception graph, each paired with how the error shows up and a concrete teacher response. Use when asked what pupils get wrong, what…
  • sequencing-auditor: Audits a draft curriculum sequence against Oak's thread-graph of coherently sequenced units and the prior knowledge statements each unit records. Use when asked to audit, sanity-check, or sequence-che…

Google Drive

Search, read, and upload files instantly

Microsoft 365

Access SharePoint, OneDrive, Outlook, and Teams directly in Claude

Slack

Auto-connect

Send messages, create canvases, and fetch Slack data

Notion

Auto-connect

Connect your Notion workspace to search, update, and power workflows across tools

Atlassian

Auto-connect

Search, read, and update Jira, Confluence, Bitbucket, Loom, and other Atlassian apps with your existing Atlassian permissions

Vercel

Auto-connect

Analyze, debug, and manage projects and deployments
