Oak National Academy

Free, national curriculum-aligned Oak teaching resources

Bring Oak National Academy's free, fully sequenced resources for England’s national curriculum into your conversations with Claude.

When you connect Oak, Claude can draw on thousands of expertly sequenced curricula and teaching resources across 17 subjects and Key Stages 1 to 4. That includes keywords, common misconceptions, prior knowledge requirements, high-quality explanations, quiz questions, cross-phase topics and more.

Oak is a publicly funded, independent body sponsored by the UK Department for Education. Oak’s content is written and quality-assured by subject experts, so Claude can work from a solid curriculum base rather than generating material from scratch.

Expertly sequenced, curriculum-aligned resources

Use Claude to access Oak's extensive library of national curriculum-aligned lessons and resources, covering every national curriculum subject across Key Stages 1 to 4. The whole library is planned for progression across these key stages, with cross-curricular links between subjects.

Made by teachers, for teachers

All of Oak's resources are made and quality-assured by subject experts.

Oak is completely free to use

Every Oak resource is free to use and adapt for your pupils.

Safe and in your control

Oak does not store your personal data or your pupils' information through this connection.

Claude can draw on Oak's content but will not always do so. Claude's outputs are AI-generated and are not endorsed by Oak. You are the expert and know your pupils best. As with all resources, check carefully that what you create is right for your pupils and context.

Oak content is licensed under the Open Government Licence v3.0 and requires attribution to Oak. A small amount of Oak’s content is not available through this Claude connector due to copyright and licensing restrictions.

Explore the full library at thenational.academy.

Tools

  • browse-curriculum
  • download-asset
  • explore-topic
  • fetch
  • get-changelog
  • get-changelog-latest
  • get-curriculum-model
  • get-key-stages
  • get-key-stages-subject-assets
  • get-key-stages-subject-lessons
  • get-key-stages-subject-questions
  • get-key-stages-subject-units
  • get-keyword-graph
  • get-keywords
  • get-lessons-assets
  • get-lessons-quiz
  • get-lessons-summary
  • get-lessons-transcript
  • get-misconception-graph
  • get-prior-knowledge-graph
  • get-programmes
  • get-programmes-assets
  • get-programmes-questions
  • get-programmes-units

Only use plugins from developers you trust. Anthropic does not control which tools developers make available and cannot verify that they will work as intended or that they won’t change.
