OG Ads Manager

From Claude, report on and manage Google Ads, Meta Ads, Microsoft Advertising, TikTok Ads, LinkedIn Ads, Apple Ads, Snapchat Ads, Reddit Ads and ChatGPT Ads, plus GA4, Search Console, Tag Manager and Merchant Center. Every change to an ad account, a website or public content returns a preview first and is applied only after you confirm it. Connection links, support reports and data reads run without a preview.
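
The preview-then-confirm rule can be pictured with a minimal sketch. This is not the plugin's own code: the ChangeGate class, its methods, the action names, the sample payloads and the one-time token are all hypothetical, chosen only to show that changes wait for confirmation while the three exempt request types run immediately.

```python
import copy
from uuid import uuid4

# Assumption: hypothetical names for the three request types that skip the preview.
NO_PREVIEW = {"connection_link", "support_report", "data_read"}


class ChangeGate:
    """Hypothetical gate that holds changes until the user confirms them."""

    def __init__(self, execute):
        self._execute = execute  # callable that performs the action
        self._pending = {}       # token -> (kind, payload) awaiting confirmation

    def request(self, kind, payload):
        if kind in NO_PREVIEW:
            # Exempt requests run straight away.
            return {"status": "done", "result": self._execute(kind, payload)}
        # Any other request is stored and returned as a preview; nothing runs yet.
        token = uuid4().hex  # assumption: a one-time token identifies the preview
        self._pending[token] = (kind, copy.deepcopy(payload))
        return {"status": "preview", "token": token, "change": payload}

    def confirm(self, token):
        # pop() makes the token single-use; an unknown or reused token raises KeyError.
        kind, payload = self._pending.pop(token)
        return {"status": "done", "result": self._execute(kind, payload)}


executed = []  # records every action that actually ran


def run_action(kind, payload):
    # Hypothetical stand-in for a call to an ad platform.
    executed.append((kind, payload))
    return "ok"


gate = ChangeGate(run_action)
read = gate.request("data_read", {"report": "campaigns"})      # runs immediately
preview = gate.request("budget_change", {"daily_budget": 50})  # held as a preview
applied = gate.confirm(preview["token"])                       # runs only now
```

Listing the exempt request types, rather than the ones that need approval, means any new kind of request defaults to a preview.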

What’s included

  • ai-server: Websites hosted on Opus Growth AI Server - building, editing and publishing sites on the user's own hosting server, deploying a zip, rebuilding Next.js or Vite sites, redirects, blocked paths, headers,…
  • analytics-search: Google Analytics 4 and Google Search Console with Opus Growth - traffic and key events by channel, source and landing page, organic queries and pages, index status, sitemaps, and how paid and organic…
  • apple-ads: Apple Ads (formerly Apple Search Ads) with Opus Growth - ad accounts, App Store and Apple Maps campaigns, ad groups, keywords and negative keywords, ads and creatives, performance and search term repo…
  • business-profile: Google Business Profile (Google Maps listing) with Opus Growth - locations, details, hours, categories, services, photos and videos, posts, reviews and replies, verification, performance insights and…
  • chatgpt-ads: ChatGPT Ads (OpenAI Ads) with Opus Growth - connecting an ad account, campaigns, ad groups, context hints, bids, chat card ads, spend limits, conversion pixels and events, insights and delivery diagno…
  • client-reporting: Marketing reports with Opus Growth - a designed PDF across all connected platforms, a live Looker Studio (Data Studio) dashboard, a shareable white-label Google Ads page, agency roll-ups across many a…

Small Business

Pre-built workflows to help you run and grow your small business. Supports most of the tools you already use. You approve every step that touches money or customers. Install it, then ask Claude to help you get onboarded.

Google Drive

Search, read, and upload files instantly

Microsoft 365

Access SharePoint, OneDrive, Outlook, and Teams directly in Claude

Slack

Auto-connect

Send messages, create canvases, and fetch Slack data

Notion

Auto-connect

Connect your Notion workspace to search, update, and power workflows across tools

Atlassian

Auto-connect

Search, read and update Jira, Confluence, Bitbucket, Loom and other Atlassian apps with your existing Atlassian permissions.
