OG for Google Ads: Manage, Audit & Report

Manage your live Google Ads account in plain words. Audit the account, see which search terms waste budget, add negative keywords, create campaigns and ads, change budgets and bids, research keywords and check conversion tracking. New campaigns start paused, and account changes show a preview first.

What’s included

  • google-ads: Google Ads with Opus Growth - Search, Performance Max, Shopping, Demand Gen, Display and App campaigns, keywords, negatives, search terms, ads and extensions, bidding, audiences, conversion tracking,…

Metricool Social Media Management

Schedule posts, then analyze and manage your social media with AI.

Windsor.ai

Report on Instagram, Meta Ads, Google Ads, Google Analytics, Google Search Console, Google Business Profile, YouTube, TikTok, LinkedIn and 350+ sources, and manage ads and posts.

Small Business

Pre-built workflows to help you run and grow your small business. Supports most of the tools you already use. You approve every step that touches money or customers. Install it, then ask Claude to help you get onboarded.

Windsor.ai for Social Media

Analyze and post organic social content across Instagram, Facebook, TikTok, YouTube, LinkedIn, Threads and Google Business Profile. Reply to comments and reviews, update videos and listings.

Meta Ads Skills by PaidSync.ai

Ask about your Facebook and Instagram ads in plain words and get answers from your live Meta ad account through the bundled PaidSync connector: "audit my Meta ads", "are my ads tired", "are my ad sets competing", "is my Meta pixel and Conversions API working", "where should my Facebook budget go", "why are my Facebook leads bad", "build a Meta campaign". Every change is shown first and made only after you approve it. No access to connect? Paste an export, a screenshot or a short brief and every skill still…

X Ads - Automations.app

12 read-only X Ads (Twitter Ads) skills for campaign planning, delivery, creative, audiences, conversion tracking, attribution, and optimization.
