OilPriceAPI — Oil, Gas & Commodity Prices

Real-time oil, gas & commodity prices. 26 tools: spot, history, futures, alerts, market briefs.

The energy commodity MCP (Model Context Protocol) server. It provides live spot prices for Brent, WTI, natural gas, diesel, gasoline and 70+ commodities, plus historical data, futures curves, refining spreads, rig counts, OPEC production, price alerts and multi-commodity market briefs. It works instantly in demo mode (no API key) with a limited commodity set; a free API key from oilpriceapi.com unlocks everything.
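
To show what a refining spread measures, here is a minimal sketch of one common benchmark, the 3-2-1 crack spread: three barrels of crude refined into two barrels of gasoline and one of diesel. The choice of the 3-2-1 ratio, the units (crude in USD per barrel, products in USD per US gallon), the function name and the sample prices are all assumptions for illustration. The server may define or quote its spreads differently.

```python
GALLONS_PER_BARREL = 42  # US gallons in one oil barrel


def crack_spread_321(crude_per_bbl: float,
                     gasoline_per_gal: float,
                     diesel_per_gal: float) -> float:
    """Hypothetical helper: 3-2-1 crack spread in USD per barrel of crude.

    Assumes crude is quoted per barrel and products per US gallon.
    """
    # Convert product prices to a per-barrel basis so the units match crude.
    gasoline_per_bbl = gasoline_per_gal * GALLONS_PER_BARREL
    diesel_per_bbl = diesel_per_gal * GALLONS_PER_BARREL

    # Value of 2 bbl gasoline + 1 bbl diesel, minus the cost of 3 bbl crude.
    gross_margin = 2 * gasoline_per_bbl + diesel_per_bbl - 3 * crude_per_bbl

    # Express the margin per barrel of crude processed.
    return gross_margin / 3


# Made-up sample prices, not market data.
spread = crack_spread_321(crude_per_bbl=80.0,
                          gasoline_per_gal=2.50,
                          diesel_per_gal=3.00)
print(f"{spread:.2f} USD/bbl")  # prints "32.00 USD/bbl"
```

The result is a gross margin: it ignores operating costs, so it works as a rough indicator of refining profitability and not as a refinery's actual profit.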
