OKX-Global-ATK-Simple

Crypto markets, smart money, news and portfolio data

The OKX connector provides read-only access to one of the largest crypto exchanges. With it you can:

  • Query real-time prices, order books, candlesticks, funding rates, open interest (OI), mark and index prices, and 70+ technical indicators across spot, perpetual swaps, futures, options, and tokenized stocks.
  • Explore yields and terms for structured products (Dual Investment) and earn offerings (flexible savings, on-chain staking, lending).
  • Screen the market for top movers and OI anomalies, and track smart-money signals from top traders.
  • Scan news and X posts with sentiment scoring, and view the macroeconomic calendar.
  • Monitor your OKX portfolio (balances, positions, earn holdings, transaction history, fees) via OAuth.
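
The listing does not say how the connector defines an open interest (OI) anomaly. As a rough illustration of the idea, the sketch below uses a plain z-score: it compares the latest fractional change in OI with the earlier changes in the same series. The function names, the threshold of 3.0, and the sample symbols and values are all hypothetical, and the connector's own screening may work differently.

```python
from math import copysign, inf
from statistics import mean, stdev


def oi_change_zscore(oi_series):
    """Hypothetical helper: z-score of the latest OI change vs. earlier ones.

    Needs at least four positive observations (two earlier changes plus one).
    """
    # Fractional change between consecutive observations.
    changes = [(curr - prev) / prev for prev, curr in zip(oi_series, oi_series[1:])]
    *history, latest = changes
    deviation = latest - mean(history)
    spread = stdev(history)
    if spread == 0:
        # Perfectly steady history: any deviation at all counts as extreme.
        return 0.0 if deviation == 0 else copysign(inf, deviation)
    return deviation / spread


def flag_oi_anomalies(series_by_symbol, threshold=3.0):
    """Hypothetical screen; the 3.0 threshold is an assumption."""
    return [
        symbol
        for symbol, series in series_by_symbol.items()
        if abs(oi_change_zscore(series)) >= threshold
    ]


# Made-up values for illustration only, not market data.
sample = {
    "AAA": [100, 101, 100, 101, 100, 120],  # last step jumps by 20%
    "BBB": [100, 101, 100, 101, 100, 101],  # last step matches the usual range
}
print(flag_oi_anomalies(sample))  # ['AAA']
```

Working with fractional changes rather than raw OI levels keeps large and small markets comparable under one threshold.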

Tools

  • account_get_asset_balance
  • account_get_balance
  • account_get_bills
  • account_get_bills_archive
  • account_get_config
  • account_get_max_avail_size
  • account_get_max_size
  • account_get_max_withdrawal
  • account_get_positions
  • account_get_positions_history
  • account_get_trade_fee
  • dca_get_order_details
  • dca_get_orders
  • dca_get_sub_orders
  • dcd_get_currency_pairs
  • dcd_get_order_state
  • dcd_get_orders
  • dcd_get_products
  • earn_get_fixed_order_list
  • earn_get_flash_earn_projects
  • earn_get_lending_history
  • earn_get_lending_rate_history
  • earn_get_savings_balance
  • event_browse
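
To show how a client might invoke one of the tools above, here is a minimal sketch that assumes the connector exposes them over the Model Context Protocol (MCP), where a tool is invoked with a JSON-RPC 2.0 "tools/call" request. The tool names come from the list; the helper name and the allowlist are hypothetical. The arguments are left empty because this page does not give the tools' input schemas, and transport and OAuth are omitted.

```python
import json

# Hypothetical allowlist: a few tool names copied from the list above.
ALLOWED_TOOLS = {
    "account_get_balance",
    "account_get_positions",
    "earn_get_savings_balance",
}


def build_tool_call(request_id, name, arguments=None):
    """Hypothetical helper: serialize an MCP-style tools/call request."""
    if name not in ALLOWED_TOOLS:
        raise ValueError(f"tool not in allowlist: {name}")
    request = {
        "jsonrpc": "2.0",
        "id": request_id,
        "method": "tools/call",
        # Assumption: empty arguments, since the input schema is not listed here.
        "params": {"name": name, "arguments": arguments or {}},
    }
    return json.dumps(request)


# Only builds the message; nothing is sent over the network.
message = build_tool_call(1, "account_get_balance")
print(message)
```

An MCP client would normally call "tools/list" first to learn which arguments each tool accepts.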

Only use plugins from developers you trust. Anthropic does not control which tools developers make available and cannot verify that they will work as intended or that they won’t change.

Intuit Accountant Suite (Beta)

Categorize, reconcile, close, and report on QuickBooks client books. Built for accounting and bookkeeping firms.

Intuit QuickBooks

Categorize bank transactions, reconcile accounts, send invoices, and run reports with QuickBooks in Claude.

Pennylane

Ask Claude about your Pennylane data (read-only): invoices, bank transactions, ledger, financial statements, and VAT.

AnythingMCP

Connect Claude to SAP, weclapp, DATEV, Odoo, Etsy, Shopware, Billbee, Sendcloud, Deutsche Bahn, Telegram, Bundesbank, and 180+ business APIs, or turn any REST, SOAP, GraphQL, or SQL API into MCP tools.

Gemini

Connect AI assistants to live crypto markets, prediction markets, and your trading accounts, all through our secure read-only plugin.

etoro

etoro. Where Our Collective Intelligence Meets Your Claude
