Omega Point

Turn market, index, and portfolio data into decisions: institutional risk, performance, and factor analytics in one place.

Omega Point is the AI-native investment intelligence platform for hedge funds, asset managers, and allocators. This connector lets Claude reason directly over your portfolio, running the same risk and performance analytics that power Omega Point's institutional dashboards. Answers are grounded in your live positions and today's market rather than the language model's best guess.

Ask in plain language and Claude returns deterministic answers that tie out to the platform:

* Intraday positioning: explore exposures and P&L drivers using the latest intraday update

* Performance & risk attribution: decompose return and risk by factor, sector, theme, macro, and crowding for long-only, long/short, or market-neutral portfolios

* Brinson attribution: measure allocation, selection, and currency effects versus a benchmark

* Stock move explainer: see why a name moved today or over a window, using factor decomposition plus live news

* Security screening: search by factor, thematic, and risk characteristics

* Deeper analysis: historical stress tests, factor hedge finder, earned-vs-bought, and risk-model evaluation
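
To get a feel for the arithmetic behind Brinson attribution and factor decomposition, here is a minimal sketch. It assumes the textbook single-period Brinson-Fachler variant (interaction folded into selection, currency effect left out) and a simple linear factor model. The function names, sectors, factors, and numbers are all hypothetical, and Omega Point's own methodology may differ.

```python
# Assumption: single-period Brinson-Fachler and a linear factor model.
# All names and numbers are hypothetical, not Omega Point's API or data.


def brinson_fachler(sectors):
    """Return {sector: (allocation, selection)}; the currency effect is omitted."""
    # Total benchmark return: benchmark weights times benchmark sector returns.
    bench_total = sum(wb * rb for _, wb, _, rb in sectors.values())
    effects = {}
    for name, (wp, wb, rp, rb) in sectors.items():
        # Positive for overweighting sectors that beat the benchmark
        # or underweighting sectors that lag it.
        allocation = (wp - wb) * (rb - bench_total)
        # Using the portfolio weight folds the interaction term into selection.
        selection = wp * (rp - rb)
        effects[name] = (allocation, selection)
    return effects


def explain_move(stock_return, exposures, factor_returns):
    """Split a stock's return into factor contributions and a specific residual."""
    parts = {f: beta * factor_returns[f] for f, beta in exposures.items()}
    # Whatever the factors do not explain is treated as stock-specific.
    parts["specific"] = stock_return - sum(parts.values())
    return parts


# sector: (portfolio weight, benchmark weight, portfolio return, benchmark return)
sectors = {
    "Tech": (0.60, 0.50, 0.04, 0.03),
    "Energy": (0.40, 0.50, 0.01, 0.02),
}
effects = brinson_fachler(sectors)
for name, (allocation, selection) in effects.items():
    print(f"{name}: allocation {allocation:.4f}, selection {selection:.4f}")

move = explain_move(
    stock_return=0.015,
    exposures={"market": 1.1, "momentum": -0.5},
    factor_returns={"market": 0.01, "momentum": 0.004},
)
for part, value in move.items():
    print(f"{part}: {value:.4f}")
```

With these made-up inputs, the portfolio returns 2.8% against a 2.5% benchmark, and the 0.3% gap splits into 0.1% allocation and 0.2% selection. In the stock example, 0.6% of the 1.5% move is left as the specific residual, which is the part live news would most plausibly help explain.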

Bring your own signals, too: host proprietary quant scores, per-security exposures, and custom classifications as content sets, so your whole team works from one shared source of truth alongside Omega Point's partner data ecosystem.
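
As a rough illustration of how per-security signals can roll up to the portfolio level, the sketch below weights a custom score by position size and nets weights by a custom classification. The data layout, tickers, themes, and function name are hypothetical and do not reflect Omega Point's actual content set format.

```python
from collections import defaultdict

# Assumption: hypothetical layout, not Omega Point's content set schema.
# ticker: (proprietary score, custom classification)
content_set = {
    "AAA": (1.0, "Theme A"),
    "BBB": (-0.5, "Theme B"),
    "CCC": (2.0, "Theme A"),
}

# Hypothetical position weights; a negative weight is a short.
weights = {"AAA": 0.6, "BBB": 0.4, "CCC": -0.1, "DDD": 0.1}


def roll_up(weights, content_set):
    """Return the weighted score, net weight per theme, and uncovered tickers."""
    score_exposure = 0.0
    by_theme = defaultdict(float)
    uncovered = []
    for ticker, weight in weights.items():
        if ticker not in content_set:
            # Report gaps so missing coverage is visible to the reader.
            uncovered.append(ticker)
            continue
        score, theme = content_set[ticker]
        score_exposure += weight * score
        by_theme[theme] += weight
    return score_exposure, dict(by_theme), uncovered


exposure, themes, missing = roll_up(weights, content_set)
print(f"Score exposure: {exposure:.2f}")
print("Not covered:", missing)
```

When everyone reads from the same scores and classifications, two analysts running this kind of roll-up on the same positions get the same numbers.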

See your portfolio through multiple lenses to surface exposures other tools miss. Requires an Omega Point account; you authenticate with your own credentials and see only the data you're entitled to. Omega Point never trains models on your data. SOC 2 Type II certified.

Tools

* describe_tool
* list_tools
* list_write_tools
* run_tool
* run_write_tool

Only use plugins from developers you trust. Anthropic does not control which tools developers make available and cannot verify that they will work as intended or that they won’t change.
