Omitly

Free on-device PDF tools for Claude: find sensitive content in a PDF, check whether a redacted PDF still exposes sensitive text, and merge, split, extract and edit pages. Your PDFs never leave your machine.

What’s included

  • Omitly: Runs on your computer

  • omitly-pre-send: Last step before a PDF leaves the firm: when the user is about to send, serve, produce, file, share or send for signature one or more PDFs, local or attached (a data-subject access response, a subpoen…
  • omitly-redaction: Check a local PDF for sensitive content that is still exposed or recoverable BEFORE it leaves the machine, re-check an already-"redacted" PDF (black boxes, black bars, redacted in Preview or Acrobat),…

  • /check: Check a local PDF for sensitive content that is still exposed or recoverable before it leaves the machine (on-device; the PDF never leaves your machine)
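
A "redacted" PDF can still expose text because a black box may simply be painted over it, leaving the text in the page's content stream. The minimal sketch below illustrates that idea only and is not Omitly's implementation. The function `find_exposed`, the two patterns, and the demo fragment are hypothetical, and it assumes the text is stored as plain literal strings shown with the PDF `Tj` operator.

```python
import re
import zlib

# Hypothetical patterns (assumption): a real checker would cover far more.
SENSITIVE = {
    "email": re.compile(r"[\w.+-]+@[\w-]+\.[\w.]+"),
    "ssn": re.compile(r"\b\d{3}-\d{2}-\d{4}\b"),
}

# Raw bytes between the "stream" and "endstream" keywords.
STREAM = re.compile(rb"(?<!end)stream\r?\n(.*?)endstream", re.DOTALL)
# Literal strings drawn with the Tj operator, e.g. (hello) Tj
SHOW_TEXT = re.compile(rb"\(((?:\\.|[^\\()])*)\)\s*Tj")


def find_exposed(pdf: bytes) -> list:
    """Hypothetical helper: return (label, match) pairs still present in the file."""
    hits = []
    for raw in STREAM.findall(pdf):
        try:
            # decompressobj tolerates the trailing newline before "endstream".
            data = zlib.decompressobj().decompress(raw)
        except zlib.error:
            data = raw  # not zlib-compressed; scan the bytes as they are
        for literal in SHOW_TEXT.findall(data):
            text = literal.decode("latin-1")  # assumes a simple font encoding
            for label, pattern in SENSITIVE.items():
                hits.extend((label, m) for m in pattern.findall(text))
    return hits


# Hypothetical fragment: draw text, then fill a black rectangle over it.
page = (b"BT /F1 12 Tf 72 700 Td (SSN: 123-45-6789) Tj ET\n"
        b"0 0 0 rg 70 695 150 18 re f")
demo = (b"4 0 obj\n<< /Filter /FlateDecode >>\nstream\n"
        + zlib.compress(page) + b"\nendstream\nendobj")

print(find_exposed(demo))  # [('ssn', '123-45-6789')]
```

The scan reads only local bytes and needs no network access. An empty result does not prove a file is safe: the sketch ignores `TJ` arrays, hex strings, custom font encodings, images, and metadata.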

Google Drive

Search, read, and upload files instantly

Microsoft 365

Access SharePoint, OneDrive, Outlook, and Teams directly in Claude

Slack

Auto-connect

Send messages, create canvases, and fetch Slack data

Notion

Auto-connect

Connect your Notion workspace to search and update content and power workflows across tools

Atlassian

Auto-connect

Search, read and update Jira, Confluence, Bitbucket, Loom and other Atlassian apps with your existing Atlassian permissions.

Linear

Auto-connect

Manage issues, projects & team workflows in Linear
