Omni Analytics

Ask questions about your business through Omni's semantic model

Ask questions about your business, explore the content your team already built, build new dashboards and custom apps, and set up schedules and routines. Every workflow you build in Claude draws on the same governed data, so analytics stays consistent across your organization.

Tools

  • askOmni
  • getData
  • runQuery
  • runSavedQuery
  • searchContent
  • listDocuments
  • listDocumentQueries
  • getFolder
  • pickModel
  • pickTopic
  • listBranches
  • getApp
  • getAppDraft
  • patchApp
  • putApp
  • publishDraft
  • startDashboardDownload
  • checkDashboardDownload
  • fetchDashboardDownload
  • listContextFiles
  • getContextFile
  • listSkills
  • listLlms
  • queryUsageAnalytics

Only use plugins from developers you trust. Anthropic does not control which tools developers make available and cannot verify that they will work as intended or that they won’t change.

Other plugins

Notion

Auto-connect

Connect your Notion workspace to search and update its content and power workflows across tools

Supabase

Auto-connect

Manage databases, authentication, and storage

Small Business

Pre-built workflows to help you run and grow your small business. Supports most of the tools you already use. You approve every step that touches money or customers. Install it, then ask Claude to walk you through onboarding.

Cloudflare

Build websites and applications, and manage your Cloudflare account

Airtable

Bring your structured data to Claude

Lovable

Auto-connect

Build, iterate, inspect, and deploy Lovable apps
