Omnicasa

Work with your Omnicasa real estate data in Claude: agenda, properties, contacts, tasks and messages. Sign in with your Omnicasa account.

What’s included

  • Omnicasa: Connects to mcp.omnicasa.com

  • daily-briefing: Omnicasa daily briefing for a real estate agent, covering the agenda grouped by property visit plus due and overdue tasks. Use when the user asks what's on today or tomorrow, wants a morning overview, or asks…
  • listing-texts: Write, rewrite or translate Omnicasa property ad texts and descriptions in Dutch, French and English from the property's own data, and save them after approval. Use for listing texts, property descrip…
  • omnicasa-basics: House rules for working in Omnicasa (real estate CRM) with the omnicasa tools. Use whenever a task reads or changes Omnicasa properties, contacts, agenda, tasks, documents or messages.

Small Business

Pre-built workflows to help you run and grow your small business. Supports most of the tools you already use. You approve every step that touches money or customers. Install it, then ask Claude to help you get onboarded.

Microsoft 365

Access SharePoint, OneDrive, Outlook, and Teams directly in Claude

HubSpot

Auto-connect

CRM context for every answer, insight, and action

ClickUp

Auto-connect

Project management & collaboration for teams & agents

monday.com

Auto-connect

monday.com project management & CRM for projects, tasks, portfolios, boards, workflows, milestones, dependencies, forms, dashboards, cross-project portfolio status, and critical paths.

Slack

Auto-connect

Send messages, create canvases, and fetch Slack data
