Omnisend MCP

Build, analyze, and improve your Omnisend marketing

Create campaigns and automations, build segments, and explore your Omnisend data directly from Claude. Ask what’s working, where customers drop off, and what to improve next. Review and edit your drafts, then decide when to send campaigns or activate automations.

Tools

  • omnisend_create
  • omnisend_delete
  • omnisend_query
  • omnisend_reference
  • omnisend_search
  • omnisend_tool_schema
  • omnisend_update
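
To show how a client might invoke one of these tools, here is a minimal sketch, assuming the server follows the standard MCP convention of a JSON-RPC 2.0 `tools/call` request. Only the tool names come from the list above. The helper `build_tool_call` is hypothetical, and the arguments are left empty, since this listing does not document each tool's parameters.

```python
import json

# Tool names as listed for the Omnisend MCP plugin.
OMNISEND_TOOLS = {
    "omnisend_create",
    "omnisend_delete",
    "omnisend_query",
    "omnisend_reference",
    "omnisend_search",
    "omnisend_tool_schema",
    "omnisend_update",
}


def build_tool_call(request_id: int, name: str, arguments: dict) -> str:
    """Hypothetical helper: serialize an MCP tools/call request as JSON."""
    # Reject names outside the published list before building the request.
    if name not in OMNISEND_TOOLS:
        raise ValueError(f"unknown tool: {name}")
    # Assumption: the server uses the standard MCP JSON-RPC 2.0 envelope.
    return json.dumps({
        "jsonrpc": "2.0",
        "id": request_id,
        "method": "tools/call",
        "params": {"name": name, "arguments": arguments},
    })


# Fill in the arguments from the tool's inputSchema.
request = build_tool_call(1, "omnisend_search", {})
print(request)
```

In practice, Claude sends these requests for you. A custom client would read each tool's real parameters from the `inputSchema` returned by MCP's `tools/list` method rather than guess them.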

Only use plugins from developers you trust. Anthropic does not control which tools developers make available and cannot verify that they will work as intended or that they won’t change.

Metricool Social Media Management

Use AI to schedule posts and to analyze and manage social media

By Metricool

Windsor.ai

Report on Instagram, Meta Ads, Google Ads, Google Analytics, Google Search Console, Google Business Profile, YouTube, TikTok, LinkedIn, and 350+ sources, and manage ads and posts.

By Windsor.ai

Windsor.ai for Social Media

Analyze and post organic social content across Instagram, Facebook, TikTok, YouTube, LinkedIn, Threads, and Google Business Profile. Reply to comments and reviews, and update videos and listings.

By Windsor.ai

Supermetrics Marketing Analytics

Analyze and manage ad campaigns and social media, with PPC, SEO, ecommerce, and social media analytics across Google Ads, Meta Ads, Facebook Ads, TikTok Ads, LinkedIn Ads, Instagram, Google Analytics, Search Console, and more.

By Supermetrics

Buffer

Plan, schedule, and analyze your social media posts

By Buffer

Klaviyo

Report, strategize, and create with real-time Klaviyo data

By Klaviyo
