OnChainDiligence

Inspect autonomous payments before execution and independently verify evidence afterward.

OnChainDiligence is independent evidence and reconciliation infrastructure for autonomous-agent payments. It does not custody funds, hold signing keys, or execute payments. It lets agents and developers inspect a proposed payment against caller-supplied policy, retrieve signed receipts, and independently verify receipt evidence.
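
The idea of inspecting a proposed payment against caller-supplied policy can be pictured with a minimal sketch. The `Policy` and `Proposal` types, their fields, the rules, and `inspect_proposal` are all hypothetical names introduced for illustration; they are not OnChainDiligence's schema or logic.

```python
from dataclasses import dataclass
from decimal import Decimal


# Assumption: these types and fields are hypothetical, not the service's schema.
@dataclass(frozen=True)
class Policy:
    max_amount: Decimal
    allowed_assets: frozenset
    allowed_recipients: frozenset


@dataclass(frozen=True)
class Proposal:
    amount: Decimal
    asset: str
    recipient: str


def inspect_proposal(proposal: Proposal, policy: Policy) -> list:
    """Return the policy violations found; never moves funds or signs anything."""
    violations = []
    if proposal.amount > policy.max_amount:
        violations.append("amount exceeds limit")
    if proposal.asset not in policy.allowed_assets:
        violations.append("asset not allowed")
    if proposal.recipient not in policy.allowed_recipients:
        violations.append("recipient not allowed")
    return violations


# The caller supplies the policy; the values here are made up.
policy = Policy(Decimal("10.00"), frozenset({"TOKEN"}), frozenset({"vendor-a"}))
result = inspect_proposal(Proposal(Decimal("25.00"), "TOKEN", "vendor-b"), policy)
print(result)  # ['amount exceeds limit', 'recipient not allowed']
```

The function only reports findings, so the decision to execute the payment stays with the caller.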

OnChainDiligence keeps provider claims explicitly separate from independently observed evidence. It helps answer three distinct questions: what an agent was permitted to do, what an external provider claimed happened, and what verifiable evidence establishes afterward.
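
One way to model that separation, as a rough sketch, is to store permission, claim, and observation in distinct fields and never fill one from another. `PaymentRecord`, its fields, and `reconcile` are hypothetical and reduce each question to a single amount for brevity.

```python
from dataclasses import dataclass
from decimal import Decimal
from typing import Optional


# Assumption: hypothetical record layout, not the service's data model.
@dataclass(frozen=True)
class PaymentRecord:
    permitted_max: Decimal             # what the agent was permitted to do
    claimed_amount: Optional[Decimal]  # what the provider says happened
    observed_amount: Optional[Decimal]  # what independent evidence shows


def reconcile(record: PaymentRecord) -> dict:
    """Answer from evidence only; None means the evidence does not settle it."""
    observed = record.observed_amount
    if observed is None:
        # A provider claim is never promoted to evidence.
        return {"within_policy": None, "claim_corroborated": None}
    claimed = record.claimed_amount
    return {
        "within_policy": observed <= record.permitted_max,
        "claim_corroborated": None if claimed is None else claimed == observed,
    }


unobserved = reconcile(PaymentRecord(Decimal("10"), Decimal("5"), None))
mismatch = reconcile(PaymentRecord(Decimal("10"), Decimal("5"), Decimal("7")))
print(unobserved)  # {'within_policy': None, 'claim_corroborated': None}
print(mismatch)    # {'within_policy': True, 'claim_corroborated': False}
```

Returning `None` rather than `False` keeps "not yet established" distinct from "contradicted by evidence".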

The public Model Context Protocol (MCP) connector exposes three read-only tools: inspect_payment inspects a payment proposal, get_receipt retrieves a public signed OnChainDiligence (OCD) receipt, and verify_receipt verifies a receipt proof. A VALID result proves only the receipt's integrity and authenticity under the verifier contract; it does not by itself prove safety, compliance, settlement, or service delivery.

Tools

  • get_receipt
  • inspect_payment
  • verify_receipt
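
An MCP client invokes these tools with a JSON-RPC 2.0 `tools/call` request. The sketch below only builds such a message. The tool names come from the list; `build_call` is the example's own helper, and the real argument schema would come from the server's `tools/list` response.

```python
import json

TOOLS = {"get_receipt", "inspect_payment", "verify_receipt"}


def build_call(request_id: int, name: str, arguments: dict) -> str:
    """Serialize an MCP tools/call request; this does not send anything."""
    if name not in TOOLS:
        raise ValueError(f"unknown tool: {name}")
    return json.dumps({
        "jsonrpc": "2.0",
        "id": request_id,
        "method": "tools/call",
        "params": {"name": name, "arguments": arguments},
    })


# Fill in the arguments from the tool's schema in the server's tools/list response.
message = build_call(1, "get_receipt", {})
print(message)
```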

Only use plugins from developers you trust. Anthropic does not control which tools developers make available and cannot verify that they will work as intended or that they won’t change.
