OnePay

Get answers about your OnePay accounts from Claude

Connect Claude to OnePay to better understand your finances. View balances across Banking, Credit Card, Pay Later, Invest, and Crypto. Drill into transactions by date, merchant, or category to see where your money goes. Monitor your investment portfolio and crypto holdings alongside your cash. Whether you're reviewing last month's budget, analyzing a spending category, or saving for your next milestone, OnePay gives Claude real-time access to your data so you can see your financial life in one place.
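
To make the drill-down by date, merchant, or category concrete, here is a minimal sketch of that kind of analysis. The function name spending_by_category, the record fields (date, merchant, category, amount), the convention that amounts are positive spend, and the sample rows are all hypothetical; this page does not document the format of OnePay's transaction data.

```python
from collections import defaultdict
from datetime import date
from decimal import Decimal


def spending_by_category(transactions, start, end, merchant=None):
    """Total spend per category for start <= date <= end (hypothetical helper)."""
    totals = defaultdict(Decimal)  # each new category starts at Decimal("0")
    for tx in transactions:
        # Assumption: the field names below are illustrative, not OnePay's schema.
        if not (start <= tx["date"] <= end):
            continue  # outside the requested date range
        if merchant is not None and tx["merchant"] != merchant:
            continue  # optional filter on a single merchant
        totals[tx["category"]] += tx["amount"]
    return dict(totals)


# Made-up sample rows; amounts are assumed to be positive spend.
sample = [
    {"date": date(2024, 5, 3), "merchant": "Example Grocer",
     "category": "groceries", "amount": Decimal("42.10")},
    {"date": date(2024, 5, 17), "merchant": "Example Grocer",
     "category": "groceries", "amount": Decimal("17.90")},
    {"date": date(2024, 5, 20), "merchant": "Example Cafe",
     "category": "dining", "amount": Decimal("8.25")},
    {"date": date(2024, 6, 2), "merchant": "Example Cafe",
     "category": "dining", "amount": Decimal("5.00")},
]

# The June row falls outside the range and is excluded.
may_totals = spending_by_category(sample, date(2024, 5, 1), date(2024, 5, 31))
print(may_totals)
```

Decimal is used instead of float so that sums of currency amounts do not pick up binary rounding error.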

Tools

  • get_account_features
  • get_atwork_earnings
  • get_atwork_instapay_availability
  • get_banking_transactions
  • get_credit_card_summary
  • get_credit_card_transactions
  • get_credit_score
  • get_credit_score_factors
  • get_credit_score_history
  • get_crypto_summary
  • get_crypto_transactions
  • get_invest_summary
  • get_invest_transactions
  • get_pay_autosave_enrollment
  • get_pay_later_summary
  • get_pay_later_transactions
  • get_rewards_conversion_rates
  • get_rewards_summary
  • get_savings_goals
  • get_user_accounts

Only use plugins from developers you trust. Anthropic does not control which tools developers make available and cannot verify that they will work as intended or that they won’t change.

Intuit QuickBooks

Categorize bank transactions, reconcile accounts, send invoices, and run reports with QuickBooks in Claude.

By Intuit QuickBooks

Intuit Accountant Suite (Beta)

Categorize, reconcile, close, and report on QuickBooks client books. Built for accounting and bookkeeping firms.

By Intuit QuickBooks

Pennylane

Ask Claude about your Pennylane data (read-only): invoices, bank transactions, ledger, financial statements, and VAT.

By Pennylane

AnythingMCP

Connect Claude to SAP, weclapp, DATEV, Odoo, Etsy, Shopware, Billbee, Sendcloud, Deutsche Bahn, Telegram, Bundesbank, and 180+ business APIs, or turn any REST, SOAP, GraphQL, or SQL API into MCP tools.

By helpcode.ai

Gemini

Connect AI assistants to live crypto markets, prediction markets, and your trading accounts, all through our secure, read-only plugin.

By Gemini Space Station, LLC

etoro

etoro. Where Our Collective Intelligence Meets Your Claude

By etoro
