OneSignal

OneSignal onboarding for coding agents: install the OneSignal SDK, set up your push credentials, and verify that a real notification reaches your device.

The OneSignal plugin connects your app to OneSignal from Claude Code. Point Claude at your project and it detects your platform, installs and initializes the OneSignal SDK, sets up your push credentials, and then proves the integration works by sending a real test notification to your device. It supports web, iOS, Android, React Native, Expo, Flutter, Cordova, Ionic, Capacitor, and Unity projects.
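
To give a feel for what platform detection can involve, here is a minimal sketch that guesses a framework from common project marker files and npm dependencies. It is not the plugin's actual logic: the marker list, the check order, and the helper names `scan_project` and `detect_platform` are assumptions made for illustration.

```python
import json
from pathlib import Path
from typing import Optional, Set, Tuple

# Assumed npm markers, most specific first (Expo apps also depend on react-native).
NPM_MARKERS = [
    ("expo", "Expo"),
    ("react-native", "React Native"),
    ("@ionic/angular", "Ionic"),
    ("@ionic/react", "Ionic"),
    ("@ionic/vue", "Ionic"),
    ("@capacitor/core", "Capacitor"),
]


def scan_project(root: Path) -> Tuple[Set[str], Set[str]]:
    """Hypothetical helper: collect top-level entry names and npm dependency names."""
    names = {entry.name for entry in root.iterdir()}
    deps: Set[str] = set()
    if "package.json" in names:
        data = json.loads((root / "package.json").read_text(encoding="utf-8"))
        deps = set(data.get("dependencies", {})) | set(data.get("devDependencies", {}))
    return names, deps


def detect_platform(names: Set[str], deps: Set[str]) -> Optional[str]:
    """Hypothetical heuristic: cross-platform frameworks win over native markers."""
    for dep, platform in NPM_MARKERS:
        if dep in deps:
            return platform
    if "pubspec.yaml" in names:
        return "Flutter"
    if {"Assets", "ProjectSettings"} <= names:
        return "Unity"
    if "config.xml" in names:
        return "Cordova"
    if any(name.endswith(".xcodeproj") for name in names):
        return "iOS"
    if names & {"build.gradle", "build.gradle.kts"}:
        return "Android"
    if names & {"package.json", "index.html"}:
        return "web"
    return None  # nothing recognized


print(detect_platform({"package.json"}, {"expo", "react-native"}))  # prints "Expo"
```

In this sketch, order matters: a generic marker such as `package.json` appears in many kinds of project, so it is only checked once the more specific markers have failed to match.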

Three skills run in order. Setup installs the SDK and adds a debug-only verification helper. Credentials walks you through the console steps for Apple APNs keys, Firebase Cloud Messaging, web push, email DNS records, and SMS senders, then uploads whichever keys it can on your behalf. Verify confirms on OneSignal’s side that a message was actually delivered. Every file change is shown as a diff for your approval before it is applied, and secrets stay in environment variables. The bundled OneSignal MCP server lets Claude look up users, check delivery stats, and send test messages directly.
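
The diff-then-approve pattern can be sketched with Python's standard `difflib` module. This is an illustration, not the plugin's code: the `propose_change` helper, the file name, and the variable name `YOUR_API_KEY_VAR` are the example's own placeholders.

```python
import difflib
from typing import Callable


def propose_change(path: str, old: str, new: str,
                   approve: Callable[[str], bool]) -> str:
    """Hypothetical helper: return the new text only if the diff is approved."""
    diff = "".join(difflib.unified_diff(
        old.splitlines(keepends=True),
        new.splitlines(keepends=True),
        fromfile="a/" + path,
        tofile="b/" + path,
    ))
    if not diff:
        return old  # identical contents, nothing to review
    return new if approve(diff) else old


def show_and_accept(diff: str) -> bool:
    """Stand-in for a human reviewer: print the diff and say yes."""
    print(diff, end="")
    return True


before = "import os\n"
# The edit refers to the secret by name; the value never enters the file.
after = before + 'API_KEY = os.environ["YOUR_API_KEY_VAR"]\n'
result = propose_change("settings.py", before, after, show_and_accept)
```

Because the proposed line reads the key from the environment, the diff can be reviewed and committed without exposing the secret.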

How to use:
Install the plugin, then describe what you want and Claude picks the right skill. Try “Set up OneSignal in this app”, “Add push notifications to my Expo app”, “Upload my APNs .p8 key to OneSignal”, “Why isn’t my Android push delivering?”, or “Send me a test notification and confirm it arrived”. You’ll need a free OneSignal account, your App ID, a REST API key set as an environment variable, and Python 3.7 or newer. The first time Claude uses the OneSignal MCP server, you sign in once through your browser.
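
If you want to check the local prerequisites before you start, a small script along these lines could do it. Replace the placeholder `YOUR_REST_API_KEY_VAR` with the name of the environment variable that holds your REST API key.

```python
import os
import sys
from typing import List, Mapping, Tuple

MIN_PYTHON = (3, 7)
# Placeholder for the variable that holds your REST API key.
REQUIRED_VARS = ("YOUR_REST_API_KEY_VAR",)


def missing_prerequisites(env: Mapping[str, str],
                          version: Tuple[int, int]) -> List[str]:
    """Hypothetical preflight check: return one message per unmet requirement."""
    problems = []
    if version < MIN_PYTHON:
        problems.append("Python 3.7 or newer is required")
    for name in REQUIRED_VARS:
        # Unset and blank values both count as missing; the value is never printed.
        if not env.get(name, "").strip():
            problems.append(name + " is not set")
    return problems


issues = missing_prerequisites(os.environ, (sys.version_info[0], sys.version_info[1]))
print("\n".join(issues) if issues else "Local prerequisites look fine")
```

This only checks that the value is present, not that OneSignal accepts it.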

What’s included

  • credentials: Upload your APNs .p8 key, Firebase FCM service-account JSON, or web Site URL to OneSignal, and get guided setup for Safari certs, email SPF/DKIM/DMARC DNS records, and SMS sender registration. Use whe…
  • setup: Set up OneSignal in your codebase by asking “set up OneSignal”. Detects the platform/framework from your project, guides you through uploading push credentials, installs and sets up the SDK, then hand…
  • verify: Verify that your OneSignal integration works end to end: builds/runs your app, waits for the first real device subscription to register, sends a real test push, and confirms server-side delivery. Use…
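
The wait, send, and confirm steps of the verify skill can be pictured as two polling loops around a single send. The sketch below is a rough model, not the skill's implementation: `find_subscription`, `send_push`, and `is_delivered` are hypothetical stand-ins for calls to OneSignal, and the retry count and delay are arbitrary assumptions.

```python
import time
from typing import Any, Callable, Optional


def poll(check: Callable[[], Any], attempts: int, delay: float) -> Any:
    """Call check() until it returns a truthy value or the attempts run out."""
    for attempt in range(attempts):
        result = check()
        if result:
            return result
        if attempt < attempts - 1:
            time.sleep(delay)  # no pointless sleep after the final attempt
    return None


def verify(find_subscription: Callable[[], Optional[str]],  # hypothetical lookup
           send_push: Callable[[str], str],                 # hypothetical send
           is_delivered: Callable[[str], bool],             # hypothetical status check
           attempts: int = 30, delay: float = 2.0) -> str:  # assumed defaults
    subscription = poll(find_subscription, attempts, delay)
    if subscription is None:
        return "no device subscribed"
    message_id = send_push(subscription)
    # A successful send only means the request was accepted, so keep checking.
    if poll(lambda: is_delivered(message_id), attempts, delay):
        return "delivered"
    return "sent but not confirmed"


# Fake backend: the device shows up on the third lookup.
lookups = iter([None, None, "sub-1"])
status = verify(lambda: next(lookups), lambda sub: "msg-1", lambda msg: True, delay=0)
print(status)  # prints "delivered"
```

Keeping the two failure results apart helps narrow down where to look: whether the device never registered, or the message was sent but not delivered.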