OneSignal

Agentic access to OneSignal’s customer engagement platform for messaging, users, and analytics.

The OneSignal MCP server gives AI agents direct access to OneSignal’s customer engagement platform. Agents can explore users, segments, messages, templates, and analytics; answer product and campaign questions; troubleshoot delivery and engagement issues; generate insights; and help create personalized omnichannel messaging across push, email, SMS, RCS, in-app messaging, and Live Activities.
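
As a rough illustration of how an agent reaches these capabilities, here is a minimal sketch of the JSON-RPC 2.0 messages an MCP client uses to discover tools (`tools/list`) and invoke one (`tools/call`). The tool name `list_segments` is one of this server's tools. The `mcp_request` helper is hypothetical, and the tool's arguments, transport, authentication, and initialization handshake are omitted.

```python
import itertools
import json

# Each JSON-RPC request needs an id so its response can be matched to it.
_request_ids = itertools.count(1)


def mcp_request(method, params=None):
    """Hypothetical helper: serialize one JSON-RPC 2.0 request as a string."""
    message = {"jsonrpc": "2.0", "id": next(_request_ids), "method": method}
    if params is not None:
        message["params"] = params
    return json.dumps(message)


# Step 1: ask the server which tools it offers and what arguments they take.
discover = mcp_request("tools/list")

# Step 2: invoke one tool by name.
call = mcp_request(
    "tools/call",
    {"name": "list_segments", "arguments": {}},
)

print(discover)
print(call)
```

In practice, the argument names should come from the input schema that `tools/list` returns for each tool, not from guesses.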

Tools

  • check_send_volume
  • create_alias_by_subscription
  • create_custom_events
  • create_or_update_alias
  • create_segment
  • create_subscription
  • create_template
  • create_user
  • export_audience_activity_csv
  • export_subscriptions_csv
  • get_app_channel_availability
  • get_active_warm_up_schedules
  • get_custom_events
  • get_email_domains
  • get_email_reputation
  • get_provider_metrics
  • get_provider_metrics_timeseries
  • get_segment
  • get_template
  • get_user_identity
  • get_user_identity_by_subscription
  • list_apps
  • list_messages
  • list_segments

Only use plugins from developers you trust. Anthropic does not control which tools developers make available and cannot verify that they will work as intended or that they won’t change.

Small Business

Pre-built workflows to help you run and grow your small business. Supports most of the tools you already use. You approve every step that touches money or customers. Install it, then ask Claude to help you get onboarded.

Skills · anthropics/knowledge-work-plugins

Gmail

Draft replies, summarize threads, and search your inbox

By Google

Microsoft 365

Access SharePoint, OneDrive, Outlook, and Teams directly in Claude

By Anthropic

Slack

Auto-connect

Send messages, create canvases, and fetch Slack data

By Slack

Shopify

Build, manage, and analyze your Shopify store

By Shopify

HubSpot

Auto-connect

CRM context for every answer, insight, and action

By HubSpot
