Oneteam

The modern Employee Experience platform to connect, train, and retain the people who represent your brand every day.

Oneteam's connector gives Claude native access to your Employee Experience platform, so you can run and analyse your organisation in natural language. Each tool operates on a single organisation you belong to.

Organisations & people: List your organisations and their structure (communities, teams, function groups). Create communities, teams, and function groups in bulk. Invite new members by email and assign them to communities and function groups.

Feed & messaging: Publish or schedule organisation messages for everyone or for a targeted audience. Read and search the social feed, and pull the comments and replies on any post to analyse how people responded.

Academy & onboarding: Create academy courses with content and quiz modules, update modules and screens, and translate a course into other languages. List and inspect courses, read learner feedback, and track completion status (starting, progressing, finished, overdue) organisation-wide or per course, down to individual users.

Documents: Browse every document folder as a flat, path-labelled list and create knowledge-base pages from Markdown or HTML.
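
To show what a flat, path-labelled list means, here is a small sketch that walks a nested folder tree depth-first and labels each folder with its full path. The id, name, and children fields, the "/" separator, and the sample folders are assumptions, not the actual format returned by list_document_folders.

```python
def flatten(folders, prefix=""):
    """Return (id, path) pairs for every folder, parents before children."""
    rows = []
    for folder in folders:
        # Assumed separator: "/" between folder names.
        path = f"{prefix}/{folder['name']}" if prefix else folder["name"]
        rows.append((folder["id"], path))
        rows.extend(flatten(folder.get("children", []), path))
    return rows


# Hypothetical folder tree with two folders that share a name.
tree = [
    {"id": 1, "name": "HR", "children": [{"id": 2, "name": "Policies"}]},
    {"id": 3, "name": "Stores", "children": [{"id": 4, "name": "Policies"}]},
]
print(flatten(tree))
# [(1, 'HR'), (2, 'HR/Policies'), (3, 'Stores'), (4, 'Stores/Policies')]
```

The path label keeps the two "Policies" folders distinguishable even though the nesting is gone.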

Reports & analytics: Query engagement metrics and user counts over time, per-community statistics, performance reviews, and survey results. A built-in reporting guide walks Claude through multi-step report flows so summaries stay accurate.

Forms & surveys: List forms and surveys and read submissions, with answers resolved to human-readable values.

Perfect for onboarding new hires, keeping frontline teams informed, spinning up training, and turning platform data into clear reports, all without leaving the conversation.

Tools

  • create_academy_course
  • create_document_page
  • create_organisation_message
  • create_organisation_structure
  • get_academy_course
  • get_academy_progress
  • get_analytics
  • get_course_feedback
  • get_feed_messages
  • get_form_submissions
  • get_message_comments
  • get_organisation_structure
  • get_performance_report
  • get_reporting_guide
  • get_survey_report
  • invite_user
  • list_academy_courses
  • list_document_folders
  • list_forms
  • list_my_organisations
  • list_surveys
  • submit_feedback
  • translate_course
  • update_course_module

Only use plugins from developers you trust. Anthropic does not control which tools developers make available and cannot verify that they will work as intended or that they won’t change.
