Onfire

GTM intelligence, prospecting, and buying signals

Onfire is an AI revenue-intelligence platform for go-to-market (GTM) teams that sell to technical buyers. Its Account Intelligence Graph blends your first-party data (CRM, trial signups) with Onfire's proprietary external data: the public footprint of 50M+ engineers, community and event activity, granular technographics, and real-time buying signals (including signals from users who post anonymously). AI refines the combined data to surface high-intent buyers and accounts that fit your ideal customer profile (ICP).

This connector brings those capabilities into Claude: run AI prospecting to rank buyers and champions, enrich contacts with verified emails and phone numbers, build account research briefs, source accounts in your territory, and analyze community sentiment and intent.
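
To make the idea of blending first-party and external data concrete, here is a toy sketch that joins the two sources on company domain, keeps accounts whose technographics match an ideal customer profile (ICP), and ranks them by a simple weighted sum. It is not Onfire's method: the weighted sum stands in for the AI refinement, and the sample records, field names, weights, and the `rank_accounts` helper are all hypothetical.

```python
# Hypothetical first-party records (e.g. trial signups), keyed by company domain.
first_party = {
    "alpha.example": {"trial_signups": 3},
    "beta.example": {"trial_signups": 0},
}

# Hypothetical external records: technographics and a count of buying signals.
external = {
    "alpha.example": {"tech": {"kubernetes"}, "intent_signals": 1},
    "beta.example": {"tech": {"kubernetes", "kafka"}, "intent_signals": 2},
    "gamma.example": {"tech": {"excel"}, "intent_signals": 9},
}


def rank_accounts(first_party, external, icp_tech, w_trial=2, w_intent=1):
    """Hypothetical helper: return (domain, score) pairs, highest score first."""
    scored = []
    for domain, ext in external.items():
        # ICP filter: skip accounts that use none of the target technologies.
        if not ext["tech"] & icp_tech:
            continue
        # Join on domain; accounts missing from first-party data count as zero trials.
        trials = first_party.get(domain, {}).get("trial_signups", 0)
        # Assumed weights, chosen only for illustration.
        scored.append((domain, w_trial * trials + w_intent * ext["intent_signals"]))
    return sorted(scored, key=lambda pair: pair[1], reverse=True)


ranked = rank_accounts(first_party, external, {"kubernetes"})
print(ranked)  # [('alpha.example', 7), ('beta.example', 2)]
```

Filtering on fit before scoring intent is why gamma.example drops out despite having the most signals.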

Tools

  • describe_onfire_schema
  • ai_prospecting
  • ai_prospecting_field_glossary
  • account_research
  • contact_data_enrichment
  • deanonymize_emails
  • match_person
  • match_company
  • query_intent_signals
  • get_company_headcount
  • search_offices
  • query_company_filings
  • community_messages_sentiment
  • list_datasets
  • describe_dataset
  • query_datasets
  • download_dataset
  • get_tenant_settings
  • get_current_tenant
  • ask_onfire
  • search_community_messages
  • detect_warm_intros
  • load_onfire_guide
  • resolve_insights
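
As a rough picture of how a client reaches these tools, here is a minimal sketch, assuming the connector speaks the Model Context Protocol (MCP), where tools are discovered with `tools/list` and invoked with `tools/call` over JSON-RPC 2.0. It only builds the request messages and sends nothing. The tool name `match_company` comes from the list above; the `rpc` helper is hypothetical, and the arguments are left empty, since the listing does not publish input schemas.

```python
import json
from itertools import count

_ids = count(1)  # each JSON-RPC request needs a unique id


def rpc(method, params=None):
    """Hypothetical helper: build a JSON-RPC 2.0 request as a dict."""
    message = {"jsonrpc": "2.0", "id": next(_ids), "method": method}
    if params is not None:
        message["params"] = params
    return message


# Assumption: the connector is an MCP server. Ask it which tools it exposes.
list_request = rpc("tools/list")

# Invoke one tool by name. Fill in the arguments from the tool's input schema.
call_request = rpc(
    "tools/call",
    {"name": "match_company", "arguments": {}},
)

print(json.dumps(call_request, indent=2))
```

In practice, the input schema returned by `tools/list` is the place to check each tool's real argument names.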

Only use plugins from developers you trust. Anthropic does not control which tools developers make available and cannot verify that they will work as intended or that they won’t change.

HubSpot

CRM context for every answer, insight, and action

By HubSpot

Metricool Social Media Management

Schedule posts, analyze, and manage social media with AI

By Metricool

Windsor.ai

Report on 350+ sources, such as Instagram, Meta Ads, Google Ads, Google Analytics, Google Search Console, Google Business Profile, YouTube, TikTok, and LinkedIn, and manage ads and posts.

By Windsor.ai

Windsor.ai for Social Media

Analyze and post organic social content across Instagram, Facebook, TikTok, YouTube, LinkedIn, Threads, and Google Business Profile. Reply to comments and reviews, and update videos and listings.

By Windsor.ai

Apollo.io

Find leads by hiring and funding signals, enrich contacts, and manage outreach sequences

By Apollo.io

Jotform

Create forms, surveys, and quizzes, and analyze submissions

By Jotform
