OnlyFonts
Anthropic verified
Free, openly licensed fonts and the CSS to use them.
- Made by system operator
Other plugins
Frontend Design
Anthropic verified
Frontend design skill for UI/UX implementation
Superpowers
Anthropic verified
Core skills library for Claude Code: TDD, debugging, collaboration patterns, and proven techniques
Code Review
Anthropic verified
Automated code review for pull requests using multiple specialized agents with confidence-based scoring
Context7
Anthropic verified
Upstash Context7 MCP server for up-to-date documentation lookup. Connects to Context7's hosted remote MCP server (https://mcp.context7.com/mcp) to pull version-specific documentation and code examples directly from source repositories into your LLM context. No local Node.js or npx is required. Authenticate with Context7 when prompted.
Code Simplifier
Anthropic verified
Agent that simplifies and refines code for clarity, consistency, and maintainability while preserving functionality
Playwright
Anthropic verified
Browser automation and end-to-end testing MCP server by Microsoft. Enables Claude to interact with web pages, take screenshots, fill forms, click elements, and perform automated browser testing workflows.
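
The Context7 entry above describes a hosted MCP server that needs no local Node.js or npx. A minimal sketch of what a client entry for such a server might look like, assuming a common MCP client layout: only the URL comes from the listing, while the keys `mcpServers`, `type`, and `url`, the value `http`, the entry name `context7`, and the helper `remote_server_entry` are assumptions for illustration, not the plugin's actual configuration.

```python
import json


def remote_server_entry(name, url):
    """Hypothetical helper: build a config entry for a hosted MCP server."""
    # Assumption: the "mcpServers", "type", and "url" keys and the "http"
    # value follow a common client layout; check your client's docs.
    # The entry holds only a URL, with no local command to launch.
    return {"mcpServers": {name: {"type": "http", "url": url}}}


# The URL is from the Context7 listing; the name "context7" is assumed.
config = remote_server_entry("context7", "https://mcp.context7.com/mcp")
print(json.dumps(config, indent=2))
```

The sketch stores no credentials, since the listing says authentication happens when prompted.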