ONLYOFFICE Developer Tools

Agent skills for building integrations with ONLYOFFICE developer SDKs and tools. The README lists the skills the plugin currently ships.

What’s included

  • apps-embed-sdk: Embed ONLYOFFICE Apps (formerly DocSpace) into web apps with the Embed SDK (@onlyoffice/docspace-sdk-js). Use when the user wants to embed an ONLYOFFICE Apps file manager, document editor or viewer, r…
  • apps-plugin-sdk: Build, audit and explain ONLYOFFICE Apps (formerly DocSpace) plugins made with the Plugins SDK. Use whenever someone wants to create, scaffold, extend or change one, or describes a feature inside the…
  • apps-ui-kit: Build React 19 screens with the ONLYOFFICE UI kit (@onlyoffice/apps-ui-kit) in your own web app - forms, dialogs, side panels, lists, empty states, toasts, theming and translations. Use when someone w…
  • doceditor: Guidance for the ONLYOFFICE Document Editor's own API contract (v8.2.0+) - embedding it via DocsAPI.DocEditor, assembling the config/document/editorConfig/events payload, implementing the callbackUrl…
  • doceditor-integration: Guidance for generating a whole ONLYOFFICE Document Editor sample/demo integration from scratch (v8.2.0+) - project scaffolding, the reusable backend vs sample-UI decision, the official React/Angular/…
  • doceditor-plugins: Guidance for plugins that run inside the ONLYOFFICE Docs editors (v10.0.0) - the HTML/JS add-ons with a config.json, an index.html and window.Asc.plugin that add a toolbar button, a side panel, a moda…
  • web-builder: Guidance for calling the ONLYOFFICE Docs Document Builder API (v8.2.0+) - generating documents, spreadsheets, presentations or PDFs server side by POSTing the URL of a .js builder script to the Docume…
  • web-converter: Guidance for calling the ONLYOFFICE Docs Conversion API (v8.2.0+) - converting a document from one format to another (e.g. docx -> pdf, csv -> xlsx) via a synchronous or async POST to the Document Ser…
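
To give a sense of the asynchronous flow the web-converter skill covers, here is a minimal sketch that POSTs a conversion request and repeats it until the server reports a result. It is not the skill's own code. The helper names (post_json, convert) are hypothetical. The request fields (async, filetype, outputtype, key, url), the response fields (endConvert, fileUrl, error) and polling by resending the same request are assumptions to check against the Conversion API reference for your server version. Request signing is left out.

```python
import json
import time
import urllib.request


def post_json(endpoint, payload):
    """Hypothetical helper: POST a JSON body and decode the JSON reply."""
    request = urllib.request.Request(
        endpoint,
        data=json.dumps(payload).encode("utf-8"),
        headers={"Content-Type": "application/json", "Accept": "application/json"},
    )
    with urllib.request.urlopen(request) as response:
        return json.load(response)


def convert(endpoint, source_url, src, dst, key,
            post=post_json, delay=1.0, attempts=30):
    """Hypothetical helper: start an async conversion and return the result URL."""
    # Assumption: these request field names match the Conversion API.
    payload = {
        "async": True,       # ask the server to reply before conversion finishes
        "filetype": src,     # input format, e.g. "docx"
        "outputtype": dst,   # output format, e.g. "pdf"
        "key": key,          # identifies this job across repeated requests
        "url": source_url,   # where the server downloads the source file
    }
    for _ in range(attempts):
        # Assumption: resending the same payload reports the job's progress.
        reply = post(endpoint, payload)
        # Assumption: these response field names match the Conversion API.
        if "error" in reply:
            raise RuntimeError(f"conversion failed with code {reply['error']}")
        if reply.get("endConvert"):
            return reply["fileUrl"]
        time.sleep(delay)  # wait before polling again
    raise TimeoutError("conversion did not finish in time")
```

Passing the transport in through the post parameter lets you test the polling loop with canned replies instead of a live server.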

Other plugins

Atlassian

Auto-connect

Search, read and update Jira, Confluence, Bitbucket, Loom and other Atlassian apps with your existing Atlassian permissions.

Figma

Auto-connect

Generate diagrams and better code from Figma context

Superpowers

Core skills library for Claude Code: TDD, debugging, collaboration patterns, and proven techniques

Supabase

Auto-connect

Manage databases, authentication, and storage

Linear

Auto-connect

Manage issues, projects & team workflows in Linear

Adobe

Design, combine, and edit with Adobe pro tools
