Ontora

Understand how your company works, uncover bottlenecks, and improve processes with knowledge from your team.

Ontora gathers knowledge from employees through AI-led conversations, helping companies understand how work gets done, uncover bottlenecks, and improve processes.

With this connector, you can ask Claude questions about your organization and get answers grounded in your team's knowledge and source evidence. Find relevant people, teams, and processes, explore how they relate, and review supporting quotes, transcripts, and reports.
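
One way to picture evidence-grounded answers is as links between people, teams, and processes, where each link carries a supporting quote. The following is a minimal sketch of that idea, not Ontora's data model: the Relation type, its fields, the related helper, and all sample records are hypothetical.

```python
from dataclasses import dataclass


@dataclass(frozen=True)
class Relation:
    """Hypothetical link between two entities (person, team, or process)."""
    source: str
    target: str
    quote: str          # supporting quote; empty means no evidence
    transcript_id: str  # assumed identifier for the source transcript


def related(entity: str, relations: list[Relation]) -> list[tuple[str, Relation]]:
    """Return (neighbor, relation) pairs for links that have a quote."""
    results = []
    for rel in relations:
        if not rel.quote:
            continue  # skip links that no evidence supports
        if rel.source == entity:
            results.append((rel.target, rel))
        elif rel.target == entity:
            results.append((rel.source, rel))
    return results


# Placeholder records invented for illustration only.
SAMPLE = [
    Relation("Finance team", "Invoice approval", "We sign off each invoice.", "t-1"),
    Relation("Invoice approval", "Procurement team", "We wait on finance.", "t-2"),
    Relation("Finance team", "Hiring", "", "t-3"),
]

for neighbor, rel in related("Invoice approval", SAMPLE):
    print(f'{neighbor}: "{rel.quote}" ({rel.transcript_id})')
```

Returning the whole relation alongside each neighbor keeps the quote and transcript attached, so a reader can check the claim against its source.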

You can also use Claude to organize employee interviews: define what you want to learn, create and edit interview campaigns (groups of interviews around a shared topic), add participants, track progress, and start, pause, or resume campaigns. Starting a campaign can send invitations to its participants.

Sign in with your Ontora account and select the workspaces to connect. Access follows your workspace membership and permissions. Choose the EU or US connection to match the region where your workspace is hosted.
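
These access rules might be modeled as a filter: a workspace is reachable when you selected it and you are a member of it. A minimal sketch; the Workspace type, the reachable helper, and the sample names are hypothetical, and finer-grained permissions are left out.

```python
from dataclasses import dataclass


@dataclass(frozen=True)
class Workspace:
    """Hypothetical workspace record."""
    name: str
    members: frozenset[str]


def reachable(user: str, selected: set[str],
              workspaces: list[Workspace]) -> list[str]:
    """Return names of workspaces this user could reach over the connection."""
    return [
        ws.name
        for ws in workspaces
        if ws.name in selected                # chosen at sign-in
        and user in ws.members                # access follows membership
    ]


# Placeholder workspaces for illustration only.
WORKSPACES = [
    Workspace("ops", frozenset({"user-a"})),
    Workspace("sales", frozenset({"user-a"})),
    Workspace("legal", frozenset({"user-b"})),
]

print(reachable("user-a", {"ops", "sales", "legal"}, WORKSPACES))
# ['ops', 'sales']
```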

Tools

  • add_contacts
  • aggregate_facts
  • create_campaign
  • export_report_markdown
  • export_transcript_markdown
  • find_participants
  • get_campaign
  • get_campaign_coverage
  • get_interview_guide
  • get_my_permissions
  • get_organization_entity
  • get_profile
  • get_progress
  • get_question_results
  • get_report_outline
  • get_report_section
  • get_transcript_page
  • list_campaign_conversations
  • list_campaigns
  • list_connected_workspaces
  • pause_campaign
  • query_campaign
  • resolve_organization_names
  • resume_campaign
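
To show what invoking one of these tools could look like, the sketch below builds a request message, assuming the connector follows the Model Context Protocol, where a client sends a JSON-RPC 2.0 tools/call request with a tool name and arguments. The split into state-changing tools is inferred from the names alone, and both helper functions are hypothetical; the real argument schemas would come from the connector itself.

```python
import json

# Assumption: inferred from the tool names, not from documentation.
STATE_CHANGING = {"add_contacts", "create_campaign", "pause_campaign", "resume_campaign"}


def needs_confirmation(tool: str) -> bool:
    """Hypothetical check: flag tools that appear to modify data."""
    return tool in STATE_CHANGING


def build_tool_call(request_id: int, tool: str, arguments: dict,
                    confirmed: bool = False) -> str:
    """Serialize a tools/call request; nothing is sent over the network."""
    if needs_confirmation(tool) and not confirmed:
        raise PermissionError(f"{tool} requires explicit confirmation")
    return json.dumps({
        "jsonrpc": "2.0",
        "id": request_id,
        "method": "tools/call",
        "params": {"name": tool, "arguments": arguments},
    })


# Arguments are left empty here; fill them in from the connector's own schemas.
read_request = build_tool_call(1, "get_progress", {})
write_request = build_tool_call(2, "pause_campaign", {},
                                confirmed=True)
print(read_request)
print(write_request)
```

Gating the state-changing tools behind a confirmation step is one way to keep lookups frictionless while making changes to a live campaign deliberate.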

Only use plugins from developers you trust. Anthropic does not control which tools developers make available and cannot verify that they will work as intended or that they won’t change.
