Ontra

Query your Ontra data directly from any AI tool

The Ontra MCP Server lets you query your Ontra data directly from Claude and other AI tools, without switching between applications. Ask questions about legal entities, ownership structures, funds, people, agreements, tax classifications, jurisdictions, and more. Results respect your existing Ontra permissions, so users see only the data they already have access to. Setup takes about a minute: you sign in through an OAuth flow with your Ontra credentials.

Tools

  • atlas_list_accounts
  • atlas_search
  • atlas_get
  • atlas_discover
  • system_info
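
An AI tool reaches these tools through the Model Context Protocol (MCP), which uses JSON-RPC 2.0 messages. The following is a minimal sketch of how a client might build those messages. The tool names come from the list above, and tools/list and tools/call are standard MCP methods. The helper functions are hypothetical, and this listing does not document each tool's parameters. Connection setup and the OAuth flow are left out.

```python
import json
from itertools import count

# Tool names as published in the listing.
ONTRA_TOOLS = {
    "atlas_list_accounts",
    "atlas_search",
    "atlas_get",
    "atlas_discover",
    "system_info",
}

# Each JSON-RPC request needs an id so the reply can be matched to it.
_request_ids = count(1)


def rpc_request(method, params=None):
    """Hypothetical helper: serialize one JSON-RPC 2.0 request."""
    message = {"jsonrpc": "2.0", "id": next(_request_ids), "method": method}
    if params is not None:
        message["params"] = params
    return json.dumps(message)


def build_tool_call(name, arguments):
    """Hypothetical helper: build a tools/call request for a listed tool."""
    if name not in ONTRA_TOOLS:
        raise ValueError(f"unknown tool: {name}")
    return rpc_request("tools/call", {"name": name, "arguments": arguments})


# Ask the server which tools it exposes and what inputs they accept.
list_request = rpc_request("tools/list")

print(list_request)
```

In practice a client would send tools/list first and read each tool's inputSchema from the reply to learn the real argument names before calling it.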

Only use plugins from developers you trust. Anthropic does not control which tools developers make available and cannot verify that they will work as intended or that they won’t change.

DocSend

Manage data rooms, track engagement, and move deals forward with Dropbox DocSend in Claude

By Dropbox DocSend

Airwallex

Manage global finances

By Airwallex

Zoho Sign

The Zoho Sign MCP Server lets AI assistants manage document signing workflows using natural language.

By Zoho Corporation

Papermark

Manage your data rooms and tracked documents from Claude

By Papermark

Intralinks DealCentre AI

AI-powered access to DealCentre AI data rooms for M&A due diligence

By SS&C Intralinks

PaperOffice

Built for companies. Ready for AI agents. The headless document management system (DMS) for Claude: search, read, extract, approve, send for signing, and archive documents in your own account, with your permissions.

By PaperOffice
