Open Targets

Drug target discovery and prioritisation platform. The Open Targets Platform supports systematic identification and prioritisation of potential therapeutic drug targets by integrating publicly available datasets to build and score target-disease associations.
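
To make "score target-disease associations" concrete, here is a minimal sketch of one way several pieces of evidence could be combined into a single score and used to rank targets. It assumes each piece of evidence is already scored between 0 and 1 and aggregates them with a normalised harmonic sum. The function names, target names, and numbers are hypothetical, and this should not be read as the platform's exact scoring pipeline.

```python
import math

# Upper bound of the harmonic sum when every score is 1: sum of 1/k^2 = pi^2/6.
MAX_HARMONIC_SUM = math.pi ** 2 / 6


def association_score(evidence_scores):
    """Hypothetical aggregator: assumes each evidence score lies in [0, 1]."""
    ranked = sorted(evidence_scores, reverse=True)
    # The strongest evidence counts in full; the k-th strongest is divided by k^2.
    total = sum(score / rank ** 2 for rank, score in enumerate(ranked, start=1))
    return total / MAX_HARMONIC_SUM


def prioritise(evidence_by_target):
    """Return target names ordered from highest to lowest association score."""
    return sorted(
        evidence_by_target,
        key=lambda target: association_score(evidence_by_target[target]),
        reverse=True,
    )


# Placeholder evidence for a single disease; these are not real data.
evidence = {
    "TARGET_A": [0.9, 0.6],
    "TARGET_B": [0.5, 0.5, 0.5],
}
ranking = prioritise(evidence)
print(ranking)  # ['TARGET_A', 'TARGET_B']
```

Dividing by the squared rank gives diminishing returns, so a pile of weak evidence adds less than one strong result.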

Other plugins

Frontend Design

Frontend design skill for UI/UX implementation.

Superpowers

Core skills library for Claude Code: TDD, debugging, collaboration patterns, and proven techniques.

Code Review

Automated code review for pull requests, using multiple specialized agents with confidence-based scoring.
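
As a rough illustration of confidence-based scoring, the sketch below merges findings from several review agents and reports only the confident ones. The 0 to 100 scale and the default threshold of 80 match the plugin's documentation. The Finding record, the deduplication step, and the sample findings are made up for this example, not the plugin's documented behavior.

```python
from dataclasses import dataclass


@dataclass(frozen=True)
class Finding:
    """Hypothetical record produced by one review agent."""
    agent: str
    location: str
    message: str
    confidence: int  # scale: 0 to 100


def report(findings, threshold=80):
    """Deduplicate findings, then keep those at or above the threshold."""
    best = {}
    for finding in findings:
        key = (finding.location, finding.message)
        # If several agents flag the same issue, keep the most confident copy.
        if key not in best or finding.confidence > best[key].confidence:
            best[key] = finding
    kept = [f for f in best.values() if f.confidence >= threshold]
    return sorted(kept, key=lambda f: f.confidence, reverse=True)


# Placeholder findings from hypothetical agents.
findings = [
    Finding("bugs", "app.py:10", "possible None dereference", 92),
    Finding("history", "app.py:10", "possible None dereference", 70),
    Finding("style", "app.py:33", "unclear variable name", 40),
]
for finding in report(findings):
    print(finding.location, finding.message, finding.confidence)
```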

Context7

Upstash Context7 MCP server for up-to-date documentation lookup. Connects to Context7's hosted remote MCP server (https://mcp.context7.com/mcp) to pull version-specific documentation and code examples directly from source repositories into your LLM context. No local Node.js or npx is required. Authenticate with Context7 when prompted.
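
Because the server is hosted, a client entry needs only a URL rather than a local launch command. The sketch below builds such an entry as JSON. The URL comes from the description above; the mcpServers, type, and url keys assume a common MCP client configuration layout, and the helper name and the "context7" label are hypothetical, so check your client's documentation.

```python
import json


def remote_server_config(name, url):
    """Hypothetical helper that describes one remote MCP server over HTTP."""
    # Assumed schema: key names can differ between MCP clients.
    return {"mcpServers": {name: {"type": "http", "url": url}}}


# There is no local command to run, so Node.js and npx are not involved.
config = remote_server_config("context7", "https://mcp.context7.com/mcp")
print(json.dumps(config, indent=2))
```

No credentials appear in the entry, on the assumption that authentication happens interactively when Context7 prompts for it.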

Code Simplifier

Agent that simplifies and refines code for clarity, consistency, and maintainability while preserving functionality.

Playwright

Browser automation and end-to-end testing MCP server by Microsoft. Enables Claude to interact with web pages, take screenshots, fill in forms, click elements, and run automated browser testing workflows.
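
An MCP client triggers browser actions like these by sending JSON-RPC "tools/call" requests to the server. The sketch below only builds two such messages and does not send them. The tool names, their arguments, the example URL, and the helper name are assumptions; a client would normally discover the real tool names with a "tools/list" request.

```python
import itertools
import json

# Each JSON-RPC request needs its own id so responses can be matched to it.
request_ids = itertools.count(1)


def tool_call(name, arguments):
    """Hypothetical helper that wraps one MCP tool invocation as JSON-RPC 2.0."""
    return {
        "jsonrpc": "2.0",
        "id": next(request_ids),
        "method": "tools/call",
        "params": {"name": name, "arguments": arguments},
    }


# Assumed tool names: open a page, then take a screenshot of it.
steps = [
    tool_call("browser_navigate", {"url": "https://example.com"}),
    tool_call("browser_take_screenshot", {}),
]
for step in steps:
    print(json.dumps(step))
```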