Open Targets

Drug target discovery and prioritisation platform

This MCP server provides a purpose-built interface and instructions for accessing and interpreting the data and analyses in the Open Targets Platform. The Platform supports the systematic identification and prioritisation of potential therapeutic drug targets by integrating publicly available datasets to build and score target-disease associations. It also integrates annotations on targets, diseases/phenotypes, drugs, variants, GWAS and molecular QTL studies, and credible sets, along with the most relevant relationships among them.
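
To make scored target-disease associations concrete, here is a minimal sketch that asks a GraphQL endpoint for the diseases associated with one target and ranks them by score. The endpoint URL and the schema fields (target, ensemblId, associatedDiseases, page, rows, score, disease) are assumptions not stated on this page and should be checked against the current schema. The function names are hypothetical, and this is not the server's own code.

```python
import json
import urllib.request

# Assumption: public GraphQL endpoint of the Platform; verify before use.
API_URL = "https://api.platform.opentargets.org/api/v4/graphql"

# Assumption: field and argument names; confirm them against the live schema.
QUERY = """
query TopDiseases($ensemblId: String!, $size: Int!) {
  target(ensemblId: $ensemblId) {
    associatedDiseases(page: {index: 0, size: $size}) {
      rows { score disease { id name } }
    }
  }
}
"""


def build_payload(ensembl_id, size=5):
    """Hypothetical helper: encode the query and its variables as a JSON body."""
    body = {"query": QUERY, "variables": {"ensemblId": ensembl_id, "size": size}}
    return json.dumps(body).encode("utf-8")


def rank_diseases(response):
    """Hypothetical helper: return (disease name, score) pairs, highest score first."""
    # A GraphQL response reports query problems in an "errors" field.
    if response.get("errors"):
        raise RuntimeError(response["errors"])
    target = response["data"]["target"]
    if target is None:  # treat a null target as "no associations found"
        return []
    rows = target["associatedDiseases"]["rows"]
    pairs = [(row["disease"]["name"], row["score"]) for row in rows]
    return sorted(pairs, key=lambda pair: pair[1], reverse=True)


def fetch_top_diseases(ensembl_id, size=5):
    """Hypothetical helper: POST the query and rank the returned associations."""
    request = urllib.request.Request(
        API_URL,
        data=build_payload(ensembl_id, size),
        headers={"Content-Type": "application/json"},
    )
    with urllib.request.urlopen(request, timeout=30) as reply:
        return rank_diseases(json.load(reply))
```

For example, fetch_top_diseases("ENSG00000157764") would request associations for BRAF, assuming targets are keyed by Ensembl gene ID. Passing the ID as a GraphQL variable keeps the query text fixed and avoids building it by string concatenation.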

Tools

  • get_open_targets_graphql_schema
  • search_entities
  • query_open_targets_graphql
  • batch_query_open_targets_graphql

Only use plugins from developers you trust. Anthropic does not control which tools developers make available and cannot verify that they will work as intended or that they won’t change.
