OpenAI Ads by Markifact

Create, manage, and report on OpenAI Ads (ads in ChatGPT) from Claude. Markifact's OpenAI Ads MCP server builds campaigns, ad groups, and ads; manages budgets, bids, audiences, pixels, and product feeds; and pulls performance reports. Every change waits for your approval.

What’s included

  • Markifact: Connects to api.markifact.com

  • getting-started: Learn how to use the Markifact plugin to discover and run marketing operations, select connections and accounts, and work with files. Use for onboarding or guidance on the plugin's workflow.
  • openai-ads: Work with OpenAI Ads (ads in ChatGPT) through Markifact. Use for OpenAI Ads reports, account audits, product feeds, pixels, audiences, and creating or changing campaigns, ad groups, ads, budgets and b…

Small Business

Pre-built workflows to help you run and grow your small business. Supports most of the tools you already use. You approve every step that touches money or customers. Install it, then ask Claude to help you get onboarded.

Google Drive

Search, read, and upload files instantly.

Microsoft 365

Access SharePoint, OneDrive, Outlook, and Teams directly in Claude.

Slack

Auto-connect

Send messages, create canvases, and fetch Slack data.

Notion

Auto-connect

Connect your Notion workspace to search it, update it, and power workflows across tools.

Atlassian

Auto-connect

Search, read and update Jira, Confluence, Bitbucket, Loom and other Atlassian apps with your existing Atlassian permissions.
