OpenAI Ads Optimizer by Automations.app

Independent educational skills by Automations.app for OpenAI ChatGPT Ads. Not affiliated with or endorsed by OpenAI. Includes 19 skills covering campaign planning, context hints, creative, budgets, conversion measurement, reporting, feeds and policy review.

What’s included

  • ad-copy-variant-studio: Draft clear headline and description variants for ChatGPT Ads based on user-provided product and landing page claims.
  • ad-group-architecture: Create a clean ad group hierarchy with meaningful themes, distinct destinations and analysis-friendly names.
  • ads-readiness-audit: Assess eligibility, setup, billing readiness and campaign launch dependencies for ChatGPT Ads without making account changes.
  • attribution-reconciliation: Explain differences between Ads Manager, analytics and CRM totals by matching definitions and accounting for uncertainty.
  • bid-strategy-diagnostics: Assess delivery and bid warnings using confirmed campaign settings instead of guessing at algorithm behavior.
  • budget-pacing-scenario: Construct bounded, hypothetical spend scenarios without initiating payments or changing campaign settings.
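
The listing does not say how budget-pacing-scenario builds its scenarios. A minimal sketch of one possible "bounded hypothetical spend scenario", assuming a simple linear run-rate projection capped at the total budget, could look like this. The names, pace multipliers and figures are all hypothetical and are not the skill's actual method.

```python
from dataclasses import dataclass


@dataclass(frozen=True)
class PacingInputs:
    """Hypothetical inputs a user might supply; nothing is read from an ad account."""
    total_budget: float   # upper bound on spend for the whole campaign
    spent_to_date: float
    days_elapsed: int
    days_total: int


def spend_scenarios(p, multipliers=(0.5, 1.0, 1.5)):
    """Project end-of-campaign spend for each assumed pace multiplier.

    Assumption: daily spend continues at the average rate so far, scaled by
    the multiplier. Each projection is capped at the total budget.
    """
    if not 0 < p.days_elapsed <= p.days_total:
        raise ValueError("days_elapsed must be between 1 and days_total")
    daily_rate = p.spent_to_date / p.days_elapsed
    days_left = p.days_total - p.days_elapsed
    return {
        m: min(p.total_budget, p.spent_to_date + daily_rate * m * days_left)
        for m in multipliers
    }


# Illustrative numbers only: 1000 spent over 10 of 25 days, budget of 3000.
example = PacingInputs(3000.0, 1000.0, 10, 25)
print(spend_scenarios(example))  # {0.5: 1750.0, 1.0: 2500.0, 1.5: 3000.0}
```

In this sketch the fastest pace would reach 3250, so the budget cap is what keeps that scenario bounded. The function only does arithmetic on its inputs, so it cannot initiate payments or change campaign settings.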

Other plugins

Small Business

Pre-built workflows to help you run and grow your small business. Supports most of the tools you already use. You approve every step that touches money or customers. Install it, then ask Claude to help you get onboarded.

Google Drive

Search, read, and upload files instantly.

Microsoft 365

Access SharePoint, OneDrive, Outlook, and Teams directly in Claude.

Slack

Auto-connect

Send messages, create canvases, and fetch Slack data.

Notion

Auto-connect

Connect your Notion workspace to search and update it, and to power workflows across tools.

Atlassian

Auto-connect

Search, read and update Jira, Confluence, Bitbucket, Loom and other Atlassian apps with your existing Atlassian permissions.
