OpenAlex

Search 250M+ research papers, citations and authors

OpenAlex is a free, open index of the world's scholarly research: more than 250 million works (journal articles, preprints, books, datasets), the citations that connect them, and more than 100 million author profiles linked to the institutions, journals, funders and topics behind them. The data is released under CC0 and maintained by OurResearch, a nonprofit.

With this connector, Claude can search the literature the way a librarian would. Ask for the most-cited papers on a topic since a given year, recent open-access reviews, or everything a lab has published. Search by keyword with Boolean operators, or describe what you're looking for in a sentence and let semantic search find papers that match its meaning. Trace which papers cite a given paper and which ones it builds on.

Paste a bibliography and have every reference checked against the index, with DOIs filled in and fabricated citations flagged. For a systematic search, Claude writes the query in OQL (OpenAlex's query language), previews the result count and a sample, tightens the query, and hands you the exact final version to reproduce or cite.
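
To make the keyword and citation searches above concrete, here is a minimal sketch of how they might look as query URLs. It assumes the public OpenAlex REST endpoint (api.openalex.org/works) and its search, filter and sort parameters rather than OQL, and it is not the connector's implementation. The helper works_url, the search terms and the work ID W123 are hypothetical.

```python
from urllib.parse import urlencode

# Assumption: the public REST endpoint, not the connector's internals or OQL.
WORKS_URL = "https://api.openalex.org/works"


def works_url(filters, search=None, sort=None):
    """Hypothetical helper: build a /works query URL without sending it."""
    params = {}
    if search:
        params["search"] = search
    # Filters are written as key:value pairs separated by commas.
    params["filter"] = ",".join(f"{key}:{value}" for key, value in filters.items())
    if sort:
        params["sort"] = sort
    # Leave ':' and ',' unescaped so the query stays readable.
    return f"{WORKS_URL}?{urlencode(params, safe=':,')}"


# Most-cited papers on a topic since a given year, with a Boolean operator.
most_cited = works_url(
    {"from_publication_date": "2020-01-01"},
    search="coral AND bleaching",
    sort="cited_by_count:desc",
)

# Open-access reviews on the same topic, newest first.
oa_reviews = works_url(
    {"type": "review", "is_oa": "true"},
    search="coral AND bleaching",
    sort="publication_date:desc",
)

work_id = "W123"  # Hypothetical placeholder ID.
citing = works_url({"cites": work_id})         # Works that cite this paper.
references = works_url({"cited_by": work_id})  # Works this paper cites.

for url in (most_cited, oa_reviews, citing, references):
    print(url)
```

Because the whole search is captured in one string, it can be saved and rerun later, which is the property a reproducible systematic search depends on.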

It also answers the questions that research offices, libraries and funders ask. Profile the output of an institution, funder or topic in one call: volume by year and type, open-access share, share of works in the top 10% most cited, strongest fields, and top collaborating countries and institutions. Find the researchers at a university who work on a topic, the no-fee open-access journals in a field, or the companies in a country that publish on a technology.
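
A profile like this is essentially a set of counts and shares over a list of works. The sketch below shows one way such figures could be computed. The profile function, the simplified field names (year, type, is_oa, top_10_percent, partner_countries) and the toy records are all hypothetical, not the connector's output format.

```python
from collections import Counter


def profile(works):
    """Hypothetical helper: summarize a list of simplified work records."""
    total = len(works)
    if total == 0:
        raise ValueError("cannot profile an empty set of works")
    # Count each partner country at most once per work.
    countries = Counter(c for w in works for c in set(w["partner_countries"]))
    return {
        "by_year": dict(Counter(w["year"] for w in works)),
        "by_type": dict(Counter(w["type"] for w in works)),
        # Booleans sum as 0 or 1, so each share is a fraction of all works.
        "oa_share": sum(w["is_oa"] for w in works) / total,
        "top_10_share": sum(w["top_10_percent"] for w in works) / total,
        "top_countries": countries.most_common(3),
    }


# Toy records with assumed field names, for illustration only.
works = [
    {"year": 2022, "type": "article", "is_oa": True,
     "top_10_percent": True, "partner_countries": ["DE", "DE", "US"]},
    {"year": 2023, "type": "article", "is_oa": True,
     "top_10_percent": False, "partner_countries": ["DE"]},
    {"year": 2023, "type": "dataset", "is_oa": True,
     "top_10_percent": False, "partner_countries": []},
    {"year": 2023, "type": "book", "is_oa": False,
     "top_10_percent": False, "partner_countries": ["DE"]},
]

result = profile(works)
print(result)
```

Counting a country once per work keeps a paper with many co-authors from one country from dominating the collaboration ranking.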

Every result comes back ready to cite, with title, authors, venue, year, citation count, field-weighted citation impact, open-access link and abstract. Full records add every author with affiliations and ORCID, plus funding, topics and citations by year.
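
As a rough picture of where those fields come from, this sketch flattens a work record into the summary described above. It assumes the field names of the public OpenAlex REST API (authorships, primary_location, fwci, open_access, abstract_inverted_index), which may differ from what the connector returns. The helpers rebuild_abstract and summarize and the sample record are hypothetical.

```python
def rebuild_abstract(index):
    """Hypothetical helper: turn {word: [positions]} back into plain text."""
    if not index:
        return ""
    ordered = sorted((pos, word) for word, spots in index.items() for pos in spots)
    return " ".join(word for _, word in ordered)


def summarize(work):
    """Hypothetical helper: pick out citation fields (assumed REST names)."""
    # The location or its source can be null, so fall back to empty dicts.
    source = (work.get("primary_location") or {}).get("source") or {}
    return {
        "title": work["display_name"],
        "authors": [a["author"]["display_name"] for a in work["authorships"]],
        "venue": source.get("display_name"),
        "year": work["publication_year"],
        "citations": work["cited_by_count"],
        "fwci": work.get("fwci"),
        "oa_link": (work.get("open_access") or {}).get("oa_url"),
        "abstract": rebuild_abstract(work.get("abstract_inverted_index")),
    }


# Toy record for illustration only; it does not describe a real paper.
sample = {
    "display_name": "A Toy Paper",
    "authorships": [{"author": {"display_name": "A. Example"}}],
    "primary_location": None,
    "publication_year": 2024,
    "cited_by_count": 3,
    "fwci": 1.5,
    "open_access": {"oa_url": "https://example.org/toy.pdf"},
    "abstract_inverted_index": {"papers": [0, 2], "cite": [1]},
}

summary = summarize(sample)
print(summary)
```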

Sign in with a free OpenAlex account, and the connector runs on your own API budget: $1 of usage per day is free, and prepaid usage or a plan adds more.

Tools

  • analyze_works
  • claim_author_profile
  • find_candidate_works
  • get_entity
  • get_my_account
  • get_work
  • group_works
  • list_citations
  • list_my_curations
  • read_docs
  • resolve_references
  • search_entities
  • search_works
  • submit_curations
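
How resolve_references matches entries is not described here, but checking a bibliography can be pictured as comparing each reference with candidate works from the index. The sketch below uses fuzzy title matching plus a year check as a stand-in technique. The functions, the 0.9 threshold, the candidate fields and the DOI are hypothetical.

```python
import re
from difflib import SequenceMatcher


def normalize(title):
    """Lowercase the title and keep only ASCII letters and digits."""
    return " ".join(re.findall(r"[a-z0-9]+", title.lower()))


def check_reference(title, year, candidates, threshold=0.9):
    """Hypothetical check: return the best match's DOI, or None to flag it."""
    best_doi, best_score = None, 0.0
    for work in candidates:
        if work["year"] != year:
            continue  # Assumption: the publication year must agree exactly.
        score = SequenceMatcher(
            None, normalize(title), normalize(work["title"])
        ).ratio()
        if score > best_score:
            best_doi, best_score = work["doi"], score
    # The 0.9 default is an assumed cutoff, not a documented value.
    return best_doi if best_score >= threshold else None


# Toy candidate with a placeholder DOI, for illustration only.
candidates = [
    {"title": "A Toy Paper on Citation Graphs", "year": 2024,
     "doi": "10.0000/example"},
]

matched = check_reference("A toy paper on citation graphs.", 2024, candidates)
flagged = check_reference("An Invented Study of Nothing", 2024, candidates)
print(matched, flagged)
```

A reference with no match is only a candidate for fabrication: it may also be mistyped or missing from the index, so it is worth a manual look.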

Only use plugins from developers you trust. Anthropic does not control which tools developers make available and cannot verify that they will work as intended or that they won’t change.
