OpenAlex

Search OpenAlex, the free and open index of the world's scholarly research, with skills that teach Claude to find literature on a topic, check reference lists, and map who works on a field.

What’s included

  • check-references: Check a reference list or citations against OpenAlex and flag the ones that don't exist, don't match, or were retracted. Use when the user pastes a bibliography or citations, asks whether references a…
  • literature-search: Find scholarly papers on a topic with OpenAlex and report them with the exact query behind them. Use when the user asks for papers, studies, evidence or prior work on a topic, a reading list, the most…
  • research-landscape: Map who works on a research topic with OpenAlex: the leading authors, institutions, countries, journals and funders, and how output has grown. Use when the user asks who publishes most on something, w…
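
To make the three skills above concrete, here is a minimal offline sketch of the kind of logic they describe. It is not the plugin's own code. The endpoint URL, the `search` and `group_by` parameters, and the record fields (`title`, `publication_year`, `is_retracted`) are assumptions about the public OpenAlex API and should be checked against its documentation. The helpers `works_query` and `check_reference`, the 0.9 title-similarity threshold, and the sample record are all hypothetical.

```python
from difflib import SequenceMatcher
from urllib.parse import urlencode

# Assumption: the OpenAlex works endpoint and its query parameter names.
WORKS_URL = "https://api.openalex.org/works"


def works_query(topic, group_by=None):
    """Hypothetical helper: build the exact query URL so it can be reported.

    Without group_by it is a literature search; with group_by it asks for
    counts per group (e.g. per year), as a landscape overview would need.
    """
    params = {"search": topic}
    if group_by:
        params["group_by"] = group_by
    return f"{WORKS_URL}?{urlencode(params)}"


def check_reference(cited, record, min_similarity=0.9):
    """Hypothetical helper: compare one citation with its looked-up record.

    `record` is None when the lookup returned nothing. The field names and
    the 0.9 threshold are assumptions made for illustration.
    """
    if record is None:
        return "not found"
    # Fuzzy, case-insensitive title match tolerates small typos.
    similarity = SequenceMatcher(
        None, cited["title"].lower(), (record.get("title") or "").lower()
    ).ratio()
    if similarity < min_similarity or cited["year"] != record.get("publication_year"):
        return "mismatch"
    # Report a retraction only once the record is known to be the cited work.
    if record.get("is_retracted"):
        return "retracted"
    return "ok"


# Hypothetical sample data, not a real paper.
sample = {"title": "An Example Paper", "publication_year": 2020, "is_retracted": False}

print(works_query("coral reef"))
print(works_query("coral reef", group_by="publication_year"))
print(check_reference({"title": "An example paper", "year": 2020}, sample))
```

A "not found" result only means the lookup came back empty, so it is best treated as a flag for manual review rather than proof that the reference does not exist.
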

Vercel

Auto-connect

Analyze, debug, and manage projects and deployments

PubMed

Search biomedical literature from PubMed

Firecrawl

Search and extract web data

Context7

Up-to-date docs for LLMs and AI code editors

Stripe

Payment processing and financial infrastructure tools

PubMed

PubMed MCP server for searching biomedical literature and research articles
