OpenLens

Track your brand's visibility across every major AI platform.

OpenLens measures how your brand appears in AI-generated answers. Connect it to Claude to check your visibility across ChatGPT, Perplexity, Google AI, Gemini, Grok, Claude, and DeepSeek. Compare your brand against competitors, see which sources these engines cite, and track how your visibility shifts over time. Built for marketing agencies and brands doing generative engine optimization (GEO).

Tools

  • add_competitors
  • add_prompt_attributes
  • add_prompts
  • add_topics
  • archive_prompt_attributes
  • cancel_run
  • delete_competitors
  • delete_project
  • delete_prompts
  • delete_topics
  • docs_search
  • get_ai_index_coverage_run
  • get_attribute_breakdown
  • get_citations
  • get_content_audit_results
  • get_content_audit_status
  • get_engine_patterns
  • get_mentions
  • get_prompt_performance
  • get_prompt_results
  • get_readiness_run
  • get_run_status
  • get_schedule
  • get_topic_visibility

Only use plugins from developers you trust. Anthropic does not control which tools developers make available and cannot verify that they will work as intended or that they won’t change.

Google Cloud BigQuery

BigQuery: Advanced analytical insights for agents

By Google

Notion

Auto-connect

Connect your Notion workspace to search, update, and power workflows across tools

By Notion

Supabase

Auto-connect

Manage databases, authentication, and storage

By Supabase

HubSpot

Auto-connect

CRM context for every answer, insight, and action

By HubSpot

Metricool Social Media Management

Use AI to schedule posts and to analyze and manage social media

By Metricool

Windsor.ai

Report on Instagram, Meta Ads, Google Ads, Google Analytics, Google Search Console, Google Business Profile, YouTube, TikTok, LinkedIn, and 350+ sources, and manage ads and posts.

By Windsor.ai
