OpenReplay

Query and explore your session replays and analytics.

Query your OpenReplay data using natural language. Search and replay user sessions. Build interactive cards to track trends, explore web analytics, map user journeys, catch drop-offs with funnels, and monitor web vitals, errors, and slow queries.

Google Drive

Search, read, and upload files instantly

By Google

Gmail

Draft replies, summarize threads, and search your inbox

By Google

Google Calendar

Manage your schedule and coordinate meetings effortlessly

By Google

Microsoft 365

Access SharePoint, OneDrive, Outlook, and Teams directly in Claude

By Anthropic

Canva

Auto-connect

Search, create, autofill, and export Canva designs

By Canva

Slack

Auto-connect

Send messages, create canvases, and fetch Slack data

By Slack
