OpenRush

SEO and competitor analysis with live search data: keyword research, rank tracking, gap analysis, and site audits

Connect OpenRush to Claude to research keywords, analyze competitors, check live Google search results, and track your own search traffic and ad spend. Claude can pull real ranking data from live Google search engine results pages (SERPs) and a full search index, find your competitors and keyword gaps, and audit a site for issues. It can also read your Google Search Console, Google Analytics, and Google Ads data for real clicks, traffic sources, positions, spend, and conversions.

Use it to find keywords to target, see why a competitor outranks you, track your website traffic over time, or see which campaigns are paying off.
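
To make "keyword gap" concrete, here is a minimal sketch, assuming a gap means a keyword where a competitor ranks near the top and you either rank lower or do not rank at all. It is not OpenRush's implementation or API: the function `keyword_gaps`, the `top_n` cutoff, the keyword-to-position dictionaries, and the sample rankings are all hypothetical.

```python
from typing import Dict, List, Optional, Tuple


# Hypothetical helper, not an OpenRush tool. Position 1 is the top result.
def keyword_gaps(
    yours: Dict[str, int],
    competitor: Dict[str, int],
    top_n: int = 10,  # assumed cutoff for "ranks near the top"
) -> List[Tuple[str, int, Optional[int]]]:
    """Return (keyword, competitor position, your position or None) tuples."""
    gaps = []
    for keyword, their_pos in competitor.items():
        # Skip keywords where the competitor is outside the cutoff.
        if their_pos > top_n:
            continue
        your_pos = yours.get(keyword)
        # Assumed gap rule: you are unranked, or ranked below the competitor.
        if your_pos is None or your_pos > their_pos:
            gaps.append((keyword, their_pos, your_pos))
    # Competitor's strongest positions first, ties broken alphabetically.
    return sorted(gaps, key=lambda gap: (gap[1], gap[0]))


# Made-up rankings, for illustration only.
my_ranks = {"trail shoes": 4, "running socks": 15}
rival_ranks = {
    "trail shoes": 7,
    "running socks": 3,
    "race belts": 2,
    "foam rollers": 40,
}

print(keyword_gaps(my_ranks, rival_ranks))
# [('race belts', 2, None), ('running socks', 3, 15)]
```

A position of `None` marks a keyword you do not rank for at all, which keeps it distinct from a keyword where you rank but trail the competitor.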

Tools

  • audit_site
  • compare_backlink_gap
  • compare_keyword_coverage
  • create_monitor
  • describe_capabilities
  • discover_ai_citations
  • discover_competitors
  • export_dataset
  • get_ad_performance
  • get_monitor_history
  • get_search_performance
  • get_website_analytics
  • inspect_ai_visibility
  • inspect_backlinks
  • inspect_domain
  • inspect_keyword
  • inspect_page
  • inspect_search_visibility
  • inspect_serp
  • list_connections
  • list_monitors
  • list_websites
  • log_change
  • research_keywords

Only use plugins from developers you trust. Anthropic does not control which tools developers make available and cannot verify that they will work as intended or that they won’t change.
