OpenSEO

SEO made simple.

Without quality data, AI gives generic advice.

OpenSEO is approachable for entrepreneurs doing SEO for the first time, yet powerful enough to grow with you as you learn.

You can do keyword research, competitor research, backlink analysis, site audits, and much more.

Connect popular integrations like Google Search Console and Google Analytics.

Tools

  • add_rank_tracking_keywords
  • create_project
  • create_rank_tracker
  • estimate_rank_tracker_cost
  • find_serp_competitors
  • get_audit_issues
  • get_audit_pages
  • get_audit_status
  • get_backlinks_overview
  • get_backlinks_profile
  • get_business_profile
  • get_business_reviews
  • get_business_updates
  • get_domain_keyword_suggestions
  • get_domain_overview
  • get_google_analytics_audience_breakdown
  • get_google_analytics_ecommerce_performance
  • get_google_analytics_key_events
  • get_google_analytics_measurement_health
  • get_google_analytics_organic_landing_pages
  • get_google_analytics_organic_overview
  • get_google_analytics_page_performance
  • get_google_analytics_site_search
  • get_google_analytics_traffic_acquisition

Only use plugins from developers you trust. Anthropic does not control which tools developers make available and cannot verify that they will work as intended or that they won’t change.

Other plugins

Shopify

Build, manage, and analyze your Shopify store

By Shopify

HubSpot

Auto-connect

CRM context for every answer, insight, and action

By HubSpot

Firecrawl

Search and extract web data

By Firecrawl

Metricool Social Media Management

Schedule posts, analyze, and manage social media with AI

By Metricool

Windsor.ai

Report on Instagram, Meta Ads, Google Ads, Google Analytics, Google Search Console, Google Business Profile, YouTube, TikTok, LinkedIn & 350+ sources, and manage ads and posts.

By Windsor.ai

Netlify

Create, deploy, manage, and secure websites on Netlify.

By Netlify
