OpenSTAAD MCP Server

MCP server for Bentley STAAD.Pro via the OpenSTAAD API

  • Developer tier: Verified (verified plugins come from developers whose identity Anthropic has verified)
  • Made by Bentley Systems Inc.

The OpenSTAAD MCP server enables Claude to interact with your STAAD.Pro models and take on time-consuming tasks such as defining load cases, extracting data, and setting properties repeatedly.

## Key Features

- **Fast and flexible**: Offers minimal latency and access to every STAAD.Pro feature covered by the OpenSTAAD API.

- **AI-friendly**: Provides documentation, guidance and feedback via dedicated tools to help your AI agent ramp up quickly on the STAAD.Pro API.

- **Multi-instance support**: Connects to multiple running STAAD.Pro instances simultaneously to parallelize tasks across models.

- **Privacy-first**: All processing happens locally on your machine. No data is sent to the cloud. No telemetry.

This server requires STAAD.Pro to be installed and running on your machine. If you don't already have it, download [STAAD.Pro (www.bentley.com)](https://www.bentley.com/software/staad) to get started.

Terms: Your use of this connector is subject to the [Bentley Systems Terms of Use (www.bentley.com)](https://www.bentley.com/legal/web-properties-terms-of-use).

## Tools

  • discover_api
  • read_skills
  • list_instances
  • execute_code
  • get_status

Only use plugins from developers you trust. Anthropic does not control which tools developers make available and cannot verify that they will work as intended or that they won’t change.
