OpenText SDP

Connect AI assistants to OpenText delivery products to securely search, create, and update work items and delivery data.

This is the official Model Context Protocol (MCP) server for OpenText delivery products. It is embedded directly in the product, so no local proxy or additional process is required. Once the server is enabled, your AI tools get real-time read and write access to your backlog, work items, and delivery data. Authentication uses OAuth 2.1 or API access keys, so every action respects the user's existing workspace permissions.

Tools

  • add_comment
  • create_entity
  • get_entities
  • get_entity
  • get_entity_field_metadata
  • get_entity_labels
  • get_entity_type_metadata
  • get_entity_types
  • update_entity
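
An MCP client invokes any of these tools with a tools/call message. The sketch below builds that message and, as a client-side precaution, refuses write tools unless the caller opts in. The split into read and write tools is an assumption inferred from the tool names. The helper function is hypothetical; a server publishes each tool's real input schema in its tools/list response.

```python
import json

# Assumption: tools named get_* only read data.
READ_TOOLS = {
    "get_entities",
    "get_entity",
    "get_entity_field_metadata",
    "get_entity_labels",
    "get_entity_type_metadata",
    "get_entity_types",
}
# Assumption: the remaining tools modify data.
WRITE_TOOLS = {"add_comment", "create_entity", "update_entity"}


def build_tool_call(request_id: int, name: str, arguments: dict,
                    allow_writes: bool = False) -> str:
    """Hypothetical helper: serialize an MCP tools/call message as JSON."""
    if name in WRITE_TOOLS:
        if not allow_writes:
            raise PermissionError(f"{name} modifies data; pass allow_writes=True")
    elif name not in READ_TOOLS:
        raise ValueError(f"unknown tool: {name}")
    return json.dumps({
        "jsonrpc": "2.0",
        "id": request_id,
        "method": "tools/call",
        "params": {"name": name, "arguments": arguments},
    })
```

The opt-in check only guards against accidental writes from the client. The user's workspace permissions still determine what each call is allowed to do.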

Only use plugins from developers you trust. Anthropic does not control which tools developers make available and cannot verify that they will work as intended or that they won’t change.

Other plugins

Supabase

Auto-connect

Manage databases, authentication, and storage

Cloudflare

Build websites and applications, and manage your Cloudflare account

Notion

Auto-connect

Connect your Notion workspace to search, update, and power workflows across tools

Atlassian

Auto-connect

Search, read, and update Jira, Confluence, Bitbucket, Loom, and other Atlassian apps with your existing Atlassian permissions

Superpowers

Core skills library for Claude Code: TDD, debugging, collaboration patterns, and proven techniques

Vercel

Auto-connect

Analyze, debug, and manage projects and deployments
