Operations

Optimize business operations: vendor management, process documentation, change management, capacity planning, and compliance tracking. Keep your organization running efficiently.

You can use Operations for:

Process Documentation:
"Document our end-to-end order fulfillment process with decision points and SLAs"

Vendor Management:
"Compare proposals from three vendors and summarize trade-offs"

Change Management:
"Draft a change management plan for our CRM migration"

Capacity Planning:
"Analyze our current team utilization and forecast hiring needs for Q3"
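
The capacity planning prompt above comes down to two pieces of arithmetic: how much of the team's available time is already committed, and how many people a forecast workload would require. Here is a minimal sketch of that arithmetic, not the plugin's own method. The function names, the 80% utilization target, and all of the figures are hypothetical assumptions.

```python
import math


def utilization(demand_hours, headcount, hours_per_person):
    """Hypothetical helper: committed hours as a fraction of available hours."""
    return demand_hours / (headcount * hours_per_person)


def hires_needed(forecast_hours, headcount, hours_per_person, target=0.8):
    """Hypothetical helper: extra people needed to stay at or below `target`."""
    # Assumption: plan to fill only 80% of each person's hours by default.
    plannable_hours = hours_per_person * target
    # Round up, since headcount comes in whole people.
    required = math.ceil(forecast_hours / plannable_hours)
    # A team that is already large enough needs zero hires, never a negative count.
    return max(0, required - headcount)


# Assumed figures for illustration: 8 people with 480 hours each per quarter.
current = utilization(demand_hours=3600, headcount=8, hours_per_person=480)
hires = hires_needed(forecast_hours=4200, headcount=8, hours_per_person=480)

print(f"Current utilization: {current:.0%}")  # Current utilization: 94%
print(f"Hires needed for Q3: {hires}")  # Hires needed for Q3: 3
```

The target matters as much as the forecast: at a 100% target the same 4,200 hours would call for one hire instead of three, but would leave little slack for unplanned work.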

What’s included

  • capacity-plan: Plan resource capacity (workload analysis and utilization forecasting). Use when heading into quarterly planning, the team feels overallocated and you need the numbers, deciding whether to hire or dep…
  • change-request: Create a change management request with impact analysis and rollback plan. Use when proposing a system or process change that needs approval, preparing a change record for CAB review, documenting risk…
  • compliance-tracking: Track compliance requirements and audit readiness. Trigger with "compliance", "audit prep", "SOC 2", "ISO 27001", "GDPR", "regulatory requirement", or when the user needs help tracking, preparing for,…
  • process-doc: Document a business process (flowcharts, RACI, and SOPs). Use when formalizing a process that lives in someone's head, building a RACI to clarify who owns what, writing an SOP for a handoff or audit,…
  • process-optimization: Analyze and improve business processes. Trigger with "this process is slow", "how can we improve", "streamline this workflow", "too many steps", "bottleneck", or when the user describes an inefficient…
  • risk-assessment: Identify, assess, and mitigate operational risks. Trigger with "what are the risks", "risk assessment", "risk register", "what could go wrong", or when the user is evaluating risks associated with a p…
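
To show what the "risk register" named under risk-assessment contains, here is a minimal sketch using the skill's register fields and its likelihood-by-impact matrix. The Risk class and the sample entries are hypothetical.

```python
from dataclasses import dataclass

# Risk level for each (likelihood, impact) pair, from the skill's risk assessment matrix.
MATRIX = {
    ("High", "Low"): "Medium",
    ("High", "Medium"): "High",
    ("High", "High"): "Critical",
    ("Medium", "Low"): "Low",
    ("Medium", "Medium"): "Medium",
    ("Medium", "High"): "High",
    ("Low", "Low"): "Low",
    ("Low", "Medium"): "Low",
    ("Low", "High"): "Medium",
}
LEVELS = ["Low", "Medium", "High", "Critical"]


@dataclass
class Risk:
    """Hypothetical risk register entry."""

    description: str
    likelihood: str  # High / Medium / Low
    impact: str  # High / Medium / Low
    mitigation: str
    owner: str
    status: str  # Open / Mitigated / Accepted / Closed

    @property
    def level(self) -> str:
        # Risk level: Critical / High / Medium / Low, looked up in the matrix.
        return MATRIX[(self.likelihood, self.impact)]


# Sample entries invented for illustration.
register = [
    Risk("Audit evidence incomplete", "High", "Medium", "Collect evidence monthly", "Compliance lead", "Open"),
    Risk("Vendor misses SLA", "Medium", "High", "Qualify a backup vendor", "Procurement lead", "Open"),
    Risk("Data loss in CRM migration", "Low", "High", "Rehearse the rollback plan", "IT lead", "Open"),
]

# Highest level first, so mitigation effort goes to the largest risks.
ranked = sorted(register, key=lambda risk: LEVELS.index(risk.level), reverse=True)

for risk in ranked:
    print(f"{risk.level:>8}  {risk.description}: {risk.mitigation}")
```

A single risk level is easy to sort, but it can rank a rare, severe event below a likelier, less severe one, so it is worth reviewing high-impact entries separately.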

Vercel

Auto-connect

Analyze, debug, and manage projects and deployments

Small Business

Pre-built workflows to help you run and grow your small business. Supports most of the tools you already use. You approve every step that touches money or customers. Install it, then ask Claude to help you get onboarded.

Atlassian

Auto-connect

Search, read, and update Jira, Confluence, Bitbucket, Loom, and other Atlassian apps with your existing Atlassian permissions.

Supabase

Auto-connect

Manage databases, authentication, and storage

HubSpot

Auto-connect

CRM context for every answer, insight, and action

Linear

Auto-connect

Manage issues, projects, and team workflows in Linear
