Operations

Operational workflows: KYC document parsing and rules-grid evaluation

What’s included

  • kyc-doc-parse: Parse an investor or client onboarding packet into structured KYC fields (identity, ownership, control, source of funds, and document inventory). Use as the first step of KYC screening; output feeds t…
  • kyc-rules: Apply the firm's KYC/AML rules grid to a parsed onboarding record. Assign a risk rating, list every rule outcome with the rule cited, and flag what's missing or escalation-worthy. Use after kyc-doc-p…
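
To make the hand-off between the two steps concrete, here is a minimal sketch of a parsed record being checked against a rules grid. It is not the plugin's implementation. Only the field categories and the outputs (risk rating, cited rule outcomes, missing items, escalations) come from the descriptions above; the class names, rule IDs, checks, weights, rating thresholds, and sample data are all hypothetical.

```python
from dataclasses import dataclass
from typing import Any, Callable, Optional


@dataclass
class OnboardingRecord:
    """Hypothetical shape of a parsed packet; None means the field was not found."""
    identity: Optional[str] = None
    ownership: Optional[dict[str, int]] = None  # owner -> percent held (assumed)
    control: Optional[list[str]] = None
    source_of_funds: Optional[str] = None
    documents: Optional[list[str]] = None


@dataclass
class Rule:
    """Hypothetical row of a rules grid."""
    rule_id: str
    field_name: str                # record field the rule inspects
    passes: Callable[[Any], bool]  # check applied when the field is present
    weight: int                    # risk points added on fail or missing
    escalate: bool = False         # flag for review when the rule does not pass


def evaluate(record: OnboardingRecord, grid: list[Rule]) -> dict[str, Any]:
    outcomes, missing, escalations, score = [], [], [], 0
    for rule in grid:
        value = getattr(record, rule.field_name)
        if value is None:
            status = "missing"
            missing.append(rule.field_name)
        else:
            status = "pass" if rule.passes(value) else "fail"
        if status != "pass":
            score += rule.weight
            if rule.escalate:
                escalations.append(rule.rule_id)
        outcomes.append((rule.rule_id, status))  # every outcome cites its rule
    # Assumed thresholds; a real firm's grid would define its own.
    rating = "high" if score >= 5 else "medium" if score >= 2 else "low"
    return {"rating": rating, "outcomes": outcomes,
            "missing": missing, "escalations": escalations}


# Hypothetical rules and sample record, for illustration only.
GRID = [
    Rule("R-1", "identity", bool, 3),
    Rule("R-2", "ownership", lambda o: sum(o.values()) == 100, 3, escalate=True),
    Rule("R-3", "source_of_funds", bool, 2),
    Rule("R-4", "documents", lambda d: "passport" in d, 1),
]
sample = OnboardingRecord(identity="Example Holdings",
                          ownership={"A": 50, "B": 25},
                          documents=["passport"])
result = evaluate(sample, GRID)
print(result["rating"])  # high
```

The sketch keeps "missing" separate from "fail" so that a gap in the packet is reported differently from a value that breaks a rule.
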

Atlassian

Auto-connect

Search, read and update Jira, Confluence, Bitbucket, Loom and other Atlassian apps with your existing Atlassian permissions.

Linear

Auto-connect

Manage issues, projects, and team workflows in Linear.

ClickUp

Auto-connect

Project management and collaboration for teams and agents.

monday.com

Auto-connect

monday.com project management & CRM for projects, tasks, portfolios, boards, workflows, milestones, dependencies, forms, dashboards, cross-project portfolio status, and critical paths.

Small Business

Pre-built workflows to help you run and grow your small business. Supports most of the tools you already use. You approve every step that touches money or customers. Install it, then ask Claude to help you get onboarded.

Google Drive

Search, read, and upload files instantly.
