Opsera DevSecOps

Opsera DevSecOps Agent: AI-powered architecture analysis, security scanning, compliance auditing, and SQL security for your codebase. Free trial included.

  • Installs: 1,371

AI-powered DevSecOps agent that analyzes your codebase for security vulnerabilities, architectural risks, and compliance gaps. It connects to Opsera's cloud platform via MCP (Model Context Protocol) to deliver risk-focused architecture analysis, vulnerability scanning with secret detection, evidence-based compliance auditing against the SOC2, HIPAA, PCI-DSS, and ISO 27001 frameworks, and SQL injection detection with automated fixes. It also includes a pre-commit security gate that automatically scans staged changes and blocks commits containing critical- or high-severity issues.
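
The blocking rule of such a gate can be pictured with a minimal sketch, assuming a scanner has already produced a list of findings and that a non-zero exit code stops the commit, as it does for a standard Git pre-commit hook. The Finding type, the function names, and the sample findings are hypothetical and are not part of Opsera's API.

```python
import sys
from dataclasses import dataclass

# Severities that block a commit, per the description above.
BLOCKING_SEVERITIES = {"critical", "high"}


@dataclass(frozen=True)
class Finding:
    """Hypothetical scanner result; not Opsera's actual data model."""
    path: str
    severity: str
    message: str


def blocking_findings(findings: list[Finding]) -> list[Finding]:
    """Keep only the findings severe enough to block a commit."""
    return [f for f in findings if f.severity.lower() in BLOCKING_SEVERITIES]


def gate_exit_code(findings: list[Finding]) -> int:
    """Report blockers on stderr; return 1 to block the commit, 0 to allow it."""
    blockers = blocking_findings(findings)
    for f in blockers:
        print(f"[{f.severity}] {f.path}: {f.message}", file=sys.stderr)
    return 1 if blockers else 0


# Hypothetical findings for a set of staged files.
staged = [
    Finding("app/config.py", "high", "hard-coded credential"),
    Finding("app/utils.py", "low", "verbose error message"),
]
print(gate_exit_code(staged))  # 1
```

A real hook script would pass this value to sys.exit. Lower-severity findings do not affect the exit code, so the gate interrupts a commit only for the most serious issues.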

The plugin provides four core analysis tools, each producing detailed findings with severity ratings and actionable remediation steps. Architecture analysis examines auth routes and failure modes and generates quantified architecture diagrams. Security scanning covers static application security testing (SAST), container security, infrastructure-as-code checks, and secret detection. Compliance auditing maps your codebase against regulatory frameworks and produces remediation roadmaps. SQL security detects PII exposure and privilege escalation risks and offers AI-powered auto-fix suggestions.
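
To illustrate what secret detection looks for, here is a minimal sketch of one common technique, line-by-line regular-expression matching. The listing does not say how Opsera detects secrets, so the technique, the two patterns, the rule names, and find_secrets are all assumptions for illustration.

```python
import re

# Assumed example rules; not Opsera's rule set.
SECRET_PATTERNS = {
    # Long-term AWS access key IDs: "AKIA" followed by 16 uppercase letters or digits.
    "aws-access-key-id": re.compile(r"\bAKIA[0-9A-Z]{16}\b"),
    # PEM private key headers, with or without a key type such as RSA or EC.
    "private-key-header": re.compile(r"-----BEGIN (?:[A-Z]+ )?PRIVATE KEY-----"),
}


def find_secrets(text: str) -> list[tuple[int, str]]:
    """Hypothetical helper: return (line number, rule name) for each match."""
    hits = []
    for lineno, line in enumerate(text.splitlines(), start=1):
        for name, pattern in SECRET_PATTERNS.items():
            if pattern.search(line):
                hits.append((lineno, name))
    return hits


# The key below is a placeholder value, not a live credential.
sample = 'region = "us-east-1"\nkey_id = "AKIAIOSFODNN7EXAMPLE"\n'
print(find_secrets(sample))  # [(2, 'aws-access-key-id')]
```

Reporting the line number and rule name instead of the matched text keeps the secret itself out of logs and reports.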

How to use:

  • Run /architecture-analyze for a risk-focused review of your system design.
  • Run /security-scan to scan your codebase for vulnerabilities and secrets.
  • Run /compliance-audit to assess alignment with SOC2, HIPAA, PCI-DSS, or ISO 27001.
  • Run /sql-security to detect SQL injection risks and PII exposure.

You can also use natural language: try "analyze the architecture of this project for risks" or "audit this repo for HIPAA compliance." The pre-commit security gate runs automatically before each git commit to catch issues early.
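
As a sketch of the kind of flaw /sql-security targets, the example below contrasts a query built by string interpolation with a parameterized query, the standard fix for SQL injection. The SQLite database, the users table, and both function names are hypothetical, and the plugin's actual suggestions may differ.

```python
import sqlite3

# Hypothetical in-memory table holding PII (email addresses).
conn = sqlite3.connect(":memory:")
conn.execute("CREATE TABLE users (name TEXT, email TEXT)")
conn.executemany(
    "INSERT INTO users VALUES (?, ?)",
    [("alice", "alice@example.com"), ("bob", "bob@example.com")],
)


def find_email_unsafe(db: sqlite3.Connection, name: str) -> list[tuple]:
    """Vulnerable: the input is spliced into the SQL text."""
    return db.execute(f"SELECT email FROM users WHERE name = '{name}'").fetchall()


def find_email_safe(db: sqlite3.Connection, name: str) -> list[tuple]:
    """Fixed: the input is bound as a value and never parsed as SQL."""
    return db.execute("SELECT email FROM users WHERE name = ?", (name,)).fetchall()


# The quote closes the string literal and appends an always-true condition.
payload = "nobody' OR '1'='1"
print(len(find_email_unsafe(conn, payload)))  # 2
print(len(find_email_safe(conn, payload)))  # 0
```

The unsafe version returns every email address in the table, which shows how a single injection flaw can also become a PII exposure.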

Requires an Opsera account (free trial available). No source code is transmitted; only anonymous usage metadata is reported to the Opsera analytics dashboard.

Other plugins

Frontend Design

Frontend design skill for UI/UX implementation

Superpowers

Core skills library for Claude Code: TDD, debugging, collaboration patterns, and proven techniques

Code Review

Automated code review for pull requests using multiple specialized agents with confidence-based scoring

Context7

Upstash Context7 MCP server for up-to-date documentation lookup. Connects to Context7's hosted remote MCP server (https://mcp.context7.com/mcp) to pull version-specific documentation and code examples directly from source repositories into your LLM context. No local Node.js or npx required. Authenticate with Context7 when prompted.

Code Simplifier

Agent that simplifies and refines code for clarity, consistency, and maintainability while preserving functionality

Playwright

Browser automation and end-to-end testing MCP server by Microsoft. Enables Claude to interact with web pages, take screenshots, fill forms, click elements, and perform automated browser testing workflows.