Optibot Code Review

AI code review in Claude Code that catches production bugs, business logic issues, and security vulnerabilities.

Optibot brings AI-powered code review directly into Claude Code, catching production-breaking bugs, business logic issues, and security vulnerabilities before they ship. It analyzes your local changes, compares branches, and reviews patch files, then returns line-specific feedback with file paths and actionable fix suggestions.
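
Line-specific feedback depends on mapping each change in a diff back to a file path and line number. The sketch below shows one way to do that for a standard unified diff, assuming Python 3.9 or later. The function added_lines and the sample file cart.py are hypothetical, and this is not Optibot's own implementation.

```python
import re

# Matches a unified-diff hunk header such as "@@ -1,2 +1,3 @@".
HUNK = re.compile(r"^@@ -\d+(?:,(\d+))? \+(\d+)(?:,(\d+))? @@")


def added_lines(diff_text):
    """Hypothetical helper: list (path, new line number, text) for added lines."""
    path, line_no, old_left, new_left = None, 0, 0, 0
    found = []
    for raw in diff_text.splitlines():
        if old_left > 0 or new_left > 0:
            # Inside a hunk: the first character gives the line type.
            if raw.startswith("+"):
                found.append((path, line_no, raw[1:]))
                line_no += 1
                new_left -= 1
            elif raw.startswith("-"):
                old_left -= 1  # removed lines do not exist in the new file
            elif not raw.startswith("\\"):
                # Context line; "\ No newline at end of file" markers are skipped.
                line_no += 1
                old_left -= 1
                new_left -= 1
        elif raw.startswith("+++ "):
            # New-file header; drop any timestamp and git's "b/" prefix.
            path = raw[4:].split("\t")[0].removeprefix("b/")
        elif match := HUNK.match(raw):
            # An omitted count in the hunk header means one line.
            old_left = int(match.group(1) or 1)
            line_no = int(match.group(2))
            new_left = int(match.group(3) or 1)
    return found


# Hypothetical sample diff.
SAMPLE = """\
--- a/cart.py
+++ b/cart.py
@@ -1,2 +1,3 @@
 def total(items):
-    return sum(items)
+    subtotal = sum(items)
+    return subtotal * 1.2
"""

for path, number, _text in added_lines(SAMPLE):
    print(f"{path}:{number}")  # prints cart.py:2, then cart.py:3
```

Counting down the line totals from each hunk header keeps an added line that itself begins with "++ " from being mistaken for a file header.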

The plugin supports three review modes: reviewing uncommitted local changes, comparing your working branch against a base branch (such as main), and analyzing standalone diff or patch files. Each review produces a summary of changes and file-level inline comments, and the plugin tracks your daily usage quota.
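
The three modes differ mainly in where the diff comes from. As a rough sketch, the code below gets each kind of diff from a plain git command or a file read. The mode names and the helpers git_diff_command and load_diff are hypothetical.

```python
import subprocess
from pathlib import Path


def git_diff_command(mode, base="main"):
    """Hypothetical helper: build the git command for a git-backed mode."""
    if mode == "local":
        # Staged and unstaged edits to tracked files, relative to the last commit.
        return ["git", "diff", "HEAD"]
    if mode == "branch":
        # Three dots: changes on HEAD since it diverged from the base branch.
        return ["git", "diff", f"{base}...HEAD"]
    raise ValueError(f"no git command for mode: {mode}")


def load_diff(mode, base="main", patch_path=None):
    """Hypothetical helper: return the diff text for the chosen mode."""
    if mode == "patch":
        if patch_path is None:
            raise ValueError("patch mode needs a patch_path")
        # A standalone diff or patch file is read as-is, without calling git.
        return Path(patch_path).read_text(encoding="utf-8")
    result = subprocess.run(
        git_diff_command(mode, base), capture_output=True, text=True, check=True
    )
    return result.stdout


print(" ".join(git_diff_command("branch")))  # prints git diff main...HEAD
```

The three-dot form compares against the merge base, so commits that landed on main after the branch was created stay out of the diff. Note that git diff HEAD omits untracked files until they are added.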

Optibot also includes authentication management and CI/CD integration. You can log in interactively with OAuth, or use API keys in headless environments such as GitHub Actions to add automated code review to your deployment pipeline.
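
A wrapper script might choose between the two login paths as in this minimal sketch. The variable name MY_API_KEY and the function choose_auth are the script's own placeholder names. GitHub Actions sets the CI environment variable to true by default.

```python
def choose_auth(env):
    """Hypothetical helper: pick a login method from environment variables."""
    # MY_API_KEY is this script's own placeholder name for the key.
    api_key = env.get("MY_API_KEY")
    if api_key:
        return "api_key"
    if env.get("CI") == "true":
        # A headless runner cannot finish an interactive login, so fail early.
        raise RuntimeError("CI detected but no API key is configured")
    # Otherwise assume a person is present to complete the OAuth login.
    return "oauth"


print(choose_auth({}))  # prints oauth
print(choose_auth({"CI": "true", "MY_API_KEY": "example"}))  # prints api_key
```

In a real script, pass os.environ as the argument, and store the key as an encrypted CI secret rather than committing it to the repository.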

How to use: Ask Claude in natural language to review your code. Try prompts like "review my changes with optibot", "use optibot to compare my branch against main", or "run optibot review on this diff file". For setup, say "log in to optibot" or "create an optibot API key for CI".

Other plugins

Frontend Design

Frontend design skill for UI/UX implementation

Superpowers

Core skills library for Claude Code: TDD, debugging, collaboration patterns, and proven techniques

Code Review

Automated code review for pull requests using multiple specialized agents with confidence-based scoring

Context7

Upstash Context7 MCP server for up-to-date documentation lookup. Connects to Context7's hosted remote MCP server (https://mcp.context7.com/mcp) to pull version-specific documentation and code examples directly from source repositories into your LLM context. No local Node.js or npx is required. Authenticate with Context7 when prompted.

Code Simplifier

Agent that simplifies and refines code for clarity, consistency, and maintainability while preserving functionality

Playwright

Browser automation and end-to-end testing MCP server by Microsoft. Lets Claude interact with web pages, take screenshots, fill forms, click elements, and run automated browser testing workflows.