Optilogic

AI-driven supply chain design and decision intelligence

Make faster, better tactical decisions within the supply chain you have today, and design the supply chain you need for tomorrow. Optilogic connects Claude to a platform that does both. Work with a live digital twin of your current supply chain, powered by agentic AI that combines mathematical optimization, simulation, and demand modeling. It supports decisions across the full planning horizon, from day-to-day operational response to long-term network, transportation, inventory, and production strategy.

- Run what-if scenario analysis on network design and sourcing models

- Analyze demand at the SKU and location level, and trace how it's served across your network

- Answer strategic and tactical routing questions to drive cost savings and service level improvements

- Place safety stock across your full network and see what it costs to hit a given service level

- Score risk across your network: single-source dependencies, demand/facility/supplier concentration, geographic exposure, capacity, and transport-time risk, so you know where to focus before a disruption

- Model the impact of tariff scenarios

- Design and compare network strategy across sourcing, manufacturing, distribution, and nearshoring scenarios

- Stress-test a plan against real-world variability such as demand swings, delayed lead times, and capacity shocks

- Compare multiple scenarios and run sensitivity analysis at scale, with outputs and critical insights generated automatically

- Translate optimization model outputs into decision-ready formats for planners, finance, and executives
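To give a feel for two of the capabilities above (the cost of hitting a service level, and supplier concentration risk), here is a minimal sketch using textbook formulas rather than Optilogic's own models. It assumes a single location, normally distributed lead-time demand, independent demand and lead time, and a cycle service level target. Concentration is scored with the Herfindahl-Hirschman index, which is an illustrative choice. All function names, parameters, and numbers are hypothetical.

```python
from math import sqrt
from statistics import NormalDist


def safety_stock(service_level, mean_demand, sd_demand, mean_lead, sd_lead):
    """Hypothetical helper: single-location safety stock, in units.

    Assumes normal lead-time demand and independent demand and lead time.
    Demand is per period; lead time is measured in the same periods.
    """
    # z-score for the target probability of no stockout per replenishment cycle
    z = NormalDist().inv_cdf(service_level)
    # Standard deviation of demand over the lead time, combining both sources
    sigma = sqrt(mean_lead * sd_demand**2 + mean_demand**2 * sd_lead**2)
    return z * sigma


def concentration(volumes):
    """Hypothetical helper: Herfindahl-Hirschman index of supplier shares.

    Returns 1.0 for a single source and 1/n for n equal suppliers.
    """
    total = sum(volumes)
    return sum((v / total) ** 2 for v in volumes)


if __name__ == "__main__":
    HOLDING_COST = 2.50  # assumed holding cost per unit per year
    for level in (0.90, 0.95, 0.99):
        # Assumed inputs: weekly demand 100 (sd 20), lead time 4 weeks (sd 1)
        units = safety_stock(level, 100, 20, 4, 1)
        print(f"{level:.0%}: {units:.0f} units, {units * HOLDING_COST:.2f} per year")
    # Assumed supplier volumes: one dominant source versus an even split
    print(f"dominant source: {concentration([80, 10, 10]):.2f}")
    print(f"even split: {concentration([25, 25, 25, 25]):.2f}")
```

Each additional point of service level costs more than the last as the target approaches 100%, so the trade-off is worth quantifying. Placing stock across a full network is a harder, multi-echelon problem that this single-location sketch does not attempt.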

Best for: S&OP/IBP leaders, network design teams, transportation teams, supply chain modelers and analysts, operational planners, and executives who want a straight answer to a "what if" question without needing modeling expertise.

Requires a free or paid Optilogic account. You will be redirected to Optilogic to sign in and authorize access. Your data and models stay secure and isolated in your own account.

Tools

  • copy_file
  • create_database
  • delete_file
  • delete_folder
  • end_agent_session
  • get_account
  • get_agent_response
  • list_agents
  • list_artifacts
  • list_database_templates
  • list_databases
  • list_files
  • list_team_members
  • list_teams
  • move_file
  • prompt_agent
  • read_artifact
  • read_file
  • rename_database
  • save_artifacts
  • share_file
  • share_folder
  • start_agent_session
  • switch_team

Only use plugins from developers you trust. Anthropic does not control which tools developers make available and cannot verify that they will work as intended or that they won’t change.
