Opus Growth

Manage Google Ads, Meta Ads, Microsoft Advertising, TikTok Ads, LinkedIn Ads, ChatGPT Ads, Apple Ads, Snapchat Ads and Reddit Ads by chatting with AI

Builds campaigns

Turns your brief into a Google Ads, Meta Ads, Microsoft Advertising, TikTok Ads or LinkedIn Ads campaign. Every change is shown as a preview and applied only after you confirm. New Google Ads, Meta Ads, Microsoft Advertising and ChatGPT Ads campaigns start paused, and LinkedIn Ads campaigns start as drafts.
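
The starting states listed here amount to a small lookup table. This minimal sketch shows how a preview might report them. Only the platform names and the paused/draft states come from the listing. The names `INITIAL_STATUS` and `campaign_preview`, the preview wording and the "unspecified" fallback are assumptions for illustration, not the connector's code.

```python
# Starting states as stated in the listing. TikTok Ads is left out because
# the listing does not say which state its new campaigns start in.
INITIAL_STATUS = {
    "Google Ads": "paused",
    "Meta Ads": "paused",
    "Microsoft Advertising": "paused",
    "ChatGPT Ads": "paused",
    "LinkedIn Ads": "draft",
}


def campaign_preview(platform: str, name: str) -> str:
    """Hypothetical helper: describe a new campaign without creating it."""
    # Assumption: report "unspecified" rather than guess a state.
    status = INITIAL_STATUS.get(platform, "unspecified")
    return f"Create '{name}' on {platform} (initial status: {status})"


# "Spring sale" is an invented campaign name.
print(campaign_preview("LinkedIn Ads", "Spring sale"))
```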

Answers from your own data

Answers your questions using data from Google Ads, Meta Ads (Facebook and Instagram), Microsoft Advertising (Bing Ads), TikTok Ads, LinkedIn Ads, ChatGPT Ads, Apple Ads, Snapchat Ads and Reddit Ads, plus Google Analytics 4 (GA4), Google Search Console, Google Tag Manager, Google Business Profile, Google Merchant Center, YouTube and WordPress.

Finds wasted spend

Names the Google Ads and Microsoft Advertising search terms, and the campaigns, that spend money without producing sales, then prepares a pause preview for you to review.
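
One plain reading of spending without sales is cost above zero with a sales count of zero. This minimal sketch applies that rule per search term and per campaign, then builds a preview that changes nothing. The `SpendRow` fields, the function names, the rule itself and the preview shape are all assumptions; the listing does not say how Opus Growth detects waste.

```python
from collections import defaultdict
from dataclasses import dataclass


@dataclass(frozen=True)
class SpendRow:
    """Hypothetical report row: one search term within one campaign."""
    campaign: str
    search_term: str
    cost: float
    sales: int


def wasted_terms(rows):
    """Rows with spend and no sales (assumed rule), costliest first."""
    wasted = [r for r in rows if r.cost > 0 and r.sales == 0]
    return sorted(wasted, key=lambda r: r.cost, reverse=True)


def wasted_campaigns(rows):
    """Campaigns whose total spend is positive and total sales are zero."""
    totals = defaultdict(lambda: [0.0, 0])  # campaign -> [cost, sales]
    for r in rows:
        totals[r.campaign][0] += r.cost
        totals[r.campaign][1] += r.sales
    return sorted(c for c, (cost, sales) in totals.items()
                  if cost > 0 and sales == 0)


def pause_preview(rows):
    """Describe the proposed pauses; nothing is applied here."""
    return [{"action": "pause", "campaign": c, "applied": False}
            for c in wasted_campaigns(rows)]
```

Campaigns are judged on their totals, so one unproductive search term does not flag a campaign that sells through its other terms.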

Catches uncounted sales

Checks conversion tracking across Google Ads, Meta Ads, GA4 and Google Tag Manager together to find sales that are not being counted.

Shows where you stand on Google and in AI answers

Reports your Google rank, keyword search volume and whether ChatGPT cites you.

Puts every account side by side

Compares Google Ads, Meta Ads, TikTok Ads, LinkedIn Ads, Microsoft Advertising and ChatGPT Ads over the same date range and on the same metric.
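
A side-by-side view is only fair when every account is cut to one date range and scored with one formula. This minimal sketch uses cost per conversion as an example metric, assuming daily rows that already share a currency and time zone. The metric choice, the row layout and the function name are hypothetical, not the connector's API.

```python
from collections import defaultdict
from datetime import date


def cost_per_conversion(rows, start: date, end: date):
    """Hypothetical helper. Each row is (platform, day, cost, conversions).

    Assumes all costs use one currency and all days use one time zone.
    """
    totals = defaultdict(lambda: [0.0, 0])  # platform -> [cost, conversions]
    for platform, day, cost, conversions in rows:
        if start <= day <= end:  # same inclusive range for every platform
            totals[platform][0] += cost
            totals[platform][1] += conversions
    # None marks a platform with no conversions, where the ratio is undefined.
    return {p: (cost / conv if conv else None)
            for p, (cost, conv) in totals.items()}
```

Summing cost and conversions before dividing avoids averaging daily ratios, which would give low-volume days too much weight.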

Writes the report from one sentence

Combines ads, GA4 and Search Console data in one PDF; the reader needs no account to view it.

Hosts and manages AI Server websites

AI Server is Opus Growth's own website hosting, not a third-party host: Opus Growth runs the servers and the DNS. The connector can create a site, deploy and edit its files, manage DNS verification and mail records, set 301 redirects, and back up or restore the site's database. Every change returns a preview first and applies only with confirm=true, after you approve it.
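
The preview-then-confirm flow can be sketched with a 301 redirect as the change. Only the `confirm` flag and the 301 status come from the listing. The function `set_redirect`, its other parameters, the in-memory redirect table and the response shape are assumptions for illustration, not the signature of any real tool.

```python
def set_redirect(redirects: dict, source: str, target: str,
                 confirm: bool = False) -> dict:
    """Hypothetical handler: preview a 301 redirect, apply it only on confirm."""
    preview = {
        "source": source,
        "target": target,
        "status": 301,
        # Show any existing target that this change would overwrite.
        "replaces": redirects.get(source),
    }
    if not confirm:
        # Default path: return the preview and leave the table untouched.
        return {"applied": False, "preview": preview}
    redirects[source] = target
    return {"applied": True, "preview": preview}


# "/old" and "/new" are invented paths.
table = {}
dry_run = set_redirect(table, "/old", "/new")                # preview only
applied = set_redirect(table, "/old", "/new", confirm=True)  # after approval
```

Because `confirm` defaults to false, a call that omits the flag can only produce a preview.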

Tools

  • account_snapshot
  • ai_server_create
  • ai_server_edit
  • ai_server_read
  • apple_ads_create
  • apple_ads_edit
  • apple_ads_read
  • business_profile_create
  • business_profile_edit
  • business_profile_read
  • chatgpt_ads_create
  • chatgpt_ads_edit
  • chatgpt_ads_read
  • fetch
  • ga4_link_google_ads
  • get_connection_status
  • get_report
  • google_ads_create
  • google_ads_edit
  • google_ads_read
  • google_analytics_create
  • google_analytics_read
  • linkedin_ads_create
  • linkedin_ads_edit

Only use plugins from developers you trust. Anthropic does not control which tools developers make available and cannot verify that they will work as intended or that they won’t change.
