OpusClip

Turn long videos into viral short clips

OpusClip turns long videos into ready-to-post short clips, right inside Claude. Submit a video file or YouTube URL for AI clipping, then review the resulting clips and read their transcripts, refine the edits (reframe shots, add auto-captions, censor sensitive moments), and organize clips into collections. Generate platform-ready social copy and schedule or publish clips to your connected social accounts, all from chat. OpusClip works on the footage you provide and supports the complete workflow, from raw upload to published short.

Tools

  • opusclip_whoami
  • opusclip_get_usage
  • opusclip_list_brand_templates
  • opusclip_list_projects
  • opusclip_list_clips
  • opusclip_describe_clip
  • opusclip_list_collections
  • opusclip_list_clips_in_collection
  • opusclip_get_transcript
  • opusclip_submit_project
  • opusclip_share_project
  • opusclip_create_collection
  • opusclip_export_collection
  • opusclip_add_clip_to_collection
  • opusclip_get_editing_script
  • opusclip_apply_editing_script
  • opusclip_create_censor_job
  • opusclip_create_upload_link
  • opusclip_list_social_accounts
  • opusclip_create_social_copy_job
  • opusclip_get_social_copy_job
  • opusclip_create_post_task
  • opusclip_schedule_publish
  • opusclip_unschedule_publish

Only use plugins from developers you trust. Anthropic does not control which tools developers make available and cannot verify that they will work as intended or that they won’t change.

Other plugins

Canva

Auto-connect

Search, create, autofill, and export Canva designs

By Canva

Figma

Auto-connect

Generate diagrams and better code from Figma context

By Figma

vidIQ

Research and create for YouTube, Instagram & TikTok

By vidIQ

Adobe

Design, combine, and edit with Adobe pro tools

By Adobe Inc.

Miro

Access and create new content on Miro boards

By Miro

HyperFrames by HeyGen

Edit videos and build motion effects, hooks, and captions with Claude

By HeyGen Technologies
