Oracle AI Data Platform Workbench Databricks Migrator

Databricks → AIDP migration: automate the move of notebooks, jobs, schedules, and DDL with Claude, using two passes (rewrite, then execute and verify).

  • Made by Oracle
  • Installs: 131

Drive the Oracle AI Data Platform (AIDP) Databricks Migration Toolkit in natural language. The plugin plans and executes automated Databricks → AIDP migrations of notebooks, jobs, schedules, and catalog DDL in two passes. Pass 1 rewrites dependencies. Pass 2 uses Claude to execute, verify, and fix each notebook cell in turn on a live AIDP cluster.

Google Drive

Search, read, and upload files instantly

Gmail

Draft replies, summarize threads, and search your inbox

Google Calendar

Manage your schedule and coordinate meetings effortlessly

Microsoft 365

Access SharePoint, OneDrive, Outlook, and Teams directly in Claude

Canva

Auto-connect

Search, create, autofill, and export Canva designs

Slack

Auto-connect

Send messages, create canvases, and fetch Slack data
