Oracle AI Data Platform Workbench Engineer Agent

37-skill Oracle AIDP agent for Claude Code: Spark/Delta lakehouse in natural language.

  • Made by Oracle
  • Installs: 207

Oracle AI Data Platform (AIDP) Workbench engineer agent for Claude Code: a 37-skill agent that operates the full Spark/Delta lakehouse through natural language. Discovers your catalog and stores it in a grounding cache, turns plain English into accurate Spark SQL, and runs the table lifecycle (CREATE/INSERT/UPDATE/DELETE/MERGE, OPTIMIZE/VACUUM, time travel). Ingests files, profiles data and sets quality rules, authors and repairs pipelines, provisions clusters, and debugs via the Spark UI. Governs the platform (roles, credential store, Delta Sharing, audit logs) and also covers native Git, bundles, and MLOps/MLflow. Runs via the official Oracle aidp CLI.

Other plugins

Frontend Design

Frontend design skill for UI/UX implementation

Superpowers

Core skills library for Claude Code: TDD, debugging, collaboration patterns, and proven techniques

Code Review

Automated code review for pull requests using multiple specialized agents with confidence-based scoring
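
One way confidence-based scoring could work is sketched here. In the plugin, each finding is scored from 0 to 100, and the default threshold is 80. The sketch drops anything under that cutoff. The Finding fields and agent names are hypothetical, not taken from the plugin.

```python
from collections import namedtuple

# Hypothetical record for one issue reported by one review agent.
Finding = namedtuple("Finding", "agent path line message confidence")


def select_findings(findings, threshold=80):
    """Filter findings scored 0-100 by a confidence cutoff."""
    kept = [f for f in findings if f.confidence >= threshold]
    # Most confident findings first.
    return sorted(kept, key=lambda f: f.confidence, reverse=True)


# Hypothetical reports from three agents.
reports = [
    Finding("bugs", "app.py", 10, "possible None dereference", 90),
    Finding("style", "app.py", 10, "unclear variable name", 40),
    Finding("history", "db.py", 5, "reverts an earlier fix", 85),
    Finding("style", "db.py", 9, "long function", 30),
]

for f in select_findings(reports):
    print(f"{f.path}:{f.line} [{f.confidence}] {f.message}")
```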

Context7

Upstash Context7 MCP server for up-to-date documentation lookup. Connects to Context7's hosted remote MCP server (https://mcp.context7.com/mcp) to pull version-specific documentation and code examples directly from source repositories into your LLM context. No local Node.js or npx is required. Authenticate with Context7 when prompted.
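
To illustrate why no local Node.js is needed, this minimal sketch builds a configuration entry that points at the hosted URL instead of a local command. Only the URL comes from the description; the mcpServers/type/url layout, the server name context7, and the helper function are assumptions, so check them against your MCP client's documentation.

```python
import json


def remote_server_config(name, url):
    """Hypothetical helper: describe a remote MCP server by URL only."""
    if not url.startswith("https://"):
        raise ValueError("expected an https:// URL for a hosted server")
    # Assumed layout: no local command or arguments, just an HTTP endpoint.
    return {"mcpServers": {name: {"type": "http", "url": url}}}


config = remote_server_config("context7", "https://mcp.context7.com/mcp")
print(json.dumps(config, indent=2))
```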

Code Simplifier

Agent that simplifies and refines code for clarity, consistency, and maintainability while preserving functionality

Playwright

Browser automation and end-to-end testing MCP server by Microsoft. Enables Claude to interact with web pages, take screenshots, fill forms, click elements, and perform automated browser testing workflows.