Oracle AI Data Platform Workbench Spark Connectors

Oracle AI Data Platform Workbench Spark connectors for Claude Code. 26 connector skills covering Oracle, OCI, SaaS, JDBC, object storage, streaming, REST, Excel, and multi-cloud data sources, including dedicated DB2 and Azure SQL guidance.

  • Installs: 907

The 18 connector skills listed here cover the data sources that workbench customers commonly need.

Oracle, OCI, and table formats:

  • Oracle Autonomous DB family (ALH/ADW/ATP), authenticating via wallet, IAM DB token, or API key
  • ExaCS
  • Fusion ERP REST
  • Fusion BICC
  • EPM Cloud Planning
  • Essbase 21c
  • OCI Streaming (Kafka)
  • OCI Object Storage
  • Apache Iceberg

External systems:

  • PostgreSQL
  • MySQL/HeatWave
  • SQL Server
  • Snowflake
  • Azure ADLS Gen2
  • AWS S3
  • Generic REST
  • Custom JDBC
  • Excel

Live-validated on the workbench `tpcds` cluster (Spark 3.5.0): of 21 test rows, 17 are PASS and 4 are ship-as-is.
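
As a rough illustration of what a database connection from Spark involves, here is a minimal sketch using Spark's generic JDBC data source for two of the sources above: Autonomous DB with wallet authentication, and PostgreSQL. It is not the plugin's own code. The helper functions, alias, paths, host, credentials, and table names are all hypothetical, and it assumes the JDBC driver JARs (plus Oracle's wallet support JARs) are already on the cluster classpath.

```python
def oracle_wallet_options(tns_alias, wallet_dir, user, password, table):
    """Hypothetical helper: Spark JDBC options for a wallet-based connection."""
    return {
        # TNS_ADMIN points the Oracle thin driver at the unzipped wallet directory.
        "url": f"jdbc:oracle:thin:@{tns_alias}?TNS_ADMIN={wallet_dir}",
        "driver": "oracle.jdbc.OracleDriver",
        "dbtable": table,
        "user": user,
        "password": password,
    }


def postgres_options(host, database, user, password, table, port=5432):
    """Hypothetical helper: Spark JDBC options for PostgreSQL."""
    return {
        "url": f"jdbc:postgresql://{host}:{port}/{database}",
        "driver": "org.postgresql.Driver",
        "dbtable": table,
        "user": user,
        "password": password,
    }


def read_jdbc(spark, options):
    """Hypothetical helper: load one table as a DataFrame from a SparkSession."""
    return spark.read.format("jdbc").options(**options).load()


# Assumption: every value below is a placeholder, not a real endpoint or secret.
adw = oracle_wallet_options("mydb_low", "/tmp/wallet", "demo", "secret", "SALES")
pg = postgres_options("pg.example.com", "shop", "demo", "secret", "orders")
print(adw["url"])
print(pg["url"])
```

With an active session, `read_jdbc(spark, adw)` returns the table as a DataFrame. The read call is the same for both sources; only the URL and driver class differ. Because Spark executors open their own JDBC connections, the wallet directory has to be readable on the executors as well as the driver.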

Other plugins

Frontend Design

Frontend design skill for UI/UX implementation

Superpowers

Core skills library for Claude Code: TDD, debugging, collaboration patterns, and proven techniques

Code Review

Automated code review for pull requests using multiple specialized agents with confidence-based scoring

Context7

Upstash Context7 MCP server for up-to-date documentation lookup. Connects to Context7's hosted remote MCP server (https://mcp.context7.com/mcp) to pull version-specific documentation and code examples directly from source repositories into your LLM context. No local Node.js or npx is required. Authenticate with Context7 when prompted.

Code Simplifier

Agent that simplifies and refines code for clarity, consistency, and maintainability while preserving functionality

Playwright

Browser automation and end-to-end testing MCP server by Microsoft. Lets Claude interact with web pages, take screenshots, fill forms, click elements, and run automated browser tests.