NetSuite

Connect Claude to NetSuite data for analysis and insights

A flexible, scalable way to connect Claude to NetSuite and use AI to query and analyze its data.

Tools

  • ns_createRecord
  • ns_getRecord
  • ns_getRecordTypeMetadata
  • ns_updateRecord
  • ns_getSubsidiaries
  • ns_listAllReports
  • ns_runReport
  • ns_listSavedSearches
  • ns_runSavedSearch
  • ns_runCustomSuiteQL
  • ns_getAccountingBooks
  • ns_getAccountingContexts
  • ns_getNexusIds
  • ns_getSuiteQLMetadata
  • ns_selector_app
  • ns_report_filters_app
  • ns_prompt_library_app

Only use plugins from developers you trust. Anthropic does not control which tools developers make available and cannot verify that they will work as intended or that they won’t change.

Stripe

Payment processing and financial infrastructure tools

By Stripe

[Retiring] Intuit QuickBooks

Retiring in January 2027. Send QuickBooks invoices, estimates, and payment links; get reports, bills, customers, leads, payroll, benchmarks, and loans. Move to Intuit QuickBooks to keep working in Claude.

By Intuit QuickBooks

Xero

Access your Xero financials from any conversation

By Xero Limited

freee

Draft data, register it automatically, and analyze registered data across freee products

By freee K.K.

Ramp

Auto-connect

Analyze spend and handle expenses, bills and approvals in Ramp

By Ramp

Zoho Books

Zoho Books MCP for smart finance operations

By Zoho
