OracleDB
Anthropic verified
Connect, query, and interact with Oracle Databases and their data.
- Installs: 460
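
The listing does not say how the plugin talks to the database, so this is only a minimal sketch of the connect-and-query pattern it describes, not the plugin's own code. It assumes the python-oracledb driver for the Oracle connection. The helper names connect_oracle and query, the employees table, and its rows are hypothetical. An in-memory SQLite database stands in for Oracle so the example runs without a server; both drivers accept :name bind placeholders.

```python
import sqlite3


def connect_oracle(user, password, dsn):
    """Hypothetical helper: open an Oracle connection (not called in the demo)."""
    import oracledb  # assumption: the python-oracledb package is installed

    return oracledb.connect(user=user, password=password, dsn=dsn)


def query(conn, sql, params=None):
    """Hypothetical helper: run a SELECT and return each row as a dict."""
    cursor = conn.cursor()
    try:
        # Values travel as bind parameters instead of being spliced into the SQL.
        cursor.execute(sql, params or {})
        # Lowercase the names, since Oracle reports unquoted columns in uppercase.
        columns = [col[0].lower() for col in cursor.description]
        return [dict(zip(columns, row)) for row in cursor.fetchall()]
    finally:
        cursor.close()


# Demo: SQLite stands in for Oracle; the table and rows are hypothetical.
conn = sqlite3.connect(":memory:")
conn.execute("CREATE TABLE employees (name TEXT, dept TEXT)")
conn.executemany(
    "INSERT INTO employees VALUES (?, ?)",
    [("Lin", "IT"), ("Sam", "HR"), ("Ada", "IT")],
)
rows = query(
    conn,
    "SELECT name FROM employees WHERE dept = :dept ORDER BY name",
    {"dept": "IT"},
)
print(rows)  # [{'name': 'Ada'}, {'name': 'Lin'}]
```

Against a real database, the connection returned by connect_oracle would be passed to query in place of the SQLite one.
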
Other plugins
Frontend Design
Anthropic verified
Frontend design skill for UI/UX implementation.
Superpowers
Anthropic verified
Core skills library for Claude Code: TDD, debugging, collaboration patterns, and proven techniques.
Code Review
Anthropic verified
Automated code review for pull requests using multiple specialized agents with confidence-based scoring.
Context7
Anthropic verified
Upstash Context7 MCP server for up-to-date documentation lookup. Connects to Context7's hosted remote MCP server (https://mcp.context7.com/mcp) to pull version-specific documentation and code examples directly from source repositories into your LLM context. No local Node.js or npx is required. Authenticate with Context7 when prompted.
Code Simplifier
Anthropic verified
Agent that simplifies and refines code for clarity, consistency, and maintainability while preserving functionality.
Playwright
Anthropic verified
Browser automation and end-to-end testing MCP server by Microsoft. Enables Claude to interact with web pages, take screenshots, fill forms, click elements, and perform automated browser testing workflows.
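
The Context7 entry describes a hosted server that needs no local Node.js or npx. As a rough sketch of what that means for a client, the snippet below builds a config entry containing only a URL, with no command to launch. The URL comes from the listing; the mcpServers, type, and url keys, the server name context7, and the helper remote_server_config are assumptions, so check your client's documentation for its actual schema.

```python
import json
from urllib.parse import urlparse


def remote_server_config(name, url):
    """Hypothetical helper: describe a remote MCP server by its URL alone."""
    if urlparse(url).scheme != "https":
        raise ValueError("expected an https URL for a hosted server")
    # Assumption: the client reads these key names; the listing does not define them.
    return {"mcpServers": {name: {"type": "http", "url": url}}}


# The URL is from the listing; the name "context7" is an assumed label.
config = remote_server_config("context7", "https://mcp.context7.com/mcp")
print(json.dumps(config, indent=2))
```

No credentials appear in the entry because, per the listing, authentication happens when the user is prompted.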