Orbit by Postman API and MCP Server

Discover APIs using Postman Orbit, an agent-friendly search API built for AI-powered app design.

  • Developer tier: Verified (verified plugins come from developers whose identity Anthropic has verified)
  • Categories: Engineering, APIs

What’s included

  • Orbit: Connects to mcp.buildwithorbit.ai

  • discover: Discover APIs using Orbit's agent-friendly search. Returns endpoints with evaluateGuide fields showing what each API can and can't do, and can generate an integration task brief for the ones you pick.…

Other plugins

Atlassian

Auto-connect

Search, read and update Jira, Confluence, Bitbucket, Loom and other Atlassian apps with your existing Atlassian permissions.

Superpowers

Core skills library for Claude Code: TDD, debugging, collaboration patterns, and proven techniques

Supabase

Auto-connect

Manage databases, authentication, and storage

Vercel

Auto-connect

Analyze, debug, and manage projects and deployments

Linear

Auto-connect

Manage issues, projects & team workflows in Linear

Context7

Up-to-date docs for LLMs and AI code editors
