Order Management for Etsy

Manage Etsy orders in chat: see what to ship first, make a packing list, check personalization before you make the item, add tracking numbers, and answer "Where is my order?" questions from buyers. You approve every tracking number before it is sent.

What’s included

  • Makebox: Connects to mcp.makebox.ai

  • add-tracking: Add tracking numbers to Etsy orders or mark them as shipped, after the seller checks each match. Use when a seller pastes tracking numbers, has a carrier export, or asks to complete or close orders.
  • check-personalization: Check the personalization text in open Etsy orders before making the items, and find what is missing, unclear or too long. Use when a seller engraves, prints or embroiders names, or asks which buyers…
  • month-summary: Summarize a month of Etsy orders: number of orders, items, order value, top products, options and countries. Use when a seller wants an order report, asks what sold best, or compares two months.
  • orders-to-ship: Show open Etsy orders that still need to be shipped, most urgent first, with ship-by dates and personalization. Use when a seller asks what to ship today, or which orders are late, open, pending or u…
  • packing-list: Make a packing list or a production list from Etsy orders, grouped by order or by product, with options, quantities and exact personalization. Use when a seller wants a pick list, packing slip text, b…
  • where-is-my-order: Use the real order status to answer an Etsy buyer who asks where their order is, when it ships or whether it is lost. Use when a seller gets a delivery question or wants a reply about a late parcel.

Small Business

Pre-built workflows to help you run and grow your small business. Supports most of the tools you already use. You approve every step that touches money or customers. Install it, then ask Claude to help you get onboarded.

Atlassian (Auto-connect)

Search, read and update Jira, Confluence, Bitbucket, Loom and other Atlassian apps with your existing Atlassian permissions.

Shopify

Build, manage, and analyze your Shopify store.

HubSpot (Auto-connect)

Bring CRM context to every answer, insight, and action.

Linear (Auto-connect)

Manage issues, projects, and team workflows in Linear.

Asana (Auto-connect)

Connect to Asana to coordinate tasks, projects, and goals.
