Ordinal

Create, schedule, and measure LinkedIn content for B2B teams

Ordinal is a LinkedIn-first social media platform for B2B teams. This connector lets Claude work inside your Ordinal workspace, so you can take an idea to a published post, then review its results, without leaving the conversation.

What you can do:

- Draft and schedule posts for LinkedIn, X, Instagram, TikTok, and YouTube Shorts, with images and video uploaded from a URL or your computer

- Capture ideas, search your content calendar, organize posts with labels, and review a post's version history

- Request and track approvals, and leave comments for your team

- Set up team engagement: schedule likes, comments, and reposts from teammates' profiles to go out when a post goes live

- Boost posts to Slack and track Amplify links to see who engaged

- Pull analytics: post performance, follower growth, and LinkedIn account trends

- Triage LinkedIn comments and @mentions, and reply or react from connected accounts

Claude signs in through your Ordinal account and acts only on workspaces you already have access to. LinkedIn comment and mention monitoring is available only on workspaces where it's enabled.

Tools

  • ordinal_create_idea
  • ordinal_create_post
  • ordinal_create_upload
  • ordinal_get_analytics
  • ordinal_get_linkedin_mention
  • ordinal_get_linkedin_profile
  • ordinal_get_post_version_content
  • ordinal_get_upload
  • ordinal_get_workspace_context
  • ordinal_list_amplify_engagers
  • ordinal_list_amplify_links
  • ordinal_list_approvals
  • ordinal_list_engagements
  • ordinal_list_linkedin_monitoring_comments
  • ordinal_list_linkedin_monitoring_mentions
  • ordinal_list_linkedin_monitoring_posts
  • ordinal_list_post_versions
  • ordinal_list_slack_boosts
  • ordinal_list_subscribers
  • ordinal_manage_approvals
  • ordinal_manage_comments
  • ordinal_manage_engagements
  • ordinal_manage_idea
  • ordinal_manage_labels

Only use plugins from developers you trust. Anthropic does not control which tools developers make available and cannot verify that they will work as intended or that they won’t change.
