O’Reilly

Discover O’Reilly’s expert learning content

Connect Claude to O’Reilly’s extensive catalog of high-quality resources for building technical and professional skills. Tell Claude what you’re looking for, and you’ll get top recommendations for O’Reilly books, video courses, upcoming live events, curated learning plans, and more.

Tools

  • search_oreilly_content

Only use plugins from developers you trust. Anthropic does not control which tools developers make available and cannot verify that they will work as intended or that they won’t change.

Google Calendar

Manage your schedule and coordinate meetings effortlessly

By Google

Microsoft 365

Access SharePoint, OneDrive, Outlook, and Teams directly in Claude

By Anthropic

Spotify

Music and podcast recommendations, just for you

By Spotify

Wispr Flow

Your meetings, notes, and tasks from Wispr Flow, now available as native context for Claude

By Wispr Flow

PGA – Play Golf

Find a golf coach

By PGA of America

Calendly

Manage scheduling and access meeting recaps

By Calendly
