Origin

See what AI agents are doing across your endpoint fleet

See what AI agents are doing across your fleet without leaving Claude. Origin Analytics connects Claude to your live endpoint telemetry through a typed analytics graph that spans endpoints, identities, sessions, prompts, and files. Ask in plain English which agents are running, who's using them, which prompts are being issued, and which files the agents are touching. Investigate suspicious sessions, audit AI usage for compliance, hunt for shadow AI (AI tools in use without approval), or build adoption reports. Every answer comes from your live telemetry, never from inference or stale data.
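
To picture how a typed graph can answer a question like "which unapproved agents are running, and what files did they touch?", here is a minimal sketch over toy data. It is not Origin's schema or query engine: the classes, field names, the allowlist approach to spotting shadow AI, the link from prompts to files, and all sample values are hypothetical.

```python
from dataclasses import dataclass


# Assumption: every class, field, and value below is hypothetical.
@dataclass(frozen=True)
class Session:
    id: str
    endpoint: str  # device the session ran on
    identity: str  # user behind the session
    agent: str     # AI agent that was running


@dataclass(frozen=True)
class Prompt:
    id: str
    session_id: str  # edge: prompt -> session


@dataclass(frozen=True)
class FileTouch:
    prompt_id: str  # edge: file access -> prompt (assumed relationship)
    path: str


def unapproved_activity(sessions, prompts, touches, approved):
    """Return (endpoint, identity, agent, files) for each unapproved session."""
    # Keep only sessions whose agent is missing from the allowlist.
    flagged = {s.id: s for s in sessions if s.agent not in approved}
    # Map each prompt in a flagged session back to its session id.
    owner = {p.id: p.session_id for p in prompts if p.session_id in flagged}
    # Collect the files reached through those prompts.
    files = {sid: set() for sid in flagged}
    for touch in touches:
        sid = owner.get(touch.prompt_id)
        if sid is not None:
            files[sid].add(touch.path)
    return [
        (s.endpoint, s.identity, s.agent, sorted(files[sid]))
        for sid, s in sorted(flagged.items())
    ]


# Toy data for illustration only.
sessions = [
    Session("s1", "laptop-1", "alice", "approved-agent"),
    Session("s2", "laptop-2", "bob", "unknown-agent"),
]
prompts = [Prompt("p1", "s1"), Prompt("p2", "s2")]
touches = [FileTouch("p1", "notes.txt"), FileTouch("p2", "payroll.csv")]

report = unapproved_activity(sessions, prompts, touches, {"approved-agent"})
print(report)  # [('laptop-2', 'bob', 'unknown-agent', ['payroll.csv'])]
```

Because each record points to its parent by id, one traversal ties a file access back to the prompt, session, user, and device involved.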

Tools

  • analytics_describe_schema
  • analytics_query

Only use plugins from developers you trust. Anthropic does not control which tools developers make available and cannot verify that they will work as intended or that they won’t change.

Other plugins

Supabase

Auto-connect

Manage databases, authentication, and storage

By Supabase

ElevenLabs

Manage your ElevenAgents voice agents from chat

By ElevenLabs

Vercel

Auto-connect

Analyze, debug, and manage projects and deployments

By Vercel

monday.com

Auto-connect

Project management and CRM on monday.com, covering projects, tasks, portfolios, boards, workflows, milestones, dependencies, forms, dashboards, cross-project portfolio status, and critical paths

By monday.com

Datadog

Auto-connect

Debug and resolve issues using Datadog telemetry

By Datadog

Sentry

Search, query, and debug errors intelligently

By Sentry.io
