Orion by Gravity

Get insights from your autonomous AI analyst

Orion works 24/7, analyzing trends, uncovering opportunities, and teeing up your next move before you even log in. Your own data tells only half the story, so Orion connects your business metrics with external data sources.

Tools

  • list_projects
  • list_conversations
  • get_conversation_history
  • list_artifacts
  • get_artifact
  • search_wiki
  • list_users
  • list_metrics
  • get_metric
  • get_metric_results
  • get_metric_insights
  • list_workflows
  • get_workflow
  • get_workflow_results
  • list_recommendations
  • get_company
  • ask_orion
  • create_conversation
  • execute_metric
  • run_workflow
  • delete_artifact

Only use plugins from developers you trust. Anthropic does not control which tools developers make available and cannot verify that they will work as intended or that they won’t change.

Other plugins

Google Cloud BigQuery

BigQuery: Advanced analytical insights for agents

By Google

Notion

Auto-connect

Connect your Notion workspace to search, update, and power workflows across tools

By Notion

Supabase

Auto-connect

Manage databases, authentication, and storage

By Supabase

Airtable

Bring your structured data to Claude

By Airtable

Cloudflare

Build websites and applications, and manage your Cloudflare account

By Cloudflare

Lovable

Auto-connect

Build, iterate, inspect, and deploy Lovable apps

By Lovable
