Orion

Bring Orion Connect portfolio data and Redtail CRM together in Claude to prep for client meetings, capture follow-ups, prioritize your pipeline, and turn reports into talking points.

The Orion plugin connects Claude to Orion Connect, our portfolio accounting solution, and Redtail, our CRM, so that advisors can move from question to answer without leaving the conversation.

Instead of pulling reports, cross-referencing systems, and reconstructing context before every client touchpoint, advisors and their teams can simply ask Claude.

Prepare for meetings and client interactions. Ask for a client update and get performance, holdings, recent activity, and relationship history pulled together into a meeting agenda with proposed talking points, grounded in the same data your firm already trusts.

Capture follow-ups. Turn meeting notes into a clean summary with clearly identified action items, owners, and next steps, so nothing is lost between the conversation and the CRM.
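
As a rough picture of what such a summary could contain, here is a minimal sketch that formats a recap and its action items as plain text. The ActionItem class, its field names, and render_summary are hypothetical names used only for illustration; they are not the plugin's output format or a Redtail schema.

```python
from dataclasses import dataclass


@dataclass(frozen=True)
class ActionItem:
    """Hypothetical shape of one follow-up (assumed, not a Redtail schema)."""

    task: str
    owner: str
    next_step: str


def render_summary(recap: str, items: list[ActionItem]) -> str:
    """Hypothetical helper: join a recap and its action items into one text note."""
    lines = [recap, "", "Action items:"]
    for item in items:
        # Flag a missing owner explicitly instead of leaving the field blank.
        owner = item.owner or "UNASSIGNED"
        lines.append(f"- {item.task} (owner: {owner}; next: {item.next_step})")
    return "\n".join(lines)


# Made-up meeting content, for illustration only.
note = render_summary(
    "Reviewed allocation and beneficiary designations.",
    [
        ActionItem("Update beneficiary form", "Operations", "send form to client"),
        ActionItem("Model rebalancing options", "", "assign an owner"),
    ],
)
print(note)
```

Marking unowned items instead of omitting them makes gaps visible before the note is saved to the CRM.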

Understand business opportunities. Get a read on your pipeline: where opportunities stand, what's stalled, and what's close, plus a prioritized list of prospects and clients worth reaching out to next.
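
One simple way to make "stalled" and "close" concrete is a pair of date thresholds followed by a sort, as in the sketch below. The Opportunity fields, the 30-day and 14-day cutoffs, the ranking order, and all function names are assumptions for illustration; they are not how the plugin or Redtail is documented to rank a pipeline.

```python
from dataclasses import dataclass
from datetime import date

STALLED_AFTER_DAYS = 30  # assumed cutoff: no activity for more than 30 days
CLOSE_WITHIN_DAYS = 14  # assumed cutoff: expected to close in the next 14 days


@dataclass(frozen=True)
class Opportunity:
    """Hypothetical record; field names are assumed, not Redtail's."""

    name: str
    amount: float
    last_activity: date
    expected_close: date


def status(opp: Opportunity, today: date) -> str:
    """Label an opportunity; 'stalled' is checked first, so it wins over 'close'."""
    if (today - opp.last_activity).days > STALLED_AFTER_DAYS:
        return "stalled"
    if 0 <= (opp.expected_close - today).days <= CLOSE_WITHIN_DAYS:
        return "close"
    return "active"


def outreach_order(opps: list[Opportunity], today: date) -> list[Opportunity]:
    """Sort by status (assumed order: close, stalled, active), then largest amount."""
    rank = {"close": 0, "stalled": 1, "active": 2}
    return sorted(opps, key=lambda o: (rank[status(o, today)], -o.amount))


# Made-up records, for illustration only.
today = date(2025, 6, 1)
pipeline = [
    Opportunity("A", 250_000, date(2025, 5, 25), date(2025, 9, 1)),
    Opportunity("B", 100_000, date(2025, 3, 1), date(2025, 8, 1)),
    Opportunity("C", 50_000, date(2025, 5, 28), date(2025, 6, 10)),
]
print([o.name for o in outreach_order(pipeline, today)])  # ['C', 'B', 'A']
```

A firm would likely tune the cutoffs to its own sales cycle, or weight by stage rather than by amount.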

Review a report. Point Claude at a report and get the notable activity called out, with talking points ready for your next client or team conversation.

Built for advisors, advisory teams, and operations staff who want to spend less time assembling information and more time advising. The plugin respects your existing Orion and Redtail permissions.

Tools

  • orion_connect_generate_report_rb3
  • orion_connect_get_current_value
  • orion_connect_get_household_address
  • orion_connect_get_report_parameters
  • orion_connect_list_household_accounts
  • orion_connect_list_reports
  • orion_connect_lookup_account_owner
  • orion_connect_search_accounts
  • orion_connect_search_households
  • redtail_add_activity
  • redtail_add_opportunity
  • redtail_create_note
  • redtail_get_activity
  • redtail_get_contact
  • redtail_list_activity_reference_data
  • redtail_list_opportunity_reference_data
  • redtail_search_activities
  • redtail_search_contacts
  • redtail_search_opportunities

Only use plugins from developers you trust. Anthropic does not control which tools developers make available and cannot verify that they will work as intended or that they won’t change.
