Orla

Your books, open to Claude: accounts and balances, transactions, budgets, net worth, who owes whom. It records and sorts. It cannot move money.

Orla keeps the books for people and small businesses whose money lives in more than one place: banks, cards, cash, crypto wallets and exchanges, invoices out and bills in.

This connector opens those books for reading and light bookkeeping, and nothing else.

It reads what you can read: accounts and balances across every rail; transactions with dates and payees; your categories; budgets and what has been spent against them; what the space is worth right now; shared expenses and who owes whom; the queue of payments waiting for a human signature; and, for business spaces with counterparty monitoring, open fraud findings on the people you pay.

It writes four things. It records a transaction; corrects a transaction's category, payee or note; sets a budget's limit; and records a shared expense. Every write takes an idempotency key, so a retried call cannot become a second transaction. A transaction's amount, date and account are never editable, by anyone: the amount is what actually moved.
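
A minimal sketch of those two rules, idempotent writes and locked fields, using an in-memory ledger. The class, method and field names are hypothetical, as is storing amounts in cents; this shows the pattern, not Orla's code or its tool signatures.

```python
from dataclasses import dataclass, replace


@dataclass(frozen=True)
class Transaction:
    # Hypothetical field names; amounts in integer cents are an assumption.
    id: int
    account: str
    date: str
    amount_cents: int
    category: str = ""
    payee: str = ""
    note: str = ""


# Only these fields may be corrected after booking.
EDITABLE = {"category", "payee", "note"}


class Ledger:
    """Hypothetical in-memory stand-in for the books."""

    def __init__(self):
        self.transactions = {}  # transaction id -> Transaction
        self._results = {}      # idempotency key -> result of the first call

    def book(self, key, account, date, amount_cents):
        # A retry with the same key returns the first result and writes nothing.
        if key in self._results:
            return self._results[key]
        tx = Transaction(len(self.transactions) + 1, account, date, amount_cents)
        self.transactions[tx.id] = tx
        self._results[key] = tx
        return tx

    def amend(self, key, tx_id, **changes):
        if key in self._results:
            return self._results[key]
        # Amount, date and account are rejected before anything changes.
        locked = set(changes) - EDITABLE
        if locked:
            raise ValueError(f"not editable: {sorted(locked)}")
        tx = replace(self.transactions[tx_id], **changes)
        self.transactions[tx_id] = tx
        self._results[key] = tx
        return tx


ledger = Ledger()
first = ledger.book("key-1", "checking", "2024-03-01", -1250)
retry = ledger.book("key-1", "checking", "2024-03-01", -1250)
print(len(ledger.transactions))  # 1
```

The caller picks one key per intended write and reuses it on every retry, so a timeout followed by a resend still books once.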

It cannot move money. Payments, transfers, card details and fraud verdicts are not offered at this address at all, so there is no such tool to call and nothing to refuse. Orla has those tools behind a separate door, with a human signature in front of them.
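
One way to picture "not offered" as opposed to "refused" is a tool registry that simply has no entry for moving money. In this sketch the two registered names come from the tool list on this page; the handlers, their return values, call_tool and send_payment are all hypothetical.

```python
# Tool names are from the listing; handlers and return values are placeholders.
BOOKKEEPING_TOOLS = {
    "orla_whoami": lambda: "demo-user",
    "orla_list_accounts": lambda: ["checking", "cash"],
}


def call_tool(registry, name):
    """Hypothetical dispatcher: run a tool only if it is registered."""
    handler = registry.get(name)
    if handler is None:
        # No permission check is involved: the tool does not exist here.
        raise LookupError(f"unknown tool: {name}")
    return handler()


print(call_tool(BOOKKEEPING_TOOLS, "orla_list_accounts"))  # ['checking', 'cash']
# "send_payment" is a made-up name for a money-moving tool.
print("send_payment" in BOOKKEEPING_TOOLS)  # False
```

With no handler registered, there is no permission rule to misconfigure and nothing for an agent to argue its way past.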

Payment details are masked by default. Card numbers, IBANs and wallet addresses come back as a short tail like 4417, both in their own fields and inside free text, because everything an agent reads is passed to a model somebody else runs. The owner can turn on full detail for a single grant, and the screen where they do so says exactly what that means.
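
A rough sketch of masking that covers both fields and free text. The regular expressions, the four-character tail and the function names are assumptions for illustration: the patterns catch only 13 to 19 digit card numbers, IBANs written without spaces and 0x-style wallet addresses, and Orla's own rules may differ.

```python
import re

# Assumed, simplified patterns; real detection would need more formats.
WALLET = re.compile(r"\b0x[0-9a-fA-F]{40}\b")
IBAN = re.compile(r"\b[A-Z]{2}\d{2}[A-Z0-9]{11,30}\b")
CARD = re.compile(r"\b(?:\d[ -]?){12,18}\d\b")


def _tail(match):
    # Drop separators, then keep the last four characters.
    return re.sub(r"[ -]", "", match.group())[-4:]


def mask_text(text):
    for pattern in (WALLET, IBAN, CARD):
        text = pattern.sub(_tail, text)
    return text


def mask_record(record, full_detail=False):
    # full_detail is a hypothetical stand-in for the owner's per-grant switch.
    if full_detail:
        return dict(record)
    # Every string value is masked, not only the dedicated fields.
    return {
        key: mask_text(value) if isinstance(value, str) else value
        for key, value in record.items()
    }


record = {"card": "4000 0000 0000 4417", "note": "paid with 4000-0000-0000-4417"}
print(mask_record(record))  # {'card': '4417', 'note': 'paid with 4417'}
```

Running the same masking over notes matters because a full number typed into free text would otherwise pass straight through.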

You choose the reach. On the consent screen you tick which spaces the connection may see, and the screen shows the two hosts that were actually verified: where the request came from and where your browser will be sent. A connection takes no agent seat in your plan and can be revoked at any moment from the Agents screen in Orla.
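
A small sketch of how such a connection might be modelled: a fixed set of ticked spaces plus a revocation flag checked on every read. The Grant class, its methods and the space names are hypothetical, not Orla's data model.

```python
from dataclasses import dataclass


@dataclass
class Grant:
    """Hypothetical record of what was ticked on the consent screen."""

    spaces: frozenset
    revoked: bool = False

    def can_read(self, space):
        # Both conditions are checked on each call, so revocation applies at once.
        return not self.revoked and space in self.spaces

    def revoke(self):
        self.revoked = True


# Space names are made up for the example.
grant = Grant(frozenset({"household"}))
print(grant.can_read("household"), grant.can_read("business"))  # True False
grant.revoke()
print(grant.can_read("household"))  # False
```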

Orla is at orla.finance. A free account is enough to connect.

Tools

  • orla_add_shared_expense
  • orla_amend_transaction
  • orla_book_transaction
  • orla_list_accounts
  • orla_list_budgets
  • orla_list_categories
  • orla_list_payments
  • orla_list_shared_expenses
  • orla_list_transactions
  • orla_net_worth
  • orla_risk_alerts
  • orla_risk_case
  • orla_risk_check
  • orla_risk_counterparties
  • orla_risk_trace
  • orla_set_budget
  • orla_split_balances
  • orla_whoami

Only use plugins from developers you trust. Anthropic does not control which tools developers make available and cannot verify that they will work as intended or that they won’t change.
