Orla Finance AI Recipes

Finance recipes packaged as skills. Each one works on a file you attach or, with the Orla plugin connected, on your live books. No skill moves money or sends anything without your approval.

What’s included

  • orla-recipe-account-opening-pack: Checks a company's document pack for opening a business bank account or for a bank's periodic review. Goes through the bank's own list item by item, checks issue and expiry dates against the bank's lim…
  • orla-recipe-approval-matrix: Checks who in a company can start, send and approve payments, change payees' bank details, book transactions and manage the team. Walks the payment approval rules band by band for each proposer, and c…
  • orla-recipe-bank-eyes-check: Reads a business's own bank statement the way the bank's reviewers might, before they ask. Lists the payments a bank may ask about and, for each one, the document that explains it or 'not found'. Works…
  • orla-recipe-bank-request-reply: Answers a bank's or payment provider's request for information about business account activity (source of funds, purpose of a payment, a new beneficiary, supporting documents). Lists the bank's questio…
  • orla-recipe-bill-vs-contract: Checks supplier bills against what was agreed in the contract before they are paid: unit prices against the contract prices and any price review clause, extra charges, the arithmetic of lines, tax and…
  • orla-recipe-bills-due: Shows the bills due this week and what can wait: which supplier bills to pay now given the cash on hand and a minimum balance you set, which can wait and what waiting costs according to the data, plus…
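
To make the orla-recipe-bills-due idea concrete, here is a minimal sketch of one way to split bills into "pay now" and "can wait" against cash on hand and a minimum balance. It is not the skill's actual logic. The Bill fields, the split_bills function, the rule of paying the costliest-to-delay bills first, and all suppliers, dates and amounts are hypothetical. It only produces a proposal and moves no money.

```python
from dataclasses import dataclass
from datetime import date
from decimal import Decimal


@dataclass(frozen=True)
class Bill:
    # Hypothetical fields, for illustration only.
    supplier: str
    amount: Decimal
    due: date
    cost_of_waiting: Decimal  # e.g. a late fee if paid after the due date


def split_bills(bills, cash, min_balance, week_end):
    """Hypothetical helper: propose (pay_now, can_wait, waiting_cost)."""
    available = cash - min_balance  # never dip below the minimum balance
    pay_now, can_wait = [], []
    waiting_cost = Decimal("0")
    # Assumption: greedy order, bills that cost most to delay come first.
    for bill in sorted(bills, key=lambda b: b.cost_of_waiting, reverse=True):
        if bill.due > week_end:
            can_wait.append(bill)  # not due this week, so no cost is counted
        elif bill.amount <= available:
            pay_now.append(bill)
            available -= bill.amount
        else:
            can_wait.append(bill)  # due this week but does not fit the cash
            waiting_cost += bill.cost_of_waiting
    return pay_now, can_wait, waiting_cost


# Made-up sample data.
bills = [
    Bill("A", Decimal("2500"), date(2025, 5, 6), Decimal("50")),
    Bill("B", Decimal("2000"), date(2025, 5, 7), Decimal("20")),
    Bill("C", Decimal("1200"), date(2025, 5, 8), Decimal("0")),
    Bill("D", Decimal("300"), date(2025, 5, 20), Decimal("0")),
]
pay_now, can_wait, waiting_cost = split_bills(
    bills, Decimal("5000"), Decimal("1000"), date(2025, 5, 9)
)
print([b.supplier for b in pay_now])   # ['A', 'C']
print([b.supplier for b in can_wait])  # ['B', 'D']
print(waiting_cost)                    # 20
```

The greedy order is easy to explain to whoever approves the payments, but it does not always minimize the total cost of waiting. Decimal is used rather than float so the amounts stay exact.
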

Other plugins

Small Business

Pre-built small business workflows to help you run and grow your business. Supports most of the tools you already use. You approve every step that touches money or customers. Install it, then ask Claude to help you get onboarded.

Notion

Connect your Notion workspace to search, update, and power workflows across tools

Stripe

Payment processing and financial infrastructure tools

[Retiring] Intuit QuickBooks

Retiring January 2027. Send QuickBooks invoices, estimates, and payment links; get reports, bills, customers, leads, payroll, benchmarks, and loans. Move to Intuit QuickBooks to keep working in Claude.

Google Drive

Search, read, and upload files instantly

Microsoft 365

Access SharePoint, OneDrive, Outlook, and Teams directly in Claude
