Orshot

Make videos, social posts, carousels, ads, and PDFs from Orshot templates, then publish or schedule them. Works with the Orshot connector (https://mcp.orshot.com/mcp): add the connector and sign in so the skills can design, render, and post.
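
Adding the connector usually comes down to one entry in the client's MCP configuration. Here is a minimal sketch, assuming the client reads a JSON file with an "mcpServers" map whose remote entries have "type" and "url" keys. Only the URL comes from this listing; the key layout, the server name "orshot", and the helper with_remote_server are assumptions, so check your client's documentation.

```python
import json


def with_remote_server(config, name, url):
    """Hypothetical helper: return a copy of config with one remote MCP server added."""
    # Copy the server map so the caller's config is left unchanged.
    servers = dict(config.get("mcpServers", {}))
    # Assumption: remote servers are declared with "type": "http" and a "url".
    servers[name] = {"type": "http", "url": url}
    return {**config, "mcpServers": servers}


# "orshot" is an assumed local name; the URL is the connector address.
config = with_remote_server({}, "orshot", "https://mcp.orshot.com/mcp")
print(json.dumps(config, indent=2))
```

The entry holds no credentials, since signing in is a separate step after the connector is added.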

Other plugins

Frontend Design

Frontend design skill for UI/UX implementation.

Superpowers

Core skills library for Claude Code: test-driven development (TDD), debugging, collaboration patterns, and proven techniques.

Code Review

Automated code review for pull requests, using multiple specialized agents and confidence-based scoring.
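
Confidence-based scoring is sketched here: each finding is scored on a 0 to 100 scale, and only high-confidence findings (default threshold: 80) are posted as comments. This is an illustration, not the plugin's implementation. The Finding fields, the helper select_findings, and the sample data are all hypothetical.

```python
from dataclasses import dataclass


@dataclass(frozen=True)
class Finding:
    """Hypothetical shape of one issue reported by a review agent."""
    agent: str
    file: str
    line: int
    confidence: int  # scale: 0 to 100


def select_findings(findings, threshold=80):
    """Hypothetical filter; 80 is the plugin's default threshold."""
    # Drop low-confidence findings and list the strongest first.
    kept = [f for f in findings if f.confidence >= threshold]
    return sorted(kept, key=lambda f: f.confidence, reverse=True)


# Made-up sample input.
sample = [
    Finding("bugs", "app.py", 10, 85),
    Finding("style", "app.py", 10, 60),
    Finding("style", "app.py", 22, 40),
    Finding("security", "db.py", 5, 95),
]
reported = select_findings(sample)
```

A higher threshold trades missed issues for fewer false positives in the review.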

Context7

Upstash Context7 MCP server for up-to-date documentation lookup. Connects to Context7's hosted remote MCP server (https://mcp.context7.com/mcp) to pull version-specific documentation and code examples directly from source repositories into your LLM context. No local Node.js or npx is required. Authenticate with Context7 when prompted.
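
No local runtime is needed because a hosted MCP server is reached with JSON-RPC messages over HTTP. This minimal sketch builds, but does not send, the opening initialize request, assuming the server uses MCP's Streamable HTTP transport. The URL comes from this listing; the client name and the helper build_initialize are assumptions, and authentication is left out.

```python
import json
import urllib.request


def build_initialize(url, client_name):
    """Hypothetical helper: build the first request of an MCP session."""
    message = {
        "jsonrpc": "2.0",
        "id": 1,
        "method": "initialize",
        "params": {
            "protocolVersion": "2025-06-18",
            "capabilities": {},
            "clientInfo": {"name": client_name, "version": "0.1.0"},
        },
    }
    return urllib.request.Request(
        url,
        data=json.dumps(message).encode("utf-8"),
        headers={
            "Content-Type": "application/json",
            # The reply may be plain JSON or a server-sent event stream.
            "Accept": "application/json, text/event-stream",
        },
        method="POST",
    )


# "demo-client" is a placeholder name.
request = build_initialize("https://mcp.context7.com/mcp", "demo-client")
```

In practice the MCP client performs this handshake, and the authentication prompt, on your behalf.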

Code Simplifier

Agent that simplifies and refines code for clarity, consistency, and maintainability while preserving functionality.

Playwright

Browser automation and end-to-end testing MCP server by Microsoft. Enables Claude to interact with web pages, take screenshots, fill forms, click elements, and perform automated browser testing workflows.
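
Each browser action reaches the server as an MCP tools/call message, so a workflow is a sequence of such calls. This minimal sketch builds the messages for opening a page and taking a screenshot. The tool names, their arguments, the target URL, and the helper tool_calls are assumptions; a tools/list request returns the names the server actually exposes.

```python
import json


def tool_calls(steps):
    """Hypothetical helper: turn (tool, arguments) pairs into JSON-RPC requests."""
    return [
        {
            "jsonrpc": "2.0",
            "id": request_id,  # a distinct id matches each response to its request
            "method": "tools/call",
            "params": {"name": name, "arguments": arguments},
        }
        for request_id, (name, arguments) in enumerate(steps, start=1)
    ]


# Assumption: tool names and arguments; confirm them with tools/list.
messages = tool_calls([
    ("browser_navigate", {"url": "https://example.com"}),
    ("browser_take_screenshot", {}),
])
for message in messages:
    print(json.dumps(message))
```

Order matters here: the screenshot only makes sense once the navigation call has returned.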