Orshot

Automatically generate marketing videos, PDFs and images from templates, post them to social platforms, and track and grow engagement

Orshot is an API for automated image, PDF and video generation from templates. Design a template once in the Orshot studio (or via Claude), then render on-brand images, PDFs and videos from it with new data.
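
To picture the "design once, render with new data" idea, here is a minimal local sketch. It does not call Orshot: the SVG layout, the `title` and `background` slots and the `render` helper are all hypothetical stand-ins for a studio template and the rendering service.

```python
from html import escape
from string import Template

# Hypothetical stand-in for a studio template: a fixed layout with named slots.
CARD = Template(
    '<svg xmlns="http://www.w3.org/2000/svg" width="1200" height="630">'
    '<rect width="100%" height="100%" fill="$background"/>'
    '<text x="60" y="320" font-size="64">$title</text>'
    "</svg>"
)


def render(template: Template, data: dict) -> str:
    """Fill every slot in the template; raises KeyError if a slot has no data."""
    # Escape values so characters like & or < cannot break the markup.
    safe = {key: escape(str(value)) for key, value in data.items()}
    return template.substitute(safe)


# One design, two sets of data.
launch = render(CARD, {"title": "Launch day", "background": "#fde68a"})
report = render(CARD, {"title": "R&D report", "background": "#bfdbfe"})
```

The layout stays fixed and only the data changes, which is what keeps each output on brand.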

With the Orshot connector, Claude works across your whole template workflow:

- Create and refine studio templates from a brief, with interactive inline previews

- Render any template with your data: Open Graph (OG) images, ad creatives, certificates, invoices, carousels and reels

- Render full video with per-element animations, transitions and soundtracks from your brand kit, and check free motion previews before you spend a render

- Start instantly with ready-made utility templates that need no design work: tweet screenshots, website captures, bar and comparison charts, app store screenshots, phone mockups, background removal and more

- Resize one design to every social format in a single call with Smart Resize

- Batch render personalized variations, like certificates for a list of names

- Pull free stock photos and video straight into your designs

- Keep everything on brand with your brand kit: colors, fonts, images, videos and audio

- Organize templates in folders, share them with your team, and switch between client workspaces

- Mint signed dynamic URLs for OG images and embeds

- Draft, schedule and publish social posts, find your best time to post from your own engagement data, and retrieve reach and engagement analytics

- Build and run automation workflows that keep producing content on a schedule
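
If signed dynamic URLs are new to you, the sketch below shows one common way the idea works: an HMAC-SHA256 signature over the query string. This is a generic illustration, not Orshot's signing scheme, which is not described here; the secret, the base URL, the `sig` parameter and both helper functions are assumptions.

```python
import hashlib
import hmac
from urllib.parse import parse_qsl, urlencode, urlsplit

# Assumptions: placeholder secret and endpoint, not real Orshot values.
SECRET = b"replace-with-a-server-side-secret"
BASE_URL = "https://example.com/render"


def _signature(params: dict) -> str:
    # Sort the parameters so their order in the URL does not affect the signature.
    canonical = urlencode(sorted(params.items()))
    return hmac.new(SECRET, canonical.encode(), hashlib.sha256).hexdigest()


def sign_url(params: dict) -> str:
    """Hypothetical helper: append a signature covering every parameter."""
    query = urlencode({**params, "sig": _signature(params)})
    return f"{BASE_URL}?{query}"


def verify_url(url: str) -> bool:
    """Hypothetical helper: recompute the signature and compare in constant time."""
    params = dict(parse_qsl(urlsplit(url).query, keep_blank_values=True))
    received = params.pop("sig", "")
    return hmac.compare_digest(received.encode(), _signature(params).encode())


url = sign_url({"template": "og-card", "title": "Launch day"})
```

Under this scheme the URL can be published in a page, but anyone who edits a parameter without the secret gets a URL that fails verification.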

Rendering is deterministic: the same template and the same data produce the same output every time. Every action happens in your own Orshot workspace, isolated to your account via OAuth.
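
One practical consequence of determinism is that a result can be reused instead of rendered again. A minimal sketch, assuming a client-side cache keyed on the template and data; `render_key`, `batch_render`, `fake_render` and the template ID are hypothetical and not part of Orshot's API.

```python
import hashlib
import json
from typing import Callable


def render_key(template_id: str, data: dict) -> str:
    # sort_keys makes the key independent of dictionary order.
    payload = json.dumps({"template": template_id, "data": data}, sort_keys=True)
    return hashlib.sha256(payload.encode()).hexdigest()


def batch_render(
    template_id: str,
    rows: list,
    render: Callable[[str, dict], str],
    cache: dict,
) -> list:
    """Hypothetical helper: render each row, skipping inputs already seen."""
    outputs = []
    for row in rows:
        key = render_key(template_id, row)
        if key not in cache:
            cache[key] = render(template_id, row)
        outputs.append(cache[key])
    return outputs


calls = []


def fake_render(template_id: str, data: dict) -> str:
    # Stand-in for a real render call; records each invocation.
    calls.append(data)
    return f"{template_id}:{data['name']}"


rows = [{"name": "Ada"}, {"name": "Grace"}, {"name": "Ada"}]
results = batch_render("certificate-v1", rows, fake_render, cache={})
```

The repeated "Ada" row is served from the cache. Editing a template changes its output, so a cache key like this should include a template version.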

Getting started takes a minute: connect, authorize with your Orshot account (100 free credits every month, no credit card needed) and ask Claude to list your templates or render your first image.

Tools

  • orshot_add_brand_color
  • orshot_auth_status
  • orshot_batch_render
  • orshot_batch_render_template
  • orshot_configure_embed
  • orshot_confirm_image_upload
  • orshot_confirm_upload
  • orshot_create_dynamic_url
  • orshot_create_image_upload_url
  • orshot_create_template_design
  • orshot_create_template_folder
  • orshot_create_upload_url
  • orshot_create_workflow
  • orshot_delete_brand_audio
  • orshot_delete_brand_color
  • orshot_delete_brand_font
  • orshot_delete_brand_image
  • orshot_delete_brand_video
  • orshot_delete_dynamic_url
  • orshot_delete_template
  • orshot_delete_template_folder
  • orshot_delete_workflow
  • orshot_discard_social_post
  • orshot_duplicate_template
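
Claude picks and calls these tools for you, but it can help to see the rough shape of a call. A minimal sketch for the Model Context Protocol (MCP), where a client sends a JSON-RPC 2.0 `tools/call` request. The `build_tool_call` helper is hypothetical, and the tools' parameter schemas are not listed here.

```python
import json
from typing import Optional


def build_tool_call(request_id: int, name: str, arguments: Optional[dict] = None) -> str:
    """Hypothetical helper: serialize an MCP tools/call request as JSON."""
    message = {
        "jsonrpc": "2.0",
        "id": request_id,
        "method": "tools/call",
        "params": {"name": name, "arguments": arguments or {}},
    }
    return json.dumps(message)
```

In MCP, a client learns each tool's actual input schema from a `tools/list` request, so it does not have to guess the arguments.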

Only use plugins from developers you trust. Anthropic does not control which tools developers make available and cannot verify that they will work as intended or that they won’t change.
