ORTEX

Better data. Better decisions. ORTEX's proprietary stock and financial data inside Claude, led by short interest: how heavily a stock is shorted, what it costs to borrow, days to cover and shares left to borrow, plus the ORTEX short score. Also options data, stock scores and peers, fundamentals, prices, earnings and macro calendars, US Congress trades and ETF data. A bundled analyst skill shows Claude how to read short-selling signals together. Read-only: ORTEX never places trades or moves

  • Developer tier: Verified (verified plugins come from developers whose identity Anthropic has verified)
  • Made by: ORTEX
  • Categories: Finance, APIs, Finances

What’s included

  • Ortex: Connects to mcp.ortex.com

  • get-started: Introduce the ORTEX plugin. Use when the user has just added ORTEX, asks what ORTEX can do here, what data is available, or how to start using it.
  • ortex-short-analysis: Methodology for reading short interest, short-squeeze risk, cost-to-borrow and securities-lending signals using ORTEX data. Use whenever the user asks how heavily a stock is shorted, about short-squee…
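
To give a rough sense of the short-selling signals named above, here is a minimal sketch using common textbook definitions: short interest as a percentage of free float, days to cover as shares short divided by average daily volume, and a simple daily borrow fee. It is not ORTEX's methodology and calls no ORTEX API. The names ShortSnapshot, short_interest_pct, days_to_cover and daily_borrow_cost, the 360-day fee convention, and the sample figures are all assumptions for illustration.

```python
from dataclasses import dataclass


@dataclass(frozen=True)
class ShortSnapshot:
    """Hypothetical record; these fields are not ORTEX's schema."""
    shares_short: float
    free_float: float
    avg_daily_volume: float
    borrow_rate_pct: float  # annualized cost to borrow, in percent


def short_interest_pct(s: ShortSnapshot) -> float:
    """Shares sold short as a percentage of free float."""
    return 100 * s.shares_short / s.free_float


def days_to_cover(s: ShortSnapshot) -> float:
    """Days of average volume needed to buy back every shorted share."""
    return s.shares_short / s.avg_daily_volume


def daily_borrow_cost(s: ShortSnapshot, position_value: float) -> float:
    """Simple daily fee on a short position (assumes a 360-day year)."""
    return position_value * s.borrow_rate_pct / 100 / 360


# Made-up numbers, not real market data.
sample = ShortSnapshot(
    shares_short=12_000_000,
    free_float=80_000_000,
    avg_daily_volume=3_000_000,
    borrow_rate_pct=10,
)
print(f"{short_interest_pct(sample):.1f}% of float short")      # 15.0% of float short
print(f"{days_to_cover(sample):.1f} days to cover")             # 4.0 days to cover
print(f"{daily_borrow_cost(sample, 36_000):.2f} fee per day")   # 10.00 fee per day
```

Each figure covers a different angle: how crowded the short side is, how long it might take to unwind, and what it costs to stay short.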

Small Business

Pre-built small business workflows to help you run and grow your business. Supports a majority of the tools you already use. You approve every step that touches money or customers. Install and then ask Claude to help you get onboarded.

Stripe

Payment processing and financial infrastructure tools.

LSEG

Price bonds, analyze yield curves, evaluate FX carry trades, value options, and build macro dashboards using LSEG financial data and analytics.

FXMacroData

Official economic data, release calendars and actual release times, with source-linked charts, release replays and FX backtests.

Windsor.ai for Finance

Report on payments, subscriptions and accounting from Claude through Windsor.ai: QuickBooks, Xero, Stripe, PayPal, Chargebee and Braintree. Ask about revenue, refunds, fees, payouts, MRR and churn, unpaid and overdue invoices, and expenses by category. Create, import, update, recategorize, void and delete QuickBooks transactions, and create Stripe customers and subscriptions.

[Retiring] Intuit QuickBooks

Retiring January 2027. Send QuickBooks invoices, estimates, payment links; get reports, bills, customers, leads, payroll, benchmarks and loans. Move to Intuit QuickBooks to keep working in Claude.