Ory Agent Plugin

Ory plugin for Claude Code: scaffolding skills, a local Ory instance, and authentication, authorization, and audit for every tool call

What’s included

MCP server

  • Ory Claude MCP: Runs on your computer

Skills

  • ory-auth-setup: Set up a complete authentication system using Ory Network with Ory Elements as the UI layer. Use whenever the user wants to add login, registration, account recovery, email verification, account setti…
  • ory-build-agent: Build your own AI agent that authenticates the user, authorizes every tool call against Ory Permissions, and records structured activity by dropping `@ory/argus` directly into the Claude Agent SDK,…
  • ory-build-integration: Wire an Ory Network integration into your own application using the ory/integrates template patterns. Use when the user wants to add an Ory integration to their app: an Action webhook handler that fi…
  • ory-contribute-integration: Author a new Ory Network integration as a contribution to the public ory/integrates repository. Use when the user wants to contribute an integration back to Ory, add an entry to the Ory integrations r…
  • ory-e2b-sandbox: Scaffold an E2B (e2b.dev) sandbox template that boots with @ory/claude-code preinstalled, so every Claude/Codex/Gemini/OpenClaw/OpenCode session running inside the sandbox is gated by Ory auth and per…
  • ory-local-dev: Run a local Ory stack (Kratos identity, Keto permissions, Hydra OAuth2, gateway on :4000) for building and testing an authentication application without an Ory Network project. Use whenever the user w…
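
The pattern that ory-build-agent describes (authorize each tool call, then record the outcome) can be pictured with a minimal sketch. It assumes the user is already authenticated and swaps in an in-memory set of relation tuples for a real Ory Permissions check. It does not use `@ory/argus`; `GatedTools`, the `Tool` namespace, the `invoke` relation, and the sample tools and user are all hypothetical.

```python
from dataclasses import dataclass, field
from typing import Any, Callable

# Assumed shape: (namespace, object, relation, subject).
RelationTuple = tuple[str, str, str, str]


@dataclass
class GatedTools:
    """Hypothetical wrapper that checks and audits every tool call."""

    tuples: set[RelationTuple]
    tools: dict[str, Callable[..., Any]]
    audit_log: list[dict[str, str]] = field(default_factory=list)

    def is_allowed(self, subject: str, tool: str) -> bool:
        # Stand-in for a permission service: exact match on one tuple.
        # "Tool" and "invoke" are hypothetical names.
        return ("Tool", tool, "invoke", subject) in self.tuples

    def call(self, subject: str, tool: str, args: dict[str, Any]) -> Any:
        allowed = self.is_allowed(subject, tool)
        # Log before acting so denied attempts are recorded too.
        self.audit_log.append(
            {"subject": subject, "tool": tool, "decision": "allow" if allowed else "deny"}
        )
        if not allowed:
            raise PermissionError(f"{subject} may not invoke {tool}")
        return self.tools[tool](**args)


# Hypothetical setup: alice may call "add" but has no tuple for "wipe".
gate = GatedTools(
    tuples={("Tool", "add", "invoke", "alice")},
    tools={"add": lambda a, b: a + b, "wipe": lambda: "wiped"},
)

total = gate.call("alice", "add", {"a": 2, "b": 3})
print(total)  # 5

try:
    gate.call("alice", "wipe", {})
except PermissionError as err:
    print(err)  # alice may not invoke wipe
```

Denying by default means a newly added tool stays unreachable until someone grants a tuple for it.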

Commands

  • /local-down
  • /local-up
  • /temporal-up

Hooks

  • PermissionRequest: Runs when Claude asks for permission
  • PostToolUse: Runs after a tool call
  • PostToolUseFailure: Runs after a tool call fails
  • PreToolUse: Runs before a tool call
  • SessionEnd: Runs when a session ends
  • SessionStart: Runs when a session starts
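
The events above suggest where gating and auditing can happen: PreToolUse fires early enough to block a call, and every event can be logged. Here is a rough sketch of such a handler, not the plugin's own code. The JSON field names (`hook_event_name`, `session_id`, `tool_name`, `hookSpecificOutput`, `permissionDecision`) are assumed from the Claude Code hook format and should be checked against its reference. `handle`, `ALLOWED_TOOLS`, and the session ID are hypothetical, and the allowlist stands in for an Ory permission check.

```python
import json
from typing import Optional

# Hypothetical allowlist standing in for a real permission check.
ALLOWED_TOOLS = {"Read", "Grep"}
audit_log: list[dict[str, Optional[str]]] = []


def handle(raw_event: str) -> str:
    """Log one hook event; return a JSON denial, or "" to make no decision."""
    event = json.loads(raw_event)
    name = event["hook_event_name"]  # assumed field name
    tool = event.get("tool_name")  # assumed absent for session events
    audit_log.append({"session": event["session_id"], "event": name, "tool": tool})

    if name == "PreToolUse" and tool not in ALLOWED_TOOLS:
        # Assumed response shape for blocking a tool call.
        return json.dumps({
            "hookSpecificOutput": {
                "hookEventName": "PreToolUse",
                "permissionDecision": "deny",
                "permissionDecisionReason": f"{tool} is not permitted",
            }
        })
    return ""


# Hypothetical session: one allowed call, then one denied call.
events = [
    {"hook_event_name": "SessionStart", "session_id": "s1"},
    {"hook_event_name": "PreToolUse", "session_id": "s1", "tool_name": "Read"},
    {"hook_event_name": "PostToolUse", "session_id": "s1", "tool_name": "Read"},
    {"hook_event_name": "PreToolUse", "session_id": "s1", "tool_name": "Bash"},
    {"hook_event_name": "SessionEnd", "session_id": "s1"},
]
responses = [handle(json.dumps(event)) for event in events]
print([bool(response) for response in responses])  # [False, False, False, True, False]
```

A deployed hook would likely run as a separate process per event, reading the payload from standard input and writing its audit entries to durable storage rather than a list in memory.
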

Other plugins

Supabase

Auto-connect

Manage databases, authentication, and storage

Cloudflare

Build websites and applications, and manage your Cloudflare account

Superpowers

Core skills library for Claude Code: TDD, debugging, collaboration patterns, and proven techniques

Vercel

Auto-connect

Analyze, debug, and manage projects and deployments

Playwright

Browser automation and end-to-end testing MCP server by Microsoft. Enables Claude to interact with web pages, take screenshots, fill forms, click elements, and perform automated browser testing workflows.

Netlify

Create, deploy, manage, and secure websites on Netlify.
