Otter.ai

Unlock your meeting intelligence

Otter's MCP server connects Claude to Otter.ai's meeting intelligence platform, so users can search meeting transcripts, retrieve conversation records, and extract insights. Its tools find meetings by date, participant, or topic and return full transcripts, summaries, and action items. Teams can review past discussions and prepare for upcoming meetings without leaving Claude.

Tools

  • get_user_info
  • search
  • fetch

Only use plugins from developers you trust. Anthropic does not control which tools developers make available and cannot verify that they will work as intended or that they won’t change.

Notion

Auto-connect

Connect your Notion workspace to search, update, and power workflows across tools.

By Notion

Granola

Auto-connect

The AI notepad for meetings, now in Claude. Ask about your notes, transcripts, and meeting context.

By Granola

Zoom for Claude

Auto-connect

Search, recap, and act on your Zoom meetings.

By Zoom

Wispr Flow

Auto-connect

Your meetings, notes, and tasks from Wispr Flow, now native context for Claude.

By Wispr Flow

Fathom – Your Meeting Intelligence Layer

Your meeting notes, transcripts, and context, now part of every Claude conversation.

By Fathom

Plaud

Search and extract insights from your Plaud recordings.

By Plaud
