Otto Travel

Plan, book, and manage business travel

Book business flights, hotels, and rental cars right inside Claude. Otto searches, compares options, and completes the booking in the conversation, then handles changes when plans shift.

- **Plans changed?** Reschedule or rebook a flight, extend a hotel stay by a night, or cancel a booking, all by asking.

- **Loyalty numbers added automatically** to every reservation.

- **Remembers how you travel:** tell Otto your preferred seat, cabin, airline, or hotel brand once, and it saves that preference for future searches.

- **Trip details on demand:** flight times, hotel addresses, confirmation numbers.

**Try asking:**

- "Ask Otto to book me SFO to JFK Tuesday morning, aisle seat, under $600"

- "Otto, extend my Chicago hotel one more night"

- "Have Otto move my Thursday flight to Friday"

- "Otto, get me a midsize rental car at O'Hare Tuesday through Thursday"

**Tools:**

- `read_skill`
- `search_flights`
- `query_flights`
- `book_flight`
- `search_hotels`
- `get_hotel_rooms`
- `book_hotel`
- `get_bookings`
- `cancel_booking`
- `task_status`
- `read_preferences`
- `write_preference`
- `read_loyalty_programs`
- `write_loyalty_program`
- `search_cars`
- `book_car`
- `get_booking_detail`

Only use plugins from developers you trust. Anthropic does not control which tools developers make available and cannot verify that they will work as intended or that they won’t change.

**Other plugins:**

- **Booking.com** (by Booking BV): Find hotels, homes, and more.

- **Expedia** (by Expedia Group): Plan travel: search flights and hotels with real-time prices and maps.

- **Kiwi.com** (by Kiwi.com): Search flights in Claude.

- **AccuWeather®** (by AccuWeather Inc.): Hyper-local forecasts & alerts.

- **lastminute.com** (by lastminute.com): Search, compare, and book flights, dynamic packages (flight + hotel), and hotels across global airlines and hotel suppliers.

- **SlickTrip** (by SlickTrip): Search flights, hotels, and seats, then get alerted the moment a price drops.