Our World in Data

Agent skills for working with Our World in Data: search published charts, explorers, and articles; fetch the data and metadata behind them; embed charts; and cite the original sources. No API key is required.
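
As a rough illustration of the fetch and embed steps, here is a minimal sketch of retrieving a chart's data and metadata without an API key. It is not the skill's own implementation. The base URL, the `.csv` and `.metadata.json` suffixes, the iframe attributes, the `life-expectancy` slug, the User-Agent string, and all function names are assumptions made for this example.

```python
import csv
import io
import json
from urllib.request import Request, urlopen

# Assumption: charts are published under this base URL, one slug per chart.
BASE_URL = "https://ourworldindata.org/grapher"


def chart_urls(slug):
    """Hypothetical helper: build the page, data, and metadata URLs for a chart."""
    page = f"{BASE_URL}/{slug}"
    # Assumption: these suffixes return the chart's data and its metadata.
    return {"page": page, "data": f"{page}.csv", "metadata": f"{page}.metadata.json"}


def parse_rows(csv_text):
    """Hypothetical helper: turn CSV text into a list of dicts keyed by header."""
    return list(csv.DictReader(io.StringIO(csv_text)))


def embed_html(slug):
    """Hypothetical helper: an iframe pointing at the chart page (size is assumed)."""
    src = chart_urls(slug)["page"]
    return f'<iframe src="{src}" loading="lazy" width="100%" height="600"></iframe>'


def fetch_text(url):
    """Download a URL as UTF-8 text; no API key or auth header is sent."""
    # Assumption: an arbitrary descriptive User-Agent string.
    request = Request(url, headers={"User-Agent": "owid-example/0.1"})
    with urlopen(request, timeout=30) as response:
        return response.read().decode("utf-8")


def fetch_chart(slug):
    """Hypothetical helper: return (rows, metadata) for one chart. Needs network access."""
    urls = chart_urls(slug)
    rows = parse_rows(fetch_text(urls["data"]))
    metadata = json.loads(fetch_text(urls["metadata"]))
    return rows, metadata


# Offline usage with an assumed example slug.
print(chart_urls("life-expectancy")["data"])
print(embed_html("life-expectancy"))
```

Fetching the metadata alongside the rows keeps any source information it carries next to the numbers, which makes it easier to cite the original sources.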

What’s included

owid (Skill): Agent skills for working with Our World in Data: search published charts, explorers and articles, fetch the data and metadata behind them, embed charts, and cite the original sources. Use whenever a t…

Vercel

Auto-connect

Analyze, debug, and manage projects and deployments

PubMed

Search biomedical literature from PubMed

Firecrawl

Search and extract web data

Context7

Up-to-date docs for LLMs and AI code editors

Stripe

Payment processing and financial infrastructure tools

Consensus

Explore scientific research
