Outliner

Access your Apple Notes, Reminders, Calendar, Contacts, Messages and Mail from Claude through Outliner Pro on your Mac. Use the outliner command in Claude Code and the Outliner connector everywhere else.

Other plugins

Frontend Design

Frontend design skill for UI/UX implementation

Superpowers

Core skills library for Claude Code: TDD, debugging, collaboration patterns, and proven techniques

Code Review

Automated pull request review that uses multiple specialized agents and confidence-based scoring
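
One way confidence-based scoring could work is sketched here: several agents report findings, and only high-confidence findings are kept. The 0-100 scale and the default threshold of 80 are the plugin's own. The `Finding` fields, the `filter_findings` helper, and the sample findings are hypothetical, not the plugin's actual implementation.

```python
from dataclasses import dataclass


@dataclass(frozen=True)
class Finding:
    """Hypothetical record of one issue reported by one review agent."""
    agent: str
    location: str
    message: str
    confidence: int  # 0-100 confidence scale


def filter_findings(findings, threshold=80):  # the plugin's default threshold
    """Drop low-confidence findings, sort best first."""
    kept = [f for f in findings if f.confidence >= threshold]
    return sorted(kept, key=lambda f: f.confidence, reverse=True)


# Made-up findings for illustration only.
sample = [
    Finding("bugs", "app.py:10", "unchecked None", 85),
    Finding("history", "app.py:25", "reverts an earlier fix", 92),
    Finding("style", "app.py:40", "long function", 55),
]
for item in filter_findings(sample):
    print(item.location, item.message, item.confidence)
```

A higher threshold reduces noisy comments at the cost of hiding some real issues.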

Context7

Upstash Context7 MCP server for up-to-date documentation lookup. Connects to Context7's hosted remote MCP server (https://mcp.context7.com/mcp) to pull version-specific documentation and code examples directly from source repositories into your LLM context. No local Node.js or npx is required. Authenticate with Context7 when prompted.
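
To illustrate why no local runtime is needed, this minimal sketch builds a client configuration entry that holds a URL rather than a command to launch. Only the URL comes from the description above. The `mcpServers` / `type` / `url` layout is assumed to match your MCP client's configuration format, and the `context7` key and `remote_server_config` helper are hypothetical.

```python
import json


def remote_server_config(name, url):
    """Hypothetical helper: describe a remote MCP server reached over HTTP."""
    # Assumed layout; check your client's documentation for the exact keys.
    # There is no "command" field because no local process is started.
    return {"mcpServers": {name: {"type": "http", "url": url}}}


config = remote_server_config("context7", "https://mcp.context7.com/mcp")
print(json.dumps(config, indent=2))
```

The sketch stores no credentials, since authentication happens when you are prompted.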

Code Simplifier

Agent that simplifies and refines code for clarity, consistency, and maintainability while preserving functionality
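
As a rough illustration of simplifying while preserving functionality, this sketch flattens nested conditionals into early returns and compares both versions on a few inputs. Both functions are hypothetical and are not output from the agent.

```python
def label_before(n):
    """Hypothetical original: nested branches assign a result variable."""
    if n is not None:
        if n > 0:
            result = "positive"
        else:
            if n == 0:
                result = "zero"
            else:
                result = "negative"
    else:
        result = "missing"
    return result


def label_after(n):
    """Hypothetical simplification: early returns, same results."""
    if n is None:
        return "missing"
    if n > 0:
        return "positive"
    return "zero" if n == 0 else "negative"


# One input per branch; both versions must agree on each.
for value in (None, 3, 0, -3):
    assert label_before(value) == label_after(value)
```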

Playwright

Browser automation and end-to-end testing MCP server by Microsoft. Lets Claude interact with web pages, take screenshots, fill forms, click elements, and run automated browser tests.
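
Over MCP, each browser action is sent as a JSON-RPC `tools/call` request. This minimal sketch only builds two such messages and does not start a browser or perform the MCP handshake. The tool names `browser_navigate` and `browser_take_screenshot`, their arguments, and the URL are assumptions, and `tool_call` is a hypothetical helper.

```python
import json


def tool_call(request_id, name, arguments):
    """Hypothetical helper: build a JSON-RPC 2.0 tools/call request."""
    return {
        "jsonrpc": "2.0",
        "id": request_id,
        "method": "tools/call",
        "params": {"name": name, "arguments": arguments},
    }


# Assumed tool names and arguments; confirm them against the server.
steps = [
    ("browser_navigate", {"url": "https://example.com"}),
    ("browser_take_screenshot", {}),
]

# Give each request a unique id so responses can be matched to it.
messages = [
    tool_call(i, name, args) for i, (name, args) in enumerate(steps, start=1)
]
for message in messages:
    print(json.dumps(message))
```

A client can send a `tools/list` request to get the tool names and input schemas the server actually exposes.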