Output.ai

Workflow development tools

  • Installs: 792

Output.ai workflow development toolkit for Claude Code. Adds five specialist agents (planner, builder, debugger, prompt writer, quality reviewer) and 40+ slash-command skills covering scaffolding, debugging, evaluation, and credential management. A SessionStart hook auto-loads Output SDK conventions so Claude understands the framework before the first prompt.
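
A minimal sketch of how a SessionStart hook of this kind could work; it is not the plugin's own hook. It assumes Claude Code runs the script at session start, sets CLAUDE_PLUGIN_ROOT, and adds the hookSpecificOutput.additionalContext value printed to stdout to the session context. The file name conventions.md and both helper functions are hypothetical.

```python
import json
import os
from pathlib import Path

# Hypothetical file name: the plugin's real layout may differ.
CONVENTIONS_FILE = "conventions.md"


def load_conventions(plugin_root: Path) -> str:
    """Hypothetical helper: return the conventions text, or "" if the file is absent."""
    path = plugin_root / CONVENTIONS_FILE
    return path.read_text(encoding="utf-8") if path.is_file() else ""


def build_hook_output(conventions: str) -> dict:
    """Hypothetical helper: wrap the text in the assumed SessionStart output shape."""
    return {
        "hookSpecificOutput": {
            "hookEventName": "SessionStart",
            "additionalContext": conventions,
        }
    }


if __name__ == "__main__":
    # Assumption: CLAUDE_PLUGIN_ROOT points at the plugin directory;
    # fall back to the current directory when it is unset.
    root = Path(os.environ.get("CLAUDE_PLUGIN_ROOT", "."))
    print(json.dumps(build_hook_output(load_conventions(root))))
```

Returning an empty string for a missing file lets the script still exit cleanly with valid JSON.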

Other plugins

Frontend Design

Frontend design skill for UI/UX implementation

Superpowers

Core skills library for Claude Code: TDD, debugging, collaboration patterns, and proven techniques

Code Review

Automated code review for pull requests using multiple specialized agents with confidence-based scoring
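
A sketch of confidence-based scoring as the Code Review plugin describes it: each finding is scored from 0 to 100, and findings below the default threshold of 80 are dropped. The Finding fields and the sample values are hypothetical.

```python
from dataclasses import dataclass


@dataclass(frozen=True)
class Finding:
    """Hypothetical record for one issue reported by one agent."""
    agent: str
    file: str
    line: int
    confidence: int  # scale: 0 to 100


def select_findings(findings: list, threshold: int = 80) -> list:
    """Keep the findings that meet the threshold."""
    kept = [f for f in findings if f.confidence >= threshold]
    # Most confident findings first.
    return sorted(kept, key=lambda f: f.confidence, reverse=True)


# Illustrative values only.
sample = [
    Finding("bugs", "app.py", 10, 90),
    Finding("style", "app.py", 10, 60),
    Finding("style", "util.py", 3, 40),
]
print([f.agent for f in select_findings(sample)])  # prints ['bugs']
```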

Context7

Upstash Context7 MCP server for up-to-date documentation lookup. Connects to Context7's hosted remote MCP server (https://mcp.context7.com/mcp) to pull version-specific documentation and code examples directly from source repositories into your LLM context. No local Node.js or npx is required. Authenticate with Context7 when prompted.
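
A small sketch of why no local runtime is needed: a remote server entry holds only a URL, not a command to launch. The URL comes from the description above; the mcpServers layout with type "http" (as in a Claude Code .mcp.json file), the server name context7, and the helper function are assumptions, and the plugin's own configuration may differ.

```python
import json

CONTEXT7_URL = "https://mcp.context7.com/mcp"


def with_remote_server(config: dict, name: str, url: str) -> dict:
    """Hypothetical helper: return a copy of config with one remote MCP server added."""
    servers = dict(config.get("mcpServers", {}))
    # Assumed schema: a remote server needs a transport type and a URL, no command.
    servers[name] = {"type": "http", "url": url}
    return {**config, "mcpServers": servers}


# "context7" is an assumed server name.
config = with_remote_server({}, "context7", CONTEXT7_URL)
print(json.dumps(config, indent=2))
```

No credentials appear in the entry because authentication happens when prompted.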

Code Simplifier

Agent that simplifies and refines code for clarity, consistency, and maintainability while preserving functionality

Playwright

Browser automation and end-to-end testing MCP server by Microsoft. Enables Claude to interact with web pages, take screenshots, fill forms, click elements, and run automated browser tests.
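
A rough sketch of what such browser actions look like at the protocol level: an MCP client sends each one as a JSON-RPC tools/call request. The tool names browser_navigate and browser_take_screenshot and their arguments are assumptions (a tools/list request returns the names a given server version exposes), and the helper function and target URL are hypothetical. The code only builds the messages; it does not send them.

```python
import itertools
import json

_request_ids = itertools.count(1)


def tool_call(name: str, arguments: dict) -> dict:
    """Hypothetical helper: build one MCP tools/call request with a unique id."""
    return {
        "jsonrpc": "2.0",
        "id": next(_request_ids),
        "method": "tools/call",
        "params": {"name": name, "arguments": arguments},
    }


# Assumed tool names and arguments; the URL is a placeholder.
steps = [
    tool_call("browser_navigate", {"url": "https://example.com"}),
    tool_call("browser_take_screenshot", {}),
]
for message in steps:
    print(json.dumps(message))
```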