Outreach

Unleash your team's best performance with Outreach AI

Bring Outreach knowledge and actions into Claude so your teams can move faster, combine insights across systems, and complete advanced revenue tasks without switching tools. Outreach is an end-to-end AI Revenue Platform for all go-to-market teams. By embedding agentic AI across every revenue workflow, Outreach increases sales productivity, boosts pipeline, and gives leaders the visibility and predictability they need to grow revenue at scale.

Tools

  • fetch_kaia_meetings
  • emails_search
  • sequence_search_by_name
  • prospect_get_by_id
  • prospect_search_by_name
  • prospect_search_by_ext_id
  • account_get_by_id
  • account_search_by_name
  • account_search_by_ext_id
  • opportunity_get_by_id
  • opportunity_search_by_name
  • opportunity_search_by_ext_id
  • user_get_by_id
  • user_search_by_nam
  • user_search_by_ext_id
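
The prospect, account, and opportunity tools above share one naming pattern: a record type followed by a lookup method. Below is a minimal sketch of how a caller might pick among those tools based on the identifier it has. Only the tool names come from the list. The `pick_tool` helper, its parameters, its order of preference, and the sample values are hypothetical. The sketch only chooses a tool name and does not call Outreach.

```python
from typing import Optional, Tuple

# Record types whose tools follow the shared naming pattern in the list above.
RECORD_TYPES = ("prospect", "account", "opportunity")


def pick_tool(
    record_type: str,
    record_id: Optional[str] = None,
    ext_id: Optional[str] = None,
    name: Optional[str] = None,
) -> Tuple[str, str]:
    """Hypothetical helper: return (tool name, lookup value) for a record."""
    if record_type not in RECORD_TYPES:
        raise ValueError(f"unsupported record type: {record_type}")

    # This helper tries IDs before names.
    candidates = (
        ("get_by_id", record_id),
        ("search_by_ext_id", ext_id),
        ("search_by_name", name),
    )
    for suffix, value in candidates:
        if value:
            return f"{record_type}_{suffix}", value

    raise ValueError("provide record_id, ext_id, or name")


# Hypothetical sample values.
print(pick_tool("account", name="Acme"))
# ('account_search_by_name', 'Acme')
print(pick_tool("prospect", ext_id="ext-42", name="Jane Doe"))
# ('prospect_search_by_ext_id', 'ext-42')
```

The sketch tries IDs before names because a name may match several records, while an ID is more likely to point at exactly one.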

Only use plugins from developers you trust. Anthropic does not control which tools developers make available and cannot verify that they will work as intended or that they won’t change.

HubSpot

Auto-connect

CRM context for every answer, insight, and action

By HubSpot

Apollo.io

Auto-connect

Find leads by hiring and funding signals, enrich contacts, and manage outreach sequences

By Apollo.io

Gmail

Draft replies, summarize threads, and search your inbox

By Google

Microsoft 365

Access SharePoint, OneDrive, Outlook, and Teams directly in Claude

By Anthropic

Slack

Auto-connect

Send messages, create canvases, and fetch Slack data

By Slack

Shopify

Build, manage, and analyze your Shopify store

By Shopify
