Overstappen.nl

Compare and save on your fixed expenses

Overstappen.nl helps you compare Dutch energy contracts directly in your chat. Ask for the cheapest energy supplier for your usage or get personalized switching advice, all without leaving the chat.

Key features:

  • Compare energy rates (electricity and gas) from major Dutch suppliers
  • Get tailored recommendations based on your usage or needs
  • View interactive comparison widgets directly in the chat

Tools

  • compare-energy

Only use plugins from developers you trust. Anthropic does not control which tools developers make available and cannot verify that they will work as intended or that they won’t change.

Intuit QuickBooks

Categorize bank transactions, reconcile accounts, send invoices, and run reports with QuickBooks in Claude.

By Intuit QuickBooks

Intuit Accountant Suite (Beta)

Categorize, reconcile, close, and report on QuickBooks client books. Built for accounting and bookkeeping firms.

By Intuit QuickBooks

Polywhaler

Whale trades, trade scores and Smart Money rankings for Polymarket and Kalshi, so Claude can research prediction market flow for you.

By Polywhaler

Pennylane

Ask Claude about your Pennylane data (read-only): invoices, bank transactions, ledger, financial statements, and VAT.

By Pennylane

AnythingMCP

Connect Claude to SAP, weclapp, DATEV, Odoo, Etsy, Shopware, Billbee, Sendcloud, Deutsche Bahn, Telegram, Bundesbank, and 180+ business APIs, or turn any REST, SOAP, GraphQL, or SQL API into MCP tools.

By helpcode.ai

Gemini

Connect AI assistants to live crypto markets, prediction markets, and your trading accounts, all through our secure read-only plugin.

By Gemini Space Station, LLC
