Owkin

Interact with AI agents built for biology. Owkin builds these agents to accelerate drug discovery and de-risk clinical trials. The Owkin connector currently powers HistoPLUS, an agent that transforms hematoxylin and eosin (H&E) slides from The Cancer Genome Atlas (TCGA) database into granular, queryable insights. Researchers can use it to quantify distinct cell types, analyze the spatial organization of complex tumor microenvironments, and validate hypotheses through cohort-level survival analysis.
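To show how cell-type counts can feed a cohort-level survival analysis, here is a minimal sketch, assuming a median split on lymphocyte fraction and a Kaplan-Meier estimate per group. It does not call the Owkin connector and is not HistoPLUS's method: the choice of estimator, the field names, the helper functions, and the patient values are all hypothetical.

```python
from statistics import median


def kaplan_meier(records):
    """Return [(time, survival)] at each event time for (time, event) pairs.

    event is True for an observed death and False for a censored patient.
    """
    survival = 1.0
    curve = []
    for t in sorted({time for time, event in records if event}):
        # Patients still under observation just before time t.
        at_risk = sum(1 for time, _ in records if time >= t)
        deaths = sum(1 for time, event in records if event and time == t)
        survival *= 1 - deaths / at_risk
        curve.append((t, survival))
    return curve


def split_by_median_fraction(cohort):
    """Split patients into low and high groups by lymphocyte fraction."""
    fractions = [p["lymphocytes"] / p["total_cells"] for p in cohort]
    cutoff = median(fractions)
    groups = {"low": [], "high": []}
    for patient, fraction in zip(cohort, fractions):
        key = "high" if fraction > cutoff else "low"
        groups[key].append((patient["months"], patient["event"]))
    return groups


# Hypothetical toy values and field names, not TCGA data or HistoPLUS output.
cohort = [
    {"lymphocytes": 50, "total_cells": 1000, "months": 6, "event": True},
    {"lymphocytes": 80, "total_cells": 1000, "months": 10, "event": True},
    {"lymphocytes": 120, "total_cells": 1000, "months": 14, "event": False},
    {"lymphocytes": 300, "total_cells": 1000, "months": 20, "event": True},
    {"lymphocytes": 350, "total_cells": 1000, "months": 30, "event": False},
    {"lymphocytes": 400, "total_cells": 1000, "months": 36, "event": False},
]

curves = {
    name: kaplan_meier(records)
    for name, records in split_by_median_fraction(cohort).items()
}
for name, curve in curves.items():
    print(name, [(t, round(s, 3)) for t, s in curve])
# low [(6, 0.667), (10, 0.333)]
# high [(20, 0.667)]
```

Censored patients stay in the at-risk count until their last follow-up but never lower the curve themselves. Comparing two curves by eye does not validate a hypothesis; that step would typically need a statistical test such as the log-rank test on a real cohort.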

Other plugins

Frontend Design

Frontend design skill for UI/UX implementation

Superpowers

Core skills library for Claude Code: test-driven development (TDD), debugging, collaboration patterns, and proven techniques

Code Review

Automated code review for pull requests, using multiple specialized agents and confidence-based scoring

Context7

Upstash Context7 MCP server for up-to-date documentation lookup. Connects to Context7's hosted remote MCP server (https://mcp.context7.com/mcp) to pull version-specific documentation and code examples directly from source repositories into your LLM context. No local Node.js or npx is required. Authenticate with Context7 when prompted.

Code Simplifier

Agent that simplifies and refines code for clarity, consistency, and maintainability while preserving functionality

Playwright

Browser automation and end-to-end testing MCP server by Microsoft. Enables Claude to interact with web pages, take screenshots, fill forms, click elements, and run automated browser tests.
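Context7 and Playwright are both MCP servers, and a client config shows why a hosted server needs no local Node.js. This is a minimal sketch, assuming an "mcpServers" JSON layout with "type" and "url" keys for remote servers and "command" and "args" keys for local ones. Only the Context7 URL comes from the listing; the key names, the helper functions, and the Playwright launch command are assumptions to check against your client's documentation.

```python
import json


def remote_server(url):
    """Hypothetical helper: a hosted server is reached over HTTP by URL."""
    return {"type": "http", "url": url}


def local_server(command, *args):
    """Hypothetical helper: a local server is launched as a child process."""
    return {"command": command, "args": list(args)}


# Assumption: the client reads servers from a top-level "mcpServers" object.
config = {
    "mcpServers": {
        # URL taken from the Context7 listing; nothing runs locally.
        "context7": remote_server("https://mcp.context7.com/mcp"),
        # Assumption: Playwright MCP is started locally through npx.
        "playwright": local_server("npx", "@playwright/mcp@latest"),
    }
}

# Only entries that launch a command depend on local tooling.
needs_local_runtime = [
    name for name, entry in config["mcpServers"].items() if "command" in entry
]

config_json = json.dumps(config, indent=2)
print(config_json)
print(needs_local_runtime)  # ['playwright']
```

The sketch stores no credentials for Context7, since the listing says authentication happens when prompted.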