Owkin

Interact with AI agents built for biology

Owkin builds AI agents for biology to accelerate drug discovery and de-risk clinical trials. The Owkin connector currently powers HistoPLUS, an agent that turns hematoxylin and eosin (H&E) slides from The Cancer Genome Atlas (TCGA) database into granular, queryable insights. Researchers can use it to quantify distinct cell types, analyze the spatial organization of complex tumor microenvironments, and validate hypotheses through cohort-level survival analysis. Use this connector to go from raw biological data to actionable patient stratification, starting with histopathology.
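
To make the step from cell counts to patient stratification concrete, here is a minimal sketch, assuming one slide per patient, a median split on one cell type's share of all cells, and a Kaplan-Meier estimate per group. The median split and Kaplan-Meier are common choices picked for illustration, not necessarily what HistoPLUS uses. The function names, field names, cell-type labels, and numbers are all hypothetical and do not come from the connector or from TCGA.

```python
from statistics import median


def cell_fraction(counts, cell_type):
    """Share of all counted cells on a slide that belong to cell_type."""
    return counts.get(cell_type, 0) / sum(counts.values())


def kaplan_meier(times, events):
    """Return the (time, survival) steps of the Kaplan-Meier estimate.

    events[i] is True if the event was observed at times[i], False if censored.
    """
    survival, curve = 1.0, []
    # The estimate only drops at times with at least one observed event.
    for t in sorted({x for x, e in zip(times, events) if e}):
        at_risk = sum(1 for x in times if x >= t)
        observed = sum(1 for x, e in zip(times, events) if x == t and e)
        survival *= 1 - observed / at_risk
        curve.append((t, survival))
    return curve


def stratified_survival(patients, cell_type):
    """Split patients at the median cell fraction and fit one curve per group."""
    fractions = [cell_fraction(p["counts"], cell_type) for p in patients]
    cutoff = median(fractions)  # assumption: a median split defines the groups
    groups = {"high": [], "low": []}
    for patient, fraction in zip(patients, fractions):
        groups["high" if fraction > cutoff else "low"].append(patient)
    return {
        name: kaplan_meier([p["months"] for p in group], [p["event"] for p in group])
        for name, group in groups.items()
    }


# Hypothetical toy cohort: made-up labels and values, not TCGA or HistoPLUS output.
cohort = [
    {"counts": {"type_a": 40, "type_b": 60}, "months": 30, "event": False},
    {"counts": {"type_a": 30, "type_b": 70}, "months": 24, "event": True},
    {"counts": {"type_a": 35, "type_b": 65}, "months": 36, "event": False},
    {"counts": {"type_a": 10, "type_b": 90}, "months": 8, "event": True},
    {"counts": {"type_a": 5, "type_b": 95}, "months": 12, "event": True},
    {"counts": {"type_a": 15, "type_b": 85}, "months": 20, "event": False},
]

curves = stratified_survival(cohort, "type_a")
for name, curve in curves.items():
    print(name, [(t, round(s, 2)) for t, s in curve])
```

Censored patients stay in the at-risk count up to their last follow-up time but never lower the curve, which is why survival analysis is used instead of simply averaging follow-up times. Comparing the two curves formally would call for a statistical test such as the log-rank test, which this sketch leaves out.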

Tools

  • list_cell_types
  • list_cohorts
  • features_description
  • filter_slides
  • get_histomics
  • display_slide_thumbnail
  • survival_analysis
  • histoplus_help

Only use plugins from developers you trust. Anthropic does not control which tools developers make available and cannot verify that they will work as intended or that they won’t change.

PubMed

Search biomedical literature from PubMed

athletedata

Connect Garmin, WHOOP, Oura, Apple Health and 40+ apps so Claude can analyse your training, sleep and HRV and send workouts straight to your watch.

Clinical Trials

Access ClinicalTrials.gov data

OpenAlex

Search 250M+ research papers, citations and authors

Hevy

Hevy is a mobile app for tracking gym workouts. Analyse your workouts, build programs and save them to Hevy.

Bio Research

Connect to preclinical research tools and databases (literature search, genomics analysis, target prioritization) to accelerate early-stage life sciences R&D
