Oxford Economics
Access Oxford Economics’ trusted economic analysis and data directly in Claude.
The Oxford Economics MCP connector gives Claude access to Oxford Economics’ research, reports, and economic data and forecasts, so users can draw on trusted insight to answer questions about economies, markets, sectors, and regions.
The connector includes two tools. EconomicAnalysis provides narrative answers grounded in Oxford Economics reports and research. EconomicData returns numerical economic data and forecasts for single indicators or cross-region comparisons. Use the connector to produce concise explanations, summaries, report-backed analysis (including assumptions, risks, and conclusions), and data tables from Oxford Economics sources.
Contact Oxford Economics about upgrading your organisation's account for MCP access: https://www.oxfordeconomics.com/ai-data-solutions/
Tools
- EconomicAnalysis
- EconomicData
Only use plugins from developers you trust. Anthropic does not control which tools developers make available and cannot verify that they will work as intended or that they won’t change.

