Oxylabs Web API

Live web search, page reading, and company lookup through the Oxylabs Web API: search results for any country, full pages returned as clean Markdown (JavaScript-rendered ones included), and company profiles.

  • Developer tier: Verified (verified plugins come from developers whose identity Anthropic has verified)
  • Made by Oxylabs

What’s included

  • Oxylabs Web API: Connects to mcp.oxylabs.io

  • oxylabs-web-api: Search the live web and read any web page through the Oxylabs Web API's MCP tools. Results are ranked for the target country, and full pages are returned as clean Markdown, JavaScript-rendered ones inc…
  • oxylabs-web-research: Answer a question from live web sources with citations, using the Oxylabs Web API to search and then read the pages. Results are ranked for the target country, and full pages are read as clean Markdown. Use…
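
The search-then-read flow described for oxylabs-web-research can be sketched roughly as follows. This is a minimal illustration, not the plugin's implementation: the search and read_page callables, the "url" field on each result, the country argument, the page limit, and the example.com URLs are all hypothetical stand-ins for whatever the actual MCP tools expose.

```python
from typing import Callable


def gather_sources(
    question: str,
    country: str,
    search: Callable[[str, str], list],  # hypothetical: returns ranked hits
    read_page: Callable[[str], str],     # hypothetical: returns Markdown
    max_pages: int = 3,                  # assumed limit, not from the listing
) -> list:
    """Search first, then read the top distinct pages in ranked order."""
    sources = []
    seen = set()
    for hit in search(question, country):
        if len(sources) >= max_pages:
            break
        url = hit["url"]  # assumed field name
        if url in seen:
            continue  # avoid reading and citing the same page twice
        seen.add(url)
        sources.append(
            {"id": len(sources) + 1, "url": url, "markdown": read_page(url)}
        )
    return sources


def format_citations(sources: list) -> str:
    """Render one numbered citation line per source."""
    return "\n".join(f"[{s['id']}] {s['url']}" for s in sources)


# Offline stubs standing in for the real tools (hypothetical data).
def fake_search(question: str, country: str) -> list:
    urls = ["https://example.com/a", "https://example.com/a", "https://example.com/b"]
    return [{"url": u} for u in urls]


def fake_read(url: str) -> str:
    return f"# Page at {url}"


sources = gather_sources("example question", "DE", fake_search, fake_read)
print(format_citations(sources))
# [1] https://example.com/a
# [2] https://example.com/b
```

Numbering each page as it is read keeps every citation tied to text that was actually fetched, rather than to a search result alone.
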

Shopify

Build, manage, and analyze your Shopify store

Vercel

Auto-connect

Analyze, debug, and manage projects and deployments

HubSpot

Auto-connect

CRM context for every answer, insight, and action

Firecrawl

Search and extract web data

Context7

Up-to-date docs for LLMs and AI code editors

Playwright

Browser automation and end-to-end testing MCP server by Microsoft. Enables Claude to interact with web pages, take screenshots, fill forms, click elements, and perform automated browser testing workflows.
