Paddle

Read your Paddle account data and take actions across pricing, billing, and integration workflows.

The Paddle MCP server is a remote, hosted Model Context Protocol (MCP) server. Once your agent connects to it over HTTPS, the agent can:

* Build and evolve your pricing model, including regional pricing and migrations.

* Investigate failed payments and resolve billing issues.

* Generate reports and analyze revenue, refunds, and transaction patterns.

* Process subscription upgrades, downgrades, pauses, and cancellations.

* Onboard enterprise customers with custom pricing and manual invoicing.

* Generate integration code, configure webhooks, and simulate events for testing.

Tools

  • execute
  • report_missing_tool
  • search
  • show_metrics_chart

Only use plugins from developers you trust. Anthropic does not control which tools developers make available and cannot verify that they will work as intended or that they won’t change.
