Padlet

Create and manage padlets

Padlet is a visual board platform that teachers, students, and teams use to collect, organize, and share content on collaborative boards called padlets. The Padlet connector links a user's own Padlet account via OAuth so the user can work with their padlets directly in conversation.

With this connector, users can:

- Create padlets and organize them with sections, layouts, wallpapers, and appearance settings.

- Add, edit, arrange, pin, and sort posts, and draw connections between posts on Freeform boards.

- Read, search, and summarize board content, including AI analysis of images, videos, audio, and document attachments.

- Comment on posts and moderate discussion.

- Manage sharing settings, including permissions, passwords, collaborators, and email invitations.

- Schedule automations such as timed freezes, and freeze or unfreeze boards on demand.

- Grade student submissions and sync grades to a connected LMS (e.g. Canvas or Schoology) via LTI.

- For school and team library admins: manage membership and invitations, per-role permissions, SSO configuration (OAuth providers and SAML), approved email domains, content safety, and allowed attachment types.

The connector does not yet fully support Padlet's Sandbox (whiteboard) format; it works with Padlet's other board formats.

All actions run against the authenticated user's Padlet account and respect Padlet's permission model: the connector can see and change only what the signed-in user could see and change in Padlet itself. Deleting a post or section is a soft delete that can be undone with a dedicated restore tool. The few irreversible operations (deleting comments, automations, or custom fields; removing collaborators, invitations, or approved domains) are annotated as destructive, so the assistant confirms with the user before proceeding.
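
A minimal in-memory sketch of how these three rules (permission check, soft delete with restore, confirmation before destructive operations) could fit together. It is an illustration, not the connector's implementation. Only the tool name `delete_comment` comes from this listing; `Board`, `run_tool`, `delete_post`, `restore_post`, `allowed`, `confirm`, and the integer IDs are hypothetical.

```python
from dataclasses import dataclass, field
from typing import Callable

# Tools treated as irreversible; only one is modeled in this sketch.
DESTRUCTIVE = {"delete_comment"}


@dataclass
class Board:
    """Hypothetical stand-in for a padlet, keyed by assumed integer IDs."""

    posts: dict[int, str]
    comments: dict[int, str]
    trash: dict[int, str] = field(default_factory=dict)

    def delete_post(self, post_id: int) -> None:
        # Hypothetical tool. Soft delete: the post moves to the trash.
        self.trash[post_id] = self.posts.pop(post_id)

    def restore_post(self, post_id: int) -> None:
        # Hypothetical restore tool: moves the post back out of the trash.
        self.posts[post_id] = self.trash.pop(post_id)

    def delete_comment(self, comment_id: int) -> None:
        # Hard delete: no copy is kept, so this cannot be undone.
        del self.comments[comment_id]


def run_tool(
    board: Board,
    tool: str,
    item_id: int,
    allowed: set[str],
    confirm: Callable[[str], bool],
) -> bool:
    """Hypothetical dispatcher. Returns True if the tool ran, False if declined."""
    # Assumption: `allowed` holds the actions the signed-in user may perform.
    if tool not in allowed:
        raise PermissionError(f"signed-in user may not run {tool}")
    # Destructive tools run only after the user explicitly agrees.
    if tool in DESTRUCTIVE and not confirm(f"{tool} cannot be undone. Proceed?"):
        return False
    getattr(board, tool)(item_id)
    return True


board = Board(posts={1: "Intro"}, comments={7: "Nice work"})
allowed = {"delete_post", "restore_post", "delete_comment"}


def decline(prompt: str) -> bool:
    """Simulate a user who refuses every confirmation prompt."""
    return False


run_tool(board, "delete_post", 1, allowed, decline)     # runs without a prompt
run_tool(board, "restore_post", 1, allowed, decline)    # brings the post back
run_tool(board, "delete_comment", 7, allowed, decline)  # declined, comment kept
```

In this sketch the permission check comes first, so the user is never asked to confirm an action they are not allowed to take. Soft deletes skip the prompt here because the restore step already makes them recoverable.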

Tools

  • add_comment_to_post
  • add_library_approved_domain
  • analyze_post_attachments
  • bulk_invite_library_members
  • complete_library_onboarding_step
  • create_automation
  • create_library_saml_connection
  • create_padlet
  • create_padlet_arcade_activity
  • create_post_connection
  • create_posts
  • delete_automations
  • delete_comment
  • delete_custom_fields
  • delete_post_connection
  • freeze_padlet
  • get_comment_url
  • get_current_user_info
  • get_library_approved_domains
  • get_library_attachment_type_settings
  • get_library_content_safety
  • get_library_info
  • get_library_invite_links
  • get_library_oauth_settings

Only use plugins from developers you trust. Anthropic does not control which tools developers make available and cannot verify that they will work as intended or that they won’t change.
