Page2AI

Convert a public web page URL to clean Markdown for LLM context. Headings, code blocks with language hints, tables, and tab panels are kept; navigation is dropped. Pass a query to get only the sections that match it. Pages are fetched by the hosted Page2AI server at page2ai.igorsaevets.com, so nothing is installed on your computer.
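
To give a rough idea of what returning only the matching sections might involve, here is a minimal sketch that filters already-converted Markdown by a query. It is not Page2AI's implementation: the helper names (`split_sections`, `filter_sections`), the sample page, splitting at `#` headings, and the rule that a section matches when it contains every query word are all assumptions made for illustration.

```python
import re

HEADING = re.compile(r"#{1,6}\s")  # "# Title" through "###### Title"
FENCE = "`" * 3  # assumption: code blocks use backtick fences


def split_sections(markdown: str) -> list[str]:
    """Hypothetical helper: split at headings, ignoring '#' lines inside code."""
    sections: list[list[str]] = [[]]
    in_fence = False
    for line in markdown.splitlines():
        if line.lstrip().startswith(FENCE):
            in_fence = not in_fence  # entering or leaving a code block
        elif not in_fence and HEADING.match(line):
            sections.append([])  # a real heading starts a new section
        sections[-1].append(line)
    joined = ("\n".join(lines).strip() for lines in sections)
    return [text for text in joined if text]  # drop empty sections


def filter_sections(markdown: str, query: str) -> str:
    """Hypothetical helper: keep sections containing every query word."""
    # Assumed matching rule: case-insensitive substring match on all terms.
    terms = query.lower().split()
    matches = [
        section
        for section in split_sections(markdown)
        if all(term in section.lower() for term in terms)
    ]
    return "\n\n".join(matches)


# Made-up sample page with a shell comment inside a code block.
page = "\n".join([
    "# Install",
    FENCE + "bash",
    "# upgrade first",
    "pip install demo",
    FENCE,
    "# Usage",
    "Call run().",
])

print(filter_sections(page, "run"))  # prints only the Usage section
```

Tracking the fence state matters because a comment such as `# upgrade first` looks like a heading; without that check the code block would be cut in half and separated from its language hint.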

Other plugins

Frontend Design

Frontend design skill for UI/UX implementation.

Superpowers

Core skills library for Claude Code: test-driven development (TDD), debugging, collaboration patterns, and proven techniques.

Code Review

Automated code review for pull requests, using multiple specialized agents and confidence-based scoring.

Context7

Upstash Context7 MCP server for up-to-date documentation lookup. Connects to Context7's hosted remote MCP server (https://mcp.context7.com/mcp) to pull version-specific documentation and code examples directly from source repositories into your LLM context. No local Node.js or npx is required. Authenticate with Context7 when prompted.

Code Simplifier

Agent that simplifies and refines code for clarity, consistency, and maintainability while preserving its functionality.

Playwright

Microsoft's MCP server for browser automation and end-to-end testing. Enables Claude to interact with web pages, take screenshots, fill forms, click elements, and run automated browser testing workflows.