PagerDuty Pre-Commit Risk Score

Score pre-commit diffs against PagerDuty incident history and surface deployment risk before you ship.

  • Made by PagerDuty
  • Installs: 4,985

Assess pre-commit risk by correlating PagerDuty incident history with your current code changes. The /risk-score command maps your repo to a PagerDuty service, checks for active incidents, analyzes 90 days of incident history, and flags overlap between the areas you're changing and the areas that have caused past incidents.

The command outputs a structured risk assessment with a 0-5 score, incident context, structural risk signals, and actionable recommendations. It requires a PagerDuty API key.

How to use:

Run /risk-score before committing changes to a production service. The plugin checks for active P1/P2 incidents on your service and warns you if your changes touch code related to one of them, so you avoid making an outage worse.
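
A rough sketch of a similar check, which builds a PagerDuty REST API incidents query for triggered and acknowledged incidents and reads the priority label from each incident's priority summary. Matching words in the incident title against file paths is this example's own simple heuristic, and the function names and sample incidents are hypothetical.

```python
import re
from urllib.parse import urlencode


def active_incidents_url(service_id):
    """Build (but do not send) a query for unresolved incidents on one service."""
    query = urlencode([
        ("service_ids[]", service_id),
        ("statuses[]", "triggered"),
        ("statuses[]", "acknowledged"),
    ])
    return f"https://api.pagerduty.com/incidents?{query}"


def words(text):
    """Lowercase tokens longer than two characters."""
    return {w for w in re.split(r"[^a-z0-9]+", text.lower()) if len(w) > 2}


def outage_warnings(incidents, changed_paths):
    """Pair each unresolved P1/P2 incident with changed files that look related."""
    warnings = []
    for incident in incidents:
        # Priority may be missing or null, or carry a summary like "P1".
        priority = (incident.get("priority") or {}).get("summary")
        if incident["status"] == "resolved" or priority not in {"P1", "P2"}:
            continue
        # This example's heuristic: a word shared by title and path means "related".
        related = [p for p in changed_paths if words(p) & words(incident["title"])]
        if related:
            warnings.append((incident["title"], related))
    return warnings


# Made-up incidents for illustration only.
incidents = [
    {"title": "Checkout latency spike", "status": "triggered", "priority": {"summary": "P1"}},
    {"title": "Search indexer lag", "status": "acknowledged", "priority": None},
]
found = outage_warnings(incidents, ["src/checkout/cart.py", "src/search/query.py"])
print(found)  # [('Checkout latency spike', ['src/checkout/cart.py'])]
```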

Run /risk-score after modifying database migration files or authentication code. The plugin identifies structural risk signals in your diff, cross-references them with past incident patterns, and reports whether similar changes preceded incidents in the last 90 days.

Run /risk-score on a new repo. The plugin auto-detects your PagerDuty service by matching the repo name, or lets you pick from a list. It caches the mapping so subsequent checks are instant.
