PagerDuty

Official PagerDuty-hosted MCP server: manage incidents, services, and on-call schedules

Manage incidents, create services, schedule overrides, and track on-call rotations with your PagerDuty account

Tools

  • browse_incidents
  • manage_incidents
  • browse_services
  • manage_services
  • browse_schedules
  • manage_schedules
  • browse_teams
  • manage_teams
  • browse_event_orchestrations
  • manage_event_orchestrations
  • browse_alert_grouping
  • manage_alert_grouping
  • browse_status_pages
  • manage_status_pages
  • browse_escalation_policies
  • browse_users
  • browse_change_events
  • browse_activity

Only use plugins from developers you trust. Anthropic does not control which tools developers make available and cannot verify that they will work as intended or that they won’t change.

Other plugins

Supabase

Auto-connect

Manage databases, authentication, and storage

Vercel

Auto-connect

Analyze, debug, and manage projects and deployments

Datadog

Auto-connect

Debug and resolve issues using Datadog telemetry

Sentry

Search, query, and debug errors intelligently

Atlassian

Auto-connect

Search, read, and update Jira, Confluence, Bitbucket, Loom, and other Atlassian apps with your existing Atlassian permissions

Superpowers

Core skills library for Claude Code: TDD, debugging, collaboration patterns, and proven techniques
