pagesjaunes

Find the right local professional in France

Finding the right professional in France has never been easier. With pagesjaunes in Claude, describe what you need and get a selection of the most relevant French businesses near you: tradespeople, restaurants, hotels, shops and services. Check opening hours, reviews, photos, contact details and other practical information to make the right choice quickly. From searching to getting in touch, everything happens without leaving the conversation.

Tools

  • get_business_details_and_phone
  • search_businesses
  • search_businessesId_by_name

Only use plugins from developers you trust. Anthropic does not control which tools developers make available and cannot verify that they will work as intended or that they won’t change.

Wispr Flow

Auto-connect

Your meetings, notes, and tasks from Wispr Flow, now available as native context for Claude.

Notion

Auto-connect

Connect your Notion workspace to search, update, and power workflows across tools

Atlassian

Auto-connect

Search, read and update Jira, Confluence, Bitbucket, Loom and other Atlassian apps with your existing Atlassian permissions.

Shopify

Build, manage, and analyze your Shopify store

HubSpot

Auto-connect

CRM context for every answer, insight, and action

Linear

Auto-connect

Manage issues, projects & team workflows in Linear
