PaidSync

Connects Claude to your own Google Ads, Meta, LinkedIn, TikTok, Microsoft Advertising and other ad accounts, plus GA4, Tag Manager, Search Console and Merchant Center, through the bundled PaidSync connector. It includes eleven skills: a start-here guide, search terms cleanup, Meta audit, creative fatigue, campaign check, tracking health, waste across channels, what needs attention, results recap, budget pacing and competitor ads. Claude is instructed to change an account only after you approve the change.

  • Developer tier: Verified (verified plugins come from developers whose identity Anthropic has verified)
  • Made by: PaidSync
  • Categories: Marketing, APIs, Finances

What’s included

  • PaidSync: Connects to mcp.paidsync.ai

  • budget-pacing: Use when someone asks if they will overspend the monthly budget, about pacing, where to add or move budget, which channel is worth it, whether to scale, a spend cap or alert, or a promo budget. Reads…
  • campaign-check: Use when a campaign is not spending or has 0 impressions, an ad was disapproved, an account is suspended or a payment failed, or to check a campaign before launch, on any platform. Checks the account…
  • competitor-ads-scan: Use when someone asks what competitors are running, for competitor ads, Ad Library research or new ad angles. Reads named competitors' ads in Meta's Ad Library, groups their themes, checks each agains…
  • creative-fatigue-scan: Use when someone asks which Meta ads are tired, about creative fatigue, why Meta results slide as frequency climbs, or what creative to brief next. Reads Meta's own fatigue flag and rankings first, co…
  • meta-ads-audit: Use for a Meta or Facebook Ads audit, a health check, or taking over a Meta account. Checks account status, the pixel against reported results, attribution windows, structure, delivery, placements, au…
  • paidsync: Start here for any question about the user's own paid ads or ad accounts on Google Ads, Meta (Facebook and Instagram), LinkedIn, TikTok, Microsoft Advertising, Snapchat, Reddit, Pinterest, X or ChatGP…

Other plugins

Small Business

Pre-built small business workflows to help you run and grow your business. Supports a majority of the tools you already use. You approve every step that touches money or customers. Install and then ask Claude to help you get onboarded.

Metricool Social Media Management

Schedule posts, analyze, and manage social media with AI

Windsor.ai

Instagram, Meta Ads, Google Ads, Google Analytics, Google Search Console, Google Business Profile, YouTube, TikTok, LinkedIn & 350+ sources. Report on them and manage ads and posts.

Stripe

Payment processing and financial infrastructure tools

Windsor.ai for Social Media

Analyze and post organic social content across Instagram, Facebook, TikTok, YouTube, LinkedIn, Threads and Google Business Profile. Reply to comments and reviews, and update videos and listings.

[Retiring] Intuit QuickBooks

Retiring January 2027. Send QuickBooks invoices, estimates, payment links; get reports, bills, customers, leads, payroll, benchmarks and loans. Move to Intuit QuickBooks to keep working in Claude.