Google Ads and Meta Ads Skills by PaidSync.ai

Free ads skills that audit, fix and build setups in Google Ads, Meta Ads, LinkedIn, GA4 and Tag Manager. They cover wasted spend, search terms and negatives, account audits, budget pacing, ad copy, conversion tracking, a full Search campaign build, call and offline conversions, cookie consent loss, location campaigns and agency weekly checks. Work from your exports or live through the bundled PaidSync connector; the skills ask for your approval before making any change.

What’s included

  • Paidsync: Connects to mcp.paidsync.ai

  • ad-budget-pacing: Projects where ad spend lands by month end against an agreed budget, from month-to-date daily spend exports of Google Ads, Microsoft, Meta or LinkedIn, and proposes budget moves that keep the total on…
  • ad-copy-writer: Reviews and writes ad copy that fits each platform's limits, built from what already wins in the account and what people actually search, for Google and Microsoft responsive search ads and Meta and Li…
  • ad-waste-finder: Finds where ad money is wasted and ranks it in dollars, from Google Ads or Microsoft Advertising search terms exports and Meta or LinkedIn ads exports. Use for "where am I wasting money", "what should…
  • ads-drop-diagnosis: Explains why ad results dropped or cost per result rose, from day-by-day or two-period exports of Google Ads, Microsoft, Meta or LinkedIn. Use for "why did results drop", "CPA went up", "leads stopped…
  • ads-results-recap: Writes a clear weekly, monthly or any-period results recap across Google Ads, Microsoft, Meta, LinkedIn and GA4 exports, for the owner, a boss or a client. Use for "how did we do", "weekly report", "m…
  • agency-weekly-check: Triages every client account in one pass for an agency or anyone running many ad accounts, from a weekly manager account export, the client targets sheet and a disapproved ads export. Ranks each accou…
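
To give a feel for the kind of arithmetic that budget pacing and waste ranking involve, here is a minimal sketch. It is not PaidSync's method: it assumes a straight-line (average daily spend) projection and treats any paid search term with zero conversions as waste. The function names, field names and sample figures are all hypothetical.

```python
import calendar


def project_month_end(daily_spend, year, month, budget):
    """Hypothetical helper: straight-line month-end spend projection.

    Assumes daily_spend has one entry per day, starting on the 1st.
    """
    days_in_month = calendar.monthrange(year, month)[1]
    days_elapsed = len(daily_spend)
    days_left = days_in_month - days_elapsed
    spent = sum(daily_spend)
    # Assumption: the remaining days spend at the month-to-date average.
    projected = spent + (spent / days_elapsed) * days_left
    # Daily spend that would land exactly on budget (0.0 once the month is over).
    daily_target = (budget - spent) / days_left if days_left > 0 else 0.0
    return {
        "projected": projected,
        "over_budget_by": projected - budget,
        "daily_to_hit_budget": daily_target,
    }


def rank_waste(search_terms):
    """Hypothetical helper: list zero-conversion terms, most expensive first."""
    # Assumption: "waste" means money spent with no recorded conversion.
    wasted = [t for t in search_terms if t["cost"] > 0 and t["conversions"] == 0]
    return sorted(wasted, key=lambda t: t["cost"], reverse=True)


# Made-up sample data: 10 days at 120 per day in a 30-day month, budget of 3000.
pacing = project_month_end([120.0] * 10, 2024, 6, 3000.0)
print(pacing)
# {'projected': 3600.0, 'over_budget_by': 600.0, 'daily_to_hit_budget': 90.0}

# Made-up search terms rows.
terms = [
    {"term": "free plumbing course", "cost": 85.0, "conversions": 0},
    {"term": "emergency plumber", "cost": 400.0, "conversions": 6},
    {"term": "plumber jobs", "cost": 140.0, "conversions": 0},
]
waste = rank_waste(terms)
print([t["term"] for t in waste])
# ['plumber jobs', 'free plumbing course']
```

A straight-line projection ignores weekday patterns and recent budget changes, and conversions that are reported late can make a term look wasted when it is not, so figures like these are best read as a starting point.
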