Palmate

Use Palmate from Claude: read your chatbot projects, conversations and statistics, run your WhatsApp templates and campaigns, and submit change requests to Palmate.

What’s included

  • Palmate: Connects to api.palmate.ai

  • palmate: Use whenever the user mentions Palmate or their chatbot, live support or WhatsApp business messaging, including reading or analysing bot conversations, statistics and reports; WhatsApp templates, contact lists…

  • /change-request: Ask Palmate for a change to your bot or project (a change request)
  • /request-status: Check the status of your Palmate change requests

ClickUp

Auto-connect

Project management and collaboration for teams and agents

Small Business

Pre-built workflows to help you run and grow your small business. Supports most of the tools you already use. You approve every step that touches money or customers. Install it, then ask Claude to help you get onboarded.

Gmail

Draft replies, summarize threads, and search your inbox

Microsoft 365

Access SharePoint, OneDrive, Outlook, and Teams directly in Claude

Slack

Auto-connect

Send messages, create canvases, and fetch Slack data

Atlassian

Auto-connect

Search, read and update Jira, Confluence, Bitbucket, Loom and other Atlassian apps with your existing Atlassian permissions.
