Secure AI Agents

Secure AI agent access with identity-first controls.

Idira Secure AI Agents by Palo Alto Networks connects Claude to any MCP server or database through one governed path, the Idira Identity Broker. Your security team registers each MCP server or database in Idira once, either from Idira's curated catalog or from your own environment, and Claude reaches it through the broker. Every request is tied to the signed-in user and the agent, checked against a deny-by-default policy that applies down to the individual tool, and recorded in the audit log. Idira handles sign-in and holds the credentials (personal access token, OAuth, or API key), so nothing sensitive sits in Claude's configuration or on a user's laptop.

Tools

  • list_database_targets
  • run_query

Only use plugins from developers you trust. Anthropic does not control which tools developers make available and cannot verify that they will work as intended or that they won’t change.

Wispr Flow

Auto-connect

Your meetings, notes, and tasks from Wispr Flow, now available as native context for Claude.

By Wispr Flow

Notion

Auto-connect

Connect your Notion workspace to search, update, and power workflows across tools.

By Notion

Atlassian

Auto-connect

Search, read, and update Jira, Confluence, Bitbucket, Loom, and other Atlassian apps with your existing Atlassian permissions.

By Atlassian

HubSpot

Auto-connect

CRM context for every answer, insight, and action.

By HubSpot

Linear

Auto-connect

Manage issues, projects, and team workflows in Linear.

By Linear (Linear Orbit, Inc.)

Granola

Auto-connect

The AI notepad for meetings, now in Claude. Ask about your notes, transcripts, and meeting context.

By Granola
