PandaDoc

Create proposals, quotes, contracts and NDAs, send them for e-signature (eSign) and track who has signed, right from your AI assistant. Official PandaDoc MCP server plus ready-made skills for NDAs, quotes, approvals, follow-ups, renewals and contract registers.

What’s included

  • pandadoc-contract-register: Build a register of signed contracts with their key terms (counterparty, dates, value and negotiated provisions) from PandaDoc's extracted metadata, labelled with how confident each value is. Use wh…
  • pandadoc-documentation: Answer PandaDoc product and developer questions from the current Help Center and developer documentation. Use when someone asks how a PandaDoc feature works, how to configure it, or how the API, SDK,…
  • pandadoc-engagement-tracker: Track per-recipient signing progress across documents that are out (who has signed, who has not, in what order, and which documents have stalled) and, on request, remind or fix signers. Use when som…
  • pandadoc-followup-list: Sweep documents that are still out for signature, rank them by how long they have been waiting and what they are worth, and draft a follow-up message for each, then send them as PandaDoc reminders onc…
  • pandadoc-html-design: Design a PandaDoc document or template as HTML and check that it converts into editable content. Fix every error and warning that the check returns, then create the document or template from the clean…
  • pandadoc-renewal-radar: Digest of signed contracts approaching renewal or expiry, with counterparty, value and days remaining. Reads the extracted renewal fields (renewal action deadline, term lengths, renewal type, opt-out…
  • pandadoc-signing-velocity: Build a signing pipeline report: status counts, average time to sign, value in flight, and documents that are stuck. Computed client-side with the sample size and method stated. Use when someone want…

  • SessionStart: Runs when a session starts
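
To give a feel for the arithmetic that pandadoc-signing-velocity and pandadoc-followup-list describe, here is a minimal sketch. It is not the skills' actual code and it does not call the PandaDoc API: the Doc record, its field names, the "out" and "signed" status labels, the 14-day threshold for a stuck document, the ranking rule (longest wait first, value as tie-breaker) and the sample documents are all hypothetical.

```python
from collections import Counter
from dataclasses import dataclass
from datetime import date
from statistics import mean
from typing import Optional


@dataclass
class Doc:
    # Hypothetical record; these are not PandaDoc field names.
    name: str
    status: str  # assumed labels: "out" or "signed"
    value: float
    sent_on: date
    signed_on: Optional[date] = None


def velocity_report(docs, today, stuck_after_days=14):
    """Summarize the pipeline; the 14-day default is an assumption."""
    out = [d for d in docs if d.status == "out"]
    # Time to sign can only be measured on documents that have been signed.
    days_to_sign = [(d.signed_on - d.sent_on).days
                    for d in docs if d.signed_on is not None]
    return {
        "status_counts": dict(Counter(d.status for d in docs)),
        "avg_days_to_sign": mean(days_to_sign) if days_to_sign else None,
        "sample_size": len(days_to_sign),  # reported alongside the average
        "value_in_flight": sum(d.value for d in out),
        "stuck": [d.name for d in out
                  if (today - d.sent_on).days > stuck_after_days],
    }


def followup_order(docs, today):
    """Assumed rule: longest wait first, higher value breaks ties."""
    out = [d for d in docs if d.status == "out"]
    out.sort(key=lambda d: ((today - d.sent_on).days, d.value), reverse=True)
    return [d.name for d in out]


# Hypothetical sample documents, for illustration only.
today = date(2025, 3, 31)
docs = [
    Doc("NDA A", "signed", 0, date(2025, 3, 1), date(2025, 3, 4)),
    Doc("Quote B", "signed", 5000, date(2025, 3, 10), date(2025, 3, 17)),
    Doc("Contract C", "out", 12000, date(2025, 3, 5)),
    Doc("Quote D", "out", 30000, date(2025, 3, 25)),
]
report = velocity_report(docs, today)
order = followup_order(docs, today)
print(report)
print(order)
```

Stating the sample size matters because the average covers signed documents only: anything still out for signature is left out of it, so a short average can sit next to several stuck documents.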

Atlassian

Auto-connect

Search, read and update Jira, Confluence, Bitbucket, Loom and other Atlassian apps with your existing Atlassian permissions.

HubSpot

Auto-connect

CRM context for every answer, insight, and action

Linear

Auto-connect

Manage issues, projects & team workflows in Linear

ClickUp

Auto-connect

Project management & collaboration for teams & agents

monday.com

Auto-connect

monday.com project management & CRM for projects, tasks, portfolios, boards, workflows, milestones, dependencies, forms, dashboards, cross-project portfolio status, and critical paths.

Small Business

Pre-built small business workflows to help you run and grow your business. Supports most of the tools you already use. You approve every step that touches money or customers. Install it, then ask Claude to help you get onboarded.
