PandaDoc

Create, send, sign, and track documents

PandaDoc lets you create, send, and track documents for signature directly from your Claude conversation. Ask Claude to prepare an NDA from your existing templates, send a proposal to a client, check which contracts are still waiting to be signed, or pull the complete audit trail for any document. Connect your PandaDoc account to manage your entire document workflow without leaving the conversation.

Tools

  • pandadoc_documents_create
  • pandadoc_documents_create_from_markdown
  • pandadoc_documents_update
  • pandadoc_documents_send
  • pandadoc_documents_status_get
  • pandadoc_documents_status_change
  • pandadoc_documents_details_get
  • pandadoc_documents_summary_get
  • pandadoc_documents_content_get
  • pandadoc_documents_list
  • pandadoc_documents_search

Only use plugins from developers you trust. Anthropic does not control which tools developers make available and cannot verify that they will work as intended or that they won’t change.

Other plugins

Google Drive

Search, read, and upload files instantly

By Google

Microsoft 365

Access SharePoint, OneDrive, Outlook, and Teams directly in Claude

By Anthropic

Slack

Auto-connect

Send messages, create canvases, and fetch Slack data

By Slack

Notion

Auto-connect

Connect your Notion workspace to search, update, and power workflows across tools

By Notion

Atlassian

Auto-connect

Search, read, and update Jira, Confluence, Bitbucket, Loom, and other Atlassian apps with your existing Atlassian permissions

By Atlassian

Linear

Auto-connect

Manage issues, projects, and team workflows in Linear

By Linear (Linear Orbit, Inc.)
