PanOS MCP

Control Palo Alto Networks PA-Series firewalls and Panorama with AI. The plugin provides 117 tools across 16 modules, covering security policies, NAT, objects, VPN, logs, WildFire, GlobalProtect, decryption, and more. It supports staged commits and read-only inspection. For multi-firewall setups, use the CLI mode; see github.com/apius-tech/Palo-MCP.
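
As a rough picture of staged commits, here is a minimal in-memory sketch. It follows the usual PAN-OS model, where edits go to a candidate configuration and take effect only when committed to the running configuration. The StagedConfig class, its methods, and the route entries are hypothetical and are not part of the plugin's API.

```python
import copy


class StagedConfig:
    """Hypothetical model of staged commits; not the Palo-MCP API."""

    def __init__(self, running):
        self.running = copy.deepcopy(running)    # configuration in effect
        self.candidate = copy.deepcopy(running)  # working copy for edits

    def stage(self, key, value):
        """Change the candidate only; the running config is untouched."""
        self.candidate[key] = value

    def pending(self):
        """Return candidate entries that are new or differ from running."""
        return {k: v for k, v in self.candidate.items()
                if k not in self.running or self.running[k] != v}

    def commit(self):
        """Promote the candidate to the running config."""
        self.running = copy.deepcopy(self.candidate)


# Hypothetical route names mapped to documentation-range next hops.
fw = StagedConfig({"default-route": "192.0.2.1"})
fw.stage("branch-route", "198.51.100.1")
print(fw.pending())  # {'branch-route': '198.51.100.1'}
fw.commit()
print(fw.pending())  # {}
```

Separating staging from committing leaves a point where a person can review the pending changes before they affect traffic.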

Tools (24 of 117 listed)

  • get_firewall_info
  • get_ha_status
  • get_active_sessions
  • get_system_resources
  • get_interfaces
  • get_zones
  • get_routing_table
  • get_arp_table
  • get_vlans
  • get_dhcp_leases
  • get_dns_proxy
  • get_static_routes
  • add_static_route
  • delete_static_route
  • get_security_rules
  • get_security_profiles
  • get_security_profile_groups
  • get_pbf_rules
  • get_dos_profiles
  • get_qos_rules
  • get_address_objects
  • get_address_groups
  • get_service_objects
  • get_service_groups
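
To show how a client might invoke one of these tools, the sketch below builds a Model Context Protocol tools/call request (JSON-RPC 2.0) and applies a client-side check that allows only tools whose names start with get_. The build_call helper is hypothetical, and the request is only constructed, not sent.

```python
import json


def build_call(request_id, tool, arguments=None, read_only=True):
    """Hypothetical helper: serialize an MCP tools/call request."""
    # The helper's own rule: allow only get_* tools.
    if read_only and not tool.startswith("get_"):
        raise PermissionError(f"{tool} is blocked in read-only mode")
    return json.dumps({
        "jsonrpc": "2.0",
        "id": request_id,
        "method": "tools/call",
        "params": {"name": tool, "arguments": arguments or {}},
    })


request = build_call(1, "get_zones")
print(request)

try:
    build_call(2, "delete_static_route")
except PermissionError as err:
    print(err)  # delete_static_route is blocked in read-only mode
```

Under this rule, add_static_route and delete_static_route are the only listed tools that would be blocked. The actual argument schema for each tool comes from the server's tools/list response.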

Only use plugins from developers you trust. Anthropic does not control which tools developers make available and cannot verify that they will work as intended or that they won’t change.
