Paperform

Create beautiful forms that do more. Take payments and bookings, get documents signed, automate what happens next and analyse the responses.

What’s included

  • Paperform: Connects to api.paperform.app

  • build-a-form: Build a new Paperform form from a description, refine it, publish it after confirmation and share the live link. Use when the user says "make me a form", "build a survey", "create a signup/contact/fee…
  • build-a-workflow: Build a Stepper workflow that acts on a trigger (a new form submission, a schedule, a webhook or an app event), test its steps, and publish it after confirmation. Use when the user says "when someone…
  • client-onboarding: Set up a client onboarding flow across Paperform, Stepper and Papersign - an intake form, a workflow that records each new client in another app, and an agreement sent for signature. Use when the user…
  • document-to-form: Turn an uploaded PDF, document or pasted text into an online Paperform form. Use when the user says "turn this PDF into a form", "make this paper form online", "convert this document/questionnaire int…
  • event-registration-with-payment: Build an event or workshop registration form that collects attendee details and takes payment, then publish it after confirmation. Use when the user says "registration form with payment", "sell ticket…
  • send-for-signature: Prepare a Papersign document from a template and send it for e-signature only after explicit confirmation. Use when the user says "send this for signature", "get this contract signed", "send an agreem…
  • summarise-responses: Find a form's submissions, filter them (for example by date) and summarise what respondents said, with counts taken only from the data. Use when the user says "summarise responses", "what did people s…
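
The summarise-responses item filters submissions by date and takes its counts only from the data. A minimal sketch of that idea follows, assuming the submissions are already loaded as Python dictionaries. The function name, the record shape ("submitted", "answers"), the "attending" field and the sample records are all hypothetical; none of them come from Paperform's API or the plugin's own code.

```python
from collections import Counter
from datetime import date


def summarise(submissions, field, start, end):
    """Count the answers to `field` for submissions dated start..end inclusive.

    Assumption: each submission is a hypothetical dict with a "submitted"
    date and an "answers" dict. This is not Paperform's data format.
    """
    # Keep only submissions inside the date range.
    in_range = [s for s in submissions if start <= s["submitted"] <= end]
    # Tally only answers that exist; skipped questions add nothing.
    counts = Counter(
        s["answers"][field] for s in in_range if field in s["answers"]
    )
    return {
        "total": len(in_range),
        "answered": sum(counts.values()),
        "counts": dict(counts),
    }


# Made-up sample records, for illustration only.
sample = [
    {"submitted": date(2024, 5, 1), "answers": {"attending": "Yes"}},
    {"submitted": date(2024, 5, 3), "answers": {"attending": "No"}},
    {"submitted": date(2024, 5, 4), "answers": {}},  # question skipped
    {"submitted": date(2024, 6, 10), "answers": {"attending": "Yes"}},  # outside May
]

may = summarise(sample, "attending", date(2024, 5, 1), date(2024, 5, 31))
print(may)  # {'total': 3, 'answered': 2, 'counts': {'Yes': 1, 'No': 1}}
```

Reporting "total" and "answered" separately keeps skipped questions visible, so a summary never implies more answers than were submitted.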

Small Business

Pre-built workflows to help you run and grow your small business. Supports most of the tools you already use. You approve every step that touches money or customers. Install it, then ask Claude to help you get onboarded.

Atlassian

Auto-connect

Search, read and update Jira, Confluence, Bitbucket, Loom and other Atlassian apps with your existing Atlassian permissions.

Linear

Auto-connect

Manage issues, projects and team workflows in Linear.

ClickUp

Auto-connect

Project management and collaboration for teams and agents.

monday.com

Auto-connect

Project management and CRM on monday.com, covering projects, tasks, portfolios, boards, workflows, milestones, dependencies, forms, dashboards, cross-project portfolio status and critical paths.

Google Drive

Search, read and upload files instantly.
