Papermark

Manage your data rooms and tracked documents from Claude

Connect Claude to your Papermark data room, the secure workspace where modern deal teams manage the documents that matter most.

Use natural language to create data room structures; upload documents and new versions; generate secure share links with expiration dates, NDAs, and dynamic watermarks; search across files; and review page-level analytics to see exactly what buyers and investors are reading.

No context switching. No security compromises.

Built for private equity firms, finance teams, venture capital investors, and founders, Papermark is SOC 2 Type II and ISO 27001 certified.

Tools

  • add_document_version
  • attach_dataroom_document
  • create_dataroom
  • create_dataroom_folder
  • create_folder
  • create_link
  • delete_dataroom
  • delete_dataroom_folder
  • delete_document
  • delete_folder
  • delete_link
  • detach_dataroom_document
  • get_dataroom
  • get_dataroom_analytics
  • get_dataroom_folder
  • get_document
  • get_document_analytics
  • get_document_version
  • get_folder
  • get_link
  • get_link_analytics
  • get_view_analytics
  • get_visitor
  • list_dataroom_documents

Only use plugins from developers you trust. Anthropic does not control which tools developers make available and cannot verify that they will work as intended or that they won’t change.
