PaperOffice

Built for companies. Ready for AI agents. The headless DMS for Claude: search, read, extract, approve, send for signing and archive documents in your own account, with your permissions.

PaperOffice is the headless document management system (DMS) for Claude. Connect your company account, and Claude works with your business documents: invoices, contracts, delivery notes, HR files, scans and phone photos. There is nothing to upload into the chat. Your documents stay in PaperOffice, and Claude works on them in place through more than 300 tools that form a complete document operations layer.

Try asking Claude:

• "Which supplier invoices are due this month?"

• "Find our lease agreement and tell me the last day for notice."

• "Check this delivery note against the order."

• "Start our approval workflow for the new invoices."

• "Redact the personal data in these HR files before I share them."

What Claude can do for you:

• Find documents by what they say, scans included: search by full text, OCR text, meaning and entities.

• Read text and extracted fields, with each value linked to its location in the original document.

• Import and classify documents, run AI-OCR on printed text, tables and handwriting, and manage versions.

• Start workflows, send documents to human review, request e-signatures, place legal holds.

• Redact personal data, translate, convert, merge and compress PDFs.

• Get overviews of document volumes, due dates, finances and audit findings.

• Validate VAT IDs, addresses, email addresses and phone numbers.
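
To illustrate why tying an extracted value to its place in the original matters, here is a minimal sketch. The record layout (a page number plus character offsets), the names ExtractedField and matches_source, and the sample invoice text are all hypothetical; PaperOffice's actual response format may look different.

```python
from dataclasses import dataclass


@dataclass(frozen=True)
class ExtractedField:
    # Hypothetical layout, not PaperOffice's actual schema.
    name: str
    value: str
    page: int   # 1-based page number
    start: int  # offset of the first character on that page
    end: int    # offset just past the last character


def matches_source(field: ExtractedField, pages: list) -> bool:
    """Return True if the value appears verbatim at its recorded location."""
    if not 1 <= field.page <= len(pages):
        return False  # the recorded page does not exist in this document
    return pages[field.page - 1][field.start:field.end] == field.value


# Made-up page text, for illustration only.
pages = ["Invoice 1001", "Due date: 2025-03-31"]
due = ExtractedField("due_date", "2025-03-31", page=2, start=10, end=20)
print(matches_source(due, pages))  # True
```

Because the location travels with the value, a reviewer can check a figure against the source page instead of trusting the extraction blindly.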

Safe by design: Claude signs in with OAuth and acts only as you, with your existing permissions and workspace rules. Every tool carries one of three labels (read-only, writing, or deleting and sending), so any action that changes something can require your confirmation. Signatures stay with people: Claude sends the signing request, and the signer signs on the signing page with an SMS code.
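
A minimal sketch of how such labels could gate a tool call, in a client that runs read-only tools directly and asks before anything else. The two tool names are placeholders, and the may_run helper and the confirm callback are the example's own, not the actual implementation.

```python
from enum import Enum
from typing import Callable


class Label(Enum):
    READ_ONLY = "read-only"
    WRITING = "writing"
    DELETING_SENDING = "deleting and sending"


# Placeholder tool names with sample labels.
TOOL_LABELS = {
    "example_read_tool": Label.READ_ONLY,
    "example_write_tool": Label.WRITING,
}


def may_run(tool: str, confirm: Callable[[str], bool]) -> bool:
    """Hypothetical gate: allow read-only tools, ask the user about the rest."""
    label = TOOL_LABELS.get(tool)
    if label is Label.READ_ONLY:
        return True  # nothing changes, so no prompt is needed
    # Tools without a known label also go to the user.
    text = label.value if label is not None else "unlabelled"
    return confirm(f"Allow {tool} ({text})?")


# A user who declines every prompt still gets read-only results.
print(may_run("example_read_tool", lambda prompt: False))   # True
print(may_run("example_write_tool", lambda prompt: False))  # False
```

Sending unlabelled tools to the user is the cautious default: a missing label never lets a change through unasked.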

Your documents are stored in PaperOffice's own EU data center or on your own NAS or server (BYOS). PaperOffice holds ISO 27001 certification and a SOC 2 Type II attestation.

Claude provides the intelligence. PaperOffice provides the document infrastructure behind it.

Tools

  • po_aiocr_analyze
  • po_analytics_audit_center_get
  • po_analytics_contacts_financial_get
  • po_analytics_contacts_stats_get
  • po_analytics_distribution_get
  • po_analytics_document_activity_get
  • po_analytics_due_dates_get
  • po_analytics_financial_flow_get
  • po_analytics_financial_overdue_get
  • po_analytics_financial_summary_get
  • po_analytics_heatmap_get
  • po_analytics_meta_fields_get
  • po_analytics_overview_get
  • po_analytics_trends_get
  • po_analytics_user_activity_get
  • po_anonymization_anonymize
  • po_anonymization_pii_detect
  • po_anonymization_redaction_apply
  • po_bi_dashboard_get
  • po_bi_document_stats_get
  • po_bi_field_analysis_get
  • po_bi_trends_get
  • po_bi_workspace_metrics_get
  • po_compliance_activate_worm

Only use plugins from developers you trust. Anthropic does not control which tools developers make available and cannot verify that they will work as intended or that they won’t change.