Papers with Code

Search and read AI/ML papers, find related work and paper lineage, browse tasks, methods, conferences, and organizations, and inspect benchmark leaderboards through the public Papers with Code catalog.

What’s included

  • Paperswithcode: Connects to paperswithcode.co

  • pwc-mcp: Papers With Code MCP tools for searching and reading AI/ML papers, discovering recent and trending research, finding related work and paper lineage, browsing tasks, methods, conferences, organizations…

Superpowers

Core skills library for Claude Code: TDD, debugging, collaboration patterns, and proven techniques

ElevenLabs

Manage your ElevenAgents voice agents in your chat

PubMed

Search biomedical literature from PubMed

Firecrawl

Search and extract web data

monday.com

monday.com project management & CRM for projects, tasks, portfolios, boards, workflows, milestones, dependencies, forms, dashboards, cross-project portfolio status, and critical paths.

Consensus

Explore scientific research
