Parallel

Web search, research, and scraping for public pages. Without an account, you can search the web and read pages: find sources for a fact check or competitor analysis, extract data from pricing pages, or check code examples against API docs. Sign in for deep research with citations. CLI skills add data enrichment, FindAll, and web monitoring for company and market research. Eligible users can also search flights and compare prices with Shopping.

What’s included

  • migrate-to-parallel: Migrate Exa, Tavily, Perplexity, or Firecrawl web-data integrations completely to the appropriate Parallel products while preserving application behavior. Use when replacing these providers' SDKs or R…
  • parallel-api: Build apps and agents on the Parallel API: Search, Extract, Responses, Task, Decisions and Monitor, through the parallel-web Python and TypeScript SDKs or REST. Use when writing, reviewing or debuggin…
  • parallel-cli-setup: Install or upgrade the Parallel CLI, authenticate, and check the account balance.
  • parallel-data-enrichment: Bulk data enrichment. Adds web-sourced fields (CEO names, funding, contact info) to lists of companies, people, or products. Use for enriching CSV files or inline data. Supports multi-turn: pass --pre…
  • parallel-decide: CLI-backed decisions grounded in current web evidence. Use when the user asks for a yes/no probability, a choice among named options, or a score on an ordered scale, such as whether it will rain tomor…
  • parallel-deep-research: ONLY use when user explicitly says 'deep research', 'exhaustive', 'comprehensive report', or 'thorough investigation'. Slower and more expensive than parallel-web-search. For normal research/lookup re…

  • parallel-subagent: Runs parallel-cli commands and returns output. Cannot read files.
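
The usage rule for parallel-deep-research can be sketched as a simple routing check. This is a minimal illustration, not how the plugin or Claude actually selects skills. The trigger phrases and skill names come from the list above; the function name choose_research_skill, the case-insensitive substring matching, and the fallback to parallel-web-search are assumptions.

```python
# Trigger phrases quoted from the parallel-deep-research description.
DEEP_RESEARCH_TRIGGERS = (
    "deep research",
    "exhaustive",
    "comprehensive report",
    "thorough investigation",
)


def choose_research_skill(request: str) -> str:
    """Hypothetical helper: pick a skill name for a research request."""
    text = request.casefold()  # ignore letter case when matching
    # Assumption: a plain substring match counts as "explicitly says".
    if any(phrase in text for phrase in DEEP_RESEARCH_TRIGGERS):
        return "parallel-deep-research"
    # Assumption: other requests go to the faster, cheaper skill.
    return "parallel-web-search"


print(choose_research_skill("Write a comprehensive report on EV pricing"))
print(choose_research_skill("Who is the CEO of this company?"))
```

Defaulting to the cheaper skill keeps the slower, more expensive one opt-in. Substring matching is crude: a request for a "non-exhaustive" list would still trigger deep research in this sketch.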

Small Business

Pre-built workflows to help you run and grow your small business. Supports most of the tools you already use. You approve every step that touches money or customers. Install it, then ask Claude to help you get onboarded.

Google Drive

Search, read, and upload files instantly.

Microsoft 365

Access SharePoint, OneDrive, Outlook, and Teams directly in Claude.

Slack

Auto-connect

Send messages, create canvases, and fetch Slack data.

Notion

Auto-connect

Connect your Notion workspace to search and update content and power workflows across tools.

Atlassian

Auto-connect

Search, read, and update Jira, Confluence, Bitbucket, Loom, and other Atlassian apps with your existing Atlassian permissions.
