Parallel Search

Web search, web research, and web scraping for public pages. Fact-check claims, find sources, and extract quotes from API docs. Get deep research reports with citations to original sources.

Search the web, read specific pages, and compare sources side by side. Use Parallel for company research, image search, or a web research report with citations. You can also search specialized sources and set up web monitoring to track changes over time.

Try asking Parallel

• Find the original study behind the claim that it takes 66 days to form a habit. What did the researchers actually measure?

• Compare the free plans for Notion and Asana. How many guests does each allow? Cite both pricing pages.

• Find the latest stable Python release. Quote the release date and link to the official announcement.

Search, Fetch, Decisions, and fast image search work without a Parallel account, subject to usage limits. Research, advanced image search, and monitoring require sign-in. Tool availability varies by account and client. Signed-in calls are billed at Parallel’s API rates after any included usage. Each scheduled monitor run is billed.

Tools

  • web_search
  • web_fetch
  • web_research
  • web_decisions
  • find_verticals
  • search_vertical
  • image_search
  • send_feedback
  • web_monitor_create
  • web_monitor_list
  • web_monitor_events
  • web_monitor_cancel
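
The sign-in rules can be matched to these tool names. This is a minimal sketch, assuming that Search, Fetch, Decisions, Research, and monitoring correspond to the similarly named tools. The requires_sign_in helper is hypothetical, not part of Parallel's API.

```python
from typing import Optional

# Assumed mapping from feature names to tool names.
NO_ACCOUNT = {"web_search", "web_fetch", "web_decisions"}
SIGN_IN = {
    "web_research",
    "web_monitor_create",
    "web_monitor_list",
    "web_monitor_events",
    "web_monitor_cancel",
}


def requires_sign_in(tool: str) -> Optional[bool]:
    """Hypothetical helper: True, False, or None when the rule is unstated."""
    if tool in SIGN_IN:
        return True
    if tool in NO_ACCOUNT:
        return False
    # No single rule is stated for the remaining tools, so do not guess.
    return None


print(requires_sign_in("web_fetch"))  # prints False
print(requires_sign_in("web_research"))  # prints True
print(requires_sign_in("find_verticals"))  # prints None
```

The helper returns None for find_verticals, search_vertical, and send_feedback because the listing does not say whether they need an account. It also returns None for image_search, because the listing gives different rules for fast and advanced image search.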

Only use plugins from developers you trust. Anthropic does not control which tools developers make available and cannot verify that they will work as intended or that they won’t change.
