Parcel
Anthropic verified
Organize your job search. Compare job roles, tailor resumes and cover letters, and prepare for interviews using your saved career profile and job details.
- Made by Simon Ho
Other plugins
Frontend Design
Anthropic verified
Frontend design skill for UI/UX implementation
Superpowers
Anthropic verified
Core skills library for Claude Code: TDD, debugging, collaboration patterns, and proven techniques
Code Review
Anthropic verified
Automated code review for pull requests using multiple specialized agents with confidence-based scoring
Context7
Anthropic verified
Upstash Context7 MCP server for up-to-date documentation lookup. Connects to Context7's hosted remote MCP server (https://mcp.context7.com/mcp) to pull version-specific documentation and code examples directly from source repositories into your LLM context. No local Node.js or npx required. Authenticate with Context7 when prompted.
Code Simplifier
Anthropic verified
Agent that simplifies and refines code for clarity, consistency, and maintainability while preserving functionality
Playwright
Anthropic verified
Browser automation and end-to-end testing MCP server by Microsoft. Enables Claude to interact with web pages, take screenshots, fill forms, click elements, and perform automated browser testing workflows.
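
The Context7 entry notes that its hosted server needs no local Node.js or npx. A minimal sketch of why, assuming an MCP client that reads a JSON config with an mcpServers map: a remote server is described by a URL, while a local one is described by a command the client must launch. Only the Context7 URL comes from the listing; the config keys are assumptions, and the helper functions, the server labels, and the package name are hypothetical. This is not the plugin's own configuration.

```python
import json


def remote_server(url: str) -> dict:
    """Hypothetical helper: a hosted server needs only an endpoint URL."""
    # Assumption: the client accepts "type" and "url" keys for HTTP servers.
    return {"type": "http", "url": url}


def local_server(command: str, args: list) -> dict:
    """Hypothetical helper: a local server is a process the client spawns."""
    # Assumption: the client accepts "command" and "args" keys.
    return {"command": command, "args": list(args)}


# Assumption: servers are grouped under a top-level "mcpServers" key.
config = {
    "mcpServers": {
        # URL from the listing; there is no command, so nothing runs locally.
        "context7": remote_server("https://mcp.context7.com/mcp"),
        # Hypothetical package, shown only for contrast; npx requires Node.js.
        "local-example": local_server("npx", ["hypothetical-mcp-package"]),
    }
}

# Serialize the config as the JSON text a client might read.
config_json = json.dumps(config, indent=2)
print(config_json)
```

No credentials appear in the remote entry, since the listing says to authenticate with Context7 when prompted.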