Passport & ID Photo

Makes a passport or ID photo from a photo in your MegaScenes library. The result has a plain white or light grey background and is cropped and sized at 300 dpi to the US, EU/UK/Italy, Canada, India, China, Japan or Australia format, with an optional 4x6 in or 10x15 cm print sheet. The face is not retouched.
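
The sizing arithmetic can be sketched as below: convert a physical format to pixels at 300 dpi, then count how many copies fit on a print sheet. This is a minimal illustration, not the plugin's own code. The photo dimensions (2x2 in for the US, 35x45 mm for EU/UK/Italy), the margin-free grid layout, and all names in the snippet are assumptions.

```python
MM_PER_INCH = 25.4
DPI = 300  # output resolution stated in the description

# Assumption: commonly used (width, height) photo sizes in mm.
PHOTO_MM = {"US": (50.8, 50.8), "EU/UK/Italy": (35.0, 45.0)}
# The two print sheets from the description, as (width, height) in mm.
SHEET_MM = {"4x6 in": (101.6, 152.4), "10x15 cm": (100.0, 150.0)}


def to_pixels(size_mm, dpi=DPI):
    """Hypothetical helper: convert (width, height) in mm to whole pixels."""
    return tuple(round(mm * dpi / MM_PER_INCH) for mm in size_mm)


def copies_per_sheet(photo_mm, sheet_mm):
    """Hypothetical helper: count copies in a uniform grid.

    Assumption: no margins or cutting gaps, all copies share one orientation.
    """
    pw, ph = to_pixels(photo_mm)
    sw, sh = to_pixels(sheet_mm)
    upright = (sw // pw) * (sh // ph)
    rotated = (sw // ph) * (sh // pw)  # every copy turned by 90 degrees
    return max(upright, rotated)


print(to_pixels(PHOTO_MM["US"]))           # (600, 600)
print(to_pixels(PHOTO_MM["EU/UK/Italy"]))  # (413, 531)
print(copies_per_sheet(PHOTO_MM["US"], SHEET_MM["4x6 in"]))             # 6
print(copies_per_sheet(PHOTO_MM["US"], SHEET_MM["10x15 cm"]))           # 2
print(copies_per_sheet(PHOTO_MM["EU/UK/Italy"], SHEET_MM["10x15 cm"]))  # 8
```

Under these assumptions the two sheets are not interchangeable: 10x15 cm is slightly smaller than 4x6 in on both sides, which drops the 2x2 in count from six to two. A layout with cutting gaps may fit fewer copies.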

Other plugins

Frontend Design

Frontend design skill for UI/UX implementation

Superpowers

Core skills library for Claude Code: test-driven development (TDD), debugging, collaboration patterns, and proven techniques

Code Review

Automated code review for pull requests using multiple specialized agents with confidence-based scoring

Context7

Upstash Context7 MCP server for up-to-date documentation lookup. Connects to Context7's hosted remote MCP server (https://mcp.context7.com/mcp) to pull version-specific documentation and code examples directly from source repositories into your LLM context. No local Node.js or npx is required. Authenticate with Context7 when prompted.

Code Simplifier

Agent that simplifies and refines code for clarity, consistency, and maintainability while preserving functionality

Playwright

Browser automation and end-to-end testing MCP server by Microsoft. Enables Claude to interact with web pages, take screenshots, fill forms, click elements, and run automated browser tests.