Pasteapp

A local Model Context Protocol (MCP) server bridge for Paste. It gives Claude Desktop, Claude Code, Cursor, Codex, and other AI tools access to your Mac clipboard history and pinboards.

  • Developer tier: Verified (verified plugins come from developers whose identity Anthropic has verified)
  • Made by Paste Team ApS (https://pasteapp.io)

Tools

  • paste_status

Only use plugins from developers you trust. Anthropic does not control which tools developers make available and cannot verify that they will work as intended or that they won’t change.

Other plugins

Gmail

Draft replies, summarize threads, and search your inbox

By Google

Google Calendar

Manage your schedule and coordinate meetings effortlessly

By Google

Google Drive

Search, read, and upload files instantly

By Google

Shopping by Supraise

Shop Amazon, Walmart, Target, Best Buy, and more in one place: compare prices, find gifts, and pay on Supraise.

By Supraise

Microsoft 365

Access SharePoint, OneDrive, Outlook, and Teams directly in Claude

By Anthropic

Rampify

SEO and AI search visibility: site audits, keyword research, Search Console insights, and fix-ready specs for your codebase

By Rampify
