Patchstack

Connect a JS/Node project to Patchstack: check its packages for known vulnerabilities, add runtime protection, and get one link to connect your Patchstack account.

What’s included

  • next: Say where the project's Patchstack setup stands and the one thing to do now. Use after Patchstack setup when the person says "done", "next", "what now?", asks whether their Patchstack account is conne…
  • setup: Set up Patchstack in the current JS/Node project by checking its packages for known vulnerabilities, adding runtime protection, and giving the person one link to connect their Patchstack account. Use when the…

Superpowers

Core skills library for Claude Code: TDD, debugging, collaboration patterns, and proven techniques

Supabase

Auto-connect

Manage databases, authentication, and storage

Cloudflare

Build websites and applications, and manage your Cloudflare account

Playwright

Microsoft's MCP server for browser automation and end-to-end testing. Enables Claude to interact with web pages, take screenshots, fill forms, click elements, and run automated browser testing workflows.

Atlassian

Auto-connect

Search, read and update Jira, Confluence, Bitbucket, Loom and other Atlassian apps with your existing Atlassian permissions.

Figma

Auto-connect

Generate diagrams and better code from Figma context
