Pathmode

Connect AI agents to your Intent Layer. Get strategic context, dependency graphs, and implementation prompts.

The Pathmode MCP Server connects Claude Code, Cursor, and other AI agents to your product team's Intent Layer. Agents receive structured specifications (objectives, outcomes, constraints, edge cases), dependency graph analysis (critical path, bottlenecks, cycles), and workspace strategy context, so they build the right thing, not just anything.
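
To make the three graph analyses concrete, here is a minimal sketch on a toy set of intents. It is not Pathmode's implementation. The intent names, effort values, and function names are hypothetical, and the definitions are assumptions: the critical path is taken as the dependency chain with the largest total effort, and a bottleneck as an intent that blocks many others, directly or transitively.

```python
from graphlib import CycleError, TopologicalSorter  # Python 3.9+

# Hypothetical data: each intent maps to the intents it depends on.
deps = {
    "auth": [],
    "billing": ["auth"],
    "profiles": ["auth"],
    "checkout": ["billing", "profiles"],
}
# Hypothetical effort estimates (arbitrary units).
effort = {"auth": 3, "billing": 5, "profiles": 2, "checkout": 4}


def find_cycle(graph):
    """Return one dependency cycle as a list of nodes, or None if acyclic."""
    try:
        TopologicalSorter(graph).prepare()
    except CycleError as err:
        return err.args[1]  # first and last entries are the same node
    return None


def critical_path(graph, cost):
    """Assumed definition: the chain with the largest summed cost."""
    finish, prev = {}, {}
    for node in TopologicalSorter(graph).static_order():
        # Dependencies come first in this order, so their totals are known.
        parent = max(graph.get(node, []), key=finish.get, default=None)
        finish[node] = cost[node] + (0 if parent is None else finish[parent])
        prev[node] = parent
    node, path = max(finish, key=finish.get), []
    while node is not None:  # walk back from the latest-finishing intent
        path.append(node)
        node = prev[node]
    return path[::-1]


def blocked_counts(graph):
    """Assumed bottleneck score: how many intents wait on each intent."""
    upstream = {}
    for node in TopologicalSorter(graph).static_order():
        upstream[node] = set()
        for dep in graph.get(node, []):
            upstream[node] |= {dep} | upstream[dep]
    return {n: sum(n in ups for ups in upstream.values()) for n in upstream}


print(find_cycle(deps))              # None
print(critical_path(deps, effort))   # ['auth', 'billing', 'checkout']
print(blocked_counts(deps)["auth"])  # 3
```

The cycle check comes first because the other two calculations need a topological order, which exists only for an acyclic graph.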

Tools

  • get_current_intent
  • list_intents
  • get_intent
  • get_intent_relations
  • search_intents
  • analyze_intent_graph
  • export_context
  • sync_context
  • get_agent_prompt
  • get_workspace
  • get_constitution
  • update_intent_status
  • log_implementation_note
  • record_implementation_finding
  • create_intent
  • update_intent
  • query_evidence
  • create_evidence
  • link_evidence
  • verify_implementation
  • intent_save
  • intent_export
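
An MCP client discovers and invokes tools like these through JSON-RPC 2.0 messages (tools/list and tools/call). The sketch below only builds such messages; it does not connect to a server and leaves out protocol version negotiation. The tool name comes from the list above. The helper functions are hypothetical, and the tool call's arguments are left empty; the real schemas are whatever the server returns from tools/list.

```python
import itertools
import json

_ids = itertools.count(1)  # each request needs its own id


def rpc(method, params=None):
    """Hypothetical helper: serialize one JSON-RPC 2.0 request."""
    message = {"jsonrpc": "2.0", "id": next(_ids), "method": method}
    if params is not None:
        message["params"] = params
    return json.dumps(message)


def call_tool(name, **arguments):
    """Hypothetical helper: build an MCP tools/call request."""
    return rpc("tools/call", {"name": name, "arguments": arguments})


requests = [
    rpc("tools/list"),  # ask the server for tool names and input schemas
    # Add whatever arguments the tool's input schema from tools/list asks for.
    call_tool("get_current_intent"),
]

for request in requests:
    print(request)
```

Clients such as Claude Code and Cursor handle this exchange for you, so the messages mainly show what happens when an agent picks a tool.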

Only use plugins from developers you trust. Anthropic does not control which tools developers make available and cannot verify that they will work as intended or that they won’t change.
