Patlytics

Prior art, claims, and portfolio search

Patlytics brings concept-level, AI-native patent search into your assistant, matching on meaning rather than keywords. Describe an invention in plain prose to get the most relevant patents, look up any patent's claims, search the scientific literature, and pull your own organization's saved patents, all through structured, predictable tools rather than a black box.

The connector's five tools are read-only: semantic patent search (optionally anchored to a reference patent), patent lookup (bibliographic data and full claims), non-patent literature search (via OpenAlex), a listing of your organization's Workspace patents, and a listing of your Patent Vault patents. Because search is semantic, a richer description (how the invention works, the problem it solves, its components) returns better results.
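
One way to write such a description is to cover the problem, the mechanism, and the components in full sentences. The following is a minimal sketch of that idea. The helper build_search_description and the example invention are hypothetical.

```python
def build_search_description(
    problem: str,
    mechanism: str,
    components: list[str],
) -> str:
    """Hypothetical helper: turn invention details into a search description."""
    # Join the three kinds of detail into plain prose, not a keyword list.
    description = (
        f"The invention addresses {problem}. "
        f"It works by {mechanism}. "
        f"Its components include {', '.join(components)}."
    )
    return description


# Hypothetical invention, used only to show the shape of a rich query.
description = build_search_description(
    problem="uneven heating in battery packs",
    mechanism="routing coolant toward the hottest cells",
    components=["temperature sensors", "valves", "a controller"],
)
print(description)
```

Compared with a bare phrase such as "battery cooling", the assembled text gives a semantic search more concepts to match against.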

Access is for existing Patlytics users: each member signs in with their own account via OAuth, and results are scoped to their organization. Deeper work, such as freedom-to-operate opinions, infringement and invalidity claim charts, and patent drafting, runs in the Patlytics web app, which every result links to.

Tools

  • find_similar_patents
  • get_patent
  • list_portfolios
  • list_vault_patents
  • search_npl
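
Your assistant normally calls these tools for you, but it can help to see what a structured call might look like. This is a minimal sketch, assuming the connector speaks the Model Context Protocol (MCP), where a tool is invoked with a JSON-RPC 2.0 "tools/call" request. Only the five tool names come from the list above; the helper build_tool_call is hypothetical, and the argument name and value are placeholders. The sketch builds the message only and leaves out transport and OAuth sign-in.

```python
import json

# The five read-only tool names listed for this connector.
TOOLS = frozenset({
    "find_similar_patents",
    "get_patent",
    "list_portfolios",
    "list_vault_patents",
    "search_npl",
})


def build_tool_call(name: str, arguments: dict, request_id: int = 1) -> str:
    """Hypothetical helper: serialize a tools/call request (assumes MCP)."""
    # Reject names outside the listed tools before building a message.
    if name not in TOOLS:
        raise ValueError(f"unknown tool: {name}")
    return json.dumps({
        "jsonrpc": "2.0",
        "id": request_id,
        "method": "tools/call",
        "params": {"name": name, "arguments": arguments},
    })


# Placeholders: fill in the tool's real argument name and value.
request = build_tool_call("get_patent", {"<argument name>": "<value>"})
print(request)
```

If the MCP assumption holds, a "tools/list" request returns each tool's input schema, which is the place to confirm the real argument names.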

Only use plugins from developers you trust. Anthropic does not control which tools developers make available and cannot verify that they will work as intended or that they won’t change.