Patsnap IP Plugin

Patent search, analytics and IP intelligence in your AI assistant, for prior art, freedom to operate (FTO), patent landscapes and more. Every finding is traceable to its source.

  • Developer tier: Verified (verified plugins come from developers whose identity Anthropic has verified)
  • Made by: Patsnap
  • Categories: Legal, Law, Reference docs

What’s included

  • Patsnap IP: Connects to connect.patsnap.com

  • competitive-patent-analysis: Use when analyzing one company's strongest technology directions and representative patents. Confirm the company and its subsidiaries, verify patent families where data permits, explain each selected…
  • ip-eou-investigation: Use when looking for third-party products that may use your own patents. Find relevant patents, explain their key claim features, research competing products, and map the evidence into a comparison ma…
  • ip-fto-search: Use for freedom-to-operate research on a confirmed product and its target countries. Screen candidate patents, let the user choose which ones go into claim analysis, build claim charts, and produce a…
  • ip-innovation-harvesting: Use when turning real R&D problems, proposals or invention disclosures into patentable ideas. Keep the supplied facts, compare them with prior art, and list differences, experiments still needed and n…
  • ip-novelty-search: Use when checking whether an invention or technical proposal is new. Compare its features with the closest patents, verify the decisive evidence, and report novelty and inventive step separately in a…
  • ip-portfolio-analysis: Use when planning patent protection for a project or company. Combine your own coverage with competitor activity across set dates and countries to recommend technical directions, patent groups, filing…
  • patent-search-report-reviewer: Review and quality-check existing patent search, novelty and inventive-step, FTO, evidence-of-use (EoU) or invalidity search reports. Check search terms and queries, selected references, original evidence and support f…

Other plugins

Vercel

Auto-connect

Analyze, debug, and manage projects and deployments

Context7

Up-to-date docs for LLMs and AI code editors

Stripe

Payment processing and financial infrastructure tools

Legal

Speed up contract review, NDA triage, and compliance workflows for in-house legal teams. Draft legal briefs, organize precedent research, and manage institutional knowledge.

Legal Data Hunter

Search 23M+ legal docs in 160+ jurisdictions.

CourtListener

Legal research across millions of court records
