Paxton Legal Research

Research U.S. law in Claude, with citations you can open and verify.

Turn a legal research question into authorities you can inspect. Use Paxton in Claude to search U.S. statutes, regulations, rules, case law, and indexed Equal Employment Opportunity Commission (EEOC) and National Labor Relations Board (NLRB) decisions. Open source links, retrieve full source text, and review case citation relationships along with any available status information.

Start with a jurisdiction and a specific question. Ask Claude to find relevant authorities, read the supporting passages, and distinguish holdings from arguments or quoted material. Follow the citations to review the source yourself.

Already a Paxton customer? Connect and sign in with your Paxton account. Model Context Protocol (MCP) access is included at no separate fee and uses your existing account and organization access. New to Paxton? Get started at https://app.paxton.ai/sign-up, then connect once your account has legal research access. Claude workspace administrators may need to enable the connector.

This connector is read-only: it searches legal sources, not your private matter files, and cannot edit or upload documents. Legal research requires professional review. Search results and citation relationships do not establish that an authority is controlling, current, or sufficient for a legal proposition.

Tools

  • get_citator_info
  • get_source_text
  • search_administrative_decisions
  • search_case_law
  • search_legal_research
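
Claude calls these tools for you, but it can help to see what a call looks like. Here is a minimal sketch, assuming the connector uses the standard MCP tools/call request over JSON-RPC 2.0. Only the tool names come from the list above. The build_tool_call helper is hypothetical, and the argument name and value are placeholders. The sketch only builds the message and does not send it.

```python
import json
from itertools import count

# Tool names exactly as listed for the connector.
PAXTON_TOOLS = frozenset({
    "get_citator_info",
    "get_source_text",
    "search_administrative_decisions",
    "search_case_law",
    "search_legal_research",
})

# Each JSON-RPC request gets its own id so responses can be matched to it.
_request_ids = count(1)


def build_tool_call(name: str, arguments: dict) -> dict:
    """Hypothetical helper: build an MCP tools/call request for a listed tool."""
    if name not in PAXTON_TOOLS:
        raise ValueError(f"unknown tool: {name}")
    return {
        "jsonrpc": "2.0",
        "id": next(_request_ids),
        "method": "tools/call",
        "params": {"name": name, "arguments": arguments},
    }


# Replace the placeholders with the arguments from the tool's input schema.
request = build_tool_call(
    "search_case_law",
    {"<argument name>": "<value>"},
)
print(json.dumps(request, indent=2))
```

An MCP client would normally learn each tool's real argument names from the input schema returned by tools/list rather than hard-coding them.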

Only use plugins from developers you trust. Anthropic does not control which tools developers make available and cannot verify that they will work as intended or that they won’t change.
