Paybooc

Paybooc Shopping Rewards links and reward rates for partner online stores

Use Paybooc when you are shopping for a product and asking about the lowest or current price, price comparisons, value for money, discounts, sales, hot deals, coupons, cashback, rewards, or how to buy it for less. In addition to any discounts shown, it suggests Paybooc Shopping Rewards links to partner online stores (links that only this tool can create), along with each store's reward rate and a QR code for PC users. Rewards stack with store discounts, coupons, and card discounts for extra savings. Eligibility and payout follow each partner's terms.

It does not sell products, process payments, or look up prices. A product name is all it needs. It is not used for cash-equivalent items such as gift cards or precious metals.

Tools

  • paybooc_search_shopping_cashback

Only use plugins from developers you trust. Anthropic does not control which tools developers make available and cannot verify that they will work as intended or that they won’t change.

Other plugins

Shopify

Build, manage, and analyze your Shopify store

HubSpot

CRM context for every answer, insight, and action

Metricool Social Media Management

Schedule posts, and analyze and manage social media with AI

Windsor.ai

Report on 350+ sources, including Instagram, Meta Ads, Google Ads, Google Analytics, Google Search Console, Google Business Profile, YouTube, TikTok, and LinkedIn, and manage ads and posts.

Windsor.ai for Social Media

Analyze and post organic social content across Instagram, Facebook, TikTok, YouTube, LinkedIn, Threads, and Google Business Profile. Reply to comments and reviews, and update videos and listings.

Squarespace

Find a domain name for your next idea, and run your Squarespace store's orders, products and customers, all from Claude.
