Paycor WISE Assistant

Bring the intelligence of Paycor WISE Assistant into Claude. Paycor's AI-powered assistant helps users complete Paycor workflow tasks, find workforce insights, and answer HR and payroll questions.

Paycor WISE Assistant connects Claude to Paycor’s workforce intelligence experience, giving HR administrators a faster, more intuitive way to work with HR, payroll, time, attendance, and reporting information. Using natural language, users can ask about their workforce, get answers about HR functions, and receive guidance on supported administrative tasks, all without leaving Claude.

- Save time by reducing context switching: Access workforce information and Paycor process guidance directly in Claude.

- Get answers and insights faster: Ask questions in plain language, retrieve authorized information, and summarize workforce trends or reporting insights.

- Simplify HR and payroll work: Receive guidance for supported processes and complete common administrative workflows more efficiently.

- Turn information into understanding: Use Claude to summarize and explain available Paycor information, such as reports and process guidance, and to draft or transform HR-related content based on the information you can access.

- Maintain appropriate controls: Responses and available actions reflect the user’s Paycor account, role, and permissions, as well as the company’s configuration and enabled services.

Tools

- ask_wise
- create_wise_upload_ticket
- get_wise_file_status
- upload_wise_file
- upload_wise_workbook
- get_wise_workbook_status

Only use plugins from developers you trust. Anthropic does not control which tools developers make available and cannot verify that they will work as intended or that they won’t change.