Paycor WISE Assistant

Bring the intelligence of Paycor WISE Assistant into Claude. Paycor's AI-powered assistant helps users complete common Paycor workflow tasks, find workforce insights, and answer HR and payroll questions.

What’s included

  • ask-wise: This skill should be used whenever the user asks an HR, payroll, benefits, time, or employee-data question that should be answered from their Paycor data, for example "ask WISE", "check my PTO balanc…
  • send-excel-data-to-wise: ONLY for Claude for Excel (the Claude add-in running inside Microsoft Excel, with the workbook open and no file access). Use there when the user wants data from the open workbook stored in or processe…
  • upload-to-wise: This skill should be used whenever the user wants to put a document INTO their Paycor records, for example "attach this certificate to employee Z", "upload this signed form to Paycor", "file this W-4…

monday.com

Auto-connect

monday.com project management & CRM for projects, tasks, portfolios, boards, workflows, milestones, dependencies, forms, dashboards, cross-project portfolio status, and critical paths.

Small Business

Pre-built small business workflows to help you run and grow your business. Supports most of the tools you already use. You approve every step that touches money or customers. Install it, then ask Claude to help you get onboarded.

Atlassian

Auto-connect

Search, read and update Jira, Confluence, Bitbucket, Loom and other Atlassian apps with your existing Atlassian permissions.

HubSpot

Auto-connect

CRM context for every answer, insight, and action

Linear

Auto-connect

Manage issues, projects & team workflows in Linear

ClickUp

Auto-connect

Project management & collaboration for teams & agents
