Payhawk

Ask and act on company spend: cards, invoices, travel

Payhawk brings spend management into Claude. Ask about expenses, corporate cards, balances, budgets, suppliers and subscriptions in plain language and get a clear answer.

Employees can do all of the following in conversation: submit expenses and reimbursements, add receipts and have them matched automatically, log mileage, check card balances and limits, request new cards, and track where a payment or approval stands.

Managers and approvers can see everything waiting on them, review an expense with its documents and policy context, and approve or return it without leaving Claude.

Finance teams can close the month without hopping between screens:

  • Find close blockers, uncoded or unexported items, failed exports and missing documents
  • Review and recode expenses
  • Manage suppliers and purchase orders
  • Monitor budgets, balances and upcoming payments
  • Ask analytical questions (spend by team, trends, anomalies) that Payhawk's insights engine answers server-side
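
As a rough picture of a month-end check, here is a minimal sketch that groups expenses by what is holding them up. It assumes that uncoded items, unexported items, failed exports and missing documents each block the close. The `Expense` record, its fields and its status values are hypothetical and are not Payhawk's data model.

```python
from dataclasses import dataclass
from typing import Dict, List, Optional


# Assumption: hypothetical record and status values, not Payhawk's schema.
@dataclass(frozen=True)
class Expense:
    id: str
    category: Optional[str]  # None means the expense is not coded yet
    has_document: bool
    export_status: str  # "exported", "pending" or "failed"


def find_close_blockers(expenses: List[Expense]) -> Dict[str, List[str]]:
    """Group expense ids by the reason they would hold up the close."""
    blockers: Dict[str, List[str]] = {
        "uncoded": [],
        "unexported": [],
        "failed_export": [],
        "missing_document": [],
    }
    for expense in expenses:
        if expense.category is None:
            blockers["uncoded"].append(expense.id)
        if not expense.has_document:
            blockers["missing_document"].append(expense.id)
        # An expense is either still waiting for export or has failed, not both.
        if expense.export_status == "pending":
            blockers["unexported"].append(expense.id)
        elif expense.export_status == "failed":
            blockers["failed_export"].append(expense.id)
    return blockers


# Made-up sample data for illustration only.
report = find_close_blockers([
    Expense("e1", "travel", True, "exported"),
    Expense("e2", None, True, "pending"),
    Expense("e3", "software", False, "failed"),
])
print(report)
```

One expense can land in several groups, so a reviewer sees every fix it needs at once.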

Every action respects your organization's approval workflows, spend policies and roles. Writes are limited to what you could already do in the Payhawk app, and sensitive actions ask for confirmation before they run.

Requires an active Payhawk account. Connect with your Payhawk login via OAuth, so there are no API keys to manage.
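
To show why an OAuth login removes the need for a stored API key, here is a minimal sketch of the first step of an authorization code flow with PKCE (RFC 7636). The listing does not say which OAuth flow Payhawk uses, so this is a generic example, not Payhawk's own flow, and the endpoint, client id and redirect URI are hypothetical placeholders.

```python
import base64
import hashlib
import secrets
from urllib.parse import urlencode

# Placeholder values, not real Payhawk endpoints or credentials.
AUTHORIZE_URL = "https://auth.example.com/authorize"
CLIENT_ID = "example-client"
REDIRECT_URI = "https://client.example.com/callback"


def s256_challenge(verifier: str) -> str:
    """Return base64url(SHA-256(verifier)) without padding, per RFC 7636."""
    digest = hashlib.sha256(verifier.encode("ascii")).digest()
    return base64.urlsafe_b64encode(digest).rstrip(b"=").decode("ascii")


def build_login_url(verifier: str, state: str) -> str:
    """Build the URL the user opens to sign in and grant access."""
    params = {
        "response_type": "code",
        "client_id": CLIENT_ID,
        "redirect_uri": REDIRECT_URI,
        "state": state,  # checked on return to reject forged callbacks
        "code_challenge": s256_challenge(verifier),
        "code_challenge_method": "S256",
    }
    return f"{AUTHORIZE_URL}?{urlencode(params)}"


# The verifier is fresh for each login and is not included in the URL.
verifier = secrets.token_urlsafe(32)
login_url = build_login_url(verifier, secrets.token_urlsafe(16))
print(login_url)
```

In this flow the user signs in on the provider's page, and the client later trades the returned code plus the verifier for an access token. Nobody has to copy a long-lived key.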

About Payhawk

Payhawk is an AI-native spend management platform that orchestrates global money across Cards, Expenses, Travel, Accounts Payable and Procurement for maximum control, automation and savings. It provides a global money account on top of your ERP, combined with agents that enforce rules, policies and budgets on every payment, while giving employees an effortless spending experience. Headquartered in London with offices across Europe and the US, Payhawk serves mid-market and enterprise companies in 33 countries.

Tools

  • add_comment
  • approve_or_return
  • budgets
  • complete_expense_review
  • confirm_expense_subscription
  • create_card_request
  • create_expense
  • dispatch_widget_action
  • draft_playbook
  • execute_payql_query_async
  • get_agent_job_status
  • get_card
  • get_card_request
  • get_expense
  • get_expense_approval_status
  • get_expense_category
  • get_expense_report
  • get_fund_account
  • get_fx_rate
  • get_invoice_inbox
  • get_job_status
  • get_merchant
  • get_payql_catalog
  • get_playbook

Only use plugins from developers you trust. Anthropic does not control which tools developers make available and cannot verify that they will work as intended or that they won’t change.

Other plugins

Intuit Accountant Suite (Beta)

Categorize, reconcile, close and report on QuickBooks client books. Built for accounting and bookkeeping firms.

Intuit QuickBooks

Categorize bank transactions, reconcile accounts, send invoices, and run reports with QuickBooks in Claude.

Pennylane

Ask Claude about your Pennylane data (read-only): invoices, bank transactions, ledger, financial statements and VAT.

AnythingMCP

Connect Claude to SAP, weclapp, DATEV, Odoo, Etsy, Shopware, Billbee, Sendcloud, Deutsche Bahn, Telegram, Bundesbank and 180+ business APIs, or turn any REST, SOAP, GraphQL or SQL API into MCP tools.

Gemini

Connect AI assistants to live crypto markets, prediction markets and your trading accounts, all through our secure read-only plugin.

etoro

etoro. Where Our Collective Intelligence Meets Your Claude
