PayPal
PayPal development plugin for Claude: integrate payments, subscriptions, invoices, disputes, and more using PayPal's APIs and MCP server.
What’s included
- PayPal Sandbox: Connects to mcp.sandbox.paypal.com
- paypal-best-practices: PayPal integration guidance, code examples, and best practices. Use for checkout, card fields, BNPL, Pay Later, Venmo, subscriptions, invoicing, disputes, payouts, webhooks, APMs, JS SDK v5, JS SDK v6…
- paypal-routing: PayPal payments, subscriptions, checkout, invoices, disputes, webhooks, BNPL, Venmo, SDK, v5, v6, Fastlane, Braintree Fastlane, braintree-web, accelerated guest checkout. Routes PayPal developer quest…
- /doctor: Diagnose PayPal integration issues by scanning your codebase, environment, and API usage patterns, then offer targeted fixes
- /explain-error: Explain a PayPal API error code or message and provide actionable solutions
- /sandbox: Show PayPal sandbox setup, credentials, and developer dashboard resources
- /setup: Configure the PayPal plugin by verifying credentials, testing the MCP server connection, and showing the active environment
- /test-accounts: Show PayPal sandbox test accounts and scenario-specific testing tips
- PreToolUse: Runs before a tool call
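
The listing does not say how /setup verifies credentials. One plausible check is sketched here, assuming an OAuth 2.0 client credentials request against PayPal's sandbox REST token endpoint. The endpoint URL, the `access_token` response field, and the reading of HTTP 401 as "rejected" are assumptions, and both function names are hypothetical. This illustrates the idea and is not the plugin's own code.

```python
import base64
import json
import urllib.error
import urllib.request

# Assumption: sandbox REST token endpoint (not named in the listing above).
SANDBOX_TOKEN_URL = "https://api-m.sandbox.paypal.com/v1/oauth2/token"


def build_token_request(client_id: str, client_secret: str) -> urllib.request.Request:
    """Hypothetical helper: build an OAuth 2.0 client credentials request."""
    # HTTP Basic auth carries base64("client_id:client_secret").
    pair = f"{client_id}:{client_secret}".encode("utf-8")
    return urllib.request.Request(
        SANDBOX_TOKEN_URL,
        data=b"grant_type=client_credentials",
        headers={
            "Authorization": "Basic " + base64.b64encode(pair).decode("ascii"),
            "Content-Type": "application/x-www-form-urlencoded",
        },
        method="POST",
    )


def credentials_are_valid(client_id: str, client_secret: str) -> bool:
    """Hypothetical helper: report whether the sandbox issues a token."""
    request = build_token_request(client_id, client_secret)
    try:
        with urllib.request.urlopen(request, timeout=10) as response:
            # Assumption: a successful reply is JSON with an "access_token" field.
            return "access_token" in json.load(response)
    except urllib.error.HTTPError as error:
        if error.code == 401:  # Assumption: 401 means the credentials were rejected.
            return False
        raise  # Other failures say nothing about the credentials, so surface them.
```

Calling `credentials_are_valid` with a sandbox client ID and secret makes one network request. Building the request in a separate function lets you inspect its headers and body offline.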

