PayPal

Access PayPal payments platform

The PayPal MCP server lets AI agents interact with the PayPal platform. PayPal is a global online payments system that supports money transfers and serves as an electronic alternative to paper methods such as checks and money orders. Through this server, AI assistants can programmatically access and manage PayPal account information, transaction details, and payment processing, with tools covering products, disputes, invoices, orders, refunds, shipment tracking, and subscriptions.
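
MCP clients talk to servers with JSON-RPC 2.0 messages: tools/list discovers the available tools and tools/call invokes one by name. The following is a minimal sketch of how a client might build those two messages. It skips the transport, authentication, and initialization handshake. The helper mcp_request is hypothetical, and the arguments for list_invoices are placeholders, since the real input schema comes back in the tools/list response.

```python
import json


def mcp_request(request_id, method, params=None):
    """Hypothetical helper: serialize one JSON-RPC 2.0 request."""
    message = {"jsonrpc": "2.0", "id": request_id, "method": method}
    if params is not None:
        message["params"] = params
    return json.dumps(message)


# Ask the server which tools it exposes, along with their input schemas.
discover = mcp_request(1, "tools/list")

# Invoke one tool by name.
# Replace the placeholder arguments with fields from the tool's input schema.
call = mcp_request(2, "tools/call", {"name": "list_invoices", "arguments": {"<field>": "<value>"}})

print(discover)  # {"jsonrpc": "2.0", "id": 1, "method": "tools/list"}
print(call)
```

In practice the host application (Claude, in this case) sends these messages on your behalf.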

Tools

  • create_product
  • list_product
  • show_product_details
  • list_disputes
  • get_dispute
  • accept_dispute_claim
  • create_invoice
  • list_invoices
  • get_invoice
  • send_invoice
  • send_invoice_reminder
  • cancel_sent_invoice
  • generate_invoice_qr_code
  • create_order
  • create_refund
  • get_order
  • get_refund
  • pay_order
  • list_transaction
  • create_shipment_tracking
  • get_shipment_tracking
  • cancel_subscription
  • create_subscription
  • create_subscription_plan
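
Judging by their names, these tools mix lookups (such as get_order) with actions that change state or move money (such as pay_order and create_refund). One way a client might separate them is sketched here, assuming that the list_, get_, and show_ prefixes mark read-only tools. That rule is inferred from the names, not confirmed by PayPal, and needs_approval and run_tool are hypothetical helpers rather than part of the server.

```python
# Assumption: tools with these name prefixes only read data.
READ_ONLY_PREFIXES = ("list_", "get_", "show_")


def needs_approval(tool_name):
    """Hypothetical helper: True unless the name looks read-only."""
    return not tool_name.startswith(READ_ONLY_PREFIXES)


def run_tool(tool_name, call, approve):
    """Hypothetical helper: run call(tool_name), asking approve() first if needed."""
    if needs_approval(tool_name) and not approve(tool_name):
        return "declined"
    return call(tool_name)


# Stand-ins for a real MCP call and a user who declines every prompt.
def fake_call(name):
    return f"called {name}"


def decline_all(name):
    return False


print(run_tool("get_order", fake_call, decline_all))  # called get_order
print(run_tool("pay_order", fake_call, decline_all))  # declined
```

The check defaults to asking, so a name that matches no prefix (generate_invoice_qr_code, for example) still requires approval.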

Only use plugins from developers you trust. Anthropic does not control which tools developers make available and cannot verify that they will work as intended or that they won’t change.

Stripe

Payment processing and financial infrastructure tools

By Stripe

[Retiring] Intuit QuickBooks

Retiring January 2027. Send QuickBooks invoices, estimates, and payment links; get reports, bills, customers, leads, payroll, benchmarks, and loans. Move to Intuit QuickBooks to keep working in Claude.

By Intuit QuickBooks

Small Business

Pre-built workflows to help you run and grow your small business. Supports most of the tools you already use. You approve every step that touches money or customers. Install it, then ask Claude to help you get onboarded.

Skills · anthropics/knowledge-work-plugins

Xero

Access your Xero financials from any conversation

By Xero Limited

NetSuite

Connect Claude to NetSuite data for analysis & insights

By Oracle NetSuite

freee

Draft data, register it automatically, and analyze registered data across freee products

By freee K.K.
