Paytm Payment Gateway

Make Claude your Paytm Payments assistant

Connect your Paytm merchant account to Claude to work with your payment operations in plain language. Look up transactions, search payment links, track refunds, review settlement status, and reconcile payments, all through conversation. No switching between dashboards, no API calls to write.

Claude becomes your payments co-pilot, working directly with your Paytm merchant account. Built for merchants, developers, and operations teams.

Tools

  • fetch_all_orders
  • fetch_payment_options
  • fetch_card_bin_details
  • fetch_order_status
  • fetch_payment_links
  • fetch_transactions_by_link_id
  • fetch_refund_status
  • fetch_refunds
  • fetch_subscription_status
  • fetch_order_by_transaction_id
  • fetch_settlement_orders
  • fetch_settlements_by_date

Only use plugins from developers you trust. Anthropic does not control which tools developers make available and cannot verify that they will work as intended or that they won’t change.

View all plugins

Stripe

Payment processing and financial infrastructure tools

Add Stripe in Claude (opens in new tab)

Retiring January 2027. Send QuickBooks invoices, estimates, payment links; get reports, bills, customers, leads, payroll, benchmarks and loans. Move to Intuit QuickBooks to keep working in Claude.

Add [Retiring] Intuit QuickBooks in Claude (opens in new tab)

Small Business

Pre-built small business workflows to help you run and grow your business. Supports a majority of the tools you already use. You approve every step that touches money or customers. Install and then ask Claude to help you get onboarded.

Add Small Business in Claude (opens in new tab)

Xero

Access your Xero financials from any conversation

Add Xero in Claude (opens in new tab)

NetSuite

Connect Claude to NetSuite data for analysis & insights

Add NetSuite in Claude (opens in new tab)

freee

freeeの各種プロダクトへのデータ下書作成、自動登録、登録済みデータの分析 / Draft, register, and analyze data across freee products

Add freee in Claude (opens in new tab)