PCB Checker for KiCad

Check a KiCad PCB or schematic before you order the circuit board. Claude runs KiCad's own rule checks, tells you what to fix and where, and exports Gerber and drill files, a schematic PDF, a picture of the board or a parts list.
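
The plugin's internals are not shown here, but the same checks and exports can be sketched with KiCad's command-line tool. A minimal sketch, assuming kicad-cli from KiCad 8 or later is on the PATH (the board render step assumes KiCad 9). The helper names, the project name "my_board" and the output paths are hypothetical, and flags are worth confirming with kicad-cli --help for your version.

```python
import shlex
import subprocess
from pathlib import Path


def build_commands(project, out="fab"):
    """Hypothetical helper: list kicad-cli calls, checks first, exports second."""
    pcb = f"{project}.kicad_pcb"
    sch = f"{project}.kicad_sch"
    check = ["--format", "json", "--exit-code-violations"]
    return [
        # Rule checks: exit nonzero when violations are reported.
        ["kicad-cli", "sch", "erc", *check, "--output", f"{out}/erc.json", sch],
        ["kicad-cli", "pcb", "drc", *check, "--output", f"{out}/drc.json", pcb],
        # Fabrication files, written into one folder.
        ["kicad-cli", "pcb", "export", "gerbers", "--output", f"{out}/gerbers/", pcb],
        ["kicad-cli", "pcb", "export", "drill", "--output", f"{out}/gerbers/", pcb],
        # Schematic PDF and parts list (BOM).
        ["kicad-cli", "sch", "export", "pdf", "--output", f"{out}/schematic.pdf", sch],
        ["kicad-cli", "sch", "export", "bom", "--output", f"{out}/parts.csv", sch],
        # Board picture (assumes KiCad 9).
        ["kicad-cli", "pcb", "render", "--output", f"{out}/board.png", pcb],
    ]


def run_all(project, out="fab"):
    """Hypothetical helper: run each step and stop at the first failure."""
    Path(out, "gerbers").mkdir(parents=True, exist_ok=True)
    for cmd in build_commands(project, out):
        subprocess.run(cmd, check=True)


if __name__ == "__main__":
    # Dry run: print the commands without calling KiCad.
    for cmd in build_commands("my_board"):  # hypothetical project name
        print(shlex.join(cmd))
```

Because the checks run first and run_all stops on a nonzero exit code, a design with reported violations never reaches the export steps.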

What’s included

  • Pagespool for KiCad: Connects to api.pagespool.com

  • kicad-checks: Use before checking a KiCad board or schematic, before someone orders a PCB, or when someone asks about DRC or ERC findings, Gerber files, drill files or a parts list from a KiCad design. Knows which…
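
One way to turn DRC (design rule check) findings into a "what and where" list is sketched here; it is not the kicad-checks implementation. It assumes a JSON report shaped like KiCad's DRC output, with "violations", "unconnected_items" and "schematic_parity" lists whose entries carry a severity, a description and items with a position. The summarize helper and the sample report are hypothetical.

```python
def summarize(report):
    """Hypothetical helper: one line per finding, errors listed first."""
    units = report.get("coordinate_units", "mm")
    findings = []
    # Assumed section names in the DRC JSON report.
    for section in ("violations", "unconnected_items", "schematic_parity"):
        findings.extend(report.get(section, []))
    # False sorts before True, so errors come first; order is otherwise kept.
    findings.sort(key=lambda f: f["severity"] != "error")

    lines = []
    for f in findings:
        spots = [
            f"({item['pos']['x']}, {item['pos']['y']}) {units}"
            for item in f.get("items", [])
            if "pos" in item
        ]
        where = ", ".join(spots) or "no location"
        lines.append(f"[{f['severity']}] {f['description']} at {where}")
    return lines


# Invented sample for illustration only, not real KiCad output.
sample = {
    "coordinate_units": "mm",
    "violations": [
        {"severity": "warning", "description": "Silkscreen overlap",
         "items": [{"pos": {"x": 5.0, "y": 8.0}}]},
        {"severity": "error", "description": "Clearance violation",
         "items": [{"pos": {"x": 12.5, "y": 40.0}}]},
    ],
}

for line in summarize(sample):
    print(line)
# [error] Clearance violation at (12.5, 40.0) mm
# [warning] Silkscreen overlap at (5.0, 8.0) mm
```

For a real board, load the report file with json.load and pass the result to summarize.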