PDF.net

Generate and edit PDFs

Connect pdf.net to edit, generate, and organize PDFs in Claude. Your pdf.net library connects directly, so you don't have to re-upload files every time.

Edit PDFs in place: change text, fix dates, and fill forms. Generate new PDFs, such as invoices, contracts, and proposals, from a prompt. Merge up to 20 PDFs, split by page range, compress, and convert to Word, Excel, or PowerPoint. Translate full documents while keeping the layout. Organize your library into folders.

---

Working with PDFs can be slow. You convert to Word to edit, switch tools to merge, pay extra to translate, and dig through folders to find the file. pdf.net puts all of it in one chat.

Edit PDFs in place, with no round trip through Word. Generate invoices, contracts, and proposals from a prompt. Merge up to 20 files, split by page range, compress, and convert to Word, Excel, or PowerPoint. Translate full documents while keeping the layout. Your pdf.net library stays connected, so files are one message away.

Tools

  • apply_editor_command
  • compress_pdf_document
  • convert_pdf_document
  • copy_pdf_document
  • create_folder
  • delete_resource
  • describe_editor_pages
  • download_pdf_document
  • find_in_documents
  • generate_pdf_document
  • get_profile
  • import_file_from_url
  • list_document_tree
  • merge_pdf_documents
  • move_resource
  • open_in_web_editor
  • open_pdf_document_editor
  • open_pdf_document_manager
  • rename_resource
  • split_pdf_document

Only use plugins from developers you trust. Anthropic does not control which tools developers make available and cannot verify that they will work as intended or that they won’t change.

Other plugins

Google Drive

Search, read, and upload files instantly

By Google

Microsoft 365

Access SharePoint, OneDrive, Outlook, and Teams directly in Claude

By Anthropic

Slack

Auto-connect

Send messages, create canvases, and fetch Slack data

By Slack

Notion

Auto-connect

Connect your Notion workspace to search, update, and power workflows across tools

By Notion

Atlassian

Auto-connect

Search, read, and update Jira, Confluence, Bitbucket, Loom, and other Atlassian apps with your existing Atlassian permissions

By Atlassian

Linear

Auto-connect

Manage issues, projects, and team workflows in Linear

By Linear (Linear Orbit, Inc.)
