PDF Token Saver

Paste a link to a PDF and ask your question. Claude reads the text, which on average takes about half the tokens of an attached PDF. Use it for papers, long reports with page numbers, several PDFs at once, and attached scans.

What’s included

  • Pagespool for MarkItDown: Connects to api.pagespool.com

  • pdf-token-saver: Summarize a PDF link, read a paper or report, answer a question about a PDF, or save tokens when PDFs use up the usage limit. Use for every link to a PDF, one or several, and to read an attached scan.…

Google Drive

Search, read, and upload files instantly

Microsoft 365

Access SharePoint, OneDrive, Outlook, and Teams directly in Claude

Slack

Auto-connect

Send messages, create canvases, and fetch Slack data

Notion

Auto-connect

Connect your Notion workspace to search, update, and power workflows across tools

Atlassian

Auto-connect

Search, read, and update Jira, Confluence, Bitbucket, Loom, and other Atlassian apps with your existing Atlassian permissions

Linear

Auto-connect

Manage issues, projects, and team workflows in Linear
