PDF Tools

Open any PDF already on your computer and work with it: read and search it in an interactive viewer, fill and sign forms, extract text and data, merge, split, and compare documents. Your files never leave your machine.

PDF Tools turns Claude Desktop into a complete PDF workstation built on local file operations. Claude can fetch PDFs from URLs, inspect them visually, fill forms, manage pages, add signature/date zones, apply local signatures or text, extract structured data, and return document content to the selected Model Context Protocol (MCP) host for analysis.

This package targets Claude Desktop and other local MCP hosts today. It does not yet include a remote Claude/Cowork connector.

**Interactive PDF Viewer:**

• View PDFs with page navigation, zoom, search, text selection, and fullscreen

• See form fields in a sidebar with fill status

• Reorder, rotate, and remove pages visually before saving

• Switch into Sign mode to work with signature/date zones on the PDF

**Sign Mode & Local Signatures:**

• Detect signature, initials, printed-name, and date zones with visible coordinates Claude can reason from

• Draw or reuse saved local signatures

• Place signatures, dates, or other text on detected or custom zones

• Inspect a region, preview it, and turn it into a typed signing zone when the automatic detector is not enough

• Keep edits local, with active-document tracking and automatic backups when a file is modified in place
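
Mapping a box on a rendered page image to PDF user space involves a change of coordinates, because a rendered image counts pixels down from the top-left corner while PDF user space counts points up from the bottom-left. A minimal sketch of that conversion follows, assuming an unrotated page whose origin is at (0, 0) and the default unit of 1/72 inch. The `Zone` type, the `region_to_zone` helper, and the sample numbers are hypothetical and are not the PDF Tools API.

```python
from dataclasses import dataclass

POINTS_PER_INCH = 72  # default PDF user-space unit is 1/72 inch


@dataclass(frozen=True)
class Zone:
    """Hypothetical typed signing zone in PDF points, origin at bottom-left."""
    kind: str  # e.g. "signature", "initials", "printed-name", "date"
    page: int
    x: float
    y: float
    width: float
    height: float


def region_to_zone(kind, page, box_px, dpi, page_height_pt):
    """Hypothetical helper: convert a pixel box on a page render to a Zone.

    Assumes an unrotated page whose origin is at (0, 0).
    """
    left, top, right, bottom = box_px
    scale = POINTS_PER_INCH / dpi
    return Zone(
        kind=kind,
        page=page,
        x=left * scale,
        # Flip the vertical axis: the box's bottom edge becomes its y origin.
        y=page_height_pt - bottom * scale,
        width=(right - left) * scale,
        height=(bottom - top) * scale,
    )


# Hypothetical box drawn on a 144 dpi render of a US Letter page (792 pt tall).
zone = region_to_zone("signature", 2, (200, 1200, 600, 1300), 144, 792)
print(zone)
# Zone(kind='signature', page=2, x=100.0, y=142.0, width=200.0, height=50.0)
```

Storing the zone in points keeps it valid regardless of the resolution used for the preview.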

**URL-to-PDF Workflows:**

• Fetch PDFs from HTTP(S) URLs to your machine, even when Claude's WebFetch is blocked

• Open downloaded PDFs immediately in the viewer to fill, sign, manage pages, extract data, or analyze them

• Use page-bounded reads, text search, page renders, and region renders instead of one brittle all-document operation
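
Page-bounded reads are less brittle because a failure affects only one batch of pages. Here is a minimal sketch of the idea, assuming a reader that takes an inclusive page range and raises `ValueError` on failure. All function names are hypothetical, and `fake_read_pages` is a stand-in that does not reflect the actual signature of `read_pdf_pages`.

```python
def page_batches(page_count, batch_size):
    """Hypothetical helper: yield inclusive, 1-indexed (first, last) ranges."""
    for first in range(1, page_count + 1, batch_size):
        yield first, min(first + batch_size - 1, page_count)


def read_in_batches(read_pages, page_count, batch_size):
    """Hypothetical helper: collect text per page and record failed ranges."""
    text, failed = {}, []
    for first, last in page_batches(page_count, batch_size):
        try:
            text.update(read_pages(first, last))
        except ValueError:  # assumed failure signal
            failed.append((first, last))
    return text, failed


def fake_read_pages(first, last):
    """Hypothetical stand-in reader in which page 4 is unreadable."""
    if first <= 4 <= last:
        raise ValueError("unreadable page in range")
    return {n: f"text of page {n}" for n in range(first, last + 1)}


text, failed = read_in_batches(fake_read_pages, page_count=7, batch_size=3)
print(sorted(text))  # [1, 2, 3, 7]
print(failed)        # [(4, 6)]
```

The failed range can then be retried page by page or inspected with a page render.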

**Forms & Reusable Profiles:**

• Fill W-9s, 1099s, rental applications, waivers, and any other fillable PDF

• Save personal or business details as reusable profiles

• List, load, and apply saved profiles so repeated forms take seconds instead of minutes

• Bulk fill many PDFs from CSV data and validate required fields before submission
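
One way profiles, CSV rows, and required-field validation could fit together is sketched here. It assumes CSV headers match form field names and that non-empty CSV cells override profile values. The field names, sample data, and `plan_fills` helper are hypothetical and do not describe how `bulk_fill_from_csv` or `validate_pdf` work internally.

```python
import csv
import io

# Hypothetical profile, required fields, and CSV data.
PROFILE = {"business_name": "Example LLC", "city": "Springfield"}
REQUIRED = ("name", "business_name", "city")
CSV_DATA = "name,city\nAda,Austin\nGrace,\n,Boston\n"


def plan_fills(csv_text, profile, required):
    """Hypothetical helper: split CSV rows into fillable and rejected sets."""
    ready, rejected = [], []
    rows = csv.DictReader(io.StringIO(csv_text))
    for row_number, row in enumerate(rows, start=1):
        # Assumption: non-empty CSV cells override the saved profile.
        values = {**profile, **{k: v for k, v in row.items() if v}}
        missing = [field for field in required if not values.get(field)]
        if missing:
            rejected.append((row_number, missing))
        else:
            ready.append(values)
    return ready, rejected


ready, rejected = plan_fills(CSV_DATA, PROFILE, REQUIRED)
print([(v["name"], v["city"]) for v in ready])
# [('Ada', 'Austin'), ('Grace', 'Springfield')]
print(rejected)  # [(3, ['name'])]
```

Validating every row before writing any PDF surfaces incomplete data early.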

**Page Organization Tools:**

• Merge multiple PDFs into one document

• Split PDFs by exact page ranges or regular intervals

• Rotate and reorder pages, or apply a full page plan in one pass

• Keep the original intact by saving organized output as a new file
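
Range-based splitting and a one-pass page plan can be sketched on plain page records. The range syntax (`1-2,4`), the plan format (source page plus clockwise rotation, with omitted pages dropped), and both helpers are assumptions for illustration, not the formats PDF Tools accepts.

```python
def parse_ranges(spec, page_count):
    """Hypothetical helper: turn '1-2,4' into one page list per output file."""
    groups = []
    for part in spec.split(","):
        first, _, last = part.strip().partition("-")
        start, end = int(first), int(last or first)
        if not 1 <= start <= end <= page_count:
            raise ValueError(f"invalid range: {part}")
        groups.append(list(range(start, end + 1)))
    return groups


def apply_plan(pages, plan):
    """Hypothetical helper: reorder, rotate, and drop pages in one pass."""
    output = []
    for number, turn in plan:  # assumed format: (1-indexed page, degrees)
        if not 1 <= number <= len(pages) or turn % 90:
            raise ValueError(f"invalid plan entry: {(number, turn)}")
        source = pages[number - 1]
        # Copy the record so the original list is left unchanged.
        output.append({**source, "rotation": (source["rotation"] + turn) % 360})
    return output


original = [{"label": label, "rotation": 0} for label in "ABCD"]
organized = apply_plan(original, [(3, 0), (1, 90), (4, 270)])
print(parse_ranges("1-2,4", len(original)))  # [[1, 2], [4]]
print([(p["label"], p["rotation"]) for p in organized])
# [('C', 0), ('A', 90), ('D', 270)]
```

Every plan entry refers to the original page numbers, so reordering and removal never shift the meaning of later entries.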

**Extraction, Rendering & Analysis:**

• Read existing PDF text layers for summarization, question answering, and research workflows

• Read specific page ranges and search PDF text with page-numbered snippets

• Convert supported born-digital page ranges to deterministic Markdown with explicit coverage gaps

• Render full pages or bounded regions to PNG for host/model vision on scanned or image-heavy documents

• Fall back to a rendered image of page 1, when available, if the selected `read_pdf_content` extraction contains no text

• Keep rendering and text recognition distinct: page and region renders are raster images, not OCR text

• Expect broad text reads to potentially miss content in mixed text/raster documents and in raster pages after page 1

• Extract structured data to CSV

• Inspect page-level details like orientation, text presence, images, and likely blank pages

• Review metadata such as page count, dimensions, form fields, and file size
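
The page 1 fallback applies only when the extraction has no text at all, which is why a scanned page inside a mixed document can go unnoticed. A minimal sketch of that gap, and of a per-page check that narrows it, follows. The page records and both helpers are hypothetical simplifications, not the output format of `read_pdf_content`.

```python
def broad_read(pages):
    """Hypothetical model of a broad read with a page 1 render fallback."""
    text = "\n".join(p["text"] for p in pages if p["text"].strip())
    if text:
        return {"text": text, "rendered_pages": []}
    return {"text": "", "rendered_pages": [1]}


def pages_to_render(pages):
    """Hypothetical helper: find pages with images but no text layer."""
    return [
        number
        for number, page in enumerate(pages, start=1)
        if page["has_images"] and not page["text"].strip()
    ]


# Hypothetical mixed document: text page, scanned page, likely blank page.
mixed = [
    {"text": "Cover letter", "has_images": False},
    {"text": "", "has_images": True},
    {"text": "", "has_images": False},
]
print(broad_read(mixed))       # {'text': 'Cover letter', 'rendered_pages': []}
print(pages_to_render(mixed))  # [2]
```

Page 2 contributes nothing to the broad read, so it needs its own render for host/model vision. Pages that mix text with images containing more text would still need a closer look.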

**Local file operations and host-aware privacy:** PDF Tools reads, renders, edits, and saves files on the user's machine and does not upload them to a separate PDF service. Text, images, or metadata returned through MCP may be processed under the selected host or model provider's data terms. Claude Desktop users choose which folders PDF Tools may read from or write to.
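
A folder allowlist of this kind is commonly enforced by resolving each path before comparing it with the permitted roots. The sketch below shows that general technique, assuming Python 3.9 or later. The `is_allowed` helper and the paths are hypothetical, and PDF Tools may enforce its limits differently.

```python
from pathlib import Path

ALLOWED_ROOTS = ["/home/user/pdfs"]  # hypothetical user-selected folder


def is_allowed(path, roots):
    """Hypothetical helper: True if path resolves inside a permitted folder."""
    # resolve() collapses ".." segments and follows symlinks before the check.
    resolved = Path(path).resolve()
    return any(resolved.is_relative_to(Path(root).resolve()) for root in roots)


print(is_allowed("/home/user/pdfs/w9.pdf", ALLOWED_ROOTS))         # True
print(is_allowed("/home/user/pdfs/../notes.pdf", ALLOWED_ROOTS))   # False
print(is_allowed("/home/user/pdfs-old/w9.pdf", ALLOWED_ROOTS))     # False
```

Comparing path components avoids the false match a plain string prefix test would give for `pdfs-old`.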

**Works with many PDF types:** Forms, contracts, research papers, technical manuals, invoices, financial statements, scanned documents, municipal packets, and encrypted PDFs. The local runtime does not currently bundle OCR; optional local OCR is planned but has not shipped.

**Best for:** People who need more than a viewer: operators processing forms, lawyers organizing contracts, accountants handling tax documents, researchers reviewing papers, and anyone who wants local PDF file operations with their chosen MCP host.

**Tools:**

  • display_pdf
  • list_pdfs
  • read_pdf_fields
  • fill_pdf
  • bulk_fill_from_csv
  • save_profile
  • load_profile
  • list_profiles
  • fill_with_profile
  • extract_to_csv
  • validate_pdf
  • read_pdf_content
  • read_pdf_pages
  • read_pdf_layout
  • convert_pdf_to_markdown
  • verify_table_proposal
  • render_pdf_page
  • render_pdf_region
  • search_pdf_text
  • get_pdf_resource_uri
  • get_pdf_identity
  • merge_pdfs
  • split_pdf
  • rotate_pdf_pages

Only use plugins from developers you trust. Anthropic does not control which tools developers make available and cannot verify that they will work as intended or that they won’t change.
