PDF Viewer

View, annotate, and sign PDFs in a live interactive viewer. Mark up contracts, fill forms with visual feedback, stamp approvals, and place signatures — then download the annotated copy.

What’s included

  • PDF: Runs on your computer

  • view-pdf: Interactive PDF viewer. Use when the user wants to open, show, or view a PDF and collaborate on it visually: annotate, highlight, stamp, fill form fields, place signature/initials, or review markup t…

  • /annotate: Collaboratively annotate a PDF (propose markup, review together, iterate)
  • /fill-form: Fill PDF form fields interactively with live visual feedback
  • /open: Open a PDF in the interactive viewer
  • /sign: Place a signature or initials image on a PDF

Google Drive

Search, read, and upload files instantly

Microsoft 365

Access SharePoint, OneDrive, Outlook, and Teams directly in Claude

Slack (Auto-connect)

Send messages, create canvases, and fetch Slack data

Notion (Auto-connect)

Connect your Notion workspace to search it, update it, and power workflows across tools

Atlassian (Auto-connect)

Search, read, and update Jira, Confluence, Bitbucket, Loom, and other Atlassian apps with your existing Atlassian permissions

Linear (Auto-connect)

Manage issues, projects, and team workflows in Linear
