pdf-viewer

Read, annotate, and interact with PDF files in an interactive viewer that supports search, navigation, annotations, form filling, and text extraction

Tools

  • list_pdfs
  • display_pdf
  • interact
  • read_pdf_bytes
  • save_pdf
  • poll_pdf_commands
  • submit_page_data
  • submit_save_data
  • submit_viewer_state

Only use plugins from developers you trust. Anthropic does not control which tools developers make available and cannot verify that they will work as intended or that they won’t change.

Google Drive

Search, read, and upload files instantly

By Google

Gmail

Draft replies, summarize threads, and search your inbox

By Google

Google Calendar

Manage your schedule and coordinate meetings effortlessly

By Google

Microsoft 365

Access SharePoint, OneDrive, Outlook, and Teams directly in Claude

By Anthropic

Canva

Auto-connect

Search, create, autofill, and export Canva designs

By Canva

Slack

Auto-connect

Send messages, create canvases, and fetch Slack data

By Slack
