PDF Viewer

Demo viewer that renders PDFs from allowed URLs such as arxiv.org

Interactive demo PDF viewer. For security reasons, it renders PDFs only from a limited set of allowed URLs (e.g., arxiv.org).
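
To illustrate what restricting a viewer to allowed URLs can look like, here is a minimal sketch of a host allowlist check. It is not the plugin's actual code. The names `ALLOWED_HOSTS` and `is_allowed_url` are hypothetical; only arxiv.org comes from the description.

```python
from urllib.parse import urlsplit

# Hypothetical allowlist. arxiv.org is the only host the listing names.
ALLOWED_HOSTS = frozenset({"arxiv.org"})


def is_allowed_url(url: str) -> bool:
    """Hypothetical helper: True if the url's host is allowlisted."""
    try:
        parts = urlsplit(url)
    except ValueError:
        # Malformed URLs (e.g., an unclosed IPv6 bracket) are rejected.
        return False
    # hostname is lowercased and has no port; compare it exactly, not by substring.
    return parts.hostname in ALLOWED_HOSTS


if __name__ == "__main__":
    # Hypothetical URLs, for illustration only.
    print(is_allowed_url("https://arxiv.org/pdf/example"))            # True
    print(is_allowed_url("https://arxiv.org.attacker.example/a.pdf"))  # False
```

Comparing the parsed host exactly matters because a prefix or substring test would also accept lookalike hosts such as the second URL. A viewer that follows redirects would likely need to repeat the check on each redirect target.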

Tools

  • display_pdf

Only use plugins from developers you trust. Anthropic does not control which tools developers make available and cannot verify that they will work as intended or that they won’t change.

Other plugins

Google Drive

Search, read, and upload files instantly

By Google

Microsoft 365

Access SharePoint, OneDrive, Outlook, and Teams directly in Claude

By Anthropic

Slack

Auto-connect

Send messages, create canvases, and fetch Slack data

By Slack

Notion

Auto-connect

Connect your Notion workspace to search and update it and to power workflows across tools

By Notion

Atlassian

Auto-connect

Search, read, and update Jira, Confluence, Bitbucket, Loom, and other Atlassian apps with your existing Atlassian permissions

By Atlassian

Linear

Auto-connect

Manage issues, projects, and team workflows in Linear

By Linear (Linear Orbit, Inc.)
