Peec AI

Analyze your brand's visibility across LLMs

Monitor and analyze your brand's visibility across AI search engines. Track your visibility, sentiment, and share of voice, and compare them with your competitors'.

Tools

  • list_projects
  • list_brands
  • list_prompts
  • list_topics
  • list_tags
  • get_brand_report
  • get_domain_report
  • get_url_report

Only use plugins from developers you trust. Anthropic does not control which tools developers make available and cannot verify that they will work as intended or that they won’t change.

Metricool Social Media Management

Schedule posts, analyze performance, and manage social media with AI

By Metricool

Windsor.ai

Report on Instagram, Meta Ads, Google Ads, Google Analytics, Google Search Console, Google Business Profile, YouTube, TikTok, LinkedIn, and 350+ sources, and manage ads and posts.

By Windsor.ai

Windsor.ai for Social Media

Analyze and post organic social content across Instagram, Facebook, TikTok, YouTube, LinkedIn, Threads, and Google Business Profile. Reply to comments and reviews, and update videos and listings.

By Windsor.ai

Supermetrics Marketing Analytics

Analyze and manage ad campaigns and social media, with PPC, SEO, ecommerce, and social media analytics. Covers Google Ads, Meta Ads, Facebook Ads, TikTok Ads, LinkedIn Ads, Instagram, Google Analytics, Search Console, and more.

By Supermetrics

Buffer

Plan, schedule, and analyze your social media posts

By Buffer

Klaviyo

Report, strategize & create with real-time Klaviyo data

By Klaviyo
