Pega Blueprint

AI-speed application design, built on enterprise-grade best practices

Pega Blueprint is an AI-powered application design tool that accelerates delivery from early discovery to production go-live while keeping governance and best practices front and center. This connector exposes Blueprint's generation engine to Claude via the Model Context Protocol (MCP), so users can turn a plain-language idea into a complete, build-ready application design without leaving the conversation.

A user describes what they want, and Claude calls the Blueprint tool to produce a full design in one step: case lifecycle stages, the steps within each stage, supporting data objects, channels, and personas. The user can review the result in the conversation and then carry it into the Pega Platform to build the application. Because each design comes from a single tool call, Claude can iterate in dialogue (refining stages, expanding data models, or reframing the workflow) and regenerate the design as the conversation evolves.

Designs follow established architectural patterns rather than an ad hoc structure, with security and governance built into the foundation and data kept under the customer's control. Teams use Blueprint to move from initial concept to a working application far faster than traditional design approaches allow.
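
To show how the parts of a generated design fit together, here is a minimal sketch of one way to model them: stages that each hold their steps, alongside data objects, channels, and personas. The class names, field names, and the loan example are hypothetical and are not Pega's actual output schema.

```python
from dataclasses import dataclass, field


# Hypothetical model: class and field names are illustrative, not Pega's schema.
@dataclass
class Stage:
    name: str
    steps: list[str]  # ordered steps within this lifecycle stage


@dataclass
class Design:
    case_name: str
    stages: list[Stage]  # ordered case lifecycle
    data_objects: list[str] = field(default_factory=list)
    channels: list[str] = field(default_factory=list)
    personas: list[str] = field(default_factory=list)

    def outline(self) -> str:
        """Render the lifecycle as numbered text for review in a conversation."""
        lines = [self.case_name]
        for number, stage in enumerate(self.stages, start=1):
            lines.append(f"{number}. {stage.name}: {', '.join(stage.steps)}")
        return "\n".join(lines)


# Made-up sample content for illustration only.
design = Design(
    case_name="Loan request",
    stages=[
        Stage("Intake", ["Collect details", "Attach documents"]),
        Stage("Decision", ["Review", "Approve or reject"]),
    ],
    data_objects=["Applicant", "Loan"],
    channels=["Web portal"],
    personas=["Applicant", "Loan officer"],
)
print(design.outline())
```

Steps nest inside stages because their order only has meaning within a stage, while data objects, channels, and personas sit at the top level because several stages can share them.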

Tools

  • Create_Blueprint

Only use plugins from developers you trust. Anthropic does not control which tools developers make available and cannot verify that they will work as intended or that they won’t change.

Other plugins

Atlassian

Auto-connect

Search, read and update Jira, Confluence, Bitbucket, Loom and other Atlassian apps with your existing Atlassian permissions.

Linear

Auto-connect

Manage issues, projects, and team workflows in Linear

Wispr Flow

Auto-connect

Your meetings, notes, and tasks from Wispr Flow, now available to Claude as native context.

Notion

Auto-connect

Connect your Notion workspace to search, update, and power workflows across tools

Superpowers

Core skills library for Claude Code: TDD, debugging, collaboration patterns, and proven techniques

Supabase

Auto-connect

Manage databases, authentication, and storage
