Brand24

Analyze online discussions

Bring your Brand24 insights directly into Claude

The Brand24 app in Claude gives you instant access to social listening insights through simple conversations. Instead of digging through dashboards, exporting reports, or manually analyzing mentions, you can ask Claude about your brand, competitors, or campaigns and get answers based on your Brand24 data.

Whether you're a marketer, PR specialist, agency, or analyst, the Brand24 app helps you turn online conversations into actionable insights in seconds.

What you can ask Claude:

1. "What's the current sentiment around my brand?" - Instantly understand how people feel about your brand and identify the topics driving positive or negative conversations.

2. "Summarize my project from the last 30 days." - Get a concise overview of key trends, spikes in mentions, sentiment changes, and the most important discussions.

3. "Compare my brand with competitors." - Analyze share of voice, sentiment, reach, and discussion volume across multiple brands without building reports manually.

4. "What caused this spike in mentions?" - Quickly identify the events behind sudden increases in visibility.

The Brand24 app makes Claude more than just an AI assistant: it becomes a source of real-time brand, market, and competitor intelligence powered by your Brand24 projects.

Tools

  • brand24_account_events
  • brand24_project_stats
  • brand24_project_sources
  • brand24_topics_overview

Only use plugins from developers you trust. Anthropic does not control which tools developers make available and cannot verify that they will work as intended or that they won’t change.

Other plugins

Metricool Social Media Management

Schedule posts, analyze, and manage social media with AI

By Metricool

Windsor.ai

Instagram, Meta Ads, Google Ads, Google Analytics, Google Search Console, Google Business Profile, YouTube, TikTok, LinkedIn & 350+ sources. Report on them and manage ads and posts.

By Windsor.ai

Windsor.ai for Social Media

Analyze and post organic social content across Instagram, Facebook, TikTok, YouTube, LinkedIn, Threads and Google Business Profile. Reply to comments and reviews, update videos and listings.

By Windsor.ai

Supermetrics Marketing Analytics

Analyze & manage ad campaigns & social. PPC, SEO, ecommerce & social media analytics. Google Ads, Meta Ads, Facebook Ads, TikTok Ads, LinkedIn Ads, Instagram, Google Analytics, Search Console & more.

By Supermetrics

Buffer

Plan, schedule and analyze your social media posts

By Buffer

Klaviyo

Report, strategize & create with real-time Klaviyo data

By Klaviyo
