Check

Run payroll, manage workers, and file taxes via Check

Check is a US payroll infrastructure platform. This server connects Claude to the Check Payroll API, exposing over 270 tools across 18+ toolsets for managing companies, employees, contractors, payrolls, tax parameters, filings, payments, and embedded UI components. Use it to onboard businesses and workers, run and approve payrolls, generate audit and census reports, configure benefits and deductions, and create embeddable component links.

A separate sandbox endpoint is available for safe testing. To limit access, the server supports a read-only mode and per-toolset filtering.

Tools (partial list)

  • search_tools
  • list_toolsets
  • run_tool
  • approve_external_payroll
  • approve_payroll
  • authorize_employee_partner
  • authorize_integration_partner
  • bulk_delete_payroll_items
  • bulk_get_employee_tax_param_settings
  • bulk_update_employee_tax_param_settings
  • bulk_update_exemptible_taxes
  • bulk_update_payroll_items
  • cancel_implementation
  • cancel_payment
  • create_bank_account
  • create_benefit
  • create_communication
  • create_company
  • create_company_benefit
  • create_company_group
  • create_company_provided_document
  • create_company_tax_elections
  • create_component
  • create_contractor

Only use plugins from developers you trust. Anthropic does not control which tools developers make available and cannot verify that they will work as intended or that they won’t change.

Intuit Accountant Suite

Beta

Categorize, reconcile, close, and report on QuickBooks client books. Built for accounting and bookkeeping firms.

Intuit QuickBooks

Categorize bank transactions, reconcile accounts, send invoices, and run reports with QuickBooks in Claude.

Pennylane

Ask Claude about your Pennylane data (read-only): invoices, bank transactions, ledger, financial statements, and VAT.

AnythingMCP

Connect Claude to SAP, weclapp, DATEV, Odoo, Etsy, Shopware, Billbee, Sendcloud, Deutsche Bahn, Telegram, Bundesbank, and 180+ business APIs, or turn any REST, SOAP, GraphQL, or SQL API into MCP tools.

Gemini

Connect AI assistants to live crypto markets, prediction markets, and your trading accounts, all through our secure read-only plugin.

etoro

etoro. Where Our Collective Intelligence Meets Your Claude
