komoot

Discover outdoor routes and highlights

komoot helps people discover outdoor routes and points of interest near any location. The connector lets Claude find hiking, cycling, running, and mountain biking routes from komoot’s community-verified route library, plus highlights such as viewpoints, summits, waterfalls, cafés, and mountain huts. Results can be shown as an interactive map or carousel widget with route details, photos, distance, elevation, duration, difficulty, and links to komoot.

Tools

  • find_routes_by_location
  • find_highlights_by_location

Only use plugins from developers you trust. Anthropic does not control which tools developers make available and cannot verify that they will work as intended or that they won’t change.

Other plugins

Booking.com

Find hotels, homes and more

By Booking BV

Expedia

Plan travel: search flights and hotels with real-time prices and maps

By Expedia Group

Kiwi.com

Search flights in Claude

By Kiwi.com

PlaceCall

Make phone calls to US businesses with an AI caller: book an appointment, reserve a restaurant table, or ask a question. You confirm each call and get back what the business said.

By VOYGR

AccuWeather®

Hyper-local forecasts & alerts

By AccuWeather Inc.

lastminute.com

Search, compare and book flights, dynamic packages (flight + hotel) and hotels across global airlines and hotel suppliers.

By lastminute.com
