Pendo

Connect to Pendo for product and user insights

The Pendo connector brings product analytics and behavioral data to AI environments. Access visitor and account metadata, query user behavior, and analyze pages, features, and events. The connector supports real-time product data integration for tasks such as customer call preparation, adoption analysis, churn investigation, and support ticket enrichment.

Tools

  • accountMetadataSchema
  • accountQuery
  • activityQuery
  • guideMetrics
  • list_all_applications
  • pes
  • searchEntities
  • segmentList
  • sessionReplayList
  • visitorMetadataSchema
  • visitorQuery

Only use plugins from developers you trust. Anthropic does not control which tools developers make available and cannot verify that they will work as intended or that they won’t change.

PostHog

Auto-connect

Query, analyze, and manage your PostHog insights

By PostHog

Amplitude

Auto-connect

Search, access, and get insights on your Amplitude data

By Amplitude

Mixpanel

Auto-connect

Analyze, query, and manage your Mixpanel data

By Mixpanel

Fullstory

Product analytics with receipts. Build segments, compute metrics, and analyze conversions from your Fullstory behavioral data. Then pull the real sessions to back up your findings.

By Fullstory

Enterpret

Get answers from your unified customer feedback.

By Enterpret Inc

Craft.io

Manage your end-to-end product lifecycle (backlog, PRDs, customer feedback, roadmaps, and strategic OKRs) with Claude connected directly to your Craft.io data.

By Craft.io
