Pennylane

Ask Claude about your Pennylane data, with read-only access: invoices, bank transactions, ledger, financial statements and VAT.

Pennylane is an accounting and financial management platform used by small and medium-sized enterprises (SMEs) and their accounting firms. The Pennylane connector gives Claude read-only access to the data the signed-in user can already see in Pennylane:

  • company context and fiscal years
  • customers and suppliers
  • customer and supplier invoices and payments
  • bank transactions
  • chart of accounts, journals and ledger entries
  • trial balance, income statement and balance sheet
  • VAT and corporate tax returns
  • a 4-week change log

Accounting-firm users can work across every client company in their portfolio.

Figures come straight from Pennylane's ledger, computed server-side, so Claude doesn't recalculate amounts itself. The connector can't create, modify or delete data, and it can't move money. Access is limited to paid plans (Essentiel and above) and to each user's existing permissions.
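
The access rules above combine as a logical AND: a request has to be a read, come from a paid plan, and fall within what the user can already see. This is a rough sketch of that logic, not Pennylane's implementation. User, is_allowed and the company IDs are hypothetical, and permissions are simplified to a set of visible companies.

```python
from dataclasses import dataclass


@dataclass(frozen=True)
class User:
    """Hypothetical model of the signed-in user."""
    paid_plan: bool  # True for Essentiel and above
    visible_companies: frozenset  # simplification: permissions per company


def is_allowed(user: User, company_id: str, operation: str) -> bool:
    """Hypothetical check: all three conditions must hold."""
    if operation != "read":  # no create, modify, delete or money movement
        return False
    if not user.paid_plan:
        return False
    return company_id in user.visible_companies


# An accounting-firm user with two (made-up) clients in their portfolio.
accountant = User(True, frozenset({"client-a", "client-b"}))
print(is_allowed(accountant, "client-b", "read"))  # True
print(is_allowed(accountant, "client-b", "delete"))  # False
print(is_allowed(accountant, "client-c", "read"))  # False
```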

Tools

  • get_changelog
  • get_company
  • get_context
  • get_customer
  • get_customer_invoice
  • get_entry
  • get_financial_report
  • get_journal
  • get_ledger_account
  • get_product
  • get_supplier
  • get_supplier_invoice
  • get_supplier_payment
  • get_tax_returns
  • get_transaction
  • get_vat_returns
  • list_accounts
  • list_customer_invoices
  • list_customer_payments
  • list_customers
  • list_ledger_entry_lines
  • list_products
  • list_supplier_invoices
  • list_supplier_payments
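
Every tool name starts with get_ or list_, which matches the read-only scope. As a sketch of what calling one might look like, the code below assumes the connector is exposed over the Model Context Protocol (MCP), where a client sends a JSON-RPC 2.0 tools/call request. The build_tool_call helper is hypothetical; the real argument names come from each tool's own schema.

```python
import json

READ_PREFIXES = ("get_", "list_")


def build_tool_call(request_id: int, name: str, arguments: dict) -> str:
    """Hypothetical helper: serialize an MCP tools/call request."""
    # Client-side guard based on the naming pattern of the listed tools.
    if not name.startswith(READ_PREFIXES):
        raise ValueError(f"not a read-only tool name: {name}")
    return json.dumps({
        "jsonrpc": "2.0",
        "id": request_id,
        "method": "tools/call",
        "params": {"name": name, "arguments": arguments},
    })


# Arguments are left empty here; fill them in from the tool's own schema.
request = build_tool_call(1, "list_customer_invoices", {})
print(request)
```

The prefix check is only a convenience on the calling side. The read-only guarantee itself comes from the connector, which has no tools that write data.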

Only use plugins from developers you trust. Anthropic does not control which tools developers make available and cannot verify that they will work as intended or that they won’t change.

Other plugins

Intuit QuickBooks

Categorize bank transactions, reconcile accounts, send invoices, and run reports with QuickBooks in Claude.

By Intuit QuickBooks

Intuit Accountant Suite

Beta

Categorize, reconcile, close and report on QuickBooks client books. Built for accounting and bookkeeping firms.

By Intuit QuickBooks

Polywhaler

Whale trades, trade scores and Smart Money rankings for Polymarket and Kalshi, so Claude can research prediction market flow for you.

By Polywhaler

AnythingMCP

Connect Claude to SAP, weclapp, DATEV, Odoo, Etsy, Shopware, Billbee, Sendcloud, Deutsche Bahn, Telegram, Bundesbank and 180+ business APIs, or turn any REST, SOAP, GraphQL or SQL API into MCP tools.

By helpcode.ai

Gemini

Connect AI assistants to live crypto markets, prediction markets and your trading accounts, all through our secure read-only plugin.

By Gemini Space Station, LLC

etoro

etoro. Where Our Collective Intelligence Meets Your Claude

By etoro
