Perplexity Computer

Hand off Claude dashboards to Perplexity Computer and keep building on them

Use Claude's Share > Export > Send to menu to send a dashboard to Perplexity Computer, which rebuilds it in a new thread that you can keep working on in Perplexity. From Claude, you can read the thread's status and messages, see the files Computer produced, and get download links for those files. Usage is billed against your Perplexity account credits.

Tools

  • create_asset_download
  • import-claude-dashboard-from-url
  • list_thread_assets
  • read_thread

Only use plugins from developers you trust. Anthropic does not control which tools developers make available and cannot verify that they will work as intended or that they won’t change.

Notion

Auto-connect

Connect your Notion workspace to search, update, and power workflows across tools

By Notion

Wispr Flow

Auto-connect

Your meetings, notes, and tasks from Wispr Flow, now available as native context for Claude.

By Wispr Flow

Google Cloud BigQuery

BigQuery: Advanced analytical insights for agents

By Google

Atlassian

Auto-connect

Search, read and update Jira, Confluence, Bitbucket, Loom and other Atlassian apps with your existing Atlassian permissions.

By Atlassian

Supabase

Auto-connect

Manage databases, authentication, and storage

By Supabase

HubSpot

Auto-connect

CRM context for every answer, insight, and action

By HubSpot
