Perseus Vault — Persistent Memory for Claude

Persistent, deterministic memory for AI agents. They guess; we remember. 122 canonical MCP tools let an agent remember, recall, search, link entities, keep a bi-temporal journal and audit trail, and manage state. AES-256-GCM encryption is enabled by default. Local-first, single Rust binary, zero cloud dependencies.
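
A bi-temporal journal generally tracks two times per fact: when the fact became true and when it was recorded. Here is a minimal sketch of that idea using Python's built-in `sqlite3` module. The table layout, the `record` and `as_of` helpers, and the sample data are hypothetical, not Perseus Vault's schema or tools.

```python
import sqlite3

db = sqlite3.connect(":memory:")
# Hypothetical schema: rows are only appended, so history doubles as an audit trail.
db.execute(
    "CREATE TABLE journal ("
    " entity TEXT, value TEXT,"
    " valid_from TEXT,"    # when the fact became true
    " recorded_at TEXT)"   # when the fact was written down
)


def record(entity, value, valid_from, recorded_at):
    """Hypothetical helper: append a fact without modifying earlier rows."""
    db.execute(
        "INSERT INTO journal VALUES (?, ?, ?, ?)",
        (entity, value, valid_from, recorded_at),
    )


def as_of(entity, valid_at, known_at):
    """Hypothetical helper: the value true at valid_at, as known at known_at."""
    # ISO 8601 dates sort correctly as text, so string comparison is enough.
    row = db.execute(
        "SELECT value FROM journal"
        " WHERE entity = ? AND valid_from <= ? AND recorded_at <= ?"
        " ORDER BY valid_from DESC, recorded_at DESC LIMIT 1",
        (entity, valid_at, known_at),
    ).fetchone()
    return row[0] if row else None


record("project.db", "postgres", "2024-01-01", "2024-01-01")
# The switch happened on March 1 but was only recorded on April 15.
record("project.db", "sqlite", "2024-03-01", "2024-04-15")

print(as_of("project.db", "2024-03-10", "2024-03-10"))  # postgres
print(as_of("project.db", "2024-03-10", "2024-05-01"))  # sqlite
```

Both queries ask about March 10. The first returns what was believed on that day, and the second returns what was later learned to be true.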

Perseus Vault gives Claude durable memory across sessions. It is a single Rust binary with an embedded SQLite database, so it needs no Docker, Postgres, or cloud service. Features include:

- **122 canonical MCP tools** for entity storage, hybrid search (FTS5 + dense vector), knowledge-graph traversal, journal audit trail, and state management

- **AES-256-GCM encryption at rest enabled by default** for fresh installations

- **Fully local** operation that never phones home, sends no telemetry, and is air-gapped by default

- **Agent-first design** with an entity lifecycle that covers Ebbinghaus decay, auto-promotion, and archiving

- **Works with any MCP host** — Claude Desktop, Claude Code, Cursor, Hermes Agent, Perseus, and more
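
Hybrid search combines a keyword ranking with a vector-similarity ranking. The listing does not say how Perseus Vault merges the two, so this minimal sketch assumes reciprocal rank fusion (RRF), one common choice. It also assumes a SQLite build with FTS5 enabled. The table name, the functions, the two-dimensional toy embeddings, and `k = 60` are all hypothetical.

```python
import math
import sqlite3

# Hypothetical memories: id -> (text, toy embedding).
DOCS = {
    1: ("user prefers dark mode", [0.9, 0.1]),
    2: ("deploy script uses rsync", [0.1, 0.9]),
    3: ("user likes a dim editor theme", [0.95, 0.05]),
}

db = sqlite3.connect(":memory:")
db.execute("CREATE VIRTUAL TABLE memory USING fts5(body)")  # assumes FTS5 support
db.executemany(
    "INSERT INTO memory (rowid, body) VALUES (?, ?)",
    [(doc_id, text) for doc_id, (text, _) in DOCS.items()],
)


def keyword_ranking(query):
    """Ids matching the FTS5 query, best match first."""
    rows = db.execute(
        "SELECT rowid FROM memory WHERE memory MATCH ? ORDER BY rank", (query,)
    )
    return [row[0] for row in rows]


def cosine(a, b):
    """Cosine similarity of two non-zero vectors."""
    dot = sum(x * y for x, y in zip(a, b))
    return dot / (math.sqrt(sum(x * x for x in a)) * math.sqrt(sum(y * y for y in b)))


def dense_ranking(query_vec):
    """All ids, most similar embedding first (brute-force scan)."""
    return sorted(DOCS, key=lambda i: cosine(DOCS[i][1], query_vec), reverse=True)


def hybrid_search(query, query_vec, k=60):
    """Assumed fusion method (RRF): each ranking adds 1 / (k + position) per id."""
    scores = {}
    for ranking in (keyword_ranking(query), dense_ranking(query_vec)):
        for position, doc_id in enumerate(ranking, start=1):
            scores[doc_id] = scores.get(doc_id, 0.0) + 1.0 / (k + position)
    return sorted(scores, key=scores.get, reverse=True)


print(hybrid_search("dark", [1.0, 0.0]))  # [1, 3, 2]
```

Memory 1 ranks first because both rankings find it. Memory 3 never contains the word "dark" but still places second through vector similarity. RRF uses only rank positions, so keyword scores and cosine scores never need a common scale.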
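
The entity lifecycle can be sketched with a common exponential form of the Ebbinghaus forgetting curve, `R = exp(-t / S)`, where `t` is the time since the last recall and `S` is a stability constant. This is a minimal sketch under assumptions: the `Entity` class, the state names, the thresholds, and the stability-doubling rule are hypothetical, not Perseus Vault's actual policy.

```python
import math
from dataclasses import dataclass

PROMOTE_AFTER = 3     # assumed: recalls needed before promotion
ARCHIVE_BELOW = 0.05  # assumed: retention below which an entity is archived


@dataclass
class Entity:
    """Hypothetical memory entity with a decaying retention score."""

    name: str
    stability_days: float = 7.0  # assumed starting value of S
    last_recalled_day: float = 0.0
    recalls: int = 0
    state: str = "active"

    def retention(self, day):
        """R = exp(-t / S), with t measured in days since the last recall."""
        return math.exp(-(day - self.last_recalled_day) / self.stability_days)

    def recall(self, day):
        """Reset the decay clock, slow future decay, and promote if used often."""
        self.last_recalled_day = day
        self.stability_days *= 2  # assumed reinforcement rule
        self.recalls += 1
        if self.recalls >= PROMOTE_AFTER:
            self.state = "promoted"

    def sweep(self, day):
        """Archive an active entity once its retention falls below the threshold."""
        if self.state == "active" and self.retention(day) < ARCHIVE_BELOW:
            self.state = "archived"


used = Entity("preferred editor")
stale = Entity("one-off error message")

for day in (1, 5, 12):
    used.recall(day)

for entity in (used, stale):
    entity.sweep(30)

print(used.state, stale.state)  # promoted archived
```

After 30 days without a recall, the stale entity's retention is `exp(-30 / 7)`, about 0.014, which is below the assumed threshold. Archiving changes only the entity's state here, so nothing is deleted.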

Install in one line: `curl -sSf https://raw.githubusercontent.com/Perseus-Computing-LLC/perseus-vault/main/scripts/install.sh | sh`
