Perspective AI

Find out why customers subscribe, stay or cancel. Design and field AI-moderated interviews with your customers, then read the themes and the transcripts behind them.

Perspective AI runs customer research as AI-moderated conversations. Where a survey captures only what its questions happen to ask, an AI interviewer holds a real conversation with each person, follows up when an answer is vague, and returns both the quotes and the structured data behind them.

This connector gives Claude the controls. Describe the question you need answered, and Claude can design the study, write the interview guide, set the structured fields to capture, and launch it through a shareable link, an embed in your product, or invitations to participants. While the study runs, Claude can check completion and trust scores, pull individual transcripts, search across every conversation, and run aggregate analysis without exporting anything.
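
To make the aggregate step concrete, here is a minimal sketch of one way completion, trust scores and a structured field could be combined into a summary. It is not Perspective AI's data model or API: the Conversation record, the 0.7 cutoff, the cancel_reason field and the sample values are all hypothetical.

```python
from collections import Counter
from dataclasses import dataclass


@dataclass
class Conversation:
    """Hypothetical record; not Perspective AI's actual schema."""
    completed: bool
    trust_score: float
    fields: dict[str, str]  # structured fields captured in the interview


def summarize(conversations, field_name, min_trust=0.7):
    """Report completion rate and tally one field over trusted interviews."""
    total = len(conversations)
    completed = [c for c in conversations if c.completed]
    # min_trust is an illustrative cutoff, not a recommended value.
    trusted = [c for c in completed if c.trust_score >= min_trust]
    counts = Counter(c.fields[field_name] for c in trusted if field_name in c.fields)
    return {
        "completion_rate": len(completed) / total if total else 0.0,
        "trusted": len(trusted),
        "counts": counts.most_common(),
    }


# Made-up sample data for illustration only.
sample = [
    Conversation(True, 0.90, {"cancel_reason": "price"}),
    Conversation(True, 0.85, {"cancel_reason": "price"}),
    Conversation(True, 0.80, {"cancel_reason": "missing feature"}),
    Conversation(True, 0.40, {"cancel_reason": "price"}),  # below the cutoff
    Conversation(False, 0.95, {}),  # not completed
]

summary = summarize(sample, "cancel_reason")
print(summary)
```

Completion is measured over every conversation, while the tally uses only completed interviews that clear the trust cutoff, so low-trust answers do not inflate a theme.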

Typical uses:

• Exit interviews with customers who cancelled, with fixes ranked by revenue at risk

• Win/loss interviews with recent buyers and lost deals

• Onboarding and activation research with new users

• Follow-up interviews with NPS detractors and passives that explain the score

• Concept and pricing tests before launch

• Conversational intake that qualifies leads instead of collecting form fields
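
Ranking fixes by revenue at risk, as in the exit-interview use, can be sketched as a sum of account revenue per cancellation theme. This is one plausible approach under stated assumptions, not Perspective AI's method: the rank_by_revenue_at_risk helper, the input shape and the figures are hypothetical.

```python
from collections import defaultdict


def rank_by_revenue_at_risk(exit_interviews):
    """Rank themes by the total revenue of the accounts that cited them.

    exit_interviews is a hypothetical shape: (annual_revenue, themes) pairs.
    """
    revenue_by_theme = defaultdict(int)
    for annual_revenue, themes in exit_interviews:
        # set() counts an account once per theme even if it repeats itself.
        for theme in set(themes):
            revenue_by_theme[theme] += annual_revenue
    # Highest revenue first; ties are broken alphabetically.
    return sorted(revenue_by_theme.items(), key=lambda item: (-item[1], item[0]))


# Made-up figures for illustration only.
interviews = [
    (12_000, ["price"]),
    (30_000, ["missing integration", "slow support"]),
    (8_000, ["slow support"]),
]

ranking = rank_by_revenue_at_risk(interviews)
for theme, revenue in ranking:
    print(f"{theme}: {revenue}")
```

An account that cites several themes adds its full revenue to each one, so the totals are useful for ordering fixes but should not be summed into a single loss figure.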

Built for customer success, product, sales and marketing teams at tech and subscription companies who need to know why customers subscribe, stay or cancel, and who want the answer in days rather than a quarter.

Requires a Perspective AI account. Sign in with OAuth; Claude works inside the workspaces you already have access to.

What Claude can change: it can create invite links for participants, send results to Slack, HubSpot, Gmail or a webhook through automations you set up, overwrite a study's settings, and permanently delete automations. Tests with AI participants use workspace credits.

Tools

  • agent_template_get
  • agent_template_search
  • automation_create
  • automation_delete
  • automation_list
  • automation_test
  • automation_update
  • campaign_get
  • conversations_data_analysis
  • conversations_explorer
  • conversations_search
  • integration_manage
  • onboarding_start
  • participant_invite
  • participant_search
  • perspective_await_job
  • perspective_create
  • perspective_get
  • perspective_get_conversation
  • perspective_get_conversations
  • perspective_get_embed_options
  • perspective_get_preview_link
  • perspective_get_stats
  • perspective_import_conversation

Only use plugins from developers you trust. Anthropic does not control which tools developers make available and cannot verify that they will work as intended or that they won’t change.
