pg-aiguide

Search Postgres and Tiger docs and learn database skills

Give your agent Postgres skills and documentation. The plugin helps AI coding tools generate better PostgreSQL code.

Tools

  • search_docs
  • view_skill

Only use plugins from developers you trust. Anthropic does not control which tools developers make available and cannot verify that they will work as intended or that they won’t change.

Other plugins

Vercel

Auto-connect

Analyze, debug, and manage projects and deployments

Context7

Up-to-date docs for LLMs and AI code editors

Atlassian

Auto-connect

Search, read, and update Jira, Confluence, Bitbucket, Loom, and other Atlassian apps with your existing Atlassian permissions

Superpowers

Core skills library for Claude Code: TDD, debugging, collaboration patterns, and proven techniques

Supabase

Auto-connect

Manage databases, authentication, and storage

Linear

Auto-connect

Manage issues, projects, and team workflows in Linear
