PGA – Play Golf

Find a golf coach

Get personalized coaching from a PGA of America Golf Professional, whose expertise and on-course insight help you understand your game more clearly and improve where it matters most. Find a golf coach matched to your goals, skill level, location, and schedule.

Use this app to compare coaches' offerings, view their availability, and book a lesson that fits your schedule. Online tips and videos can help, but a lesson with the right coach is the most effective way to make lasting improvements and play better golf with confidence.

Tools

  • book_golf_lesson
  • get_golf_coach_availability
  • search_golf_coaches
  • search_golf_programs

Only use plugins from developers you trust. Anthropic does not control which tools developers make available and cannot verify that they will work as intended or that they won’t change.

Other plugins

Google Calendar

Manage your schedule and coordinate meetings effortlessly

Microsoft 365

Access SharePoint, OneDrive, Outlook, and Teams directly in Claude

Wispr Flow

Auto-connect

Your meetings, notes, and tasks from Wispr Flow, now native context for Claude

O’Reilly

Discover O’Reilly’s expert learning content

Calendly

Manage scheduling and access meeting recaps

Superhuman Mail

Auto-connect

The best email & calendar assistant for Gmail & Outlook
