Phished
Anthropic verified
Phished MCP plus reporting, simulation and risk-detection scripts for Claude Code
Other plugins
Frontend Design
Anthropic verified
Frontend design skill for UI/UX implementation
Superpowers
Anthropic verified
Core skills library for Claude Code: TDD, debugging, collaboration patterns, and proven techniques
Code Review
Anthropic verified
Automated code review for pull requests using multiple specialized agents with confidence-based scoring
Context7
Anthropic verified
Upstash Context7 MCP server for up-to-date documentation lookup. Connects to Context7's hosted remote MCP server (https://mcp.context7.com/mcp) to pull version-specific documentation and code examples directly from source repositories into your LLM context. No local Node.js or npx is required. Authenticate with Context7 when prompted.
Code Simplifier
Anthropic verified
Agent that simplifies and refines code for clarity, consistency, and maintainability while preserving functionality
Playwright
Anthropic verified
Browser automation and end-to-end testing MCP server by Microsoft. Enables Claude to interact with web pages, take screenshots, fill forms, click elements, and perform automated browser testing workflows.
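
The Context7 entry above notes that a hosted MCP server needs no local Node.js or npx. A minimal sketch of what that difference can look like in a client configuration, contrasting a remote entry with a locally launched one. Only the Context7 URL comes from the listing. The mcpServers layout, the type/url/command/args keys, the server names, and the @playwright/mcp package are assumptions, and needs_local_runtime is a hypothetical helper. The plugins may configure themselves differently.

```python
import json

# Assumption: the "mcpServers" layout and key names below are illustrative.
config = {
    "mcpServers": {
        # Remote server: the client only needs the URL from the listing.
        "context7": {
            "type": "http",
            "url": "https://mcp.context7.com/mcp",
        },
        # Local server (assumed package name): the client starts it via npx.
        "playwright": {
            "command": "npx",
            "args": ["@playwright/mcp@latest"],
        },
    }
}


def needs_local_runtime(server: dict) -> bool:
    """Hypothetical helper: True if the entry launches a local process."""
    return "command" in server


# Print the configuration as JSON, then report how each server is reached.
print(json.dumps(config, indent=2))
for name, server in config["mcpServers"].items():
    print(name, "local" if needs_local_runtime(server) else "remote")
```

In this sketch the remote entry holds no credentials, since the listing says authentication with Context7 happens when prompted.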