Phished

Phished's entire ZIR app at your fingertips, directly in Claude

Phished's MCP server connects Claude directly to your Phished tenant. It gives you access to every endpoint in our API, so you can control Phished from your local Claude instance.

Tools

  • create-administrator
  • create-allow-block-list-entry
  • create-button-response
  • create-department
  • create-domain
  • create-email-branding-template
  • create-landing-page
  • create-location
  • create-recipient
  • create-simulation-template
  • create-smtp-profile
  • create-sso-configuration
  • create-target-list
  • delete-activation-report
  • delete-administrator
  • delete-allow-block-list-entry
  • delete-button-response
  • delete-department
  • delete-email-branding-template
  • delete-landing-page
  • delete-location
  • delete-recipient
  • delete-recipient-by-email
  • delete-smtp-profile
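
Claude builds these tool calls for you, but it can help to see roughly what one looks like. The minimal sketch here builds an MCP tools/call request (a JSON-RPC 2.0 message) for two of the tools listed above. Only the tool names come from this listing. The helper build_tool_call is the example's own, and the argument keys and values are placeholders; the real argument keys are defined by the input schema the server publishes for each tool.

```python
import json


def build_tool_call(request_id: int, tool: str, arguments: dict) -> str:
    """Hypothetical helper: serialize an MCP tools/call request as JSON-RPC 2.0."""
    message = {
        "jsonrpc": "2.0",
        "id": request_id,  # lets the client match the response to this request
        "method": "tools/call",
        "params": {"name": tool, "arguments": arguments},
    }
    return json.dumps(message)


# Replace the placeholder keys and values with the ones that each tool's
# inputSchema defines.
create_request = build_tool_call(1, "create-department", {"<argument key>": "<value>"})
delete_request = build_tool_call(
    2, "delete-recipient-by-email", {"<argument key>": "<value>"}
)

# Only prints the messages; nothing is sent to a server.
print(create_request)
print(delete_request)
```

A client would typically send a tools/list request first, which returns each tool's inputSchema, and then fill in the arguments to match it.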

Only use plugins from developers you trust. Anthropic does not control which tools developers make available and cannot verify that they will work as intended or that they won’t change.
