Phoenix by HG Insights

AI-powered B2B data intelligence & analytics

Phoenix by HG Insights gives Claude access to B2B technographic data (the technologies a company uses) and firmographic data (company attributes such as industry and size) for analyzing technology adoption, competitors, and markets. Query which technologies companies use, how they spend, and what their firmographic profiles look like. Phoenix uses agent-based automation to answer complex business questions, helping sales, marketing, and strategy teams make data-driven decisions about target accounts, market sizing, and competitive positioning.

Tools

  • company_technographic
  • company_firmographic
  • company_search
  • company_intent
  • company_spend
  • company_cloud_spend
  • company_contracts
  • company_fai
  • company_operating_signals
  • company_install_time_series
  • company_gov_opportunities
  • company_gov_relationships
  • contact_search
  • contact_enrich
  • web_search

Only use plugins from developers you trust. Anthropic does not control which tools developers make available and cannot verify that they will work as intended or that they won’t change.

Other plugins

Shopify

Build, manage, and analyze your Shopify store

By Shopify

HubSpot

Auto-connect

CRM context for every answer, insight, and action

By HubSpot

monday.com

Auto-connect

Project management and CRM on monday.com, covering projects, tasks, portfolios, boards, workflows, milestones, dependencies, forms, dashboards, cross-project portfolio status, and critical paths.

By monday.com

[Retiring] Intuit QuickBooks

Retiring January 2027. Send QuickBooks invoices, estimates, and payment links; get reports, bills, customers, leads, payroll, benchmarks, and loans. Move to Intuit QuickBooks to keep working in Claude.

By Intuit QuickBooks

Apollo.io

Auto-connect

Find leads by hiring and funding signals, enrich contacts, and manage outreach sequences

By Apollo.io

Hostinger Connector

Manage your Hostinger services via Claude: deploy websites, launch eCommerce stores, configure domains and DNS, control VPS servers, run email marketing campaigns, and manage your subscriptions.

By Hostinger
