Photo Album Builder
Anthropic verified
Photo Album Builder helps you pick 2 to 14 photos from your library, exports them as one finished album sheet (grid or strip), and saves the sheet in your MegaScenes account.
- Made by MegaScenes
Other plugins
Frontend Design
Anthropic verified
Frontend design skill for UI/UX implementation.
Superpowers
Anthropic verified
Core skills library for Claude Code: TDD, debugging, collaboration patterns, and proven techniques.
Code Review
Anthropic verified
Automated code review for pull requests using multiple specialized agents with confidence-based scoring.
Context7
Anthropic verified
Upstash Context7 MCP server for up-to-date documentation lookup. Connects to Context7's hosted remote MCP server (https://mcp.context7.com/mcp) to pull version-specific documentation and code examples directly from source repositories into your LLM context. No local Node.js or npx is required. Authenticate with Context7 when prompted.
Code Simplifier
Anthropic verified
Agent that simplifies and refines code for clarity, consistency, and maintainability while preserving functionality.
Playwright
Anthropic verified
Browser automation and end-to-end testing MCP server by Microsoft. Enables Claude to interact with web pages, take screenshots, fill forms, click elements, and perform automated browser testing workflows.
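
To show why the Context7 entry needs no local Node.js or npx, here is a minimal sketch of a client config that points at a hosted MCP server by URL instead of launching a local process. Only the URL comes from the listing. The mcpServers, type, and url keys, the server name context7, and the helper remote_server_entry are assumptions and may differ from what the plugin ships.

```python
import json

# URL taken from the Context7 listing.
CONTEXT7_URL = "https://mcp.context7.com/mcp"


def remote_server_entry(url):
    """Hypothetical helper: describe an MCP server reached over HTTP."""
    # Assumed keys. There is no local command because nothing runs on this machine.
    return {"type": "http", "url": url}


# Assumed top-level layout: a map from server name to connection details.
config = {"mcpServers": {"context7": remote_server_entry(CONTEXT7_URL)}}
config_text = json.dumps(config, indent=2)
print(config_text)
```

The sketch leaves credentials out of the config because the listing says to authenticate with Context7 when prompted.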