Photo Restoration

Restore old or damaged photos from your MegaScenes library. Scratches, tears, creases, stains and faded colors are repaired, and the result is the same photo with the same people.

What’s included

  • Megascenes Photo Restoration: Connects to megascenes.com

  • photo-restorationUse whenever the person asks for a restored photo, or for things like photo restoration, restore old photos or repair damaged photo. Delivers it as a finished file with Photo Restoration by MegaScenes…