PHP LSP

PHP language server (Intelephense) for code intelligence

  • Installs: 32,856

PHP LSP integrates Intelephense, a high-performance PHP language server, into Claude Code. For .php files, the plugin adds code completion, signature help, go to definition, find all references, symbol search, and real-time diagnostics.
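Features such as go to definition correspond to Language Server Protocol (LSP) messages, which are JSON-RPC 2.0 bodies preceded by a Content-Length header. The following is a minimal sketch of that wire format, not the plugin's own code. The helper name lsp_frame, the file URI, the request id, and the position are hypothetical values chosen for illustration.

```shell
#!/bin/sh
# Hypothetical helper: wrap a JSON-RPC body in an LSP header.
# Content-Length counts bytes, so measure with wc -c rather than ${#1}.
lsp_frame() {
  len=$(printf '%s' "$1" | wc -c | tr -d ' ')
  printf 'Content-Length: %s\r\n\r\n%s' "$len" "$1"
}

# Assumed example values: the URI, id, line, and character are made up.
request='{"jsonrpc":"2.0","id":2,"method":"textDocument/definition","params":{"textDocument":{"uri":"file:///project/src/App.php"},"position":{"line":9,"character":14}}}'

# Print the framed message, then a newline for terminal readability.
lsp_frame "$request"
echo
```

A real session must begin with an initialize request before the server answers requests like this one.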

Hover information, code formatting, syntax highlighting, and advanced type support work out of the box. These features help Claude understand the structure of your PHP codebase and navigate precisely between files, classes, and methods.
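Hover and navigation both target an exact position in a file, and LSP positions are zero-based while most editors display one-based lines and columns. Here is a rough sketch of that conversion for a hover request, assuming a URI that needs no JSON escaping and a line of ASCII text. The function hover_request and all argument values are hypothetical and do not come from the plugin.

```shell
#!/bin/sh
# Hypothetical helper: build a textDocument/hover JSON-RPC body.
# Arguments: file URI, one-based line, one-based column.
# Assumptions: the URI needs no JSON escaping, the line is ASCII,
# and the request id 3 is arbitrary.
hover_request() {
  line=$(( $2 - 1 ))   # convert to a zero-based line
  char=$(( $3 - 1 ))   # convert to a zero-based character offset
  printf '{"jsonrpc":"2.0","id":3,"method":"textDocument/hover","params":{"textDocument":{"uri":"%s"},"position":{"line":%d,"character":%d}}}\n' \
    "$1" "$line" "$char"
}

# Made-up location: editor line 10, column 15.
hover_request "file:///project/src/User.php" 10 15
```

The ASCII assumption matters because LSP counts character offsets in UTF-16 code units by default, so an editor's column can differ on lines containing characters such as emoji.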

How to use: The plugin requires Intelephense, so first install it globally with npm install -g intelephense. Once the plugin is installed, work with your PHP files as usual. Claude uses the language server automatically for better code understanding, more accurate suggestions, and more reliable refactoring assistance.
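One way to confirm the prerequisite is to check that the global install is reachable from your shell. This is a minimal sketch, assuming a POSIX shell on macOS or Linux. The helper name require_cmd is hypothetical.

```shell
#!/bin/sh
# Hypothetical helper: report whether a command is available on PATH.
# Returns 0 when found and 1 when missing.
require_cmd() {
  if command -v "$1" >/dev/null 2>&1; then
    echo "found: $1"
  else
    echo "missing: $1"
    return 1
  fi
}

# This check only prints hints; it does not install anything.
if ! require_cmd intelephense; then
  echo 'Install it with: npm install -g intelephense'
  echo 'Then make sure "$(npm prefix -g)/bin" is on your PATH'
fi
```

If the package is installed but still reported as missing, npm's global bin directory is probably not on PATH.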

Other plugins

Frontend Design

Frontend design skill for UI/UX implementation

Superpowers

Core skills library for Claude Code: TDD, debugging, collaboration patterns, and proven techniques

Code Review

Automated code review for pull requests using multiple specialized agents with confidence-based scoring

Context7

Upstash Context7 MCP server for up-to-date documentation lookup. Connects to Context7's hosted remote MCP server (https://mcp.context7.com/mcp) to pull version-specific documentation and code examples directly from source repositories into your LLM context. No local Node.js or npx is required. Authenticate with Context7 when prompted.

Code Simplifier

Agent that simplifies and refines code for clarity, consistency, and maintainability while preserving functionality

Playwright

Browser automation and end-to-end testing MCP server by Microsoft. Lets Claude interact with web pages, take screenshots, fill forms, click elements, and run automated browser tests.