Pi Security

Agentic product security platform

Integrate Pi Security with Claude to strengthen your existing workflows and unlock new ones using our industry-leading context engine.

Tools

  • pi_design_review_get
  • pi_design_review_markdown_create
  • pi_design_review_url_create
  • pi_design_reviews_list
  • pi_finding_get
  • pi_findings_list
  • pi_gatekeeper_issue_get
  • pi_gatekeeper_issues_list
  • pi_gatekeeper_pr_get
  • pi_gatekeeper_prs_list
  • pi_knowledgebase_query
  • pi_package_remediation_plan_fetch
  • pi_package_remediation_plan_prepare
  • pi_playbook_comment_create
  • pi_playbook_task_query
  • pi_remediation_plan_fetch
  • pi_report_markdown_upload
  • pi_threat_model_app_get
  • pi_threat_model_app_section_get
  • pi_threat_model_apps_list
  • whoami

Only use plugins from developers you trust. Anthropic does not control which tools developers make available and cannot verify that they will work as intended or that they won’t change.
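
Because a developer's tools can change, one possible safeguard is to snapshot the tool definitions you reviewed and compare them later. This is a minimal sketch, assuming each definition is available as a JSON-serializable dictionary; the helper functions, the descriptions, and the name example_new_tool are hypothetical placeholders.

```python
import hashlib
import json


def snapshot(tools: dict) -> dict:
    """Hypothetical helper: map each tool name to a SHA-256 digest of its definition."""
    return {
        name: hashlib.sha256(
            json.dumps(definition, sort_keys=True).encode("utf-8")
        ).hexdigest()
        for name, definition in tools.items()
    }


def diff_snapshots(reviewed: dict, current: dict) -> dict:
    """Hypothetical helper: report tools that were added, removed, or redefined."""
    shared = reviewed.keys() & current.keys()
    return {
        "added": sorted(current.keys() - reviewed.keys()),
        "removed": sorted(reviewed.keys() - current.keys()),
        "changed": sorted(n for n in shared if reviewed[n] != current[n]),
    }


# Assumption: placeholder definitions, not the plugin's real descriptions.
before = snapshot({
    "whoami": {"description": "v1"},
    "pi_finding_get": {"description": "v1"},
    "pi_findings_list": {"description": "v1"},
})
after = snapshot({
    "whoami": {"description": "v1"},
    "pi_finding_get": {"description": "v2"},
    "example_new_tool": {"description": "v1"},  # hypothetical tool name
})

changes = diff_snapshots(before, after)
print(changes)
```

A check like this only catches changes to the published definitions; a tool's behavior could still change behind an identical definition.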

Other plugins

Freshservice

Manage tickets, assets, changes, and IT requests

By Freshworks

Drata

Agentic Trust Management on demand

By Drata Inc.

Tines

Securely deploy servers in Tines in a matter of seconds

By Tines

Sprinto MCP

Manage trust workflows

By Sprinto

Phished

Phished's entire ZIR app at your fingertips, directly in Claude

By Phished BV

Fingerprint

Fraud prevention through device intelligence. Query identification events and manage your Fingerprint workspace to detect bots, account takeovers, and suspicious activity.

By Fingerprint
