PicPay

PicPay. Your next bank.

Integrate artificial intelligence directly into PicPay's core banking.

Let your agents carry out operations, manage piggy banks (cofrinhos), and check balances in real time, while you stay in control by approving actions on your phone.

Tools

  • balance_account_get
  • bills_slips_list
  • cards_invoice_get
  • cards_invoice_summary_get
  • cards_invoice_transactions_list
  • cards_invoices_list
  • cards_list
  • investments_list
  • piggy_list
  • pix_contacts_list
  • pix_keys_list
  • pix_limits_get
  • statements_list
  • open_finance_connected_accounts_list
  • open_finance_prepaid_transactions_list
  • open_finance_credit_card_transactions_list
  • open_finance_prepaid_balance_get

Only use plugins from developers you trust. Anthropic does not control which tools developers make available and cannot verify that they will work as intended or that they won’t change.

Stripe

Payment processing and financial infrastructure tools

By Stripe

[Retiring] Intuit QuickBooks

Retiring January 2027. Send QuickBooks invoices, estimates, and payment links; get reports, bills, customers, leads, payroll, benchmarks, and loans. Move to Intuit QuickBooks to keep working in Claude.

By Intuit QuickBooks

Interactive Brokers (IBKR)

Trade, invest, analyze, and manage global markets

By Interactive Brokers

Era Context

Manage your personal finances using Claude

By Tinwell Labs Inc, DBA Era

PocketSmith Complete Access

Search and categorise transactions, track your budgets and analyse spending trends, forecast your net worth and monitor your cashflow! Work with your live PocketSmith data in plain language.

By PocketSmith Ltd

Intuit Credit Karma

Credit score factors & insights

By Intuit Credit Karma
