Picsart Media Studio

Turn your clips and photos into finished videos

Create, edit, and render videos and images in Claude. Picsart Media Studio turns plain-language requests into editable scenes built from your clips and photos, Picsart Drive files, text, and the built-in templates, looks, and transitions. You can save the results to your Picsart Drive.

Use Picsart Media Studio to:

Start from a Template:

"Use the end-card template to make a spring sale outro with a 'Shop now' button."

Use Your Own Media:

"Upload a photo or pick one from my Picsart Drive and put it in a heart-shaped frame."

Edit and Assemble Videos:

"Join these three clips into a 9:16 video with a transition on every cut."

Add Captions:

"Transcribe this interview and add captions that highlight each word as it's spoken."

Reframe Videos:

"Reframe this video to 9:16, following the speaker instead of center-cropping."

Preview and Export:

"Show me a few frames, then render it as an MP4 and a GIF."
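
To see how following the speaker differs from center-cropping, here is a minimal sketch of the geometry behind a 9:16 reframe. It assumes a landscape source and that the speaker's horizontal position is already known for each frame. The function names, the sample positions, and the exponential smoothing are illustrative assumptions, not Picsart's method.

```python
def crop_window(src_w: int, src_h: int, subject_x: float) -> tuple[int, int]:
    """Hypothetical helper: return (left edge, width) of a full-height 9:16 crop."""
    crop_w = src_h * 9 // 16
    crop_w -= crop_w % 2  # round down to an even width
    left = round(subject_x - crop_w / 2)  # center the window on the subject
    left = max(0, min(left, src_w - crop_w))  # keep the window inside the frame
    return left, crop_w


def follow_speaker(src_w: int, src_h: int, xs: list[float], alpha: float = 0.5) -> list[int]:
    """Hypothetical helper: one crop left edge per frame."""
    smoothed = xs[0]
    lefts = []
    for x in xs:
        # Assumption: exponential smoothing, so the crop eases toward the speaker
        smoothed += alpha * (x - smoothed)
        lefts.append(crop_window(src_w, src_h, smoothed)[0])
    return lefts


# A center crop of a 1920x1080 frame never moves.
center = crop_window(1920, 1080, 960)
print(center)  # (657, 606)

# Made-up positions: the speaker steps to the right and the crop follows.
path = follow_speaker(1920, 1080, [960, 1500, 1500])
print(path)  # [657, 927, 1062]
```

A lower alpha gives a steadier crop that lags further behind the speaker.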

Every result is an editable scene you can refine and render again.
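
One way to picture an editable scene is as plain data that describes the video: you change one field and render again instead of starting over. This minimal sketch models three joined clips with a transition on every cut. The Scene class, its fields, and the rule that each transition overlaps two neighboring clips are assumptions for illustration, not Picsart's scene format.

```python
from dataclasses import dataclass, replace


@dataclass(frozen=True)
class Scene:
    """Hypothetical scene description, not the real Picsart schema."""
    clip_seconds: tuple[float, ...]
    transition_seconds: float
    aspect: str

    def duration(self) -> float:
        # Assumption: each cut overlaps two clips by the transition length
        cuts = max(len(self.clip_seconds) - 1, 0)
        return sum(self.clip_seconds) - cuts * self.transition_seconds


draft = Scene(clip_seconds=(4.0, 6.0, 5.0), transition_seconds=0.5, aspect="9:16")
print(draft.duration())  # 14.0

# Refine one setting; the earlier version is left unchanged.
revised = replace(draft, transition_seconds=1.0)
print(revised.duration())  # 13.0
```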

Tools

  • picsart_media_analyze_audio
  • picsart_media_apply_effect
  • picsart_media_apply_gradient
  • picsart_media_apply_look
  • picsart_media_apply_motion_preset
  • picsart_media_apply_scene_template
  • picsart_media_apply_text_animation
  • picsart_media_contact_sheet
  • picsart_media_describe_scene_template
  • picsart_media_describe_video
  • picsart_media_diff_layouts
  • picsart_media_discover_fonts
  • picsart_media_drive_list
  • picsart_media_drive_save
  • picsart_media_expand_scene_ref
  • picsart_media_export
  • picsart_media_get_capabilities
  • picsart_media_get_recipe
  • picsart_media_get_scene_schema
  • picsart_media_import_figma_paint
  • picsart_media_import_svg_path
  • picsart_media_job_status
  • picsart_media_layout_lint
  • picsart_media_list_fonts

Only use plugins from developers you trust. Anthropic does not control which tools developers make available and cannot verify that they will work as intended or that they won’t change.
