Pigment

Analyze business data and build planning models in your Pigment workspace

  • Developer tier: Verified (verified plugins come from developers whose identity Anthropic has verified)
  • Categories: Data, Databases
  • Installs: 652

Analyze business data and build custom Pigment models, metrics, and boards through natural language.

What’s included

  • aggregating-view-data: Execution skill. Use when a View needs totals or subtotals, when a value must roll up with something other than Sum (average, min, max, count, last), when a snapshot metric adds up across time instead…
  • analyzing-pigment-data: Always use this skill when querying, exploring, or analyzing existing data in a Pigment workspace. Covers the analysis workflow, query formulation, data concepts, analysis patterns, ambiguity handling…
  • architecting-multi-application-solutions: Planning skill. Use when deciding how to split work across Pigment applications, designing Hub-and-spoke data flows, or planning Test & Deploy across environments.
  • auditing-a-pigment-application: Execution skill. Use when auditing, reviewing, or health-checking a Pigment application. Covers the structured audit checklist, severity classification, and output format. Also triggers on requests to…
  • building-a-full-application: Planning skill. Use when building a complete Pigment application from scratch or when the request spans multiple modeling phases. This skill, together with any other planning skill the request calls f…
  • building-pigment-frames: Use this skill whenever you're building, updating, or troubleshooting a Pigment Frame, which is a full-page, custom-coded visualisation (JavaScript, canvas, or inline SVG) that reads Pigment data through the…
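
The aggregating-view-data skill mentions rolling values up with something other than Sum. A minimal sketch in plain Python (not Pigment's API or formula language) may help show why that choice matters for a snapshot metric. The roll_up helper, the AGGREGATORS table, and the sample numbers are all hypothetical.

```python
from statistics import mean

# Hypothetical lookup of the roll-up methods named in the skill description.
AGGREGATORS = {
    "sum": sum,
    "average": mean,
    "min": min,
    "max": max,
    "count": len,
    "last": lambda values: values[-1],  # assumes values are in time order
}


def roll_up(values, method="sum"):
    """Hypothetical helper: collapse monthly values into one quarterly value."""
    return AGGREGATORS[method](values)


# Illustrative data only: three months of one quarter.
revenue = [100, 120, 130]  # flow metric: each month is new activity
headcount = [10, 12, 14]   # snapshot metric: the level at each month end

print(roll_up(revenue))               # 350, a meaningful quarterly total
print(roll_up(headcount))             # 36, counts the same people repeatedly
print(roll_up(headcount, "last"))     # 14, headcount at quarter end
print(roll_up(headcount, "average"))  # 12, average headcount over the quarter
```

Summing suits flows such as revenue, while a snapshot such as headcount usually calls for last or average across time.
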

Notion

Auto-connect

Connect your Notion workspace to search, update, and power workflows across tools

Supabase

Auto-connect

Manage databases, authentication, and storage

Small Business

Pre-built small business workflows to help you run and grow your business. Supports a majority of the tools you already use. You approve every step that touches money or customers. Install and then ask Claude to help you get onboarded.

Cloudflare

Build websites and applications, and manage your Cloudflare account

Airtable

Bring your structured data to Claude

Lovable

Auto-connect

Build, iterate, inspect, and deploy Lovable apps
