Pigment

Analyze business data

Analyze data from your Pigment workspace without leaving Claude. Query metrics, surface insights, generate forecasts, and create reports. All requests respect your existing permissions and access controls. Ideal for finance teams, analysts, and planners who need quick answers from their planning data to make informed decisions.

Tools

  • GetApplications
  • FindAiMetrics
  • QueryData

Only use plugins from developers you trust. Anthropic does not control which tools developers make available and cannot verify that they will work as intended or that they won’t change.

Stripe

Payment processing and financial infrastructure tools

[Retiring] Intuit QuickBooks

Retiring January 2027. Send QuickBooks invoices, estimates, and payment links; get reports, bills, customers, leads, payroll, benchmarks, and loans. Move to Intuit QuickBooks to keep working in Claude.

Small Business

Pre-built workflows to help you run and grow your small business. Supports most of the tools you already use. You approve every step that touches money or customers. Install it, then ask Claude to help you get set up.

Xero

Access your Xero financials from any conversation

NetSuite

Connect Claude to NetSuite data for analysis and insights

freee

Draft data, register it automatically, and analyze registered data across freee products
