Pinata
Anthropic verified
Upload, share and manage files on Pinata from Claude: the Pinata MCP server plus the pinata skill
- Made by Pinata
Other plugins
Frontend Design
Anthropic verified
Frontend design skill for UI/UX implementation
Superpowers
Anthropic verified
Core skills library for Claude Code: TDD, debugging, collaboration patterns, and proven techniques
Code Review
Anthropic verified
Automated code review for pull requests using multiple specialized agents with confidence-based scoring
Context7
Anthropic verified
Upstash Context7 MCP server for up-to-date documentation lookup. Connects to Context7's hosted remote MCP server (https://mcp.context7.com/mcp) to pull version-specific documentation and code examples directly from source repositories into your LLM context. No local Node.js or npx is required. Authenticate with Context7 when prompted.
Code Simplifier
Anthropic verified
Agent that simplifies and refines code for clarity, consistency, and maintainability while preserving functionality
Playwright
Anthropic verified
Browser automation and end-to-end testing MCP server by Microsoft. Enables Claude to interact with web pages, take screenshots, fill forms, click elements, and perform automated browser testing workflows.
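
The Context7 entry needs no local Node.js or npx because the client connects to a hosted URL instead of launching a local process. A minimal sketch of what such a remote server entry could look like follows. Only the URL comes from the listing; the `mcpServers` / `type` / `url` layout and the server name `context7` are assumptions, and `remote_mcp_config` is a hypothetical helper, not the plugin's actual configuration.

```python
import json


def remote_mcp_config(name, url):
    """Hypothetical helper: build a config entry for a hosted MCP server."""
    # Assumption: the client reads an "mcpServers" map whose entries have
    # "type" and "url" keys. A remote entry has a URL and no launch command.
    return {"mcpServers": {name: {"type": "http", "url": url}}}


# The URL is from the listing; the name "context7" is an assumed label.
config = remote_mcp_config("context7", "https://mcp.context7.com/mcp")

# Serialize to JSON, the form a client config file would typically use.
config_json = json.dumps(config, indent=2)
print(config_json)
```

The sketch stores no credentials, since the listing says to authenticate with Context7 when prompted.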