Pine Labs Payments Assistant

Query your Pine Labs payments data in plain language: orders, transactions, settlements, subscriptions, and success rates, plus integration help for developers.

Pine Labs Payments Assistant connects Claude to your Pine Labs merchant account, so you can ask questions about your payments data in plain language and get straight answers without hopping between dashboards.

Once connected, you can:

  • Look up orders and transactions: find an order by its Pine Labs order ID or your own merchant reference, pull orders and refunds over a date range, or search for a transaction by ID, and see the full status and payment-method breakdown.
  • Track settlements: check settlement status, amounts, and which transactions make up a given payout, either by UTR (Unique Transaction Reference) or across a date range.
  • Monitor payment links: retrieve payment link details and current status, individually or as a date-range report.
  • Review recurring payments: view subscription plans, subscriptions, and subscription presentations, with filters for status, frequency, amount, and date.
  • Monitor performance: check your transaction success rate over a recent time window.
  • Ship integrations faster: generate Pine Labs checkout integration code for your stack (Django, Flask, FastAPI, Express, Next.js, or Gin) and pull the relevant API reference from the live OpenAPI specs.
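
To make two of these questions concrete, here is a minimal sketch of grouping transactions into payouts by UTR and computing a success rate over a recent window. The record fields, the status strings, the sample data, and the choice to leave pending transactions out of the rate are all assumptions for illustration; they are not the Pine Labs schema, and the connector may calculate these figures differently.

```python
from collections import defaultdict
from dataclasses import dataclass
from datetime import datetime, timedelta, timezone
from decimal import Decimal
from typing import Optional


@dataclass(frozen=True)
class Txn:
    # Hypothetical record shape, not the Pine Labs API schema.
    txn_id: str
    amount: Decimal
    status: str                # assumed values: SUCCESS, FAILED, PENDING
    created_at: datetime
    utr: Optional[str] = None  # assumed to be set once the txn is settled


def group_by_utr(txns):
    """Map each UTR to the transactions that make up that payout."""
    payouts = defaultdict(list)
    for t in txns:
        if t.utr is not None:  # skip transactions with no payout yet
            payouts[t.utr].append(t)
    return dict(payouts)


def success_rate(txns, now, window):
    """Successful / completed transactions in [now - window, now], or None."""
    start = now - window
    # Assumption: PENDING transactions are excluded from the denominator.
    done = [t for t in txns
            if start <= t.created_at <= now
            and t.status in ("SUCCESS", "FAILED")]
    if not done:
        return None  # the rate is undefined for an empty window
    return sum(t.status == "SUCCESS" for t in done) / len(done)


# Made-up sample data.
now = datetime(2025, 1, 10, 12, 0, tzinfo=timezone.utc)
sample = [
    Txn("T1", Decimal("500.00"), "SUCCESS", now - timedelta(hours=2), "UTR-A"),
    Txn("T2", Decimal("250.50"), "SUCCESS", now - timedelta(hours=5), "UTR-A"),
    Txn("T3", Decimal("100.00"), "FAILED", now - timedelta(hours=1)),
    Txn("T4", Decimal("75.00"), "PENDING", now - timedelta(minutes=30)),
    Txn("T5", Decimal("900.00"), "SUCCESS", now - timedelta(days=3), "UTR-B"),
]

for utr, group in group_by_utr(sample).items():
    gross = sum((t.amount for t in group), Decimal("0"))
    print(utr, [t.txn_id for t in group], gross)
# UTR-A ['T1', 'T2'] 750.50
# UTR-B ['T5'] 900.00

print(f"{success_rate(sample, now, timedelta(hours=24)):.1%}")  # 66.7%
```

The per-UTR totals in this sketch are gross sums. A real payout may be lower once fees, taxes, or refunds are netted off, so the settlement amount reported by Pine Labs is the figure to reconcile against.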

Built for merchants, finance and operations teams, and developers integrating Pine Labs.

Access uses OAuth: you sign in with your Pine Labs credentials, and Claude can see data only for the accounts you authorise. The payments, settlement, subscription, and reporting tools are read-only: they retrieve and explain your data. The integration tools read your project's dependency files to detect your stack, then generate code for you to review before you apply it. No tool in this connector can move funds, issue refunds, or modify your account.
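
As a rough picture of how a stack can be detected by reading dependency files alone, here is a minimal sketch covering the six supported frameworks. The choice of manifests (requirements.txt, package.json, go.mod), the matching rules, and the helpers read_manifests and guess_stack are hypothetical; this is not the implementation of the detect_stack tool.

```python
import json
import re
from pathlib import Path

# Assumption: only these three manifests are inspected.
MANIFESTS = ("requirements.txt", "package.json", "go.mod")
PYTHON_STACKS = {"django": "Django", "flask": "Flask", "fastapi": "FastAPI"}
NODE_STACKS = {"next": "Next.js", "express": "Express"}


def read_manifests(root):
    """Hypothetical helper: read the known manifests under root, never write."""
    paths = (Path(root) / name for name in MANIFESTS)
    return {p.name: p.read_text(encoding="utf-8") for p in paths if p.is_file()}


def guess_stack(files):
    """Hypothetical helper: return frameworks found in {filename: contents}."""
    found = []

    # requirements.txt: take the package name before any extras or version pin,
    # so "flask-cors" is not mistaken for "flask".
    names = set()
    for line in files.get("requirements.txt", "").splitlines():
        match = re.match(r"[A-Za-z0-9][A-Za-z0-9._-]*", line.strip())
        if match:
            names.add(match.group().lower())
    found += [label for pkg, label in PYTHON_STACKS.items() if pkg in names]

    # package.json: check runtime and development dependencies.
    if "package.json" in files:
        pkg_json = json.loads(files["package.json"])
        deps = {**pkg_json.get("dependencies", {}),
                **pkg_json.get("devDependencies", {})}
        found += [label for pkg, label in NODE_STACKS.items() if pkg in deps]

    # go.mod: look for Gin's module path followed by a version.
    if re.search(r"github\.com/gin-gonic/gin\s+v", files.get("go.mod", "")):
        found.append("Gin")

    return found


print(guess_stack({"requirements.txt": "fastapi[all]==0.110.0\nflask-cors\n"}))
# ['FastAPI']
```

Calling guess_stack(read_manifests(".")) would inspect the current project. Returning a list rather than a single name leaves room for repositories that combine frameworks, such as a Next.js front end with a Django back end.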

Tools

  • detect_stack
  • get_api_documentation
  • get_bin_details
  • get_merchant_success_rate
  • get_order_details
  • get_payment_link
  • get_plans
  • get_presentation
  • get_settlement
  • get_subscriptions
  • integrate_pinelabs_checkout
  • list_plural_apis
  • search_transaction

Only use plugins from developers you trust. Anthropic does not control which tools developers make available and cannot verify that they will work as intended or that they won’t change.
