Pinecone

Pinecone vector database integration. Streamline your Pinecone development with powerful tools for managing vector indexes, querying data, and rapid prototyping. Use slash commands like /quickstart to generate AGENTS.md files and initialize Python projects and /query to quickly explore indexes. Access the Pinecone MCP server for creating, describing, upserting and querying indexes with Claude. Perfect for developers building semantic search, RAG applications, recommendation systems, and other ve

  • Installs: 10,334

Integrate the Pinecone vector database directly into your Claude Code workflow. This plugin provides a toolkit for managing vector indexes, querying data in natural language, and rapidly prototyping semantic search applications, all without leaving your editor.

The MCP server exposes seven tools: list-indexes, describe-index, describe-index-stats, search-records, create-index-for-model, upsert-records, and rerank-documents. Use them to build RAG applications, recommendation systems, and semantic search features with full control over your vector data.
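
To show how upsert-records, search-records, and rerank-documents might fit together, here is a minimal in-memory sketch of an upsert, search, rerank flow. It does not call Pinecone. Every function, parameter, and record below is hypothetical: word counts stand in for an embedding model (so the match is lexical, not semantic), and an exact-phrase check stands in for a reranking model.

```python
import math
from collections import Counter, defaultdict

# Hypothetical store: namespace -> {record id: text}. Not the Pinecone API.
index = defaultdict(dict)


def embed(text):
    # Assumption: word counts stand in for a real embedding model.
    return Counter(text.lower().split())


def cosine(a, b):
    # Cosine similarity between two sparse word-count vectors.
    dot = sum(a[term] * b[term] for term in a)
    norm_a = math.sqrt(sum(v * v for v in a.values()))
    norm_b = math.sqrt(sum(v * v for v in b.values()))
    return dot / (norm_a * norm_b) if norm_a and norm_b else 0.0


def upsert_records(namespace, records):
    # Upsert: insert new ids and overwrite existing ones.
    index[namespace].update(records)


def search_records(namespace, query, top_k):
    # First stage: score every record in the namespace, keep the top_k.
    q = embed(query)
    ranked = sorted(
        index[namespace].items(),
        key=lambda item: cosine(q, embed(item[1])),
        reverse=True,
    )
    return ranked[:top_k]


def rerank_documents(query, hits):
    # Second stage (assumption): move exact-phrase matches to the front.
    return sorted(hits, key=lambda item: query.lower() in item[1].lower(), reverse=True)


upsert_records("docs", {
    "a": "search by vector",
    "b": "a guide to vector search at scale",
    "c": "baking bread at home",
})
hits = search_records("docs", "vector search", top_k=2)
reranked = rerank_documents("vector search", hits)
print([record_id for record_id, _ in hits])      # ['a', 'b']
print([record_id for record_id, _ in reranked])  # ['b', 'a']
```

The reranker sees only the shortlist returned by the search, so it can reorder those results but cannot recover a record the first stage dropped.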

How to use:

  • Run /pinecone:quickstart to generate AGENTS.md files and walk through a Python tutorial.
  • Run /pinecone:query to search your indexes interactively by specifying an index name, a namespace, and an optional reranker.
  • Run /pinecone:help for setup guidance and troubleshooting.
  • Ask Claude directly, for example "list my Pinecone indexes" or "create a new index for my embeddings model."
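
A request like "list my Pinecone indexes" would plausibly be served by the list-indexes tool. The sketch below builds the JSON-RPC tools/call message that MCP clients use to invoke a server tool. The build_tool_call helper is hypothetical; the server's published tool schema defines the actual arguments.

```python
import json

# The seven tool names exposed by the Pinecone MCP server.
TOOLS = {
    "list-indexes", "describe-index", "describe-index-stats", "search-records",
    "create-index-for-model", "upsert-records", "rerank-documents",
}


def build_tool_call(request_id, tool, arguments=None):
    # Hypothetical helper: wrap a tool invocation in a JSON-RPC 2.0 request.
    if tool not in TOOLS:
        raise ValueError(f"unknown tool: {tool}")
    return {
        "jsonrpc": "2.0",
        "id": request_id,
        "method": "tools/call",
        "params": {"name": tool, "arguments": arguments or {}},
    }


# Placeholder: fill in the arguments that the tool's schema defines.
arguments = {}
message = build_tool_call(1, "list-indexes", arguments)
print(json.dumps(message))
```

Claude Code sends these messages for you; the sketch only illustrates the shape of the request.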

Requires a Pinecone API key, set in the PINECONE_API_KEY environment variable before you start Claude Code. To get started, sign up for a free account at pinecone.io.
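
A process inherits its environment at launch, so a key exported afterward is not visible to a session that is already running. As a minimal preflight sketch, run the following from the same shell you will use to start Claude Code. The has_pinecone_key helper is hypothetical and not part of the plugin; it checks only that the variable is set, not that the key is valid.

```python
import os


def has_pinecone_key(env=os.environ):
    # Hypothetical helper: True if the variable is set and not blank.
    return bool(env.get("PINECONE_API_KEY", "").strip())


# Report status without printing the secret itself.
if has_pinecone_key():
    print("PINECONE_API_KEY is set.")
else:
    print("PINECONE_API_KEY is missing; set it before starting Claude Code.")
```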

Other plugins

Frontend Design

Frontend design skill for UI/UX implementation

Superpowers

Core skills library for Claude Code: TDD, debugging, collaboration patterns, and proven techniques

Code Review

Automated code review for pull requests using multiple specialized agents with confidence-based scoring

Context7

Upstash Context7 MCP server for up-to-date documentation lookup. Connects to Context7's hosted remote MCP server (https://mcp.context7.com/mcp) to pull version-specific documentation and code examples directly from source repositories into your LLM context, with no local Node.js or npx required. Authenticate with Context7 when prompted.

Code Simplifier

Agent that simplifies and refines code for clarity, consistency, and maintainability while preserving functionality

Playwright

Browser automation and end-to-end testing MCP server by Microsoft. Enables Claude to interact with web pages, take screenshots, fill forms, click elements, and run automated browser tests.