Pinegap

AI-powered Equity Research Platform

Pinegap supports the day-to-day fundamental research workflows of buy-side equity analysts and portfolio managers at hedge funds, mutual funds, and registered investment advisers (RIAs), from idea generation and ramping up on new companies to ongoing maintenance research.

Tools

  • company-profile
  • competitive-landscape
  • earnings-price-reactions
  • executive-bios
  • health
  • latest-period
  • management-compensation-drivers
  • market-quote
  • podcast
  • primer
  • proxy-review
  • proxy-voting
  • red-flag-governance
  • stock-lookup
  • value-chain
  • watchlist-create
  • watchlist-list
  • watchlist-update

Only use plugins from developers you trust. Anthropic does not control which tools developers make available and cannot verify that they will work as intended or that they won’t change.

Other plugins

Gemini

Connect AI assistants to live crypto markets, prediction markets, and your trading accounts, all through our secure read-only plugin

By Gemini Space Station, LLC

NetSuite

Connect Claude to NetSuite data for analysis & insights

By Oracle NetSuite

Polywhaler

Whale trades, trade scores and Smart Money rankings for Polymarket and Kalshi, so Claude can research prediction market flow for you.

By Polywhaler

[Retiring] Intuit QuickBooks

Retiring January 2027. Send QuickBooks invoices, estimates, and payment links; get reports, bills, customers, leads, payroll, benchmarks, and loans. Move to Intuit QuickBooks to keep working in Claude.

By Intuit QuickBooks

Xero

Access your Xero financials from any conversation

By Xero Limited

Interactive Brokers (IBKR)

Trade, invest, analyze, and manage global markets

By Interactive Brokers
