Pinelabs one

View transactions, settlements, stores, point-of-sale (POS) support, and PineAI workflows from your Pine Labs One merchant account.

Pine Labs One connects Claude to a merchant’s authenticated Pine Labs account. Merchants can view their profile, stores, POS terminals, recent transactions, transaction summaries, settlements, payouts, and service-ticket status. They can raise support tickets and manage PineAI agents, chat sessions, and scheduled business reports.

Access is secured through OAuth, and results are scoped to the signed-in merchant account. The connector does not initiate payments, refunds, payouts, or transfers of funds.
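
Account scoping of this kind can be illustrated with a minimal sketch whose own handler resolves the merchant from the OAuth access token rather than from a caller-supplied argument. The token table, the transaction records, and the function last_transactions are all hypothetical; they are not Pine Labs code or data.

```python
from dataclasses import dataclass


@dataclass(frozen=True)
class Transaction:
    merchant_id: str
    txn_id: str


# Hypothetical stand-in for real OAuth token validation.
TOKEN_OWNERS = {"token-a": "merchant-a", "token-b": "merchant-b"}

# Hypothetical records, stored oldest first.
TRANSACTIONS = [
    Transaction("merchant-a", "t1"),
    Transaction("merchant-b", "t2"),
    Transaction("merchant-a", "t3"),
]


def last_transactions(access_token: str, limit: int = 10) -> list[Transaction]:
    """Hypothetical read-only handler: newest transactions for the token's owner."""
    # In this sketch, the merchant is derived from the token, never from an argument.
    merchant_id = TOKEN_OWNERS.get(access_token)
    if merchant_id is None:
        raise PermissionError("invalid access token")
    owned = [t for t in TRANSACTIONS if t.merchant_id == merchant_id]
    # Reverse to newest first, then keep at most `limit` records.
    return owned[::-1][:limit]


print([t.txn_id for t in last_transactions("token-a")])  # prints ['t3', 't1']
```

Because this handler takes no merchant parameter, a caller has no way to ask it for another merchant's records.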

Tools

  • createAutonomousAgent
  • createChatSession
  • createSchedule
  • deleteSchedule
  • enableAgent
  • getActivationStatus
  • getAgents
  • getAppOverview
  • getAvailableTools
  • getIssueCategories
  • getLastTransactions
  • getMerchantOverview
  • getPayoutSummary
  • getPosTerminals
  • getRunHistory
  • getScheduleCount
  • getScheduleRuns
  • getSessionMessages
  • getSettlementByUtr
  • getSettlementList
  • getStoreDetails
  • getStoreList
  • getStorePerformance
  • getTicketStatus

Only use plugins from developers you trust. Anthropic does not control which tools developers make available and cannot verify that they will work as intended or that they won’t change.

Notion

Auto-connect

Connect your Notion workspace to search, update, and power workflows across tools

By Notion

ClickUp

Auto-connect

Project management & collaboration for teams & agents

By ClickUp

Wispr Flow

Auto-connect

Your meetings, notes, and tasks from Wispr Flow, now available as native context for Claude

By Wispr Flow

Google Cloud BigQuery

BigQuery: Advanced analytical insights for agents

By Google

Gmail

Draft replies, summarize threads, & search your inbox

By Google

Microsoft 365

Access SharePoint, OneDrive, Outlook, and Teams directly in Claude

By Anthropic
