Pinterest Ads by Markifact

Create, manage and report on Pinterest Ads in Claude. Markifact's Pinterest Ads MCP builds campaigns, ad groups and ads (image, video and carousel); manages budgets, keywords, audiences and promotions; and pulls reports. Every change waits for your approval.
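
One way to picture the approval step is as a queue: proposed changes are held and only take effect once you accept them. The sketch here is a minimal illustration of that pattern, not Markifact's implementation or API. The names `Change`, `ApprovalQueue`, `propose`, `review` and the `spring_sale` budget are all hypothetical.

```python
from dataclasses import dataclass, field
from typing import Callable


# Hypothetical types for illustration only; not part of Markifact's API.
@dataclass
class Change:
    description: str            # what the reviewer sees before deciding
    apply: Callable[[], None]   # runs only if the change is approved


@dataclass
class ApprovalQueue:
    pending: list[Change] = field(default_factory=list)

    def propose(self, change: Change) -> None:
        """Record a change without applying it."""
        self.pending.append(change)

    def review(self, approve: Callable[[Change], bool]) -> list[str]:
        """Apply approved changes, discard the rest, and list what was applied."""
        applied = []
        for change in self.pending:
            if approve(change):
                change.apply()
                applied.append(change.description)
        self.pending.clear()
        return applied


# Hypothetical campaign budget, held in memory for the example.
budgets = {"spring_sale": 50}
queue = ApprovalQueue()
queue.propose(Change("Raise spring_sale budget to 80",
                     lambda: budgets.update(spring_sale=80)))

print(budgets)  # {'spring_sale': 50}, nothing has changed yet
queue.review(lambda change: True)  # stands in for a person approving
print(budgets)  # {'spring_sale': 80}
```

Separating the proposal from its execution means a rejected change never touches the account.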

Other plugins

Frontend Design

Frontend design skill for UI/UX implementation.

Superpowers

Core skills library for Claude Code: TDD, debugging, collaboration patterns, and proven techniques.

Code Review

Automated code review for pull requests, using multiple specialized agents and confidence-based scoring.

Context7

Upstash Context7 MCP server for up-to-date documentation lookup. Connects to Context7's hosted remote MCP server (https://mcp.context7.com/mcp) to pull version-specific documentation and code examples directly from source repositories into your LLM context. No local Node.js or npx is required. Authenticate with Context7 when prompted.

Code Simplifier

Agent that simplifies and refines code for clarity, consistency, and maintainability while preserving functionality.

Playwright

Browser automation and end-to-end testing MCP server by Microsoft. Lets Claude interact with web pages, take screenshots, fill forms, click elements, and run automated browser testing workflows.
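
The Context7 entry notes that its hosted server needs no local Node.js or npx. A minimal sketch of what that difference might look like in an MCP client configuration: a remote server is reached by URL, while a local server is launched as a process. Only the Context7 URL comes from this page. The `mcpServers` layout, its field names, and the `@playwright/mcp@latest` package launched through npx are assumptions; check your client's documentation, since installing the plugins may handle this for you.

```python
import json

# Assumed config layout; field names may differ between MCP clients.
config = {
    "mcpServers": {
        # Remote server: the client connects over HTTP, so nothing runs locally.
        "context7": {
            "type": "http",
            "url": "https://mcp.context7.com/mcp",
        },
        # Local server (assumed setup): the client starts it as a process via npx.
        "playwright": {
            "command": "npx",
            "args": ["@playwright/mcp@latest"],
        },
    }
}


def needs_node(server: dict) -> bool:
    """Return True if the entry is launched through npx and so needs Node.js."""
    return server.get("command") == "npx"


# Print the config as JSON, then report which entries need a local Node.js.
print(json.dumps(config, indent=2))
for name, server in config["mcpServers"].items():
    print(name, "needs Node.js:", needs_node(server))
```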