Pinterest Ads Optimizer - Automations.app

12 read-only Pinterest Ads skills for campaign audits, creative, keywords, Shopping, Performance+, attribution, budget pacing, and testing.

What’s included

  • pinterest-ads-ab-test: Design or interpret a Pinterest Ads split test for creative, targeting, or optimization.
  • pinterest-ads-attribution: Reconcile Pinterest Ads conversion and revenue reporting with GA4 or aggregate order data.
  • pinterest-ads-audience-placement: Diagnose Pinterest audience and placement performance from comparable ad group reporting.
  • pinterest-ads-budget-pacing: Review Pinterest Ads budget pacing and propose capped budget scenarios without changing spend.
  • pinterest-ads-campaign-audit: Audit Pinterest Ads campaign and ad group performance against the business objective.
  • pinterest-ads-catalog-shopping: Review Pinterest Catalogs, product groups, and Shopping ads for practical feed or merchandising fixes.
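
The split-test, attribution, and budget-pacing skills describe read-only calculations on reported numbers. A minimal sketch of what such calculations might look like follows. It is not the plugin's implementation: every function and parameter name is hypothetical, and the two-proportion z-test, the linear pacing model, and the 20% cap on increases are assumptions chosen for illustration.

```python
from math import erfc, sqrt

# All names below are hypothetical; nothing here calls the Pinterest Ads API.


def split_test_p_value(conv_a, n_a, conv_b, n_b):
    """Two-sided p-value from a pooled two-proportion z-test (assumed method)."""
    pooled = (conv_a + conv_b) / (n_a + n_b)
    se = sqrt(pooled * (1 - pooled) * (1 / n_a + 1 / n_b))
    if se == 0:
        # Both arms converted at 0% or both at 100%: no observable difference.
        return 1.0
    z = (conv_b / n_b - conv_a / n_a) / se
    return erfc(abs(z) / sqrt(2))


def reporting_gap(platform_value, reference_value):
    """Relative gap between platform-reported and reference (GA4 or order) totals.

    A positive result means the platform reports more than the reference.
    """
    return (platform_value - reference_value) / reference_value


def pacing_ratio(spend_to_date, budget, days_elapsed, days_total):
    """Actual spend divided by expected spend, assuming linear pacing."""
    expected = budget * days_elapsed / days_total
    return spend_to_date / expected


def capped_daily_budget(spend_to_date, budget, days_elapsed, days_total,
                        current_daily, max_increase=0.2):
    """Propose a daily budget for the remaining days without applying it.

    The proposal spreads the unspent budget evenly, but never exceeds
    current_daily by more than max_increase (the 20% default is an assumption).
    """
    days_left = days_total - days_elapsed
    if days_left <= 0:
        return 0.0
    needed = max(budget - spend_to_date, 0) / days_left
    return min(needed, current_daily * (1 + max_increase))
```

With made-up figures, a campaign that has spent 800 of a 3,000 budget by day 10 of 30 is pacing at 0.8. Spending the remainder would take 110 per day, but from a current daily budget of 80 the cap limits the proposal to 96. Each function only returns a number, which keeps the sketch read-only.
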

Other plugins

Shopify

Build, manage, and analyze your Shopify store.

Metricool Social Media Management

Schedule posts and analyze and manage social media with AI.

Windsor.ai

Report on Instagram, Meta Ads, Google Ads, Google Analytics, Google Search Console, Google Business Profile, YouTube, TikTok, LinkedIn, and 350+ sources, and manage ads and posts.

Small Business

Pre-built workflows to help you run and grow your small business. Supports most of the tools you already use. You approve every step that touches money or customers. Install it, then ask Claude to help you get onboarded.

Windsor.ai for Social Media

Analyze and post organic social content across Instagram, Facebook, TikTok, YouTube, LinkedIn, Threads and Google Business Profile. Reply to comments and reviews, update videos and listings.

Realize Plugin

Query Realize campaigns, pull performance reports, and create or update campaigns, ad items, and conversion rules through natural language. Powered by the Realize remote MCP.
