Pipe17

Search, analyze and act on orders, inventory and fulfillments in Pipe17

This connector gives Claude access to Pipe17, the connected order management system (OMS) for brands and third-party logistics providers (3PLs). Claude reads the orders, shipments, fulfillments, inventory, products, customers, locations, integrations, routing rules, automations and exceptions in your account. That data comes from the sales channels, ERPs, warehouses and 3PLs you connect to Pipe17.

Ask Claude why an order is stuck and which exceptions it has, how much inventory a SKU has at each location, how your routing rules are set up, or how a field maps between Pipe17 and a connected system.

Claude can also create sales orders, update or cancel orders, and record fulfillments. A cancellation starts with a summary of what will change, and Claude asks you to confirm before going ahead.
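
The summarize-then-confirm step for cancellations can be sketched as follows. This is a minimal illustration of the pattern, not the connector's implementation: the Order fields, the status values, the summary text and the cancel_with_confirmation helper are all hypothetical.

```python
from dataclasses import dataclass
from typing import Callable


@dataclass
class Order:
    # Hypothetical fields, not Pipe17's order schema.
    order_id: str
    status: str


def cancel_with_confirmation(order: Order, confirm: Callable[[str], bool]) -> bool:
    """Hypothetical helper: summarize the change, cancel only if confirmed."""
    summary = f"Order {order.order_id}: status {order.status} -> canceled"
    if not confirm(summary):
        return False  # Declined, so the order is left untouched.
    order.status = "canceled"  # Stands in for the real cancellation.
    return True


order = Order("ORD-1001", "open")  # Made-up sample order.
declined = cancel_with_confirmation(order, lambda summary: False)
print(declined, order.status)  # prints: False open
```

In this sketch nothing is written until the confirm callback returns True, so declining leaves the order as it was.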

You sign in with your Pipe17 account, which gives the connector access to every organization you belong to. Claude acts as your Pipe17 user and sees only what you can see. Admins can turn off Model Context Protocol (MCP) access for an organization in Pipe17.
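
One way to read these rules is that Claude can reach the organizations you belong to, minus any where an admin has turned off MCP access. The sketch below assumes that reading and ignores your permissions inside each organization; the reachable_orgs function and the organization names are hypothetical.

```python
def reachable_orgs(memberships: set[str], mcp_disabled: set[str]) -> set[str]:
    """Hypothetical model: the user's organizations that still allow MCP access."""
    return memberships - mcp_disabled


# Made-up organization names, for illustration only.
my_orgs = {"brand-a", "brand-b", "3pl-c"}
turned_off = {"brand-b", "other-org"}
print(sorted(reachable_orgs(my_orgs, turned_off)))  # prints: ['3pl-c', 'brand-a']
```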

Tools

  • cancel-order
  • create-sales-order
  • fulfill-order
  • get-automation
  • get-customer
  • get-customers
  • get-exception
  • get-fulfillment
  • get-fulfillments
  • get-fulfillments-by-order
  • get-integration
  • get-inventory
  • get-location
  • get-order
  • get-order-by-external-id
  • get-order-routing
  • get-orders
  • get-product
  • get-product-variants
  • get-products
  • get-schema-mapping-context
  • get-schema-mappings
  • get-shipments-by-order
  • get-shipping-request
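
MCP clients invoke tools like these with a JSON-RPC 2.0 request whose method is tools/call. Below is a minimal sketch of such a request for get-order. The build_tool_call helper is the example's own, and the argument name and value are placeholders, since this page does not list each tool's parameters.

```python
import json


def build_tool_call(request_id: int, name: str, arguments: dict) -> str:
    """Hypothetical helper: serialize an MCP tools/call request as JSON."""
    request = {
        "jsonrpc": "2.0",
        "id": request_id,
        "method": "tools/call",
        "params": {"name": name, "arguments": arguments},
    }
    return json.dumps(request)


# The argument name and value are placeholders.
payload = build_tool_call(1, "get-order", {"<argument-name>": "<value>"})
print(payload)
```

A client would normally read the real argument names from the input schema that the server returns for tools/list.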

Only use plugins from developers you trust. Anthropic does not control which tools developers make available and cannot verify that they will work as intended or that they won’t change.
