Pipedrive

Find deals, update records, manage activities and work with your live CRM data using natural language.

Connect Claude directly to your CRM to securely search customer information, update records and complete everyday sales tasks without switching between applications. The official Pipedrive connector gives Claude access to your live CRM data while respecting your existing user permissions.

Key features:

- Find deals, contacts, organisations, activities and customer information instantly

- Create and update CRM records using natural language

- Keep deals, contacts and organisations up to date

- Review pipeline progress, recent activities and customer interactions

- Add notes and schedule follow-up activities

Example prompts:

- Show me all open deals over €10,000 that haven't been updated in the last two weeks

- Create a follow-up activity for next Monday and add today's meeting notes to the deal

- Find all contacts at Acme and show me our recent interactions

- Move the Acme deal to the Proposal Sent stage and schedule a follow-up for Friday

- Create a new contact for Sarah Lee at TechCorp and link it to the existing organisation
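
To show what these prompts ask for in concrete terms, here is a minimal sketch of the logic behind the first two: the deal filter and the "next Monday" date. It is not how the connector is implemented. The Deal fields, the function names and the sample records are hypothetical, and it assumes that "over €10,000" is a strict comparison and that "two weeks" means 14 days.

```python
from dataclasses import dataclass
from datetime import date, timedelta


@dataclass
class Deal:
    # Hypothetical fields, not Pipedrive's actual deal schema.
    title: str
    status: str
    value_eur: float
    updated_on: date


def stale_large_deals(deals, today, min_value=10_000, days=14):
    """Return open deals above min_value last updated before the cutoff."""
    cutoff = today - timedelta(days=days)  # assumption: two weeks = 14 days
    return [
        d for d in deals
        if d.status == "open"
        and d.value_eur > min_value  # assumption: "over" is strict
        and d.updated_on < cutoff
    ]


def next_monday(today):
    """Return the first Monday strictly after today."""
    # weekday() is 0 for Monday, so a Monday moves forward a full week.
    return today + timedelta(days=7 - today.weekday())


# Made-up sample records for illustration only.
deals = [
    Deal("Acme renewal", "open", 25_000, date(2024, 12, 20)),
    Deal("Acme expansion", "open", 40_000, date(2025, 1, 10)),
    Deal("TechCorp pilot", "open", 8_000, date(2024, 12, 1)),
    Deal("TechCorp licence", "won", 30_000, date(2024, 11, 5)),
]
today = date(2025, 1, 15)

print([d.title for d in stale_large_deals(deals, today)])  # ['Acme renewal']
print(next_monday(today))  # 2025-01-20
```

Phrases such as "over" and "next Monday" can be read in more than one way, so stating exact amounts or dates in a prompt may give more predictable results.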

Why use the official connector?

- Built and maintained by Pipedrive

- Secure OAuth authentication

- Works with live CRM data

- Respects your existing permissions

- No coding or custom integrations required

- Available on all paid Pipedrive plans

Tools

  • addActivity
  • addDeal
  • addNote
  • addOrganization
  • addPerson
  • convertLeadToDeal
  • getActivities
  • getActivity
  • getDeal
  • getDeals
  • getLeadConversionStatus
  • getNote
  • getNotes
  • getOrganization
  • getOrganizations
  • getPerson
  • getPersons
  • getStage
  • getStages
  • searchDeals
  • searchLeads
  • searchOrganization
  • searchPersons
  • updateActivity

Only use plugins from developers you trust. Anthropic does not control which tools developers make available and cannot verify that they will work as intended or that they won’t change.

HubSpot

Auto-connect

CRM context for every answer, insight, and action

By HubSpot

monday.com

Auto-connect

Project management and CRM from monday.com, covering projects, tasks, portfolios, boards, workflows, milestones, dependencies, forms, dashboards, cross-project portfolio status, and critical paths.

By monday.com

Wispr Flow

Auto-connect

Your meetings, notes, and tasks from Wispr Flow, now available as native context for Claude.

By Wispr Flow

Apollo.io

Auto-connect

Find leads by hiring and funding signals, enrich contacts, and manage outreach sequences

By Apollo.io

Notion

Auto-connect

Connect your Notion workspace to search, update, and power workflows across tools

By Notion

Atlassian

Auto-connect

Search, read and update Jira, Confluence, Bitbucket, Loom and other Atlassian apps with your existing Atlassian permissions.

By Atlassian
