Pitch

Create, edit, and share presentations, then see who engaged with them

Build on-brand decks directly from Claude, drawing on the context you’ve already connected. Describe what you need and Pitch creates it in your template’s style, or have Pitch fill in variables from your data for precise results. You can also search your decks and reuse their content, organize your workspace, set up share links, and track engagement.

Tools

  • add-slide-from-template
  • compose-slide
  • create-presentation
  • create-presentation-link
  • create-presentation-with-variables
  • create-theme
  • delete-slide
  • get-job
  • get-media
  • get-presentation
  • get-presentation-link-analytics
  • get-presentation-link-visit
  • get-presentation-slides
  • get-teamspace
  • get-template
  • get-template-slides-html
  • get-workspace-info
  • list-folders
  • list-pitch-skills
  • list-presentation-link-visits
  • list-presentation-links
  • list-teamspaces
  • list-templates
  • list-workspace-members

Only use plugins from developers you trust. Anthropic does not control which tools developers make available and cannot verify that they will work as intended or that they won’t change.
