Pitch Agent

From comps, precedents, and LBO analysis to a branded pitch deck, end to end

What’s included

  • 3-statement-model: Completes and populates 3-statement financial model templates (Income Statement, Balance Sheet, Cash Flow Statement). Use when asked to fill out model templates, complete existing model frame…
  • audit-xls: Audits a spreadsheet for formula accuracy, errors, and common mistakes. Scopes to a selected range, a single sheet, or the entire model (including financial-model integrity checks like balance sheet (BS) balance, cash…
  • comps-analysis: Builds institutional-grade comparable company analyses with operating metrics, valuation multiples, and statistical benchmarking in Excel/spreadsheet format. Perfect for: public company valuation…
  • dcf-model: Creates real DCF (Discounted Cash Flow) models for equity valuation. Retrieves financial data from SEC filings and analyst reports, builds comprehensive cash flow projections with proper WACC calculat…
  • deck-refresh: Updates a presentation with new numbers, such as quarterly refreshes, earnings updates, comp rolls, and rebased market data. Use whenever the user asks to "update the deck with Q4 numbers", "refresh the comps",…
  • ib-check-deck: Investment banking presentation quality checker. Reviews a pitch deck or client-ready presentation for (1) number consistency across slides, (2) data-narrative alignment, (3) language polish against I…

  • pitch-agent: End-to-end investment banking pitch agent. Given a target company and a strategic situation (e.g., "exploring strategic alternatives"), autonomously pulls comps and precedents from market data, builds…
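
The dcf-model entry above mentions cash flow projections and WACC. A minimal sketch of the textbook arithmetic behind those terms, assuming end-of-year cash flows and a Gordon growth terminal value, might look like this. The function names and input figures are hypothetical, and the sketch is not a description of how the skill itself is built.

```python
# Hypothetical sketch of textbook DCF arithmetic; not the skill's own code.

def wacc(equity, debt, cost_of_equity, cost_of_debt, tax_rate):
    """Weight each cost of capital by its share; debt is taken after tax."""
    total = equity + debt
    return (equity / total) * cost_of_equity + (debt / total) * cost_of_debt * (1 - tax_rate)


def enterprise_value(free_cash_flows, discount_rate, terminal_growth):
    """Discount projected cash flows and add a discounted terminal value."""
    if discount_rate <= terminal_growth:
        raise ValueError("discount rate must exceed terminal growth")
    # Assumption: each cash flow arrives at the end of its year.
    present_value = sum(
        cash / (1 + discount_rate) ** year
        for year, cash in enumerate(free_cash_flows, start=1)
    )
    # Assumption: Gordon growth terminal value based on the final year.
    terminal = free_cash_flows[-1] * (1 + terminal_growth) / (discount_rate - terminal_growth)
    return present_value + terminal / (1 + discount_rate) ** len(free_cash_flows)


def equity_value(ev, net_debt):
    """Bridge from enterprise value to equity value by subtracting net debt."""
    return ev - net_debt


# Illustrative inputs only, not data for any real company.
rate = wacc(equity=600, debt=400, cost_of_equity=0.10, cost_of_debt=0.05, tax_rate=0.25)
ev = enterprise_value([100, 110, 120], rate, terminal_growth=0.02)
print(f"WACC: {rate:.2%}, equity value: {equity_value(ev, net_debt=400):.1f}")
```

The guard on the discount rate matters because the Gordon growth formula only gives a finite, meaningful value when the rate exceeds terminal growth.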

Small Business

Pre-built workflows to help you run and grow your small business. Supports most of the tools you already use. You approve every step that touches money or customers. Install it, then ask Claude to help you get onboarded.

Google Drive

Search, read, and upload files instantly

Microsoft 365

Access SharePoint, OneDrive, Outlook, and Teams directly in Claude

Slack

Auto-connect

Send messages, create canvases, and fetch Slack data

Notion

Auto-connect

Connect your Notion workspace to search, update, and power workflows across tools

Atlassian

Auto-connect

Search, read, and update Jira, Confluence, Bitbucket, Loom, and other Atlassian apps with your existing Atlassian permissions
