PitchBook Premium

PitchBook data, embedded in the way you work.

Bring the depth of PitchBook's industry-leading private capital market intelligence into Claude. Through our MCP server, PitchBook clients can search and analyze firms, deals, funds, and key players, and use trusted data for decision-making, actionable intelligence, and market benchmarking, all within their AI workflows.

Tools

  • pitchbook_search
  • pitchbook_get_profile
  • pitchbook_get_company_deals
  • pitchbook_get_company_investors
  • pitchbook_get_company_financials
  • pitchbook_get_deal_participants
  • pitchbook_get_deal_cap_table
  • pitchbook_get_investor_funds
  • pitchbook_get_investor_investments
  • pitchbook_get_fund_lp_commitments
  • pitchbook_get_team_members
  • pitchbook_get_news_analysis
  • pitchbook_get_call_transcripts_analysis
  • pitchbook_get_private_market_reports_analysis
  • pitchbook_get_public_market_reports_analysis
  • pitchbook_get_help_center_analysis
  • pitchbook_get_vc_exit_predictor
  • pitchbook_get_valuation_estimates
  • pitchbook_get_fund_portfolio_holdings
  • pitchbook_get_employee_counts
  • pitchbook_get_similar_companies
  • pitchbook_get_public_equity_data
  • pitchbook_search_document_titles
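
To show roughly how an MCP client such as Claude invokes one of these tools, here is a minimal sketch that builds the JSON-RPC 2.0 messages MCP uses for tool discovery (tools/list) and invocation (tools/call). Only the tool name pitchbook_search comes from the list above. The helper build_request is hypothetical, and the arguments object is left empty; the real argument names come from the input schema the server reports for each tool. Transport, authentication, and session initialization are left out.

```python
import json


def build_request(request_id, method, params=None):
    """Hypothetical helper: serialize one JSON-RPC 2.0 request to a string."""
    message = {"jsonrpc": "2.0", "id": request_id, "method": method}
    if params is not None:
        message["params"] = params
    return json.dumps(message)


# Ask the server which tools it offers and what inputs each one accepts.
list_request = build_request(1, "tools/list")

# Invoke one tool by name.
# Fill in "arguments" from the input schema that tools/list returns for this tool.
call_request = build_request(
    2,
    "tools/call",
    {"name": "pitchbook_search", "arguments": {}},
)

print(list_request)
print(call_request)
```

Reading the schemas returned by tools/list, rather than hard-coding argument names, helps a client keep working if the available tools change.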

Only use plugins from developers you trust. Anthropic does not control which tools developers make available and cannot verify that they will work as intended or that they won’t change.

Stripe

Payment processing and financial infrastructure tools.

By Stripe

[Retiring] Intuit QuickBooks

Retiring January 2027. Send QuickBooks invoices, estimates, and payment links; get reports, bills, customers, leads, payroll, benchmarks, and loans. Move to Intuit QuickBooks to keep working in Claude.

By Intuit QuickBooks

Bigdata.com

Financial news, SEC filings, earnings call transcripts, fundamentals, sentiment, market data and stock research for AI, with every answer cited. The sources that move markets.

By RavenPack

Financial Datasets

Access stock market data.

By Financial Datasets, Inc.

Quartr

Financial data and AI infrastructure for company research.

By Quartr

Pinegap

AI-powered equity research platform.

By PineGap
