Pixeltable

Build multimodal AI applications with Pixeltable: tables, computed columns, embedding search, UDFs, tool-calling agents, and 25+ AI provider integrations.

  • Installs: 119

The Pixeltable plugin helps you build multimodal AI applications on Pixeltable's declarative table framework. It provides guidance on tables, computed columns, embedding indexes, user-defined functions (UDFs), tool-calling agents, and integrations with 25+ AI providers, including OpenAI, Anthropic, Gemini, Groq, Bedrock, Together, Fireworks, and Ollama. Instead of stitching together LangChain, pandas, and a vector database, you work in a single system where inserting a row automatically triggers the entire computed-column pipeline.
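
The insert-triggers-pipeline idea can be sketched in plain Python. This is a minimal conceptual model, not Pixeltable's API: ToyTable, its methods, and the column names are all hypothetical, and it assumes computed columns run in the order they were declared, so a later column can read an earlier one.

```python
from typing import Any, Callable

Row = dict[str, Any]


class ToyTable:
    """Hypothetical stand-in for a declarative table (not Pixeltable's API)."""

    def __init__(self) -> None:
        self.rows: list[Row] = []
        # Assumption: declaration order is evaluation order.
        self.computed: dict[str, Callable[[Row], Any]] = {}

    def define_computed(self, name: str, fn: Callable[[Row], Any]) -> None:
        self.computed[name] = fn
        # Assumption: a new column is backfilled for rows that already exist.
        for row in self.rows:
            row[name] = fn(row)

    def insert(self, **values: Any) -> Row:
        row = dict(values)
        # One insert runs every computed column on the new row.
        for name, fn in self.computed.items():
            row[name] = fn(row)
        self.rows.append(row)
        return row


docs = ToyTable()
docs.define_computed("tokens", lambda r: r["text"].lower().split())
docs.define_computed("n_tokens", lambda r: len(r["tokens"]))  # reads "tokens"

row = docs.insert(text="Insert once and compute everything")
print(row["n_tokens"])  # 5
```

The caller supplies only the raw text; the derived values come from the column definitions, so no separate orchestration code is needed.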

The plugin includes two specialist agents. The Pipeline Architect designs Pixeltable schemas for multimodal ML pipelines, mapping out tables, views, computed columns, indexes, and UDFs. The Debugger diagnoses failing or stale pipelines using CLI inspection and SDK validation. Both agents encode Pixeltable-specific best practices and anti-patterns to help you avoid common pitfalls.
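
To make "failing" versus "stale" concrete, here is one possible check, sketched in plain Python. It is not the Debugger's method: the diagnose function, the sample rows, and the n_words column are hypothetical, and it assumes each computed column is deterministic, so recomputing a value and comparing it with the stored one is meaningful.

```python
from typing import Any, Callable

Row = dict[str, Any]


def diagnose(
    rows: list[Row], computed: dict[str, Callable[[Row], Any]]
) -> list[tuple[int, str, str]]:
    """Hypothetical helper: report (row index, column, problem) triples."""
    findings = []
    for i, row in enumerate(rows):
        for name, fn in computed.items():
            try:
                fresh = fn(row)
            except Exception as exc:
                # The column cannot be computed for this row at all.
                findings.append((i, name, f"failing: {type(exc).__name__}"))
                continue
            # Assumption: fn is deterministic, so a mismatch means stale data.
            if row.get(name) != fresh:
                findings.append((i, name, "stale"))
    return findings


# Hypothetical sample data: one healthy, one stale, and one failing row.
rows = [
    {"text": "a b", "n_words": 2},
    {"text": "a b c", "n_words": 2},
    {"text": None, "n_words": None},
]
computed = {"n_words": lambda r: len(r["text"].split())}

findings = diagnose(rows, computed)
print(findings)
# [(1, 'n_words', 'stale'), (2, 'n_words', 'failing: AttributeError')]
```

Columns backed by a model call usually return different output on each run, so this comparison would not apply to them as written.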

Two slash commands round out the plugin: /scaffold generates new Pixeltable projects from templates (knowledge bases, chat agents, audio transcription, video search, and more), and /add-provider walks you through wiring any supported AI provider into your tables as a computed column.
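
Treating a provider as a computed column amounts to wrapping the model call in a per-row function. The sketch here is a rough model of that idea, not the code /add-provider generates: stub_chat, provider_column, the model name, and the response shape are hypothetical, and the stub stands in for a real network call so the example runs offline.

```python
from typing import Any, Callable

Row = dict[str, Any]
Provider = Callable[[str, str], dict[str, str]]


def stub_chat(model: str, prompt: str) -> dict[str, str]:
    """Hypothetical provider: echoes the prompt instead of calling an API."""
    return {"model": model, "text": f"echo: {prompt}"}


def provider_column(provider: Provider, model: str, source: str) -> Callable[[Row], str]:
    """Hypothetical helper: build a per-row function around a provider call."""

    def compute(row: Row) -> str:
        # Assumption: the response carries its output under a "text" key.
        return provider(model, row[source])["text"]

    return compute


# The "answer" column is derived from the "question" column.
answer = provider_column(stub_chat, model="demo-model", source="question")

rows = [{"question": "What is a UDF?"}]
for row in rows:
    row["answer"] = answer(row)

print(rows[0]["answer"])  # echo: What is a UDF?
```

Because the provider is passed in as an argument, switching providers changes the column definition and leaves the row data untouched.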

How to use:

  • Type /scaffold to create a new Pixeltable project from a template.
  • Use /add-provider to integrate an AI provider like OpenAI or Anthropic into your pipeline.
  • Ask questions like "design a RAG pipeline for PDF documents", "debug why my computed column returns empty results", or "set up a video search table with embedding indexes" to get expert Pixeltable guidance from the built-in agents.
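
The RAG and video search prompts both rest on embedding search: embed each item, embed the query, and rank items by similarity. A minimal sketch in plain Python, not Pixeltable's index: it swaps in word counts for a learned embedding and a brute-force cosine scan for a real index, and toy_embed, search, and the sample captions are hypothetical.

```python
import math
from collections import Counter


def toy_embed(text: str) -> Counter:
    # Assumption: word counts stand in for a learned embedding model.
    return Counter(text.lower().split())


def cosine(a: Counter, b: Counter) -> float:
    dot = sum(a[word] * b[word] for word in a)
    norm_a = math.sqrt(sum(v * v for v in a.values()))
    norm_b = math.sqrt(sum(v * v for v in b.values()))
    return dot / (norm_a * norm_b) if norm_a and norm_b else 0.0


def search(index: list[tuple[str, Counter]], query: str, k: int) -> list[str]:
    """Hypothetical helper: return the k items most similar to the query."""
    q = toy_embed(query)
    ranked = sorted(index, key=lambda item: cosine(q, item[1]), reverse=True)
    return [text for text, _ in ranked[:k]]


# Hypothetical captions for video frames, embedded once up front.
captions = [
    "a dog runs on the beach",
    "a chef slices onions",
    "waves crash on the beach at night",
]
index = [(caption, toy_embed(caption)) for caption in captions]

hits = search(index, "dog on the beach", k=2)
print(hits)
# ['a dog runs on the beach', 'waves crash on the beach at night']
```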

Other plugins

Frontend Design

Frontend design skill for UI/UX implementation

Superpowers

Core skills library for Claude Code: TDD, debugging, collaboration patterns, and proven techniques

Code Review

Automated code review for pull requests using multiple specialized agents with confidence-based scoring

Context7

Upstash Context7 MCP server for up-to-date documentation lookup. Connects to Context7's hosted remote MCP server (https://mcp.context7.com/mcp) to pull version-specific documentation and code examples directly from source repositories into your LLM context. No local Node.js or npx is required. Authenticate with Context7 when prompted.

Code Simplifier

Agent that simplifies and refines code for clarity, consistency, and maintainability while preserving functionality

Playwright

Browser automation and end-to-end testing MCP server by Microsoft. Enables Claude to interact with web pages, take screenshots, fill forms, click elements, and perform automated browser testing workflows.