PlaceCall

Make phone calls to US businesses with an AI caller: book a restaurant table or an appointment, or ask a question. You confirm each call and get back what the business said.

PlaceCall places real outbound phone calls to US businesses on your behalf and returns a structured result: whether the task was completed, what the business said, and a transcript. Use it to check whether a place is open, confirm hours or availability, ask a specific question, or book a table. It can also suggest which businesses to call for a given request, with a phone number and a ready-to-use brief for each.
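One way to picture the two kinds of output is the minimal sketch below. The class names, field names, types and sample values are all hypothetical; they only mirror the items described here and are not PlaceCall's actual schema.

```python
from dataclasses import dataclass, field


# Assumption: all names and types here are hypothetical, not PlaceCall's schema.
@dataclass
class CallResult:
    completed: bool        # whether the task was completed
    business_said: str     # what the business said
    transcript: list[str] = field(default_factory=list)  # one entry per turn


@dataclass
class Suggestion:
    business: str  # the business to call
    phone: str     # its phone number
    brief: str     # ready-to-use instructions for the AI caller


def summarize(result: CallResult) -> str:
    """Condense a result into one line: task status plus the business's reply."""
    status = "completed" if result.completed else "not completed"
    return f"Task {status}: {result.business_said}"


# Made-up sample data; the phone number is fictional.
suggestion = Suggestion("Example Bistro", "+1-212-555-0100", "Book a table for two at 7 pm.")
result = CallResult(True, "Table for two is booked at 7 pm.")
print(summarize(result))  # Task completed: Table for two is booked at 7 pm.
```

Keeping the completion flag separate from the reply matters because a business can answer clearly and still decline the request.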

No call is placed until you confirm that specific number and brief. Each call opens by stating that the caller is an AI assistant and that the line is recorded. If the business asks something your request didn't cover, PlaceCall asks you in the chat and relays your answer to the call.
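These three rules (confirm first, disclose up front, relay unknown questions) can be modeled in a minimal sketch. The function simulate_call, its parameters, the disclosure wording and the exact-match lookup of known answers are assumptions for illustration; nothing here dials a phone or uses PlaceCall's real tools.

```python
from typing import Callable


# Assumption: hypothetical model of the described behavior, not PlaceCall code.
def simulate_call(
    number: str,
    brief: str,
    confirmed: set[tuple[str, str]],
    questions: list[str],
    known_answers: dict[str, str],
    ask_user: Callable[[str], str],
) -> list[str]:
    # Rule 1: the exact (number, brief) pair must have been confirmed.
    if (number, brief) not in confirmed:
        raise PermissionError("number and brief not confirmed")

    # Rule 2: the disclosure comes first (the wording is an assumption).
    transcript = ["Caller: I am an AI assistant and this line is recorded."]

    for question in questions:
        transcript.append(f"Business: {question}")
        # Rule 3: questions the request didn't cover go back to the user.
        if question in known_answers:
            answer = known_answers[question]
        else:
            answer = ask_user(question)
        transcript.append(f"Caller: {answer}")
    return transcript


# Made-up sample data; the lambda stands in for your reply in the chat.
number, brief = "+1-212-555-0100", "Book a table for two at 7 pm."
transcript = simulate_call(
    number,
    brief,
    confirmed={(number, brief)},
    questions=["How many people?", "Indoors or outdoors?"],
    known_answers={"How many people?": "Two."},
    ask_user=lambda question: "Outdoors, please.",
)
print("\n".join(transcript))
```

Because this sketch checks the pair rather than the number alone, changing the brief requires a fresh confirmation.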

To connect, sign in with Google or email; a PlaceCall account with free credits is created automatically. Calls and place suggestions use prepaid credits from that account. PlaceCall calls US phone numbers only, and does not call numbers in Indiana, Louisiana, Minnesota, Montana or Nebraska.
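The coverage rule amounts to a two-part check, sketched below. The helper is_callable is hypothetical, and it assumes the number's country and state are already known; how PlaceCall maps a number to a state is not described here.

```python
# Postal codes for Indiana, Louisiana, Minnesota, Montana and Nebraska.
EXCLUDED_STATES = {"IN", "LA", "MN", "MT", "NE"}


# Assumption: hypothetical helper; country and state are supplied by the caller.
def is_callable(country: str, state: str) -> bool:
    """Return True for a US number outside the excluded states."""
    return country.upper() == "US" and state.upper() not in EXCLUDED_STATES


print(is_callable("US", "NY"))  # True
print(is_callable("US", "MN"))  # False
print(is_callable("CA", "ON"))  # False
```

The sketch takes the country explicitly because the +1 prefix alone is not enough: Canada shares it.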

Tools

  • answer_question
  • get_call_result
  • place_call
  • prepare_call
  • suggest_places

Only use plugins from developers you trust. Anthropic does not control which tools developers make available and cannot verify that they will work as intended or that they won’t change.
