Plaid Developer Tools

Monitor, debug, and optimize your Plaid integration

Enables developers to use the Anthropic API to build agents that fetch Plaid Link conversion insights, usage metrics, and Item diagnostics.

Tools

  • plaid_debug_item
  • plaid_get_link_analytics
  • plaid_get_usages
  • plaid_list_teams
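
A minimal sketch of how an agent might be limited to these tools, assuming they are exposed through a remote MCP server and reached with the Anthropic Messages API's MCP connector. Only the four tool names come from this listing. The helper build_request, the server name, URL, token, and model ID are hypothetical placeholders. The server is defined in mcp_servers, and an mcp_toolset entry in tools sets which of its tools are enabled.

```python
import json

# Tool names as listed for this plugin.
PLAID_TOOLS = (
    "plaid_debug_item",
    "plaid_get_link_analytics",
    "plaid_get_usages",
    "plaid_list_teams",
)


def build_request(prompt, model, server_url, token, allowed_tools=PLAID_TOOLS):
    """Hypothetical helper: build a request body without sending it."""
    # Reject names outside the published list so typos fail early.
    unknown = sorted(set(allowed_tools) - set(PLAID_TOOLS))
    if unknown:
        raise ValueError(f"unknown Plaid tools: {unknown}")
    return {
        "model": model,
        "max_tokens": 1024,
        "messages": [{"role": "user", "content": prompt}],
        "mcp_servers": [
            {
                "type": "url",
                "url": server_url,
                "name": "plaid",  # hypothetical server label
                "authorization_token": token,
            }
        ],
        "tools": [
            {
                "type": "mcp_toolset",
                "mcp_server_name": "plaid",
                "default_config": {"enabled": False},
                "configs": {name: {"enabled": True} for name in allowed_tools},
            }
        ],
    }


# Placeholder values: substitute a real model ID, server URL, and token.
body = build_request(
    prompt="Summarize Link conversion and usage for my team.",
    model="YOUR_MODEL_ID",
    server_url="https://example.com/plaid-mcp",
    token="YOUR_TOKEN",
    allowed_tools=["plaid_get_link_analytics", "plaid_get_usages"],
)
print(json.dumps(body, indent=2))
```

Passing a subset of the tools keeps an agent scoped to its task; a reporting agent, for example, may not need plaid_debug_item.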

Only use plugins from developers you trust. Anthropic does not control which tools developers make available and cannot verify that they will work as intended or that they won’t change.

Supabase

Auto-connect

Manage databases, authentication, and storage

By Supabase

Vercel

Auto-connect

Analyze, debug, and manage projects and deployments

By Vercel

Datadog

Auto-connect

Debug and resolve issues using Datadog telemetry

By Datadog

Sentry

Search, query, and debug errors intelligently

By Sentry.io

Atlassian

Auto-connect

Search, read, and update Jira, Confluence, Bitbucket, Loom, and other Atlassian apps with your existing Atlassian permissions

By Atlassian

Linear

Auto-connect

Manage issues, projects, and team workflows in Linear

By Linear (Linear Orbit, Inc.)
