Planday

Manage Planday scheduling (Early access)

With early access, you can connect Claude to your Planday account and manage scheduling, shifts, and team absences through natural conversation.

Save time on daily operations by bringing workforce information into your conversation with Claude. Instead of switching tabs, ask for what you need: check who is on shift next Saturday, see Anna’s remaining annual leave balance, or verify James’s working-time compliance before booking his next shift. You can draft, assign, and publish shifts individually, or ask Claude to factor in upcoming events and help you coordinate next week’s schedule.

Core Capabilities:

Scheduling: View, create, assign, and publish shifts by department, employee, or date.

Employees: Look up staff groups, roles, and department structures.

Absence: Check live leave balances and review absence policies.

Compliance: Check a schedule against working-time rules.
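
To give a feel for what a working-time check involves, here is a minimal sketch that tests a proposed shift against two common kinds of rule: minimum rest between shifts and maximum weekly hours. It is not Planday’s logic. The function `check_shift`, the `(start, end)` shift format, the 11-hour and 48-hour limits, and the sample dates are all assumptions; the rules that apply to you are the ones configured in your Planday account.

```python
from datetime import datetime, timedelta

# Assumed limits, for illustration only.
MIN_REST = timedelta(hours=11)
MAX_WEEK = timedelta(hours=48)


def check_shift(existing, proposed):
    """Hypothetical check. Shifts are (start, end) datetime pairs."""
    start, end = proposed
    violations = []

    for s, e in existing:
        # Time between the two shifts; negative when they overlap.
        gap = max(start - e, s - end)
        if gap < MIN_REST:
            violations.append("rest")
            break

    # Assumption: a shift counts toward the ISO week in which it starts.
    week = start.isocalendar()[:2]
    total = sum(
        (e - s for s, e in existing + [proposed] if s.isocalendar()[:2] == week),
        timedelta(),
    )
    if total > MAX_WEEK:
        violations.append("weekly hours")

    return violations


# Made-up data: a shift ending at 22:00, then a proposed 06:00 start.
james = [(datetime(2025, 3, 7, 14), datetime(2025, 3, 7, 22))]
early = (datetime(2025, 3, 8, 6), datetime(2025, 3, 8, 14))
print(check_shift(james, early))  # ['rest']
```

In this example the early shift leaves only 8 hours of rest, so it would be flagged before booking.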

Enterprise-Grade Security & Permissions:

Every action respects your existing Planday user permissions. Managers can access only manager-level data, and employees see only their own information. Claude surfaces no data that you could not already see inside the Planday app.
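
One simple way to picture this rule is as a filter applied before any record is returned. The sketch below is only an illustration, not Planday’s permission model: the `User` class, the `visible` helper, the record fields, and the idea that a manager’s scope is a set of departments are all assumptions.

```python
from dataclasses import dataclass


@dataclass(frozen=True)
class User:
    """Hypothetical user; an employee manages no departments."""
    id: int
    managed_departments: frozenset = frozenset()


def visible(user, records):
    """Keep a record if it is the user's own or in a department they manage."""
    return [
        r for r in records
        if r["employee_id"] == user.id
        or r["department"] in user.managed_departments
    ]


# Made-up records with assumed field names.
records = [
    {"employee_id": 1, "department": "kitchen"},
    {"employee_id": 2, "department": "kitchen"},
    {"employee_id": 3, "department": "bar"},
]
employee = User(id=1)
manager = User(id=9, managed_departments=frozenset({"kitchen"}))

print(len(visible(employee, records)))  # 1
print(len(visible(manager, records)))   # 2
```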

Connect securely with your standard Planday login; no configuration is required.

Tools

  • approve_shift_swap
  • assign_shift
  • create_draft_shift
  • get_working_time_rule
  • list_absence_accounts
  • list_absence_policies
  • list_departments
  • list_employees
  • list_shifts
  • list_working_time_rules
  • profile
  • publish_draft_shifts

Only use plugins from developers you trust. Anthropic does not control which tools developers make available and cannot verify that they will work as intended or that they won’t change.
