PlanetScale

An authenticated, hosted MCP server that accesses your PlanetScale organizations, databases, branches, schema, and Insights data. Query your data, surface slow queries, and retrieve organization and account information.

  • Installs: 2,633

Connect Claude directly to your PlanetScale databases through an authenticated MCP server. Without leaving Claude Code, you can browse your organizations, databases, branches, and schema, run queries against your data, surface slow queries through PlanetScale Insights, and retrieve organization and account information.
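
Under the hood, MCP clients talk to servers with JSON-RPC 2.0 messages, and invoking a server tool uses the "tools/call" method. The minimal sketch that follows shows the shape of such a request. The tool name "get_schema" and its arguments are hypothetical; the real names come from the server's "tools/list" response, and Claude Code builds these messages for you.

```python
import json


def tool_call(request_id: int, tool: str, arguments: dict) -> str:
    """Serialize an MCP tools/call request as a JSON-RPC 2.0 message."""
    return json.dumps({
        "jsonrpc": "2.0",
        "id": request_id,  # lets the client match the response to this request
        "method": "tools/call",
        "params": {"name": tool, "arguments": arguments},
    })


# Hypothetical tool name and argument values, for illustration only.
message = tool_call(
    1,
    "get_schema",
    {"organization": "acme", "database": "app", "branch": "main"},
)
print(message)
```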

The plugin also includes database skills for MySQL, PostgreSQL, Vitess, and Neki (PlanetScale's sharded Postgres offering). These skills give Claude expert guidance on schema design, indexing strategies, query optimization, transaction handling, sharding patterns, VSchema setup, online DDL operations, and production-safe migration workflows.
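
As one illustration of a production-safe migration, a common pattern is to add a nullable column first and then backfill it in small batches. This is a minimal sketch of that general pattern, not the plugin's own workflow. SQLite stands in for a PlanetScale database so the example runs anywhere, and the users table, its columns, and the batch size are hypothetical.

```python
import sqlite3

# SQLite is a stand-in; the table and column names are hypothetical.
db = sqlite3.connect(":memory:")
db.execute("CREATE TABLE users (id INTEGER PRIMARY KEY, email TEXT NOT NULL)")
db.executemany(
    "INSERT INTO users (email) VALUES (?)",
    [(f"User{i}@Example.com",) for i in range(10)],
)
db.commit()

# Step 1: add the column as nullable so existing inserts keep working.
db.execute("ALTER TABLE users ADD COLUMN email_lower TEXT")


def backfill(conn: sqlite3.Connection, batch_size: int) -> int:
    """Fill email_lower in batches and return the number of batches run."""
    batches = 0
    while True:
        with conn:  # commits after each batch, keeping transactions short
            cursor = conn.execute(
                "UPDATE users SET email_lower = lower(email) WHERE id IN ("
                "SELECT id FROM users WHERE email_lower IS NULL "
                "ORDER BY id LIMIT ?)",
                (batch_size,),
            )
        if cursor.rowcount == 0:  # no unfilled rows remain
            return batches
        batches += 1


# Step 2: backfill existing rows, four at a time.
batches_run = backfill(db, batch_size=4)
print(batches_run)  # 3
```

Because each batch selects only rows that are still NULL, the backfill can be stopped and resumed safely. The batching SQL would need adjusting for MySQL, Vitess, or Postgres.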

How to use: After you install the plugin, ask Claude about your PlanetScale resources in natural language. Try prompts like:

  • "List all databases in my PlanetScale organization"
  • "Show the schema for the users table on the main branch"
  • "Find the slowest queries hitting my production database"
  • "Help me design an index strategy for this query pattern"
  • "What's the best way to run this schema migration safely on PlanetScale?"
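
To see the kind of reasoning behind the index-strategy prompt, compare a query plan with and without a composite index. This is a minimal sketch that uses SQLite as a stand-in for a PlanetScale database; the orders table, the query, and the index name are hypothetical, and plan output looks different in MySQL and Postgres.

```python
import sqlite3

# Hypothetical query pattern: one user's most recent orders.
QUERY = (
    "SELECT id, total FROM orders WHERE user_id = ? "
    "ORDER BY created_at DESC LIMIT 10"
)


def query_plan(with_index: bool) -> str:
    """Return SQLite's plan for QUERY on a fresh in-memory database."""
    db = sqlite3.connect(":memory:")
    db.execute(
        "CREATE TABLE orders (id INTEGER PRIMARY KEY, user_id INTEGER, "
        "created_at TEXT, total REAL)"
    )
    if with_index:
        # Equality column first, then the sort column.
        db.execute(
            "CREATE INDEX idx_orders_user_created "
            "ON orders (user_id, created_at)"
        )
    rows = db.execute("EXPLAIN QUERY PLAN " + QUERY, (1,)).fetchall()
    db.close()
    return " | ".join(row[-1] for row in rows)  # last column is the detail text


before = query_plan(with_index=False)
after = query_plan(with_index=True)
print("without index:", before)
print("with index:   ", after)
```

Without the index, the plan scans the whole table and sorts the matches in a temporary structure. With it, the plan seeks to one user's rows, which are already ordered by created_at, so the separate sort disappears.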

Other plugins

Frontend Design

Frontend design skill for UI/UX implementation

Superpowers

Core skills library for Claude Code: TDD, debugging, collaboration patterns, and proven techniques

Code Review

Automated code review for pull requests using multiple specialized agents with confidence-based scoring

Context7

Upstash Context7 MCP server for up-to-date documentation lookup. Connects to Context7's hosted remote MCP server (https://mcp.context7.com/mcp) to pull version-specific documentation and code examples directly from source repositories into your LLM context. No local Node.js or npx is required. Authenticate with Context7 when prompted.

Code Simplifier

Agent that simplifies and refines code for clarity, consistency, and maintainability while preserving functionality

Playwright

Browser automation and end-to-end testing MCP server by Microsoft. Enables Claude to interact with web pages, take screenshots, fill forms, click elements, and perform automated browser testing workflows.
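
A hosted remote MCP server such as Context7 needs only a URL on the client side rather than a local command to run. As a minimal sketch, the snippet builds such an entry in the "mcpServers" layout of a Claude Code .mcp.json file. That layout, the "http" transport type, and the server label are assumptions to check against the Claude Code documentation; the URL is the one in the Context7 listing.

```python
import json


def remote_server_config(name: str, url: str) -> dict:
    """Build a config entry for a remote MCP server reached over HTTP."""
    # Assumed layout: verify the keys against the Claude Code MCP docs.
    return {"mcpServers": {name: {"type": "http", "url": url}}}


# "context7" is a hypothetical label chosen for this example.
config = remote_server_config("context7", "https://mcp.context7.com/mcp")
print(json.dumps(config, indent=2))
```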