PlanetScale

Authenticated access to your Postgres and MySQL databases

Access your PlanetScale organizations, databases, branches, schemas, and Insights data.

Tools

  • planetscale_list_organizations
  • planetscale_list_databases
  • planetscale_list_branches
  • planetscale_get_organization
  • planetscale_get_database
  • planetscale_get_branch
  • planetscale_get_branch_schema
  • planetscale_execute_read_query
  • planetscale_execute_write_query
  • planetscale_get_insights
  • planetscale_list_regions_for_organization
  • planetscale_list_cluster_size_skus
  • planetscale_list_invoices
  • planetscale_get_invoice_line_items
  • planetscale_search_documentation
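
Judging by name alone, planetscale_execute_write_query is the only tool in this list that modifies data. One way to act on that is to require human approval for anything that does not look read-only. This is a minimal sketch, assuming the names reflect what the tools do; needs_approval and the prefix rule are hypothetical and are not part of the plugin.

```python
# Assumption: tools with these prefixes only read data (inferred from names).
READ_PREFIXES = (
    "planetscale_list_",
    "planetscale_get_",
    "planetscale_search_",
)
# The read query tool shares the "execute" prefix with the write tool,
# so it is matched by its exact name instead.
READ_TOOLS = {"planetscale_execute_read_query"}


def needs_approval(tool: str) -> bool:
    """Hypothetical gate: True unless the name matches a read-only pattern."""
    return not (tool in READ_TOOLS or tool.startswith(READ_PREFIXES))


print(needs_approval("planetscale_get_insights"))         # False
print(needs_approval("planetscale_execute_write_query"))  # True
```

Allowing known read patterns, rather than blocking known write tools, means a tool whose name matches none of the patterns requires approval by default.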

Only use plugins from developers you trust. Anthropic does not control which tools developers make available and cannot verify that they will work as intended or that they won’t change.
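
Because a plugin's tools can change after you review them, it may help to keep a snapshot and compare it with what the plugin currently offers. This is a minimal sketch, assuming you can obtain each tool's definition as a dictionary keyed by tool name; diff_tools, the definition contents, and hypothetical_new_tool are made up for illustration.

```python
def diff_tools(reviewed: dict, current: dict) -> dict:
    """Hypothetical helper: report added, removed, and changed tool names."""
    shared = reviewed.keys() & current.keys()
    return {
        "added": sorted(current.keys() - reviewed.keys()),
        "removed": sorted(reviewed.keys() - current.keys()),
        "changed": sorted(n for n in shared if reviewed[n] != current[n]),
    }


# Assumption: these definitions are placeholders, not the plugin's real ones.
reviewed = {
    "planetscale_get_branch": {"description": "v1"},
    "planetscale_list_invoices": {"description": "v1"},
}
current = {
    "planetscale_get_branch": {"description": "v2"},
    "hypothetical_new_tool": {"description": "v1"},
}

report = diff_tools(reviewed, current)
print(report["added"])    # ['hypothetical_new_tool']
print(report["removed"])  # ['planetscale_list_invoices']
print(report["changed"])  # ['planetscale_get_branch']
```

A check like this only catches changes to the advertised definitions. A tool whose behavior changes while its definition stays the same would pass unnoticed.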

Other plugins

Supabase

Auto-connect

Manage databases, authentication, and storage

By Supabase

Cloudflare

Build websites and applications, and manage your Cloudflare account

By Cloudflare

Notion

Auto-connect

Connect your Notion workspace to search, update, and power workflows across tools

By Notion

Atlassian

Auto-connect

Search, read, and update content in Jira, Confluence, Bitbucket, Loom, and other Atlassian apps with your existing Atlassian permissions

By Atlassian

Superpowers

Core skills library for Claude Code: test-driven development (TDD), debugging, collaboration patterns, and proven techniques

Skills and hooks · obra/superpowers

Vercel

Auto-connect

Analyze, debug, and manage projects and deployments

By Vercel
