Planning Center

Interact with your church data

Connect Planning Center to Claude to work with your ministry data through natural conversation. Each user connects with their own account, so Claude sees only the data that user's Planning Center permissions allow.
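
The per-user scoping idea can be illustrated with a minimal sketch, assuming each record requires one named permission. The Account and Record types, the permission names, and the visible_records function are all hypothetical; they model the concept and are not Planning Center's API or its actual permission system.

```python
from dataclasses import dataclass


# Hypothetical types: illustrative only, not Planning Center's data model.
@dataclass(frozen=True)
class Account:
    name: str
    permissions: frozenset


@dataclass(frozen=True)
class Record:
    label: str
    required_permission: str


def visible_records(account, records):
    """Return labels of the records the connected account is allowed to see."""
    return [r.label for r in records if r.required_permission in account.permissions]


# Assumed sample data and permission names.
records = [
    Record("group roster", "view_groups"),
    Record("background check", "view_background_checks"),
]
volunteer = Account("volunteer", frozenset({"view_groups"}))
admin = Account("admin", frozenset({"view_groups", "view_background_checks"}))

# The same request yields different results depending on who is connected.
print(visible_records(volunteer, records))  # ['group roster']
print(visible_records(admin, records))      # ['group roster', 'background check']
```

In this model, access follows the connected account rather than the assistant, so two users asking the same question can get different answers.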

Tools

  • groups_event_attendances
  • groups_events
  • groups_group_types
  • groups_memberships
  • groups_search
  • people_background_checks
  • people_church_campuses
  • people_current_organization
  • people_field_data
  • people_field_definitions
  • people_form_fields
  • people_form_submissions
  • people_form_submissions_create
  • people_forms
  • people_households
  • people_list_results
  • people_lists
  • people_note_categories
  • people_notes
  • people_notes_create
  • people_search
  • people_tabs
  • people_workflow_cards
  • people_workflow_categories
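
The tool names above follow a visible pattern: a groups_ or people_ prefix and, in two cases, a _create suffix. A minimal sketch for reviewing them, using a subset of the list and assuming that the prefix names the data area and that _create marks a tool that writes data (an inference from the names, not something this page states); the helpers group_by_prefix and likely_writes are hypothetical.

```python
from collections import defaultdict

# A subset of the tool names listed on this page.
TOOLS = [
    "groups_events",
    "groups_search",
    "people_form_submissions_create",
    "people_notes",
    "people_notes_create",
    "people_search",
]


def group_by_prefix(tools):
    """Hypothetical helper: bucket names by the text before the first underscore."""
    grouped = defaultdict(list)
    for tool in tools:
        prefix = tool.partition("_")[0]
        grouped[prefix].append(tool)
    return dict(grouped)


def likely_writes(tools):
    """Hypothetical helper. Assumption: a '_create' suffix means the tool writes data."""
    return [tool for tool in tools if tool.endswith("_create")]


print(group_by_prefix(TOOLS)["groups"])  # ['groups_events', 'groups_search']
print(likely_writes(TOOLS))  # ['people_form_submissions_create', 'people_notes_create']
```

A name-based check like this is only a heuristic, so confirm what each tool does in the developer's own documentation.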

Only use plugins from developers you trust. Anthropic does not control which tools developers make available and cannot verify that they will work as intended or that they won’t change.

Google Calendar

Manage your schedule and coordinate meetings effortlessly

By Google

Microsoft 365

Access SharePoint, OneDrive, Outlook, and Teams directly in Claude

By Anthropic

Shopify

Build, manage, and analyze your Shopify store

By Shopify

HubSpot

Auto-connect

CRM context for every answer, insight, and action

By HubSpot

monday.com

Auto-connect

Project management and CRM on monday.com, covering projects, tasks, portfolios, boards, workflows, milestones, dependencies, forms, dashboards, cross-project portfolio status, and critical paths.

By monday.com

Wispr Flow

Auto-connect

Your meetings, notes, and tasks from Wispr Flow, now available as native context for Claude.

By Wispr Flow
