Plaud

Search and extract insights from your Plaud recordings.

Plaud AI connects your voice recordings to Claude. Through natural conversation, you can browse your recording library, read transcripts, get AI summaries, extract action items, and draft follow-up emails.

Tools

  • list_files
  • get_file
  • get_note
  • get_transcript
  • get_current_user

Only use plugins from developers you trust. Anthropic does not control which tools developers make available and cannot verify that they will work as intended or that they won’t change.

Notion

Auto-connect

Connect your Notion workspace to search it, update it, and power workflows across tools

By Notion

Zoom for Claude

Auto-connect

Search, recap, and act on your Zoom meetings

By Zoom

Google Drive

Search, read, and upload files instantly

By Google

Microsoft 365

Access SharePoint, OneDrive, Outlook, and Teams directly in Claude

By Anthropic

Slack

Auto-connect

Send messages, create canvases, and fetch Slack data

By Slack

Atlassian

Auto-connect

Search, read, and update Jira, Confluence, Bitbucket, Loom, and other Atlassian apps with your existing Atlassian permissions

By Atlassian
