Play Sheet Music

Ask Claude to generate sheet music and play it for you with a visual component.

Spotify

Music and podcast recommendations, just for you.

By Spotify

Sonos

Control your Sonos system.

By Sonos, Inc.

Splice

Search Splice's sound catalog, build stacks, and more!

By Splice

Melon

Browse music charts and your personalized music picks.

By Kakao Entertainment

Descript

Transcribe, edit, clean up, and clip videos and podcasts.

By Descript

beehiiv

Connect your beehiiv workspace to draft, design, analyze, and more.

By beehiiv
