Playground

Creates interactive HTML playgrounds: self-contained, single-file explorers with visual controls, a live preview, and prompt output with a copy button

  • Installs: 64,198

Generates interactive HTML playgrounds: self-contained explorers with visual controls, a live preview panel, and a natural-language prompt output with a one-click copy button. Every playground is a single HTML file with all CSS and JavaScript inline, so it needs no external dependencies.
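
To make the single-file idea concrete, here is a minimal sketch of how one control, a preview, a prompt, and a copy button might fit into one HTML document. It is not the plugin's actual output: the function name buildPlaygroundHtml, the element ids, the corner-radius control, and the prompt wording are all hypothetical.

```javascript
// Hypothetical helper: returns one self-contained HTML document as a string.
// The ids, the radius control, and the prompt wording are assumptions.
function buildPlaygroundHtml() {
  return `<!DOCTYPE html>
<html lang="en">
<head>
<meta charset="utf-8">
<title>Button playground</title>
<style>
  body { background: #111; color: #eee; font-family: sans-serif; }
</style>
</head>
<body>
<label>Corner radius
  <input id="radius" type="range" min="0" max="24" value="8">
</label>
<button id="preview">Preview</button>
<p id="prompt"></p>
<button id="copy">Copy prompt</button>
<script>
  const radiusInput = document.getElementById("radius");
  const previewEl = document.getElementById("preview");
  const promptEl = document.getElementById("prompt");

  // Refresh both the preview and the prompt from the control's value.
  function render() {
    const px = Number(radiusInput.value);
    previewEl.style.borderRadius = px + "px";
    promptEl.textContent =
      "Give the button " + (px < 8 ? "sharp" : "rounded") + " corners.";
  }

  radiusInput.addEventListener("input", render);
  document.getElementById("copy").addEventListener("click", () => {
    navigator.clipboard.writeText(promptEl.textContent);
  });
  render(); // Draw the default state on load.
</script>
</body>
</html>`;
}
```

Save the returned string as an .html file and open it in a browser; nothing is loaded from the network. Note that navigator.clipboard is available only in secure contexts, so a fallback may be needed in some setups.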

Choose from six built-in templates:

  • Design Playground for exploring visual components like buttons, cards, and typography
  • Data Explorer for constructing SQL queries, API calls, and regex patterns
  • Concept Map for knowledge mapping and educational tools
  • Document Critique for review workflows with approve/reject actions
  • Diff Review for line-by-line code review
  • Code Map for visualizing codebase relationships and data flow

Each playground ships with a dark theme, sensible defaults, 3–5 named presets, and a live preview that updates instantly as you adjust the controls. The generated prompt describes your settings in qualitative, human-readable language rather than dumping raw values, so it is ready to paste directly into Claude or other tools.
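
One plausible way to get from presets and raw values to a qualitative prompt is to merge a preset over the defaults, then map each number to a descriptive band. The sketch below assumes that approach; the preset names, settings, thresholds, and helper functions are hypothetical and not taken from the plugin's source.

```javascript
// Hypothetical defaults and presets; names and values are assumptions.
const DEFAULTS = { radius: 8, shadow: 2, weight: 500 };
const PRESETS = {
  Minimal: { radius: 2, shadow: 0 },
  Friendly: { radius: 16, shadow: 4 },
  Bold: { shadow: 10, weight: 700 },
};

// Assumed bands: [inclusive upper bound, phrase], in ascending order.
const BANDS = {
  radius: [[3, "sharp"], [12, "softly rounded"], [Infinity, "very round"]],
  shadow: [[0, "no shadow"], [5, "a subtle shadow"], [Infinity, "a strong shadow"]],
  weight: [[400, "regular"], [600, "medium-weight"], [Infinity, "bold"]],
};

// Return the phrase of the first band whose upper bound covers the value.
function describe(key, value) {
  return BANDS[key].find(([max]) => value <= max)[1];
}

// A preset overrides only the settings it names; the rest keep their defaults.
function applyPreset(name) {
  return { ...DEFAULTS, ...PRESETS[name] };
}

// Turn numeric state into a sentence with no raw values in it.
function buildPrompt(state) {
  return `Design a button with ${describe("radius", state.radius)} corners, ` +
    `${describe("shadow", state.shadow)}, and ` +
    `${describe("weight", state.weight)} text.`;
}

console.log(buildPrompt(applyPreset("Friendly")));
// Design a button with very round corners, a subtle shadow, and medium-weight text.
```

Because the prompt is derived from a single state object, the same function can run on every control change, which keeps the prompt in step with the preview.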

How to use: Invoke the skill with /playground followed by what you want to explore. Try prompts like:

  • "create a playground for button design styles"
  • "build a SQL query explorer for my users table"
  • "make an interactive concept map for machine learning fundamentals"
  • "create a diff review tool for my PR changes"

Other plugins

Frontend Design

Frontend design skill for UI/UX implementation

Superpowers

Core skills library for Claude Code: TDD, debugging, collaboration patterns, and proven techniques

Code Review

Automated code review for pull requests using multiple specialized agents with confidence-based scoring

Context7

Upstash Context7 MCP server for up-to-date documentation lookup. Connects to Context7's hosted remote MCP server (https://mcp.context7.com/mcp) to pull version-specific documentation and code examples directly from source repositories into your LLM context. No local Node.js or npx is required. Authenticate with Context7 when prompted.

Code Simplifier

Agent that simplifies and refines code for clarity, consistency, and maintainability while preserving functionality

Playwright

Browser automation and end-to-end testing MCP server by Microsoft. Enables Claude to interact with web pages, take screenshots, fill forms, click elements, and perform automated browser testing workflows.