PlayMCP

Connect and use PlayMCP servers in your toolbox

You can add a variety of Model Context Protocol (MCP) servers to your toolbox, including the Kakao services registered in PlayMCP, and use them through the Connector.

Wispr Flow

Auto-connect

Your meetings, notes, and tasks from Wispr Flow, now available as native context for Claude.

By Wispr Flow

Notion

Auto-connect

Connect your Notion workspace to search it, update it, and power workflows across tools.

By Notion

Atlassian

Auto-connect

Search, read, and update Jira, Confluence, Bitbucket, Loom, and other Atlassian apps with your existing Atlassian permissions.

By Atlassian

HubSpot

Auto-connect

CRM context for every answer, insight, and action.

By HubSpot

Linear

Auto-connect

Manage issues, projects, and team workflows in Linear.

By Linear (Linear Orbit, Inc.)

Granola

Auto-connect

The AI notepad for meetings, now in Claude. Ask about your notes, transcripts, and meeting context.

By Granola
