Playwright

Microsoft's MCP server for browser automation and end-to-end testing. It lets Claude interact with web pages, take screenshots, fill forms, click elements, and run automated browser tests.

  • Installs: 319,887

Playwright MCP lets Claude automate the browser through structured accessibility data rather than screenshots. Because Claude works directly with the page's accessibility tree, no vision model is required, and interactions are fast, lightweight, deterministic, and reliable.
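To see why an accessibility tree makes targeting deterministic, here is a minimal sketch that looks up an element by its role and accessible name instead of by pixel position. The Node class, the find_ref helper, the ref values, and the sample login form are all hypothetical; this is not Playwright MCP's actual snapshot format or code.

```python
from dataclasses import dataclass, field
from typing import Iterator, List


@dataclass
class Node:
    """Hypothetical accessibility-tree node (not the server's real format)."""
    role: str                  # e.g. "button", "textbox"
    name: str = ""             # accessible name, e.g. the button's label
    ref: str = ""              # assumed handle that identifies the element
    children: List["Node"] = field(default_factory=list)


def walk(node: Node) -> Iterator[Node]:
    """Yield every node in the tree, depth first."""
    yield node
    for child in node.children:
        yield from walk(child)


def find_ref(root: Node, role: str, name: str) -> str:
    """Hypothetical helper: return the ref of the one node matching role and name."""
    matches = [n.ref for n in walk(root) if n.role == role and n.name == name]
    if len(matches) != 1:
        # Fail on zero or multiple matches rather than guessing.
        raise LookupError(f"expected 1 {role} named {name!r}, found {len(matches)}")
    return matches[0]


# Hypothetical login form.
page = Node("form", "Login", "e1", [
    Node("textbox", "Username", "e2"),
    Node("textbox", "Password", "e3"),
    Node("button", "Submit", "e4"),
])

print(find_ref(page, "button", "Submit"))  # prints e4
```

The same tree and the same query always produce the same element, regardless of screen size or styling.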

Key capabilities include navigating to URLs, clicking elements, filling forms, uploading files, handling browser dialogs, taking screenshots, generating PDFs, and running custom Playwright scripts. The server also provides tab management, network request inspection, console message retrieval, and assertion tools for end-to-end tests.
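An MCP client reaches capabilities like these by sending JSON-RPC 2.0 tools/call requests to the server. The sketch below only builds such a request; it does not send it. The tool name browser_navigate and its url argument are assumptions, so check the server's tools/list response for the real names, and tool_call is a hypothetical helper.

```python
import itertools
import json

# JSON-RPC request IDs, used to match each response to its request.
_ids = itertools.count(1)


def tool_call(name: str, arguments: dict) -> dict:
    """Hypothetical helper: build an MCP tools/call request."""
    return {
        "jsonrpc": "2.0",
        "id": next(_ids),
        "method": "tools/call",
        "params": {"name": name, "arguments": arguments},
    }


# Assumed tool name and argument; verify against the server's tools/list output.
request = tool_call("browser_navigate", {"url": "https://example.com"})
print(json.dumps(request))
```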

How to use: Ask Claude to perform browser tasks naturally. Try prompts like:

  • "Navigate to example.com and take a screenshot"
  • "Fill out the login form with username test@email.com"
  • "Click the Submit button and wait for the confirmation message"
  • "Run an end-to-end test that verifies the checkout flow works correctly"

Claude will use the appropriate browser automation tools to complete these tasks.

Other plugins

Frontend Design

Frontend design skill for UI/UX implementation

Superpowers

Core skills library for Claude Code: TDD, debugging, collaboration patterns, and proven techniques

Code Review

Automated code review for pull requests using multiple specialized agents with confidence-based scoring

Context7

Upstash Context7 MCP server for up-to-date documentation lookup. Connects to Context7's hosted remote MCP server (https://mcp.context7.com/mcp) to pull version-specific documentation and code examples directly from source repositories into your LLM context. No local Node.js or npx is required. Authenticate with Context7 when prompted.

Code Simplifier

Agent that simplifies and refines code for clarity, consistency, and maintainability while preserving functionality

GitHub

Official GitHub MCP server for repository management. Create issues, manage pull requests, review code, search repositories, and interact with GitHub's full API directly from Claude Code.