Pliant

Query and manage your Pliant corporate spend, cards, team, and accounting directly in Claude.

Pliant is a corporate card and spend management platform. Query and manage your Pliant data directly in Claude, within your existing Pliant permissions.

Key features:

• Spending: Explore transactions, account activity, and trends.

• Receipts: Find receipts and get your receipt-inbox address.

• Transactions: Comment on, categorize, assign, and split transactions.

• Accounting: Maintain suppliers, projects, categories, and VAT rates.

• Cards: Request cards, change limits, lock or unlock cards, and approve requests.

• Members and teams: Invite and update members, and organize teams and budgets.

Security: Claude only accesses data permitted by your Pliant role. Changes require your approval, and card requests and limit changes follow your organization's approval rules. The connector cannot transfer money or initiate payments.
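
The security rules above can be read as a short sequence of checks. The following is a minimal sketch of that reading, not Pliant's implementation. The names `Kind` and `decide`, the boolean inputs, the result strings, and the order of the checks are all illustrative assumptions.

```python
from enum import Enum


class Kind(Enum):
    """Hypothetical categories of action; not a Pliant type."""
    READ = "read"
    CHANGE = "change"
    CARD_REQUEST = "card_request"
    LIMIT_CHANGE = "limit_change"
    PAYMENT = "payment"


def decide(kind: Kind, role_permits: bool, user_approved: bool = False) -> str:
    """Hypothetical helper; the order of the checks is an assumption."""
    # The connector cannot transfer money or initiate payments.
    if kind is Kind.PAYMENT:
        return "blocked"
    # Assumption: anything outside the user's Pliant role is refused.
    if not role_permits:
        return "blocked"
    # Claude only accesses data permitted by the user's Pliant role.
    if kind is Kind.READ:
        return "permitted by your role"
    # Changes require the user's approval.
    if not user_approved:
        return "awaiting your approval"
    # Card requests and limit changes also follow organization rules.
    if kind in (Kind.CARD_REQUEST, Kind.LIMIT_CHANGE):
        return "subject to organization approval rules"
    return "allowed"


print(decide(Kind.READ, role_permits=True))    # permitted by your role
print(decide(Kind.CHANGE, role_permits=True))  # awaiting your approval
print(decide(Kind.LIMIT_CHANGE, True, True))   # subject to organization approval rules
print(decide(Kind.PAYMENT, True, True))        # blocked
```

The payment check comes first in this sketch so that neither a broad role nor your approval can override it.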

Tools

  • add_team_members
  • approve_card_request
  • approve_limit_change_request
  • assign_card_project
  • assign_card_team
  • assign_project_team
  • attach_receipt
  • claim_card_copilot
  • code_transaction
  • create_accounting_dimension
  • create_beneficiary
  • create_custom_field
  • create_custom_field_option
  • create_team
  • create_transfer_draft
  • deactivate_custom_field
  • deactivate_custom_field_option
  • deactivate_member
  • deactivate_team
  • delete_accounting_dimension
  • delete_custom_field
  • delete_custom_field_option
  • delete_teams
  • demote_team_managers
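
Each tool name above starts with a verb, so the names can be grouped by action when reviewing them. This is a minimal sketch over a sample of the listed names. The helpers `group_by_verb` and `needs_extra_review` are hypothetical, and treating `deactivate`, `delete`, and `demote` as removal actions is an assumption based on the names alone.

```python
from collections import defaultdict

# A sample of names copied from the tool list.
SAMPLE = [
    "add_team_members",
    "create_team",
    "create_transfer_draft",
    "deactivate_member",
    "delete_teams",
    "demote_team_managers",
]

# Assumption: these verbs remove or reduce something, judging by name only.
REMOVAL_VERBS = {"deactivate", "delete", "demote"}


def group_by_verb(names: list[str]) -> dict[str, list[str]]:
    """Hypothetical helper: group names by the text before the first underscore."""
    groups: dict[str, list[str]] = defaultdict(list)
    for name in names:
        groups[name.partition("_")[0]].append(name)
    return dict(groups)


def needs_extra_review(name: str) -> bool:
    """Hypothetical helper: True when the leading verb is a removal verb."""
    return name.partition("_")[0] in REMOVAL_VERBS


print(group_by_verb(SAMPLE)["create"])
# ['create_team', 'create_transfer_draft']
print([name for name in SAMPLE if needs_extra_review(name)])
# ['deactivate_member', 'delete_teams', 'demote_team_managers']
```

A name is only a hint about behavior, so a grouping like this does not replace reading what a specific change will do before you approve it.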

Only use plugins from developers you trust. Anthropic does not control which tools developers make available and cannot verify that they will work as intended or that they won’t change.

Other plugins

Intuit QuickBooks

Categorize bank transactions, reconcile accounts, send invoices, and run reports with QuickBooks in Claude.

By Intuit QuickBooks

Intuit Accountant Suite

Beta

Categorize, reconcile, close, and report on QuickBooks client books. Built for accounting and bookkeeping firms.

By Intuit QuickBooks

Pennylane

Ask Claude about your Pennylane data (read-only): invoices, bank transactions, ledger, financial statements, and VAT.

By Pennylane

AnythingMCP

Connect Claude to SAP, weclapp, DATEV, Odoo, Etsy, Shopware, Billbee, Sendcloud, Deutsche Bahn, Telegram, Bundesbank, and 180+ business APIs, or turn any REST, SOAP, GraphQL, or SQL API into MCP tools.

By helpcode.ai

Gemini

Connect AI assistants to live crypto markets, prediction markets, and your trading accounts, all through our secure, read-only plugin.

By Gemini Space Station, LLC

etoro

etoro. Where Our Collective Intelligence Meets Your Claude

By etoro
