Plintify

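The craft of Italian construction documentation, for Claude: the bill of quantities (computo metrico) drawn from the project documents, the specifications (capitolato), the POS (operational safety plan), the SAL (work progress statement), the new-prices report, the works schedule, site close-out, and PriMus estimates in XPWE format, all styled like the documents of whoever issues them.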

What’s included

  • Plintify: Connects to app.plintify.com

  • capitolato: The special tender specifications (capitolato speciale d'appalto) as the designer writes them: the draft contract and the two-part specifications under Annex I.7, Art. 32, of D.Lgs. 36/2023, each item of the price list with the…
  • chiusura-cantiere: The site close-out checklist as the works supervisor (direttore dei lavori) and the contractor keep it: one row per document (fitness for occupancy, or agibilità, and its attachments, declarations of conformity for building systems, fascicolo dell'ope…
  • computo: The quantity surveyor's method for writing a bill of quantities or a priced bill of quantities from a project's documents (reports, specifications, lists, PDF drawing sheets, and extracted DWG drawings): the map of the documents…
  • cronoprogramma: The works schedule as a designer or a contractor prepares it: durations derived from labor (man-days = amount × labor share ÷ daily cost of a worker, duration = man-days…
  • dati-dello-studio: How to read the firm's data when Plintify is connected to Claude (there are tools such as elenca_documenti, cerca_nei_documenti, leggi_documento, elenca_fonti_di_prezzo, cerca_voci_di_prezzo, legg…
  • nuovi-prezzi: New prices during the works: the analysis of each new price from elementary prices and their source, with overheads, profit, and any tender discount, plus the draft agreement report (verbale di concordamento), in a…
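
One of these skills, cronoprogramma, rests on simple arithmetic that a minimal sketch can make concrete. The man-days formula follows the cronoprogramma entry; the duration step is omitted because that part of the entry is cut off. All function names, rates, and figures are hypothetical and are not Plintify's own code or data.

```python
from decimal import Decimal


def man_days(amount: Decimal, labor_share: Decimal, daily_cost: Decimal) -> Decimal:
    """man-days = amount x labor share / daily cost of a worker."""
    return amount * labor_share / daily_cost


# Hypothetical figures, for illustration only.
days = man_days(Decimal("50000"), Decimal("0.40"), Decimal("250"))
print(days)
```

With these invented inputs, 50,000 × 0.40 ÷ 250 gives 80 man-days. Decimal keeps monetary values free of binary floating-point error.
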

Atlassian

Auto-connect

Search, read and update Jira, Confluence, Bitbucket, Loom and other Atlassian apps with your existing Atlassian permissions.

Superpowers

Core skills library for Claude Code: TDD, debugging, collaboration patterns, and proven techniques

Supabase

Auto-connect

Manage databases, authentication, and storage

Linear

Auto-connect

Manage issues, projects & team workflows in Linear

Playwright

Browser automation and end-to-end testing MCP server by Microsoft. Enables Claude to interact with web pages, take screenshots, fill forms, click elements, and perform automated browser testing workflows.

Cloudflare

Build websites and applications, and manage your Cloudflare account
