Plotly Cloud

Build and deploy Plotly Dash apps to Plotly Cloud from a conversation with Claude.

Plotly Cloud lets Claude create, deploy, and manage interactive Dash data apps directly from the chat. Describe the dashboard or data app you want, and Claude writes the code, deploys it to Plotly Cloud, and within seconds returns a live URL you can open and share.
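
For a sense of what an interactive Dash app looks like, here is a minimal sketch: a slider that redraws a chart through a callback. It assumes the dash package is installed. The function names, component IDs, and plotted data are hypothetical, and the code Claude actually writes depends on what you describe.

```python
def make_figure(power):
    """Return a Plotly figure, as a plain dict, that plots y = x ** power."""
    xs = list(range(11))  # hypothetical sample data: 0 through 10
    return {
        "data": [
            {
                "type": "scatter",
                "mode": "lines+markers",
                "x": xs,
                "y": [x ** power for x in xs],
            }
        ],
        "layout": {"title": {"text": f"y = x^{power}"}},
    }


def build_app():
    """Build a one-page Dash app (hypothetical example, assumes dash is installed)."""
    # Imported here so make_figure() stays usable without Dash installed.
    from dash import Dash, Input, Output, dcc, html

    app = Dash(__name__)
    app.layout = html.Div(
        [
            # "power" and "chart" are hypothetical component IDs.
            dcc.Slider(min=1, max=3, step=1, value=2, id="power"),
            dcc.Graph(id="chart"),
        ]
    )

    # Redraw the chart whenever the slider value changes.
    @app.callback(Output("chart", "figure"), Input("power", "value"))
    def update_chart(power):
        return make_figure(power)

    return app
```

With a recent version of Dash, build_app().run(debug=True) should serve the app locally. Keeping the figure logic in a plain function makes it easy to check without starting a server.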

Tools

  • authenticate
  • create_app
  • delete_app
  • get_app_logs
  • get_app_status
  • get_app_thumbnail
  • list_apps
  • publish_app
  • stop_app

Only use plugins from developers you trust. Anthropic does not control which tools developers make available and cannot verify that they will work as intended or that they won’t change.

Other plugins

Google Drive

Search, read, and upload files instantly

By Google

Opus Growth

Manage Google Ads, Meta Ads, Microsoft Advertising, TikTok Ads, LinkedIn Ads, ChatGPT Ads, Apple Ads, Snapchat Ads and Reddit Ads by chatting with AI

By Opus Growth

Metricool Social Media Management

Schedule posts, analyze, and manage social media with AI

By Metricool

OpenAlex

Search 250M+ research papers, citations and authors

By OurResearch

Buffer

Plan, schedule and analyze your social media posts

By Buffer

[Retiring] Intuit QuickBooks

Retiring January 2027. Send QuickBooks invoices, estimates, and payment links; get reports, bills, customers, leads, payroll, benchmarks, and loans. Move to Intuit QuickBooks to keep working in Claude.

By Intuit QuickBooks