Ploy

Make your website self-optimizing. Grow revenue.

Ploy is an AI marketing platform that turns your website into a growth engine. Use Ploy in Claude to build and improve your site, grow traffic, and turn more visitors into customers.

With Ploy, you can:

  • Build and update pages that match your brand.
  • Improve your website’s visibility in search engines and AI answers.
  • Create personalized landing pages for campaigns and target accounts.
  • Review identified visitors and form submissions to find new leads.
  • Run marketing workflows using your connected tools and business data.

Start a task, check its progress, and give Ploy feedback directly in your conversation. Review the results and publish site updates or growth workflows when you’re ready.

Connect your Ploy account to get started.

More info:

  • Documentation: https://docs.ploy.ai/
  • Support: support@ploy.ai

Tools

  • ploy_answer
  • ploy_artifact
  • ploy_artifacts
  • ploy_delete
  • ploy_document
  • ploy_documents
  • ploy_form_submissions
  • ploy_get
  • ploy_list
  • ploy_mark_read
  • ploy_questions
  • ploy_read
  • ploy_recover
  • ploy_send
  • ploy_site_publish
  • ploy_site_publish_status
  • ploy_site_status
  • ploy_sites
  • ploy_start
  • ploy_stop
  • ploy_update
  • ploy_upload
  • ploy_visitors
  • ploydb_column

Only use plugins from developers you trust. Anthropic does not control which tools developers make available and cannot verify that they will work as intended or that they won’t change.
