Plugin Developer Toolkit

Plugin development toolkit with skills for creating agents, commands, hooks, and MCP integrations, plus comprehensive guidance on plugin structure

  • Installs: 67,663

A comprehensive toolkit for building Claude Code plugins. Its 7 specialized skills cover hook development (PreToolUse, PostToolUse, Stop, and 6 other event types), MCP server integration (stdio, SSE, HTTP, WebSocket), plugin structure, plugin settings, slash command creation, agent development, and skill authoring. It also includes 12+ working examples, 6 production-ready validation scripts, and approximately 21,000 words of documentation.
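
To give a feel for hook development, here is a minimal sketch of the logic a PreToolUse hook might use to screen shell commands. It assumes the event arrives as JSON with tool_name and tool_input fields, and that exit code 2 blocks the call while 0 allows it. The run_hook function and the deny-list are hypothetical, not one of the toolkit's bundled examples.

```python
import json
import sys

# Hypothetical deny-list, chosen only for illustration.
BLOCKED_FRAGMENTS = ("rm -rf /", "mkfs", "> /dev/sda")


def run_hook(raw_event: str) -> int:
    """Return 0 to allow the tool call or 2 to block it (assumed convention)."""
    try:
        event = json.loads(raw_event)
    except json.JSONDecodeError:
        # Fail closed: input that cannot be parsed is blocked.
        print("Unreadable hook input; blocking.", file=sys.stderr)
        return 2

    # Assumption: shell calls are reported with tool_name == "Bash".
    if event.get("tool_name") != "Bash":
        return 0

    command = event.get("tool_input", {}).get("command", "")
    for fragment in BLOCKED_FRAGMENTS:
        if fragment in command:
            # The reason for the block is written to stderr.
            print(f"Blocked: command contains {fragment!r}", file=sys.stderr)
            return 2
    return 0


sample = json.dumps({"tool_name": "Bash", "tool_input": {"command": "ls -la"}})
print(run_hook(sample))  # prints 0
```

As a standalone hook script, the last two lines would give way to sys.exit(run_hook(sys.stdin.read())). Substring matching is easy to evade, so treat it as a starting point rather than a security boundary.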

The toolkit emphasizes security-first development, portable configurations built on environment variables, and progressive disclosure, which keeps context usage low by loading detailed guidance only when it is needed.
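
As a rough illustration of portable configuration, the sketch below keeps install paths and secrets out of an MCP server entry by using placeholders. It assumes an mcpServers key and a ${CLAUDE_PLUGIN_ROOT} variable pointing at the plugin's install directory. The notes server, NOTES_API_TOKEN, and the expand helper are hypothetical, and expand only imitates the substitution a host application would perform.

```python
import json
from string import Template

# Hypothetical stdio server entry: no absolute paths, no literal secrets.
CONFIG = """{
  "mcpServers": {
    "notes": {
      "command": "${CLAUDE_PLUGIN_ROOT}/servers/notes-server",
      "env": {"API_TOKEN": "${NOTES_API_TOKEN}"}
    }
  }
}"""


def expand(value, env):
    """Hypothetical helper: recursively fill placeholders from env."""
    if isinstance(value, str):
        # substitute() raises KeyError when a variable is missing.
        return Template(value).substitute(env)
    if isinstance(value, dict):
        return {key: expand(item, env) for key, item in value.items()}
    if isinstance(value, list):
        return [expand(item, env) for item in value]
    return value


# Stand-in values; a real setup would read them from the environment.
env = {"CLAUDE_PLUGIN_ROOT": "/opt/plugins/notes", "NOTES_API_TOKEN": "dummy"}
resolved = expand(json.loads(CONFIG), env)
print(resolved["mcpServers"]["notes"]["command"])
# prints /opt/plugins/notes/servers/notes-server
```

The same file can then be shared across machines.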

How to use: Run /plugin-dev:create-plugin to start a guided 8-phase workflow whose phases include discovery, planning, design, implementation, validation, testing, and documentation. To load the relevant skill automatically, ask a question such as "How do I create a PreToolUse hook?", "How do I set up an MCP server?", or "What's the best plugin structure?"
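
For a sense of what a plugin's structure can look like, this sketch scaffolds a skeleton and runs a basic check on it. It assumes a manifest at .claude-plugin/plugin.json and component folders named commands, agents, skills, and hooks. The scaffold and validate helpers, the plugin name, and the kebab-case naming rule are illustrative assumptions, not the workflow's actual output or the toolkit's validation scripts.

```python
import json
import re
import tempfile
from pathlib import Path

# Assumed layout: one folder per component type at the plugin root.
COMPONENT_DIRS = ("commands", "agents", "skills", "hooks")


def scaffold(parent: Path, name: str) -> Path:
    """Hypothetical helper: create component folders and a minimal manifest."""
    root = parent / name
    for folder in (".claude-plugin", *COMPONENT_DIRS):
        (root / folder).mkdir(parents=True, exist_ok=True)
    manifest = {"name": name, "version": "0.1.0"}
    (root / ".claude-plugin" / "plugin.json").write_text(
        json.dumps(manifest, indent=2), encoding="utf-8"
    )
    return root


def validate(root: Path) -> list:
    """Hypothetical helper: return problems found; an empty list means none."""
    manifest_path = root / ".claude-plugin" / "plugin.json"
    if not manifest_path.is_file():
        return ["missing manifest"]
    manifest = json.loads(manifest_path.read_text(encoding="utf-8"))
    # Assumed rule: lowercase words or digits joined by single hyphens.
    if not re.fullmatch(r"[a-z0-9]+(-[a-z0-9]+)*", manifest.get("name", "")):
        return ["name is not kebab-case"]
    return []


# Build in a temporary directory so nothing is left behind.
with tempfile.TemporaryDirectory() as tmp:
    print(validate(scaffold(Path(tmp), "demo-plugin")))  # prints []
```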

Other plugins

Frontend Design

Frontend design skill for UI/UX implementation

Superpowers

Core skills library for Claude Code: TDD, debugging, collaboration patterns, and proven techniques

Code Review

Automated code review for pull requests using multiple specialized agents with confidence-based scoring

Context7

Upstash Context7 MCP server for up-to-date documentation lookup. Connects to Context7's hosted remote MCP server (https://mcp.context7.com/mcp) to pull version-specific documentation and code examples directly from source repositories into your LLM context. No local Node.js or npx installation is required. Authenticate with Context7 when prompted.

Code Simplifier

Agent that simplifies and refines code for clarity, consistency, and maintainability while preserving functionality

Playwright

Browser automation and end-to-end testing MCP server by Microsoft. Enables Claude to interact with web pages, take screenshots, fill forms, click elements, and perform automated browser testing workflows.
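
Context7 is reached as a hosted server, so its configuration only has to name a URL, while a locally launched MCP server has to name a command to run. The sketch below contrasts the two shapes. Only the Context7 URL comes from this page; the mcpServers, type, url, command, and args keys are assumptions, and the local-example entry and needs_local_process helper are hypothetical.

```python
import json

config = {
    "mcpServers": {
        # Remote server: assumed to need only a transport type and a URL.
        "context7": {"type": "http", "url": "https://mcp.context7.com/mcp"},
        # Hypothetical local server, started as a subprocess over stdio.
        "local-example": {"command": "node", "args": ["server.js"]},
    }
}


def needs_local_process(entry: dict) -> bool:
    """Hypothetical check: an entry with a command must be launched locally."""
    return "command" in entry


local = [
    name
    for name, entry in config["mcpServers"].items()
    if needs_local_process(entry)
]
print(json.dumps(local))  # prints ["local-example"]
```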