Plus AI MCP

Highest-rated MCP for professional presentation makers

Plus AI is an AI agent and set of tools for professional presentation makers.

Create and edit professional PowerPoint presentations with Plus AI directly from Claude. Turn documents, notes, and other source material into decks, use custom PowerPoint templates and example slides, and refine presentations through the Plus AI MCP server.

With Plus AI, you can:

- Create native PowerPoint presentations in PPTX format.

- Upload custom PowerPoint templates and design references.

- Edit slide content and layouts in existing presentations.

- Generate charts, tables, diagrams, and icons.

- Apply updates to presentations using your templates.

- Find and use existing PowerPoint files in your Plus AI workspace.

- Preview slides in compatible Claude interfaces.

- Export presentations as editable PowerPoint files and PDFs.

Example requests:

“Use my PowerPoint template to create a presentation on the history of ChatGPT.”

“Give me three design-forward versions of slide 3.”

“Update this sales deck based on my call notes with ACME Corp.”

Connect your Plus AI account to get started. Creating and editing presentations requires eligible account access and uses your Plus AI credits.

Tools

- continue_presentation_agent_session
- create_presentation
- create_presentation_with_agent
- get_presentation_agent_session
- list_files
- open_presentation
- upload_file
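
To show roughly what calling one of these tools looks like on the wire, here is a minimal sketch that builds the JSON-RPC 2.0 messages an MCP client would send: `tools/list` to discover the tools and `tools/call` to invoke one. It only builds the messages and leaves out the connection, initialization, and authentication steps that Claude handles for you. The helpers `rpc_request` and `call_tool` are hypothetical names, and the sketch defines `call_tool` without calling it, since this listing does not describe tool parameters.

```python
import itertools
import json

# Each JSON-RPC request needs its own id so responses can be matched to it.
_ids = itertools.count(1)


def rpc_request(method, params=None):
    """Hypothetical helper: build a JSON-RPC 2.0 request as a dict."""
    message = {"jsonrpc": "2.0", "id": next(_ids), "method": method}
    if params is not None:
        message["params"] = params
    return message


def call_tool(name, arguments):
    """Hypothetical helper: build an MCP tools/call request for one tool."""
    return rpc_request("tools/call", {"name": name, "arguments": arguments})


# Ask the server which tools it offers and what input each one accepts.
discover = rpc_request("tools/list")

print(json.dumps(discover))
```

The `tools/list` response includes an input schema for each tool, so a client can read the real parameters for tools such as `create_presentation` or `upload_file` from there instead of guessing them.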

Only use plugins from developers you trust. Anthropic does not control which tools developers make available and cannot verify that they will work as intended or that they won’t change.
