Finaloop

Your business's financial brain. Talk to every number in your business, in real time.

Connect 1,000+ sources (Shopify, Amazon, Stripe, Meta, Google, banks, payroll, inventory) and run your business from a Claude conversation, backed by accrual-grade accounting data. Ask about anything: sales and profits, blended return on ad spend (ROAS), true SKU margin, cash runway, or anomalies. Build dashboards and schedule reports in plain English.

Every answer is reconciled to the penny, so you get numbers you can defend in a board meeting.

Tools

  • get_fdql_syntax
  • list_datasets
  • get_dataset_schema
  • list_my_companies
  • execute_query
  • get_distinct_values
  • get_sample_rows
  • open_transactions_requiring_input
  • open_integration_connection

Only use plugins from developers you trust. Anthropic does not control which tools developers make available and cannot verify that they will work as intended or that they won’t change.

Stripe

Payment processing and financial infrastructure tools

By Stripe

[Retiring] Intuit QuickBooks

Retiring January 2027. Send QuickBooks invoices, estimates, and payment links; get reports, bills, customers, leads, payroll, benchmarks, and loans. Move to Intuit QuickBooks to keep working in Claude.

By Intuit QuickBooks

Shopify

Build, manage, and analyze your Shopify store

By Shopify

Xero

Access your Xero financials from any conversation

By Xero Limited

NetSuite

Connect Claude to NetSuite data for analysis and insights

By Oracle NetSuite

freee

Draft data, register it automatically, and analyze registered data across freee products

By freee K.K.
