Pmitz

Add subscription plans, feature access and usage limits to an application with Pmitz, on your own server or in a sandbox.

  • Developer tier: Verified (verified plugins come from developers whose identity Anthropic has verified)
  • Made by: Terpomo Software
  • Categories: Engineering, APIs

What’s included

  • Pmitz Local: Runs on your computer
  • Pmitz Sandbox: Connects to pmitz-mcp.web.app

  • pmitz: Implements subscription plans, feature access and usage limits in an application with Pmitz. Use when adding or changing plan entitlements, quotas, seat limits or usage tracking, in embedded Java or o…
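
To make these terms concrete, here is a minimal plain-Java sketch of how plan entitlements, seat limits and usage tracking can fit together. It does not use Pmitz. Every class, method, plan, feature and limit name is hypothetical, and the in-memory storage and the treatment of an unlisted limit as zero are assumptions made for illustration.

```java
import java.util.HashMap;
import java.util.Map;
import java.util.Set;

// Hypothetical illustration only: none of these names come from the Pmitz API.
class PlanLimitsSketch {

    // A plan lists the features it grants and the maximum for each usage counter.
    static final class Plan {
        final Set<String> features;
        final Map<String, Long> limits;

        Plan(Set<String> features, Map<String, Long> limits) {
            this.features = Set.copyOf(features);
            this.limits = Map.copyOf(limits);
        }
    }

    // A subscription pairs a plan with usage counters (assumption: held in memory).
    static final class Subscription {
        private final Plan plan;
        private final Map<String, Long> usage = new HashMap<>();

        Subscription(Plan plan) {
            this.plan = plan;
        }

        // Feature access: true only if the plan grants the feature.
        boolean hasFeature(String feature) {
            return plan.features.contains(feature);
        }

        // Usage limit: checks and records in one synchronized step.
        // Assumption: a counter with no configured limit has a limit of zero.
        synchronized boolean tryConsume(String counter, long amount) {
            if (amount <= 0) {
                throw new IllegalArgumentException("amount must be positive");
            }
            long limit = plan.limits.getOrDefault(counter, 0L);
            long used = usage.getOrDefault(counter, 0L);
            if (amount > limit - used) {
                return false; // would exceed the limit; usage is left unchanged
            }
            usage.put(counter, used + amount);
            return true;
        }

        // Usage tracking: amount recorded so far for a counter.
        synchronized long used(String counter) {
            return usage.getOrDefault(counter, 0L);
        }
    }

    public static void main(String[] args) {
        // Hypothetical plan: one feature and a limit of three seats.
        Plan team = new Plan(Set.of("export"), Map.of("seats", 3L));
        Subscription sub = new Subscription(team);

        System.out.println(sub.hasFeature("export"));   // true
        System.out.println(sub.tryConsume("seats", 2)); // true
        System.out.println(sub.tryConsume("seats", 2)); // false
        System.out.println(sub.used("seats"));          // 2
    }
}
```

Checking and recording usage in a single step keeps two concurrent requests from both passing the check and together exceeding the limit. An application running on several servers would likely need the same guarantee from shared storage rather than from a lock in one process.
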

Atlassian

Auto-connect

Search, read and update Jira, Confluence, Bitbucket, Loom and other Atlassian apps with your existing Atlassian permissions.

Superpowers

Core skills library for Claude Code: TDD, debugging, collaboration patterns, and proven techniques

Supabase

Auto-connect

Manage databases, authentication, and storage

Vercel

Auto-connect

Analyze, debug, and manage projects and deployments

Linear

Auto-connect

Manage issues, projects & team workflows in Linear

Context7

Up-to-date docs for LLMs and AI code editors
