Mojo — Pocket Capture

Talk to your leads, funnel, and capture setup

Pocket Capture turns field lead capture (QR codes, links, and forms at events, booths, and sites) into something you can just *ask about*. Connect it and ask about your own capture operation in plain language: who to follow up with, how a capture point is converting, whether adoption is growing, and whether anything in your setup is broken or going to waste.

It can also **propose** new capture forms and capture points for you — but it never creates anything on its own. Proposals land in Pocket Capture as drafts that you review and approve; nothing goes live until you say so.
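
One way to picture the propose-then-approve flow is the minimal sketch below. It is an illustration, not Pocket Capture's actual code: the `propose` method, the `Proposal`, `Connector`, and `Operator` classes, the two statuses, and the sample form name are all the sketch's own.

```python
from dataclasses import dataclass
from enum import Enum


class Status(Enum):
    """Hypothetical lifecycle: every proposal starts as a draft."""
    DRAFT = "draft"
    LIVE = "live"


@dataclass
class Proposal:
    kind: str  # a capture form or a capture point
    name: str
    status: Status = Status.DRAFT


class Connector:
    """Hypothetical assistant side: it can add drafts but has no approve method."""

    def __init__(self, store: list[Proposal]) -> None:
        self._store = store

    def propose(self, kind: str, name: str) -> Proposal:
        # Status always defaults to DRAFT.
        proposal = Proposal(kind, name)
        self._store.append(proposal)
        return proposal


class Operator:
    """Hypothetical human side: approval is the only step that sets LIVE."""

    def approve(self, proposal: Proposal) -> None:
        proposal.status = Status.LIVE


def live(store: list[Proposal]) -> list[str]:
    """Return the names of proposals that have been approved."""
    return [p.name for p in store if p.status is Status.LIVE]


store: list[Proposal] = []
draft = Connector(store).propose("form", "Booth signup")
print(live(store))  # []
Operator().approve(draft)
print(live(store))  # ['Booth signup']
```

In this sketch, approval lives only on the operator's side, so nothing the connector exposes can move a draft to live.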

The connector is **read-only by default** (every tool that touches your data only reads it), and it only ever sees your own captured leads and setup, never anything else. It's built for the operator who wants more leverage over their pipeline, not more process.

Tools

  • capture_point_stats
  • capture_velocity
  • create_draft
  • data_quality
  • get_creation_contract
  • get_draft
  • get_lead
  • list_capture_points
  • list_drafts
  • list_forms
  • list_tasks
  • plan_for_goal
  • search_leads
  • setup_health
  • unused_capabilities
  • who_to_follow_up

Only use plugins from developers you trust. Anthropic does not control which tools developers make available and cannot verify that they will work as intended or that they won’t change.
