PocketSmith Complete Access

Search and categorize transactions, track your budgets, analyze spending trends, forecast your net worth and monitor your cash flow! Work with your live PocketSmith data in plain language.

PocketSmith is leading personal finance software, trusted by over 380,000 users in 190 countries. We help Household CFOs around the world take control of their money and achieve their financial goals. With powerful forecasting, multi-currency support and flexible budgeting tools, PocketSmith offers a highly customizable approach to money management.

This connector gives Claude full, secure access to your PocketSmith data, so you can work with your finances in plain language.

Understand your money: search, filter and categorize your transactions in plain language. Investigate patterns across all your accounts, check balances, and review your categories, labels and saved searches.

Go beyond "what did I spend?": uncover unusual merchant and timing patterns, see what your spending reveals about your priorities, and turn years of financial data into answers, stories and decisions that are relevant to your life.

Get answers to questions like: "why does my cash flow dip next month?", "what changed our net worth most this year?" and "what does our spending suggest we valued, and which choices bought us the most joy, ease or security?"

Keep your budget in check: review budget performance, analyze spending trends across periods, find recurring expenses, and access monthly reviews and financial health snapshots.
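
To give a feel for what "find recurring expenses" can mean in practice, here is a minimal sketch of one simple heuristic: a payee counts as recurring when its charges arrive at a steady interval for a steady amount. It is not PocketSmith's method. The function name, the (payee, date, amount) layout, the tolerances and the sample transactions are all assumptions for illustration.

```python
from collections import defaultdict
from datetime import date
from statistics import median


# Hypothetical helper; thresholds are assumed values, not PocketSmith settings.
def find_recurring(transactions, min_count=3, day_tolerance=4, amount_tolerance=0.10):
    """Return {payee: (typical gap in days, typical amount in cents)}."""
    by_payee = defaultdict(list)
    for payee, when, cents in transactions:
        if cents < 0:  # Assumption: negative amounts are expenses.
            by_payee[payee].append((when, -cents))

    recurring = {}
    for payee, rows in by_payee.items():
        if len(rows) < min_count:
            continue  # Too few charges to call it a pattern.
        rows.sort()
        gaps = [(b[0] - a[0]).days for a, b in zip(rows, rows[1:])]
        amounts = [cents for _, cents in rows]
        gap, typical = median(gaps), median(amounts)
        steady_timing = gap > 0 and all(abs(g - gap) <= day_tolerance for g in gaps)
        steady_amount = all(abs(a - typical) <= amount_tolerance * typical for a in amounts)
        if steady_timing and steady_amount:
            recurring[payee] = (gap, typical)
    return recurring


# Made-up sample data.
sample = [
    ("Streaming", date(2025, 1, 5), -1599),
    ("Streaming", date(2025, 2, 5), -1599),
    ("Streaming", date(2025, 3, 5), -1599),
    ("Cafe", date(2025, 1, 2), -450),
    ("Cafe", date(2025, 1, 4), -450),
    ("Cafe", date(2025, 2, 20), -450),
]
print(find_recurring(sample))  # {'Streaming': (29.5, 1599)}
```

The day tolerance lets months of different lengths still count as one monthly pattern, while the irregular cafe visits are left out.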

Plan ahead: use PocketSmith's forecasting engine to predict future cash flow and net worth, and manage the budget events that map out your future.
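
The idea of projecting a balance from budget events can be sketched as a day-by-day running total. This is a simplified illustration, not PocketSmith's forecasting engine: the BudgetEvent fields, the fixed-day repeat rule, the function names and the sample figures are all assumptions.

```python
from dataclasses import dataclass
from datetime import date, timedelta


# Hypothetical event shape, not PocketSmith's data model.
@dataclass
class BudgetEvent:
    name: str
    amount: int          # Positive for income, negative for spending.
    start: date
    every_days: int = 0  # Assumption: 0 means a one-off event.


def occurs_on(event, day):
    """True if the event falls on the given day."""
    elapsed = (day - event.start).days
    if elapsed < 0:
        return False
    if event.every_days == 0:
        return elapsed == 0
    return elapsed % event.every_days == 0


def forecast(opening, events, start, end):
    """Return a list of (day, end-of-day balance) from start to end inclusive."""
    balance, day, projection = opening, start, []
    while day <= end:
        balance += sum(e.amount for e in events if occurs_on(e, day))
        projection.append((day, balance))
        day += timedelta(days=1)
    return projection


# Made-up sample events, in whole currency units.
events = [
    BudgetEvent("Salary", 2000, date(2025, 3, 7), every_days=14),
    BudgetEvent("Rent", -800, date(2025, 3, 3), every_days=7),
    BudgetEvent("Insurance", -1200, date(2025, 3, 18)),
]
projection = forecast(1000, events, date(2025, 3, 1), date(2025, 3, 31))
low_day, low_balance = min(projection, key=lambda row: row[1])
print(low_day, low_balance)  # 2025-03-18 -600
```

Finding the lowest point and the events around it is one way to answer a question like "why does my cash flow dip next month?": in this sample, the one-off insurance bill lands three days before payday.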

Keep things tidy: categorize your transactions, create new category rules, manage files and sync bank feeds.

Jump straight to PocketSmith: describe the report you need, and you'll get a deep link to that exact report.

Claude connects to PocketSmith via OAuth: you sign in with PocketSmith when you connect, and you can revoke access at any time. A read-only version of this connector is also available if you never want Claude to modify your data.

Tools

  • assign_transaction_attachment
  • cash_flow_forecast
  • create_account
  • create_attachment
  • create_category
  • create_category_rule
  • create_event
  • create_institution
  • create_transaction
  • delete_account
  • delete_attachment
  • delete_category
  • delete_event
  • delete_forecast_cache
  • delete_institution
  • delete_transaction
  • financial_health_snapshot
  • find_recurring_expenses
  • forecast_accuracy
  • get_account
  • get_attachment
  • get_budget
  • get_budget_summary
  • get_category
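
The names above suggest which tools only read data and which ones change it. Here is a minimal sketch that sorts them on that basis, assuming each name reflects what the tool does. The allowlist and helper are hypothetical, and the result is not a statement of which tools the read-only connector actually offers.

```python
TOOLS = [
    "assign_transaction_attachment", "cash_flow_forecast", "create_account",
    "create_attachment", "create_category", "create_category_rule",
    "create_event", "create_institution", "create_transaction",
    "delete_account", "delete_attachment", "delete_category", "delete_event",
    "delete_forecast_cache", "delete_institution", "delete_transaction",
    "financial_health_snapshot", "find_recurring_expenses", "forecast_accuracy",
    "get_account", "get_attachment", "get_budget", "get_budget_summary",
    "get_category",
]

# Assumption: these prefixes and names identify tools that do not modify data.
READ_PREFIXES = ("get_", "find_")
READ_NAMES = {"cash_flow_forecast", "financial_health_snapshot", "forecast_accuracy"}


def looks_read_only(tool):
    """Hypothetical check: anything not on the allowlist is treated as a write."""
    return tool.startswith(READ_PREFIXES) or tool in READ_NAMES


reads = [t for t in TOOLS if looks_read_only(t)]
writes = [t for t in TOOLS if not looks_read_only(t)]
print(len(reads), len(writes))  # 9 15
```

An allowlist is the cautious choice here: an unfamiliar tool name is treated as able to modify data until you confirm otherwise.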

Only use plugins from developers you trust. Anthropic does not control which tools developers make available and cannot verify that they will work as intended or that they won’t change.
