PointOne

Timekeeping and firm intelligence

PointOne is an AI-powered timekeeping and billing-compliance platform for law firms. This connector gives Claude access to the signed-in user’s PointOne workspace, where it can find clients and matters, review billing guidelines and classification codes, summarize time, check existing compliance findings, and view active timers.

Through the connector, users can also create, update, and archive their own time entries, start and stop timers, and, after confirming, submit eligible entries for billing. Authorized administrators can request firm-wide summaries. All actions remain subject to the user’s permissions, firm settings, ownership restrictions, and ethical walls.

Tools

  • create_time_entries
  • delete_time_entry
  • get_active_timer
  • get_compliance_results
  • get_time_summary
  • get_user_info
  • list_codes
  • list_compliance_results
  • list_time_entries
  • list_timekeepers
  • release_time_entries
  • search_clients_matters
  • search_rules
  • start_timer
  • stop_timer
  • update_time_entry

Only use plugins from developers you trust. Anthropic does not control which tools developers make available and cannot verify that they will work as intended or that they won’t change.

Other plugins

Shopify

Build, manage, and analyze your Shopify store

By Shopify

HubSpot

Auto-connect

CRM context for every answer, insight, and action

By HubSpot

monday.com

Auto-connect

Project management and CRM covering projects, tasks, portfolios, boards, workflows, milestones, dependencies, forms, dashboards, cross-project portfolio status, and critical paths.

By monday.com

[Retiring] Intuit QuickBooks

Retiring January 2027. Send QuickBooks invoices, estimates, and payment links; get reports, bills, customers, leads, payroll, benchmarks, and loans. Move to Intuit QuickBooks to keep working in Claude.

By Intuit QuickBooks

Apollo.io

Auto-connect

Find leads by hiring and funding signals, enrich contacts, and manage outreach sequences

By Apollo.io

Filevine

Connect Claude through the Filevine API to securely access and work with Filevine data and features.

By Filevine
