Polar Analytics

Bring all your data into one place and connect it to Claude

Polar is the trusted data layer for commerce brands. Combine your Shopify, Meta, Google, Klaviyo, and 45+ other data sources into a unified semantic layer with validated metrics, custom business rules, and cross-platform attribution. Turn Claude into your data analyst: ask about ROAS (return on ad spend), CAC (customer acquisition cost), top-performing SKUs, profit margins, and more, and get answers grounded in consistent, reconciled data instead of raw API pulls. Polar eliminates the "different answer every time" problem by applying your business definitions, exclusions, and attribution logic to every query. It supports multi-store setups and works with major e-commerce integrations.
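To make the idea of shared definitions concrete, here is a minimal sketch in which one set of exclusions and one attribution rule feed every ROAS and CAC calculation. It is not Polar's implementation or API: the Order record, the function names, the exclusion of test and refunded orders, the last-click attribution model, and the sample numbers are all assumptions made for illustration.

```python
from dataclasses import dataclass


# Hypothetical record for illustration only; not Polar's schema.
@dataclass(frozen=True)
class Order:
    store: str
    revenue: float
    touchpoints: tuple  # marketing channels the buyer touched, oldest first
    new_customer: bool
    is_test: bool = False
    refunded: bool = False


def included(order):
    """Assumed exclusion rule: ignore test and refunded orders."""
    return not (order.is_test or order.refunded)


def attributed_channel(order):
    """Assumed last-click model: the final touchpoint gets all the credit."""
    return order.touchpoints[-1] if order.touchpoints else "direct"


def channel_metrics(orders, spend, channel):
    """Compute ROAS and CAC for one channel using the shared rules."""
    credited = [
        o for o in orders
        if included(o) and attributed_channel(o) == channel
    ]
    revenue = sum(o.revenue for o in credited)
    new_customers = sum(1 for o in credited if o.new_customer)
    cost = spend.get(channel, 0.0)
    return {
        # ROAS = attributed revenue / ad spend (None when there is no spend)
        "roas": revenue / cost if cost else None,
        # CAC = ad spend / new customers (None when none were acquired)
        "cac": cost / new_customers if new_customers else None,
    }


# Made-up sample data spanning two stores.
orders = [
    Order("us", 120.0, ("google", "meta"), new_customer=True),
    Order("eu", 80.0, ("meta",), new_customer=False),
    Order("us", 200.0, ("meta", "google"), new_customer=True),
    Order("us", 500.0, ("meta",), new_customer=True, is_test=True),
]
spend = {"meta": 100.0, "google": 50.0}

print(channel_metrics(orders, spend, "meta"))    # {'roas': 2.0, 'cac': 100.0}
print(channel_metrics(orders, spend, "google"))  # {'roas': 4.0, 'cac': 50.0}
```

Because the exclusion and attribution rules live in one place, the test order never inflates a result and each order is credited to exactly one channel, so the same question returns the same number.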

Tools

  • get_context
  • list_dashboards
  • get_dashboard_details
  • list_dimensions
  • get_dimension_values
  • get_view_details
  • get_metrics
  • get_custom_dimension_details
  • generate_report
  • generate_app_report_link
  • rate_report

Only use plugins from developers you trust. Anthropic does not control which tools developers make available and cannot verify that they will work as intended or that they won’t change.

Other plugins

Shopify

Build, manage, and analyze your Shopify store

By Shopify

Zillow

Search homes, rentals, neighborhoods, and affordability

By Zillow Inc.

Squarespace

Find a domain name for your next idea, and run your Squarespace store's orders, products and customers, all from Claude.

By Squarespace

SlickTrip

Search flights, hotels and seats, then get alerted the moment a price drops.

By SlickTrip

Kajabi

Build and grow your Kajabi business with Claude

By Kajabi

Helium 10

Access your Helium 10 data directly in Claude

By Helium 10
