Polly

Create polls, surveys, standups, Q&A, and more without leaving Claude

Polly brings team engagement and participation workflows directly into Claude. Create polls, surveys, recurring standups, live Q&A, team check-ins, and other interactive experiences, then retrieve and analyze the results without switching between tools.

Capabilities

- Create polls, surveys, quizzes, and team check-ins

- Run recurring standups and pulse workflows

- Support Q&A and interactive team participation

- Retrieve responses and results

- Summarize feedback and identify themes

- Help draft questions, activities, and engagement formats

- Turn team responses into clear insights and next steps

Tools

  • cancel_draft
  • close_polly
  • create_polly
  • draft_polly
  • get_draft
  • get_polly
  • get_polly_results
  • list_pollys
  • reopen_polly
  • search_templates
  • send_reminder
  • update_polly

Only use plugins from developers you trust. Anthropic does not control which tools developers make available and cannot verify that they will work as intended or that they won’t change.

Other plugins

HubSpot

Auto-connect

CRM context for every answer, insight, and action

By HubSpot

ClickUp

Auto-connect

Project management and collaboration for teams and agents

By ClickUp

Wispr Flow

Auto-connect

Your meetings, notes, and tasks from Wispr Flow, now native context for Claude

By Wispr Flow

Gmail

Draft replies, summarize threads, and search your inbox

By Google

Microsoft 365

Access SharePoint, OneDrive, Outlook, and Teams directly in Claude

By Anthropic

Slack

Auto-connect

Send messages, create canvases, and fetch Slack data

By Slack
