Polywhaler

Whale trades, trade scores and Smart Money rankings for Polymarket and Kalshi, so Claude can research prediction market flow for you.

Polywhaler tracks the large trades behind prediction markets. Connect it and Claude can look up whale trades on Polymarket and Kalshi, see which wallets placed them, and read Polywhaler's analysis of that flow.

What you can ask about:

- Whale trades: the largest recent trades, filtered by market, category, side, size, wallet or date. Each Polymarket buy comes with its trade score, and once a market resolves you can see how the trade did.

- Wallets: a trader's record, open and closed positions, score history, and the clusters of wallets that appear to belong to one trader.

- Smart Money: wallets ranked by Smart Money Score, what they are buying, and net whale flow by category.

- Markets: events ranked by whale volume or by high-scoring buys, positions built from many smaller fills, Polymarket's crypto price markets, the Black Swan tail-risk radar and The Prophet's daily briefings.

- Forecasts: Polywhaler's hourly Bitcoin price forecast, fitted to Polymarket and Kalshi price markets, with its source markets and history.

- Your watchlist: the wallets you follow and where they agree. If you allow it when you connect, Claude can also follow and unfollow wallets for you.

Apart from changes to your watchlist, every tool is read-only. No tool can place orders, move money or access a trading account.

The trade score (0 to 100) rates a single Polymarket buy on five inputs: how large a stake it puts on long odds, the kind of market, its share of the market's volume, the wallet's age and the timing. It describes the buy, not the trader: a specialist can score high on a routine bet, and a high score is not evidence of insider trading. Trade and Smart Money scores are algorithmic estimates from public trading activity. They are not findings about any person and not financial advice.

Requires a Polywhaler account on the Quant plan. Each tool call counts as one request against the account's daily API quota.
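
Because every call counts, a single question can use many requests. As a rough sketch, suppose Claude fetches the leaderboard once and then makes three calls for each wallet it looks into. The tool names come from this listing; the call pattern, the helper names and the absence of extra calls for paging are assumptions.

```python
# Assumption: a hypothetical research plan, one request per tool call.
SETUP_CALLS = ["list_smart_money_leaderboard"]
PER_WALLET_CALLS = ["get_wallet", "get_wallet_positions", "get_wallet_score_history"]


def requests_needed(wallets):
    """Requests used to profile the given number of wallets."""
    return len(SETUP_CALLS) + wallets * len(PER_WALLET_CALLS)


def wallets_affordable(remaining):
    """Wallets that fit in the remaining quota after the setup calls."""
    return max(0, (remaining - len(SETUP_CALLS)) // len(PER_WALLET_CALLS))


print(requests_needed(10))      # 31
print(wallets_affordable(100))  # 33 (100 is a made-up remaining quota)
```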

Tools

  • add_to_watchlist
  • get_active_methodology
  • get_black_swan_status
  • get_btc_forecast
  • get_smart_money_flow
  • get_trade
  • get_usage
  • get_wallet
  • get_wallet_clusters
  • get_wallet_positions
  • get_wallet_score_history
  • list_aggregated_positions
  • list_btc_forecast_history
  • list_btc_forecast_markets
  • list_clusters
  • list_crypto_markets
  • list_insider_events
  • list_markets
  • list_oracle_editions
  • list_outcomes
  • list_smart_money_leaderboard
  • list_smart_money_trades
  • list_trades
  • list_wallet_trades

Only use plugins from developers you trust. Anthropic does not control which tools developers make available and cannot verify that they will work as intended or that they won’t change.
