Pop Ups & Forms - Poptin

Analyze popup and form performance, and rename, pause, resume, move to another domain, or delete existing popups and forms in Poptin.

  • Developer tier: Verified (verified plugins come from developers whose identity Anthropic has verified)
  • Made by: Poptin
  • Categories: Marketing, Websites

What’s included

  • Poptin Popups and Forms: Connects to mcp.popt.in

  • analyze-poptin-popups-and-forms: Review the performance and rankings of Poptin popups and embedded forms using the connected Poptin account.
  • manage-poptin-popups: Inspect and manage existing Poptin popups and embedded forms, including renaming, pausing, resuming, changing domains, and deleting them. Also use it to explain current limits on popup creation and design; this launc…

Shopify

Build, manage, and analyze your Shopify store

HubSpot (Auto-connect)

CRM context for every answer, insight, and action

Metricool Social Media Management

Schedule posts, analyze, and manage social media with AI

Firecrawl

Search and extract web data

Playwright

Browser automation and end-to-end testing MCP server by Microsoft. Enables Claude to interact with web pages, take screenshots, fill forms, click elements, and perform automated browser testing workflows.

Windsor.ai

Report on Instagram, Meta Ads, Google Ads, Google Analytics, Google Search Console, Google Business Profile, YouTube, TikTok, LinkedIn & 350+ sources, and manage ads and posts.
