Popcorn

Connect your phone number to Claude and make calls.

Tell Claude who to call and what you need. Popcorn can call in another language, call into another time zone, or schedule multiple calls at once. Approve the plan, and your Assistant makes the call from your own number or a secret line. You get a summary when it’s done.

Your Popcorn Assistant also screens spam and takes messages. Ask Claude what a caller said, find a detail in a transcript, or catch up on the week’s follow-ups.

Try asking

• “Call Sky Tours in Rio and ask in Portuguese if we can move our booking to Tuesday.”

• “Call the camera shop in Tokyo when it opens and ask if they have the lens in stock.”

• “Call these three restaurants and see who has a table for six on Friday.”

• “Who called while I was on my flight, and what did they need?”
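
A request like the Tokyo one above comes down to turning a local opening hour into an exact moment to dial. Here is a minimal sketch of that time zone arithmetic, not Popcorn’s own code. The next_opening_utc helper, the 10:00 opening hour, the sample date, and the idea that the shop opens every day are all assumptions for illustration.

```python
from datetime import datetime, time, timedelta, timezone

# Japan Standard Time is UTC+9 all year, so a fixed offset is enough here.
JST = timezone(timedelta(hours=9))


# Hypothetical helper; assumes the shop opens at the same hour every day.
def next_opening_utc(now_utc: datetime, opens_at: time, shop_tz: timezone) -> datetime:
    local_now = now_utc.astimezone(shop_tz)
    # Opening time on the shop's current local date.
    candidate = datetime.combine(local_now.date(), opens_at, tzinfo=shop_tz)
    # If that moment has already passed, use the next day's opening.
    if candidate < local_now:
        candidate += timedelta(days=1)
    return candidate.astimezone(timezone.utc)


# Assumed values: asked at 18:00 UTC (03:00 the next day in Tokyo), shop opens at 10:00.
asked_at = datetime(2025, 3, 3, 18, 0, tzinfo=timezone.utc)
dial_at = next_opening_utc(asked_at, time(10, 0), JST)
print(dial_at.isoformat())  # 2025-03-04T01:00:00+00:00
```

The date has to be taken in the shop’s time zone rather than the caller’s, since it may already be the next day there. Places that observe daylight saving time would need a named zone instead of a fixed offset.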

Tools

  • answer_question
  • cancel_call
  • edit_call
  • get_assistant_stats
  • get_assistant_status
  • get_call_details
  • get_call_status
  • get_data_usage
  • get_plan
  • get_transcript
  • list_agent_calls
  • list_calls
  • list_follow_ups
  • list_missed_calls
  • list_numbers
  • list_screened_calls
  • mark_call_read
  • pause_assistant
  • place_call
  • plan_call
  • resume_assistant
  • schedule_call
  • search_calls

Only use plugins from developers you trust. Anthropic does not control which tools developers make available and cannot verify that they will work as intended or that they won’t change.
