PopHIVE

Yale's harmonized US public health surveillance data

PopHIVE provides harmonized US public health surveillance data from the Yale School of Public Health. Ask about respiratory disease activity (RSV, flu, COVID-19, measles), chronic disease prevalence (diabetes, obesity), injury trends (overdose, firearm, heat illness), and childhood vaccination coverage across US states and counties. Signals are synthesized from CDC systems, Epic Cosmos, wastewater monitoring, Google Health Trends, and other sources. Every level, trend, rank, and correlation is computed server-side and returned with full provenance, caveats, and a deep link to the matching pophive.org chart. All data is public, aggregate, and de-identified.

Tools

  • get_overview
  • get_current_status
  • get_trend
  • get_map
  • compare
  • get_coverage
  • get_data
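
As a rough sketch of how a client might invoke one of these tools, the snippet assumes they are exposed over the Model Context Protocol (MCP), where a tool call is a JSON-RPC 2.0 `tools/call` request. That transport is an assumption, and only the tool names come from the list. The `build_call` helper is hypothetical; the real argument schema would come from the server.

```python
import json

# Tool names as published in the listing.
TOOLS = {
    "get_overview",
    "get_current_status",
    "get_trend",
    "get_map",
    "compare",
    "get_coverage",
    "get_data",
}


def build_call(request_id, name, arguments):
    """Hypothetical helper: serialize an MCP-style tools/call request.

    Assumption: the tools are served over MCP (JSON-RPC 2.0).
    """
    if name not in TOOLS:
        raise ValueError(f"unknown tool: {name}")
    return json.dumps({
        "jsonrpc": "2.0",
        "id": request_id,
        "method": "tools/call",
        "params": {"name": name, "arguments": arguments},
    })


# Fill in the arguments from the tool's input schema.
payload = build_call(1, "get_trend", {})
print(payload)
```

Under the same MCP assumption, a `tools/list` request returns each tool's input schema, which is the place to look up the actual argument names.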

Only use plugins from developers you trust. Anthropic does not control which tools developers make available and cannot verify that they will work as intended or that they won’t change.

PubMed

Search biomedical literature from PubMed

By Anthropic

athletedata

Connect Garmin, WHOOP, Oura, Apple Health and 40+ apps so Claude can analyse your training, sleep and HRV and send workouts straight to your watch.

By HealthspanOS AG

Clinical Trials

Access ClinicalTrials.gov data

By Anthropic

OpenAlex

Search 250M+ research papers, citations and authors

By OurResearch

Hevy

Hevy is a mobile app for tracking gym workouts. Analyse your workouts, build programs and save them to Hevy.

By Hevy Studios S.L.

bioRxiv

Access bioRxiv and medRxiv preprint data

By Anthropic
