PopHIVE Public Health Data

Access near real-time public health data from PopHIVE dashboards, including immunizations, respiratory diseases, chronic conditions, hospital capacity, injury and overdose rates, and youth mental health trends.

This plugin provides access to PopHIVE's public health datasets from the Yale School of Public Health. Coverage includes childhood immunization data from the CDC National Immunization Survey (NIS) and Epic Cosmos, respiratory disease surveillance from multiple CDC systems, wastewater monitoring, Google Health Trends, and chronic disease prevalence data. This version adds datasets for hospital capacity, injury and overdose deaths, and youth mental health emergency department visits. It is intended for epidemiologists, public health researchers, policymakers, and anyone analyzing population health trends.

Tools

  • filter_data
  • compare_states
  • time_series_analysis
  • get_available_datasets
  • search_health_data

Only use plugins from developers you trust. Anthropic does not control which tools developers make available and cannot verify that they will work as intended or that they won’t change.
