Email Marketing & Pop Ups - Poptin

Run email marketing campaigns and manage popups and forms with Poptin in Claude. Draft newsletters or promotional emails, choose an email template, and preview exactly who can receive each campaign. Build audience segments based on subscriber activity, compare popup conversion rates by device, and pause or resume existing popups and forms. See which campaigns get the most clicks, use those insights to plan your next offer, and approve each send or scheduled send.

What’s included

  • Poptin: Connects to mcp.popt.in

  • analyze-poptin-performance: Review Poptin popup and email campaign performance, inspect saved segments, and list contact-property definitions using the connected Poptin account.
  • manage-poptin-audiences: Create, preview, update, and manage Poptin segments, contact properties, and subscription topics through Poptin MCP. Use for audience organization, not bulk contact import or campaign sending.
  • manage-poptin-email-campaigns: Create, edit and design Poptin email campaigns, review launch readiness, send approved tests, send or schedule with confirmation, and manage existing campaigns. Use for campaign work, not popup design…
  • manage-poptin-popups: Inspect and manage existing Poptin popups and embedded forms, including rename, pause, resume, domain changes, and deletion. Use also to explain current limits on popup creation and design; this launc…

Small Business

Pre-built small business workflows to help you run and grow your business. Supports most of the tools you already use. You approve every step that touches money or customers. Install it, then ask Claude to help you get onboarded.

Gmail

Draft replies, summarize threads, and search your inbox

Microsoft 365

Access SharePoint, OneDrive, Outlook, and Teams directly in Claude

Canva

Auto-connect

Search, create, autofill, and export Canva designs

Slack

Auto-connect

Send messages, create canvases, and fetch Slack data

Figma

Auto-connect

Generate diagrams and better code from Figma context
