Popups Design & Copy - Automations.app

Turn your website URL and brand kit into popup designs, popup copy, and mobile-ready HTML previews. Write headlines, offers, calls to action, signup forms, and success messages. Design lead capture, newsletter, discount, exit-intent, and spin-the-wheel popups for creators, agencies, ecommerce, SaaS, or any other industry. Plan targeting, accessibility checks, and A/B tests. Use the result with your own popup builder, or prepare it for Poptin.

Other plugins

Frontend Design

Frontend design skill for UI/UX implementation

Superpowers

Core skills library for Claude Code: TDD, debugging, collaboration patterns, and proven techniques

Code Review

Automated code review for pull requests using multiple specialized agents with confidence-based scoring

Context7

Upstash Context7 MCP server for up-to-date documentation lookup. Connects to Context7's hosted remote MCP server (https://mcp.context7.com/mcp) to pull version-specific documentation and code examples directly from source repositories into your LLM context. No local Node.js or npx is required. Authenticate with Context7 when prompted.

Code Simplifier

Agent that simplifies and refines code for clarity, consistency, and maintainability while preserving functionality

Playwright

MCP server by Microsoft for browser automation and end-to-end testing. Enables Claude to interact with web pages, take screenshots, fill forms, click elements, and run automated browser testing workflows.
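
To illustrate why the Context7 entry needs no local Node.js or npx, here is a minimal sketch of what a client configuration for a hosted MCP server might look like. Only the URL comes from the listing. The `mcpServers`, `type`, and `url` keys and the server name `context7` are assumptions, and the plugin's own configuration may differ.

```python
import json

# Assumption: the key names and the server name "context7" are illustrative;
# check the schema your MCP client expects.
config = {
    "mcpServers": {
        "context7": {
            # A remote server is reached over HTTP, so there is no local
            # command (such as npx) to launch.
            "type": "http",
            "url": "https://mcp.context7.com/mcp",
        }
    }
}

# Serialize the entry as JSON text for a client configuration file.
config_json = json.dumps(config, indent=2)
print(config_json)
```

The sketch stores no credentials, since the listing says to authenticate with Context7 when prompted.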