Porkbun

Register domains and manage them, along with DNS, DNSSEC, SSL, email forwarding, the marketplace, static hosting, and webhooks, through the official Porkbun API.

The official Porkbun MCP (Model Context Protocol) server exposes the Porkbun v3 API as native tools for AI agents. From your assistant, you can register, renew, and transfer domains; manage DNS and DNSSEC records; retrieve SSL bundles; configure nameservers, glue records, URL forwarding, and domain contacts; provision and deploy Secure Static Hosting; and subscribe to signed webhooks.

The server is built for autonomous use: write tools attach an Idempotency-Key, so a retried request never charges you twice, and per-key domain and IP allowlists let you limit each API key to exactly what an agent should touch. The documentation-search and mock tools need no credentials, and you can mint a free, isolated **sandbox** key to rehearse the full domain lifecycle without spending money or touching a real registry.
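
To show how these two safeguards can work together, here is a toy in-memory model of the general pattern, not Porkbun's implementation. The `ToyRegistrar` class, its fields, the exact-match allowlist rule, and the use of a UUID as the key are all assumptions made for illustration.

```python
import uuid


class ToyRegistrar:
    """Hypothetical stand-in for an API that honors idempotency keys."""

    def __init__(self, allowed_domains, allowed_ips):
        self.allowed_domains = set(allowed_domains)
        self.allowed_ips = set(allowed_ips)
        self.charges = []  # one entry per billed operation
        self._results = {}  # idempotency key -> stored result

    def register(self, domain, ip, idempotency_key):
        # Assumption: allowlists are exact matches, checked before anything else.
        if domain not in self.allowed_domains or ip not in self.allowed_ips:
            raise PermissionError("request is outside this key's allowlist")
        # A repeated key replays the stored result instead of billing again.
        if idempotency_key in self._results:
            return self._results[idempotency_key]
        self.charges.append(domain)
        result = {"domain": domain, "status": "registered"}
        self._results[idempotency_key] = result
        return result


registrar = ToyRegistrar({"example.com"}, {"203.0.113.7"})
key = str(uuid.uuid4())  # generated once per operation, reused on every retry
first = registrar.register("example.com", "203.0.113.7", key)
retry = registrar.register("example.com", "203.0.113.7", key)
print(len(registrar.charges))  # 1
```

In this model the protection depends on reusing the same key: a retry sent with a fresh key would count as a new operation.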

Tools

  • ping
  • check_domain
  • get_registration_requirements
  • get_pricing
  • list_marketplace
  • list_domains
  • get_domain
  • get_balance
  • get_api_settings
  • get_nameservers
  • list_dns_records
  • list_dnssec_records
  • list_url_forwards
  • list_glue_records
  • list_transfers
  • get_transfer_status
  • get_ssl_bundle
  • get_contacts
  • register_domain
  • renew_domain
  • transfer_domain
  • update_auto_renew
  • update_nameservers
  • update_contacts
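
An MCP client invokes a tool by name with a JSON-RPC 2.0 `tools/call` request. This sketch builds that message and asks for confirmation before anything that might change state. The read-only split is inferred from the tool names above, `build_call` and the `confirmed` flag are hypothetical, and the arguments are placeholders; each tool's real input schema comes from the server.

```python
import json

# Assumption: these name prefixes mark read-only tools (inferred from the names).
READ_ONLY_PREFIXES = ("ping", "check_", "get_", "list_")


def build_call(request_id, name, arguments, confirmed=False):
    # Hypothetical guard: any tool not recognized as read-only needs approval.
    if not name.startswith(READ_ONLY_PREFIXES) and not confirmed:
        raise PermissionError(f"{name} may change state; confirm it first")
    return json.dumps({
        "jsonrpc": "2.0",
        "id": request_id,
        "method": "tools/call",
        "params": {"name": name, "arguments": arguments},
    })


# Replace the placeholders with the fields from each tool's input schema.
check = build_call(1, "check_domain", {"<argument>": "<value>"})
register = build_call(2, "register_domain", {"<argument>": "<value>"}, confirmed=True)
print(check)
```

Listing the read-only prefixes, rather than the write ones, means any tool with an unrecognized prefix requires confirmation by default.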

Only use plugins from developers you trust. Anthropic does not control which tools developers make available and cannot verify that they will work as intended or that they won’t change.
