Port IO

Search your context lake and safely run actions

Connect Port's context lake and software catalog directly to Claude. Query services, dependencies, and ownership using natural language. Analyze scorecards and service health. Execute governed self-service actions and workflows with built-in guardrails.

Tools

  • list_blueprints
  • list_entities
  • list_scorecards
  • list_actions
  • run_action
  • search_port_knowledge_sources
  • load_skill
  • upsert_blueprint
  • upsert_entity
  • upsert_scorecard
  • upsert_action
  • list_integrations

Only use plugins from developers you trust. Anthropic does not control which tools developers make available and cannot verify that those tools will work as intended or that they won’t change.

Other plugins

Atlassian

Auto-connect

Search, read, and update Jira, Confluence, Bitbucket, Loom, and other Atlassian apps with your existing Atlassian permissions.

By Atlassian

Supabase

Auto-connect

Manage databases, authentication, and storage

By Supabase

Vercel

Auto-connect

Analyze, debug, and manage projects and deployments

By Vercel

Linear

Auto-connect

Manage issues, projects, and team workflows in Linear

By Linear (Linear Orbit, Inc.)

Context7

Up-to-date docs for LLMs and AI code editors

By Context7

Cloudflare

Build websites and applications, and manage your Cloudflare account

By Cloudflare
