PostHog

Access PostHog analytics, feature flags, experiments, error tracking, and insights directly from your AI coding tool. Optionally capture Claude Code sessions to PostHog LLM Analytics.

  • Installs: 13,453

Connect Claude Code directly to your PostHog analytics platform. This plugin gives you natural-language access to 27+ PostHog tools for querying insights, managing feature flags, running A/B experiments, tracking errors, and analyzing LLM costs. Ask "What are my top errors this week?" or say "Create a feature flag for 50% of users", and Claude handles the API calls for you.

The plugin includes 12 slash commands for streamlined workflows, among them:

  • /posthog:flags for feature flag management
  • /posthog:insights for analytics queries
  • /posthog:experiments for A/B testing
  • /posthog:errors for debugging
  • /posthog:dashboards for dashboard administration
  • /posthog:surveys for user surveys
  • /posthog:llm-analytics for AI usage tracking

How to use: Install the plugin by running "claude plugin install posthog", then run the /mcp command in Claude Code to authenticate via OAuth. Try prompts like "Show me my feature flags", "Create an experiment to test the new checkout flow", "What errors happened in the last 24 hours?", or "Query page views by country".

EU Cloud users can append ?region=eu to the MCP URL. Self-hosted instances are supported via the POSTHOG_BASE_URL environment variable.
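The setup steps above can be sketched as a small script. The install command, the ?region=eu parameter, and the POSTHOG_BASE_URL name come from this page. The helper names and both example.com URLs are hypothetical placeholders.

```shell
# Hypothetical wrapper around the install command; defined here but not called.
# After installing, run /mcp inside Claude Code to complete the OAuth step.
install_posthog_plugin() {
  claude plugin install posthog
}

# Hypothetical helper for EU Cloud: add region=eu to an MCP URL,
# using "&" instead of "?" when the URL already has a query string.
with_eu_region() {
  case "$1" in
    *\?*) printf '%s&region=eu\n' "$1" ;;
    *)    printf '%s?region=eu\n' "$1" ;;
  esac
}

# Self-hosted only: point at your own instance (placeholder URL).
export POSTHOG_BASE_URL="https://posthog.example.com"

# EU Cloud only: print the adjusted URL for a placeholder MCP address.
with_eu_region "https://mcp.example.com/mcp"
# prints https://mcp.example.com/mcp?region=eu
```

The two settings cover different deployments, so you would likely need at most one of them.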

Other plugins

Frontend Design

Frontend design skill for UI/UX implementation

Superpowers

Core skills library for Claude Code: TDD, debugging, collaboration patterns, and proven techniques

Code Review

Automated code review for pull requests using multiple specialized agents with confidence-based scoring

Context7

Upstash Context7 MCP server for up-to-date documentation lookup. Connects to Context7's hosted remote MCP server (https://mcp.context7.com/mcp) to pull version-specific documentation and code examples directly from source repositories into your LLM context. No local Node.js or npx is required. Authenticate with Context7 when prompted.

Code Simplifier

Agent that simplifies and refines code for clarity, consistency, and maintainability while preserving functionality

Playwright

Browser automation and end-to-end testing MCP server by Microsoft. Enables Claude to interact with web pages, take screenshots, fill forms, click elements, and perform automated browser testing workflows.