PostHog

Query, analyze, and manage your PostHog insights

Connect to PostHog and work with your product data through natural conversation. Query analytics in natural language or in HogQL (PostHog's SQL dialect), build and manage dashboards and insights, control feature flags, run and monitor experiments, create and analyze surveys, track errors, explore logs, and monitor LLM costs. Results include inline charts, so you can visualize trends without leaving the conversation. You can also browse event and property definitions to understand your data model, search across all PostHog entities, and look up the PostHog docs when you need context.
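
To give a sense of what a HogQL query looks like, here is a minimal sketch that builds one for a question such as "How many pageviews did we get each day last week?" It assumes PostHog's events table with its event and timestamp columns and the $pageview event name. The helper daily_event_counts is hypothetical and is not part of the plugin, and the query the plugin generates for the same question may differ.

```python
def daily_event_counts(event: str, days: int) -> str:
    """Hypothetical helper: HogQL counting one event per day over a trailing window."""
    if days < 1:
        raise ValueError("days must be at least 1")
    # Escape backslashes first, then single quotes, so the name stays one string literal.
    escaped = event.replace("\\", "\\\\").replace("'", "\\'")
    # Assumption: an events table with event and timestamp columns.
    return (
        "SELECT toDate(timestamp) AS day, count() AS total\n"
        "FROM events\n"
        f"WHERE event = '{escaped}'\n"
        f"  AND timestamp >= now() - INTERVAL {days} DAY\n"
        "GROUP BY day\n"
        "ORDER BY day"
    )


print(daily_event_counts("$pageview", 7))
```

One row per day, ordered by date, is the kind of result that plots naturally as a trend chart.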

Tools

  • query-run
  • query-generate-hogql-from-question
  • insight-create-from-query
  • insight-get
  • insights-get-all
  • insight-update
  • insight-delete
  • insight-query
  • dashboard-create
  • dashboard-get
  • dashboards-get-all
  • dashboard-update
  • dashboard-delete
  • dashboard-reorder-tiles
  • add-insight-to-dashboard
  • create-feature-flag
  • feature-flag-get-definition
  • feature-flag-get-all
  • update-feature-flag
  • delete-feature-flag
  • experiment-create
  • experiment-get
  • experiment-get-all
  • experiment-results-get

Only use plugins from developers you trust. Anthropic does not control which tools developers make available and cannot verify that they will work as intended or that they won’t change.

Other plugins

Supabase

Auto-connect

Manage databases, authentication, and storage

By Supabase

Vercel

Auto-connect

Analyze, debug, and manage projects and deployments

By Vercel

Datadog

Auto-connect

Debug and resolve issues using Datadog telemetry

By Datadog

Sentry

Search, query, and debug errors intelligently

By Sentry.io

Hostinger Connector

Manage your Hostinger services via Claude: deploy websites, launch eCommerce stores, configure domains and DNS, control virtual private servers (VPS), run email marketing campaigns, and manage your subscriptions.

By Hostinger

Resend

Email for developers. The best way to reach humans instead of spam folders. Deliver transactional and marketing emails at scale.

By Resend
