Postiz

Social media automation CLI: schedule posts, manage integrations, upload media, track analytics (28+ platforms)

  • Made by Nevo David
  • Installs: 3,412

Postiz is a social media automation plugin for Claude Code. It lets you schedule posts, manage integrations, upload media, and track analytics across 28+ platforms, including X, LinkedIn, Reddit, YouTube, TikTok, Instagram, and Facebook. Its CLI commands cover discovering connected accounts, creating multi-platform campaigns, and monitoring post performance.

Key features include:

  • Multi-platform posting with a single command
  • Threaded posts with follow-up comments and per-comment media
  • Scheduled publishing with precise timestamps
  • Platform-specific settings discovery (e.g. Reddit flairs, YouTube playlists)
  • Media uploads (images, videos, audio, documents)
  • Analytics tracking for both platform-level and individual post engagement
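
Scheduled publishing depends on turning a loose request such as "tomorrow at 9am" into one unambiguous instant. Here is a minimal sketch of that conversion, which outputs a UTC ISO 8601 string (this listing does not say which format Postiz expects). The helper name tomorrow_at and the sample date are hypothetical.

```python
from datetime import datetime, time, timedelta, timezone


def tomorrow_at(now: datetime, hour: int) -> str:
    """Hypothetical helper: tomorrow at `hour` local time, as a UTC timestamp."""
    if now.tzinfo is None:
        # A naive datetime has no offset, so "9am" would be ambiguous.
        raise ValueError("now must be timezone-aware")
    # Build the wall-clock time in the caller's own time zone.
    local = datetime.combine(
        now.date() + timedelta(days=1), time(hour), tzinfo=now.tzinfo
    )
    # Format as UTC ISO 8601 with a trailing "Z".
    return local.astimezone(timezone.utc).strftime("%Y-%m-%dT%H:%M:%SZ")


# Sample input: 4:30pm at a fixed UTC-5 offset.
sample_now = datetime(2025, 3, 3, 16, 30, tzinfo=timezone(timedelta(hours=-5)))
print(tomorrow_at(sample_now, 9))  # 2025-03-04T14:00:00Z
```

A fixed offset ignores daylight saving changes, so a named zone from the zoneinfo module is likely the safer input for real schedules.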

How to use: Set your POSTIZ_API_KEY environment variable, then try prompts like:

  • "List all my connected social media integrations"
  • "Schedule a post to LinkedIn and X for tomorrow at 9am announcing our new feature"
  • "Upload this image and create a post with it on Instagram"
  • "Show me analytics for my recent posts"
  • "Create a multi-platform campaign with a main post and follow-up comments"
  • "What Reddit flairs are available for my connected subreddit?"
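
Before trying these prompts, it can help to confirm that the key is visible in your environment. This is a small sketch of such a check, not part of the plugin: only the variable name POSTIZ_API_KEY comes from the setup step, and the helper require_api_key is hypothetical. It tests that the variable is present, not that Postiz accepts the key.

```python
import os
from collections.abc import Mapping


def require_api_key(env: Mapping[str, str] = os.environ) -> str:
    """Hypothetical helper: return the key, or raise if it is missing or blank."""
    key = env.get("POSTIZ_API_KEY", "").strip()
    if not key:
        raise RuntimeError("POSTIZ_API_KEY is not set")
    return key


try:
    require_api_key()
    # Report presence only, so the secret never lands in terminal logs.
    print("POSTIZ_API_KEY is set")
except RuntimeError as err:
    print(err)
```

A process inherits its environment when it starts, so export the variable in your shell before launching Claude Code from it.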

The plugin supports both simple single-post workflows and advanced JSON-based campaigns. Campaigns add custom delays, draft mode, URL shortening, tags, and batch operations, which makes the plugin well suited to automating social media management at scale.
