Postman

Full API lifecycle management for Claude Code. Sync collections, generate client code, discover APIs, run tests, create mocks, publish docs, and audit security. Powered by the Postman MCP Server.

  • Installs: 20,482

Other plugins

Frontend Design

Frontend design skill for UI/UX implementation

Superpowers

Core skills library for Claude Code: TDD, debugging, collaboration patterns, and proven techniques

Code Review

Automated code review for pull requests using multiple specialized agents with confidence-based scoring

Context7

Upstash Context7 MCP server for up-to-date documentation lookup. Connects to Context7's hosted remote MCP server (https://mcp.context7.com/mcp) to pull version-specific documentation and code examples directly from source repositories into your LLM context. No local Node.js or npx is required. Authenticate with Context7 when prompted.
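
To illustrate why a hosted server needs no local runtime, here is a minimal sketch of what a client-side entry for it might look like. Only the URL comes from the description above. The helper name remote_mcp_config and the server key "context7" are hypothetical, the "mcpServers", "type", and "url" fields are an assumed config layout, and the plugin's own configuration may differ.

```python
import json


def remote_mcp_config(name: str, url: str) -> dict:
    """Hypothetical helper: describe one MCP server reached over HTTP."""
    # Assumption: the client reads a "mcpServers" map whose remote entries
    # carry a transport "type" and a "url".
    # There is no command to launch, so nothing runs locally via Node.js or npx.
    return {"mcpServers": {name: {"type": "http", "url": url}}}


# "context7" is a hypothetical key; the URL is the hosted endpoint.
config = remote_mcp_config("context7", "https://mcp.context7.com/mcp")

# Print the entry as JSON, the format assumed for the client's config file.
print(json.dumps(config, indent=2))
```

The sketch stores no credentials, since authentication happens when Context7 prompts for it.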

Code Simplifier

Agent that simplifies and refines code for clarity, consistency, and maintainability while preserving functionality

Playwright

Browser automation and end-to-end testing MCP server by Microsoft. Lets Claude interact with web pages, take screenshots, fill forms, click elements, and run automated browser testing workflows.