Postman

Give API context to your coding agents

With Postman's Model Context Protocol (MCP) server, you can prompt an AI agent to automate work across your Postman collections, environments, workspaces, and more.

Tools

  • createCollection
  • updateCollection
  • deleteCollection
  • getCollection
  • getAllCollections
  • createFolder
  • updateFolder
  • deleteFolder
  • getFolder
  • createRequest
  • updateRequest
  • deleteRequest
  • getRequest
  • createResponse
  • updateResponse
  • deleteResponse
  • getResponse
  • createEnvironment
  • updateEnvironment
  • deleteEnvironment
  • getEnvironment
  • getAllEnvironments
  • createWorkspace
  • updateWorkspace
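
To show how an agent reaches these tools, here is a minimal sketch of the message an MCP client sends to invoke one. MCP uses JSON-RPC 2.0, and a tool is invoked with the "tools/call" method. The tool name getCollection comes from the list; build_tool_call is the example's own helper, and the argument name and value are placeholders.

```python
import itertools
import json

# Each JSON-RPC request needs its own id so the response can be matched to it.
_request_ids = itertools.count(1)


def build_tool_call(name: str, arguments: dict) -> dict:
    """Hypothetical helper: build an MCP "tools/call" request (does not send it)."""
    return {
        "jsonrpc": "2.0",
        "id": next(_request_ids),
        "method": "tools/call",
        "params": {"name": name, "arguments": arguments},
    }


# Replace the placeholders with the arguments from the tool's input schema.
request = build_tool_call("getCollection", {"<argument-name>": "<value>"})
print(json.dumps(request, indent=2))
```

In practice the client sends these messages for you. The real argument names come from the input schema that the server returns for each tool in response to "tools/list".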

Only use plugins from developers you trust. Anthropic does not control which tools developers make available and cannot verify that those tools will work as intended or that they won’t change.

Other plugins

Atlassian

Auto-connect

Search, read, and update Jira, Confluence, Bitbucket, Loom, and other Atlassian apps with your existing Atlassian permissions.

By Atlassian

Superpowers

Core skills library for Claude Code: test-driven development (TDD), debugging, collaboration patterns, and proven techniques

Skills and hooks · obra/superpowers

Supabase

Auto-connect

Manage databases, authentication, and storage

By Supabase

Vercel

Auto-connect

Analyze, debug, and manage projects and deployments

By Vercel

Linear

Auto-connect

Manage issues, projects, and team workflows in Linear

By Linear (Linear Orbit, Inc.)

Context7

Up-to-date docs for LLMs and AI code editors

By Context7
