Postman

Work with Postman from your agent: bootstrap a repo's Postman setup, mock an API before it's implemented, run collection and governance checks in CI, monitor a live endpoint, deploy and debug Postman Flows, and publish generated API documentation.
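
To make the idea of a governance check in CI concrete, here is a minimal sketch that scans an OpenAPI document for gaps and derives a pass/fail exit code. It is plain Python, not the plugin's or Postman's own checker: the three rules, the `find_violations` helper, and the sample `/orders` spec are all hypothetical.

```python
# Assumption: the rules, helper name, and sample spec below are hypothetical,
# not Postman's governance rules.

# Keys of an OpenAPI path item that describe operations.
HTTP_METHODS = {"get", "put", "post", "delete", "options", "head", "patch", "trace"}


def find_violations(spec: dict) -> list:
    """Return one message per rule that an operation in the spec breaks."""
    violations = []
    for path, path_item in spec.get("paths", {}).items():
        for method, operation in path_item.items():
            if method not in HTTP_METHODS:
                continue  # Skip non-operation keys such as "parameters".
            label = f"{method.upper()} {path}"
            if not operation.get("operationId"):
                violations.append(f"{label}: missing operationId")
            if not (operation.get("summary") or operation.get("description")):
                violations.append(f"{label}: missing summary or description")
            # Accept any 4xx/5xx entry or a "default" response as error coverage.
            codes = [str(code) for code in operation.get("responses", {})]
            if not any(c.startswith(("4", "5")) or c == "default" for c in codes):
                violations.append(f"{label}: no error response documented")
    return violations


# Hypothetical spec fragment: GET is complete, POST has two gaps.
sample_spec = {
    "paths": {
        "/orders": {
            "get": {
                "operationId": "listOrders",
                "summary": "List orders",
                "responses": {"200": {}, "400": {}},
            },
            "post": {"summary": "Create an order", "responses": {"201": {}}},
        }
    }
}

violations = find_violations(sample_spec)
for message in violations:
    print(message)

# A non-zero code signals failure to a CI runner.
exit_code = 1 if violations else 0
```

In a pipeline, the spec would be loaded from the repo (for example with `json.load`) and the script would end with `sys.exit(exit_code)` so that any violation fails the job.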

What’s included

  • ai-readiness: Use when assessing or improving how well AI agents can discover, call, and recover from errors with an API. Scores an existing Postman collection or OpenAPI spec and turns measured gaps into contract…
  • api-discovery: Use when finding an API, its owner or its consumers, integrating a public provider, locating existing Postman resources, or before changing or removing an HTTP endpoint or field that other services ma…
  • api-documentation: Use when defining or improving an API contract, generating documentation from a collection or OpenAPI spec, publishing API docs, or sharing a documentation link. Makes auth, inputs, responses, and exa…
  • api-engineer: Use when adding or changing the behavior of an HTTP API your service exposes, such as an endpoint, its request or response shape, status codes, auth or limits, however small the code edit. Settles the…
  • api-mocking: Use when something needs an API that isn't built or reachable yet (a frontend, client or demo), when other teams should build against your API before it ships, or when asked to mock an API or fake a b…
  • api-monitoring: Use when setting up recurring API checks, running or diagnosing a Postman Monitor, changing its schedule, or reaching private APIs through a self-hosted runner. Reuses collection assertions and their…

  • SessionStart: Runs when a session starts
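
The api-mocking and api-monitoring entries share one idea: example responses stand in for an API that isn't built yet, and the same assertions can later run against the live endpoint. A minimal sketch, using Python's standard library in place of a Postman mock server or Monitor; the `/orders/1` route, its payload, and the `MockHandler` and `check_endpoint` names are hypothetical.

```python
import json
import threading
from http.client import HTTPConnection
from http.server import BaseHTTPRequestHandler, HTTPServer

# Assumption: hypothetical example responses, keyed by request path.
EXAMPLES = {"/orders/1": (200, {"id": 1, "status": "shipped"})}


class MockHandler(BaseHTTPRequestHandler):
    """Hypothetical mock: serves a stored example, or 404 if none exists."""

    def do_GET(self):
        status, body = EXAMPLES.get(self.path, (404, {"error": "no example"}))
        payload = json.dumps(body).encode("utf-8")
        self.send_response(status)
        self.send_header("Content-Type", "application/json")
        self.send_header("Content-Length", str(len(payload)))
        self.end_headers()
        self.wfile.write(payload)

    def log_message(self, format, *args):
        pass  # Silence the default per-request logging.


def check_endpoint(host: str, port: int, path: str) -> list:
    """Hypothetical check: return failed assertions (empty means healthy)."""
    conn = HTTPConnection(host, port, timeout=5)
    try:
        conn.request("GET", path)
        response = conn.getresponse()
        body = json.loads(response.read())
    finally:
        conn.close()
    failures = []
    if response.status != 200:
        failures.append(f"expected 200, got {response.status}")
    if "id" not in body:
        failures.append("missing field: id")
    return failures


# Port 0 asks the OS for any free port.
server = HTTPServer(("127.0.0.1", 0), MockHandler)
threading.Thread(target=server.serve_forever, daemon=True).start()
host, port = server.server_address[:2]

known_route = check_endpoint(host, port, "/orders/1")
unknown_route = check_endpoint(host, port, "/orders/2")
print(known_route, unknown_route)

server.shutdown()
server.server_close()
```

Because `check_endpoint` takes the host and port as arguments, the same assertions could be pointed at the real service once it ships and run on a schedule; an HTTPS endpoint would need `HTTPSConnection` instead.
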

Supabase

Auto-connect

Manage databases, authentication, and storage

Atlassian

Auto-connect

Search, read, and update Jira, Confluence, Bitbucket, Loom, and other Atlassian apps with your existing Atlassian permissions

Superpowers

Core skills library for Claude Code: TDD, debugging, collaboration patterns, and proven techniques

Vercel

Auto-connect

Analyze, debug, and manage projects and deployments

Linear

Auto-connect

Manage issues, projects, and team workflows in Linear

Cloudflare

Build websites and applications, and manage your Cloudflare account
