Power BI Skills - Automations.app

Agent Skills for Power BI semantic models, DAX, Power Query, refresh, security, report design, performance, governance, and marketing analytics.

What’s included

  • power-bi-dax-measures: Draft and debug Power BI DAX measures, filter context, ratios, and subtotal behavior.
  • power-bi-incremental-refresh: Plan incremental refresh policies, RangeStart and RangeEnd filters, and partition validation for Power BI.
  • power-bi-metric-reconciliation: Reconcile Power BI cost, conversion, revenue, and ROI reports with source exports and a metric contract.
  • power-bi-performance-diagnostics: Diagnose Power BI report slowness with Performance Analyzer and distinguish visual, DAX, model, and source bottlenecks.
  • power-bi-power-query: Review Power Query M transformations, data types, joins, query folding, and data quality for Power BI.
  • power-bi-refresh-triage: Diagnose Power BI semantic-model refresh failures, stale reports, gateway issues, and source changes.
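
To illustrate the kind of check that partition validation for power-bi-incremental-refresh might involve, here is a minimal sketch in Python. It is not the skill's own code. It assumes each partition uses a half-open filter (RangeStart inclusive, RangeEnd exclusive) and reports rows that fall into no partition or into more than one. The function names, monthly partitions, and sample dates are hypothetical.

```python
from datetime import datetime


def in_partition(ts, range_start, range_end):
    """Hypothetical helper. Assumed filter: RangeStart <= ts < RangeEnd."""
    return range_start <= ts < range_end


def validate_partitions(timestamps, partitions):
    """Hypothetical helper. Return (missing, duplicated) timestamps.

    missing: matched by no partition, so the row would not be loaded.
    duplicated: matched by several partitions, so it would load repeatedly.
    """
    missing, duplicated = [], []
    for ts in timestamps:
        # Count how many partitions accept this timestamp.
        hits = sum(in_partition(ts, start, end) for start, end in partitions)
        if hits == 0:
            missing.append(ts)
        elif hits > 1:
            duplicated.append(ts)
    return missing, duplicated


# Hypothetical adjacent monthly partitions as (RangeStart, RangeEnd) pairs.
partitions = [
    (datetime(2024, 1, 1), datetime(2024, 2, 1)),
    (datetime(2024, 2, 1), datetime(2024, 3, 1)),
]

# Hypothetical source rows; the last two sit exactly on a boundary.
order_dates = [datetime(2024, 1, 15), datetime(2024, 2, 1), datetime(2024, 3, 1)]

missing, duplicated = validate_partitions(order_dates, partitions)
print(missing)     # [datetime.datetime(2024, 3, 1, 0, 0)]
print(duplicated)  # []
```

Because only one end of the range is inclusive, the February 1 row lands in exactly one partition. With an inclusive comparison on both ends, it would match both and be counted twice.
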