PowerPoint (By Anthropic)

Control Microsoft PowerPoint with AppleScript automation

This extension lets Claude create presentations, manage slides, and edit slide content in Microsoft PowerPoint on macOS.

It controls PowerPoint through macOS AppleScript automation and requires your explicit permission, granted through macOS security prompts, before it can access the app. It is not affiliated with or endorsed by Microsoft Corporation.
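
As a rough illustration of this kind of automation, the minimal sketch here builds an AppleScript snippet and runs it with the macOS osascript command. It is not the extension's own code. The Python helper names are hypothetical, and the PowerPoint scripting terms (make new presentation, slide layout title only, text range of text frame) are assumptions worth checking against PowerPoint's dictionary in Script Editor.

```python
import subprocess
import sys


def quote(text: str) -> str:
    """Return text as an AppleScript string literal (hypothetical helper)."""
    # Escape backslashes first so the ones added for quotes are not doubled.
    escaped = text.replace("\\", "\\\\").replace('"', '\\"')
    return f'"{escaped}"'


def title_slide_script(title: str) -> str:
    """Build a script that creates a deck with one titled slide (hypothetical helper)."""
    # Assumption: these terms match PowerPoint's scripting dictionary,
    # and shape 1 on a title-only layout is the title placeholder.
    return "\n".join([
        'tell application "Microsoft PowerPoint"',
        "    activate",
        "    set deck to make new presentation",
        "    set firstSlide to make new slide at end of deck"
        " with properties {layout:slide layout title only}",
        "    set content of text range of text frame of shape 1"
        f" of firstSlide to {quote(title)}",
        "end tell",
    ])


def run_applescript(script: str) -> str:
    """Run a script with osascript and return its output (hypothetical helper)."""
    result = subprocess.run(
        ["osascript", "-e", script], capture_output=True, text=True
    )
    if result.returncode != 0:
        # Error -1743 means macOS has not authorized sending Apple events to the app.
        if "-1743" in result.stderr:
            raise PermissionError("Automation access to PowerPoint was not granted")
        raise RuntimeError(result.stderr.strip())
    return result.stdout.strip()


# osascript exists only on macOS, so skip execution on other platforms.
if __name__ == "__main__" and sys.platform == "darwin":
    run_applescript(title_slide_script("Quarterly review"))
```

On a first run, macOS would typically show a prompt asking whether the calling app may control PowerPoint; if access is refused, the sketch reports it as a PermissionError rather than a generic failure.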

Tools

  • create_presentation
  • open_presentation
  • add_slide
  • get_slide_content
  • set_slide_title
  • add_text_to_slide
  • insert_image
  • delete_slide
  • save_presentation
  • close_presentation
  • export_pdf
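
One plausible way these tools could chain together for a request such as "build a deck and export it as a PDF" is sketched here as an ordered plan of calls. The tool names come from the list; the plan_deck helper and the slide titles are the example's own.

```python
def plan_deck(titles):
    """Return tool names in call order (hypothetical helper)."""
    calls = ["create_presentation"]
    for _ in titles:
        calls.append("add_slide")
        calls.append("set_slide_title")
    # Save and export while the deck is still open, then close it.
    calls.append("save_presentation")
    calls.append("export_pdf")
    calls.append("close_presentation")
    return calls


# Hypothetical titles, used only to print the plan.
for tool in plan_deck(["Agenda", "Results"]):
    print(tool)
```

Editing an existing file would presumably start with open_presentation instead, followed by get_slide_content to inspect slides before changing them.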

Only use plugins from developers you trust. Anthropic does not control which tools developers make available and cannot verify that they will work as intended or that they won’t change.

Other plugins

  • Google Drive (By Google): Search, read, and upload files instantly
  • Gmail (By Google): Draft replies, summarize threads, and search your inbox
  • Google Calendar (By Google): Manage your schedule and coordinate meetings effortlessly
  • Microsoft 365 (By Anthropic): Access SharePoint, OneDrive, Outlook, and Teams directly in Claude
  • Canva (By Canva, auto-connect): Search, create, autofill, and export Canva designs
  • Slack (By Slack, auto-connect): Send messages, create canvases, and fetch Slack data