PPC & Paid Media Skills - Automations.app

12 PPC and paid media agent skills for paid search, paid social, media buying, budget forecasting, campaign QA, creative testing, conversion measurement, attribution, and cross-channel optimization.

  • Developer tier: Verified (verified plugins come from developers whose identity Anthropic has verified)
  • Made by: Automations.app
  • Categories: Marketing, APIs

What’s included

  • ppc-ab-test-design: Design paid-media A/B tests, holdouts, and lift analyses with guardrails and predeclared decisions.
  • ppc-ad-creative-brief: Draft a differentiated ad creative matrix for paid search or social with verifiable claims and a testable message.
  • ppc-agency-handoff: Prepare an agency or in-house PPC handoff with permission, ownership, quality controls, and decision history.
  • ppc-audience-segmentation: Plan compliant prospecting, retargeting, exclusions, and audience tests without uploading lists.
  • ppc-budget-forecast: Build low/base/high media forecasts, budget allocations, and pacing plans without changing spend.
  • ppc-channel-strategy: Plan PPC and paid media across paid search, paid social, and retargeting when selecting channels, funnel roles, or first tests.
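
To make the low/base/high forecasts and the holdout lift analyses with predeclared decisions more concrete, here is a minimal sketch of the kind of arithmetic involved. It is not the plugin's own logic. The function names, the fixed CPC and conversion rate per scenario, the one-sided pooled two-proportion z-test, the thresholds, and all numbers are illustrative assumptions.

```python
from dataclasses import dataclass
from math import sqrt
from statistics import NormalDist


@dataclass(frozen=True)
class Scenario:
    """Hypothetical forecast inputs; assumes CPC and CVR stay constant as spend grows."""
    cpc: float  # cost per click
    cvr: float  # conversions per click


def forecast(budget: float, scenarios: dict) -> dict:
    """Hypothetical helper: clicks, conversions, and CPA for each scenario."""
    results = {}
    for name, s in scenarios.items():
        clicks = budget / s.cpc
        conversions = clicks * s.cvr
        results[name] = {
            "clicks": clicks,
            "conversions": conversions,
            "cpa": budget / conversions,
        }
    return results


def holdout_decision(conv_t: int, n_t: int, conv_c: int, n_c: int,
                     alpha: float = 0.05, min_lift: float = 0.10):
    """Hypothetical helper: relative lift of treated vs. holdout, plus a decision.

    alpha and min_lift are assumed thresholds, fixed before the test starts.
    """
    p_t, p_c = conv_t / n_t, conv_c / n_c
    lift = (p_t - p_c) / p_c

    # Assumed technique: one-sided pooled two-proportion z-test.
    pooled = (conv_t + conv_c) / (n_t + n_c)
    se = sqrt(pooled * (1 - pooled) * (1 / n_t + 1 / n_c))
    p_value = 1 - NormalDist().cdf((p_t - p_c) / se)

    # Scale only if the lift is both statistically significant and large enough.
    decision = "scale" if p_value < alpha and lift >= min_lift else "hold"
    return lift, p_value, decision


# Made-up example inputs, not real campaign data.
scenarios = {
    "low": Scenario(cpc=2.50, cvr=0.020),
    "base": Scenario(cpc=2.00, cvr=0.025),
    "high": Scenario(cpc=1.60, cvr=0.040),
}
for name, r in forecast(10_000, scenarios).items():
    print(f"{name}: {r['clicks']:.0f} clicks, "
          f"{r['conversions']:.0f} conversions, CPA {r['cpa']:.2f}")
# low: 4000 clicks, 80 conversions, CPA 125.00
# base: 5000 clicks, 125 conversions, CPA 80.00
# high: 6250 clicks, 250 conversions, CPA 40.00

lift, p_value, decision = holdout_decision(260, 10_000, 200, 10_000)
print(f"lift {lift:.0%}, decision: {decision}")  # lift 30%, decision: scale
```

Fixing alpha and min_lift before any results arrive is what makes the decision predeclared: the rule cannot be adjusted afterward to fit the outcome.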

Other plugins

Metricool Social Media Management

Schedule posts, and analyze and manage social media with AI.

Windsor.ai

Report on 350+ sources, including Instagram, Meta Ads, Google Ads, Google Analytics, Google Search Console, Google Business Profile, YouTube, TikTok, and LinkedIn, and manage ads and posts.

Small Business

Pre-built workflows to help you run and grow your small business. Supports most of the tools you already use. You approve every step that touches money or customers. Install it, then ask Claude to help you get onboarded.

Windsor.ai for Social Media

Analyze and post organic social content across Instagram, Facebook, TikTok, YouTube, LinkedIn, Threads, and Google Business Profile. Reply to comments and reviews, and update videos and listings.

Windsor.ai Ads and Marketing Data

Analyze Instagram, Meta Ads (Facebook Ads), Google Ads, Google Analytics 4, YouTube, Search Console, TikTok, Google Business Profile, and Facebook Pages in Claude, Cowork, and Claude Code through Windsor.ai. It also covers LinkedIn, Shopify, Google Merchant Center, Amazon, Threads, Microsoft Ads, GoHighLevel, HubSpot, Salesforce, Stripe, and the rest of Windsor.ai's 350+ sources, and can make changes on many of them. Report on campaigns, keywords, search terms, quality score, impression share, ROAS and

Adspirer

Cross-platform ad management for Google Ads, Meta Ads, TikTok Ads, and LinkedIn Ads. 91 tools for keyword research, campaign creation, performance analysis, and budget optimization.
