PR Review Toolkit

Comprehensive PR review agents specializing in comments, tests, error handling, type design, code quality, and code simplification

  • Installs: 114,856

PR Review Toolkit is a suite of six specialized agents for thorough pull request reviews. Each agent focuses on one aspect of code quality: comment accuracy, test coverage, error handling, type design, compliance with project guidelines, or opportunities for simplification.

The toolkit includes:

  • Comment Analyzer: verifies documentation accuracy against the actual code
  • PR Test Analyzer: identifies gaps in test coverage and prioritizes missing tests by impact
  • Silent Failure Hunter: detects hidden error handling issues and inadequate logging
  • Type Design Analyzer: evaluates type invariants and encapsulation quality
  • Code Reviewer: validates compliance with project guidelines
  • Code Simplifier: suggests clarity improvements while preserving functionality
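A minimal sketch of the kind of code Silent Failure Hunter and Type Design Analyzer are described as looking for, each paired with one possible fix. All function, class, and setting names here are hypothetical, and the example is an illustration rather than actual output from the agents.

```python
import json
import logging
from dataclasses import dataclass

logger = logging.getLogger(__name__)


# Hypothetical silent failure: any error is swallowed and replaced by a
# default, so a typo in the settings goes unnoticed and unlogged.
def parse_retries_silent(raw: str) -> int:
    try:
        return int(json.loads(raw)["retries"])
    except Exception:
        return 3


# One possible fix: catch only the expected errors, log them, and raise.
# json.JSONDecodeError is a subclass of ValueError, so it is covered too.
def parse_retries(raw: str) -> int:
    try:
        return int(json.loads(raw)["retries"])
    except (ValueError, KeyError, TypeError) as exc:
        logger.error("invalid retry settings %r: %r", raw, exc)
        raise ValueError("invalid retry settings") from exc


# Hypothetical weak type: nothing prevents end from being less than start.
@dataclass
class LooseLineRange:
    start: int
    end: int


# One possible fix: check the invariant at construction and freeze the
# fields so ordinary assignment cannot break it afterward.
@dataclass(frozen=True)
class LineRange:
    start: int
    end: int

    def __post_init__(self) -> None:
        if self.start < 1 or self.end < self.start:
            raise ValueError("expected 1 <= start <= end")


print(parse_retries_silent('{"retires": 5}'))  # prints 3: the typo is hidden
print(parse_retries('{"retries": 5}'))  # prints 5
```

In both pairs, the fix moves the failure to the point where the bad value first appears, which makes it easier to trace.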

How to use: The agents activate based on your requests. Try prompts like:

  • "Check if the tests cover all edge cases" to trigger the test analyzer
  • "Review the error handling in this module" for silent failure detection
  • "Are my code comments accurate?" for documentation review
  • "Review my code before I create this PR" for a comprehensive quality check across all dimensions
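To show the sort of gap that "Check if the tests cover all edge cases" is meant to surface, here is a small sketch: a hypothetical page_count function, a happy-path test, and edge-case tests a reviewer might ask for. The function, the test names, and the choice of cases are assumptions for illustration, not actual output from the test analyzer.

```python
import unittest


# Hypothetical function under review.
def page_count(total_items: int, page_size: int) -> int:
    """Return how many pages are needed to hold total_items."""
    if page_size <= 0:
        raise ValueError("page_size must be positive")
    if total_items < 0:
        raise ValueError("total_items must not be negative")
    # Ceiling division, so a partial last page still counts as a page.
    return (total_items + page_size - 1) // page_size


class ExistingTests(unittest.TestCase):
    # Happy path only: this would also pass if the code used plain floor division.
    def test_exact_multiple(self):
        self.assertEqual(page_count(20, 10), 2)


class SuggestedEdgeCaseTests(unittest.TestCase):
    # Catches a rounding bug that the exact-multiple test cannot see.
    def test_partial_last_page(self):
        self.assertEqual(page_count(21, 10), 3)

    def test_no_items(self):
        self.assertEqual(page_count(0, 10), 0)

    # Exercises both validation branches.
    def test_invalid_arguments(self):
        with self.assertRaises(ValueError):
            page_count(5, 0)
        with self.assertRaises(ValueError):
            page_count(-1, 10)
```

Saved as test_pages.py (a hypothetical filename), the file runs with python -m unittest test_pages.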

Other plugins

Frontend Design

Frontend design skill for UI/UX implementation

Superpowers

Core skills library for Claude Code: TDD, debugging, collaboration patterns, and proven techniques

Code Review

Automated code review for pull requests using multiple specialized agents with confidence-based scoring

Context7

Upstash Context7 MCP server for up-to-date documentation lookup. Connects to Context7's hosted remote MCP server (https://mcp.context7.com/mcp) to pull version-specific documentation and code examples directly from source repositories into your LLM context. No local Node.js or npx is required. Authenticate with Context7 when prompted.
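A minimal sketch of what an entry for a hosted MCP server can look like, built as JSON. Only the URL comes from this listing; the mcpServers layout, the "http" type, and the entry name "context7" are assumptions about the client's configuration format, not the plugin's actual files.

```python
import json

# Assumed layout: key names other than the URL value may differ per client.
config = {
    "mcpServers": {
        "context7": {
            "type": "http",
            "url": "https://mcp.context7.com/mcp",
        }
    }
}

# The entry names a URL and no command to launch, so no local server
# process is started.
config_text = json.dumps(config, indent=2)
print(config_text)
```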

Code Simplifier

Agent that simplifies and refines code for clarity, consistency, and maintainability while preserving functionality

Playwright

Browser automation and end-to-end testing MCP server by Microsoft. Enables Claude to interact with web pages, take screenshots, fill forms, click elements, and perform automated browser testing workflows.