Prefect

Inspect Prefect workflows

Connect Prefect Cloud to inspect workflows; diagnose failed, late, or stuck runs; review workspace and worker health; and search current Prefect documentation and release notes. The hosted tools are read-only.

Tools

  • docs_get_release_notes
  • docs_search_prefect
  • get_automations
  • get_dashboard
  • get_deployments
  • get_flow_run_logs
  • get_flow_runs
  • get_flows
  • get_identity
  • get_object_schema
  • get_task_runs
  • get_work_pools
  • list_authorized_workspaces
  • orientation
  • read_events
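
One way these tools might fit together when diagnosing failed, late, or stuck runs is sketched here: sort each run into a problem type, then pick the read-only tools to consult next. Only the tool names come from the listing. The record fields (id, state, expected_start, last_update), the state strings, the one-hour threshold, the problem-to-tool mapping, the helper functions, and the sample runs are all assumptions for illustration. The sketch calls no tools and does not describe their actual inputs or outputs.

```python
from datetime import datetime, timedelta, timezone

# Assumption: an illustrative mapping from problem type to follow-up tools.
NEXT_TOOLS = {
    "failed": ["get_flow_run_logs", "get_task_runs"],
    "late": ["get_work_pools", "get_deployments"],
    "stuck": ["get_task_runs", "read_events"],
}


def classify_run(run, now, stuck_after=timedelta(hours=1)):
    """Hypothetical helper: return 'failed', 'late', 'stuck', or None."""
    state = run["state"]  # field names and state strings are assumptions
    if state in ("Failed", "Crashed"):
        return "failed"
    # Late: still waiting to start after the expected start time has passed.
    if state in ("Scheduled", "Late") and run["expected_start"] < now:
        return "late"
    # Stuck: in progress, but with no update for longer than the threshold.
    if state in ("Pending", "Running") and now - run["last_update"] > stuck_after:
        return "stuck"
    return None


def plan_diagnosis(runs, now):
    """Hypothetical helper: map each problem run's id to (problem, tools)."""
    plan = {}
    for run in runs:
        problem = classify_run(run, now)
        if problem is not None:
            plan[run["id"]] = (problem, NEXT_TOOLS[problem])
    return plan


# Made-up records standing in for a summary of flow runs.
now = datetime(2025, 1, 1, 12, 0, tzinfo=timezone.utc)
earlier = now - timedelta(hours=2)
runs = [
    {"id": "a", "state": "Failed", "expected_start": earlier, "last_update": earlier},
    {"id": "b", "state": "Scheduled", "expected_start": earlier, "last_update": earlier},
    {"id": "c", "state": "Running", "expected_start": earlier, "last_update": earlier},
    {"id": "d", "state": "Completed", "expected_start": earlier, "last_update": now},
]

plan = plan_diagnosis(runs, now)
for run_id, (problem, tools) in plan.items():
    print(run_id, problem, ", ".join(tools))
```

In this sketch a late run points toward work pools and deployments, on the assumption that a run that never started has little in its logs. A failed run points toward logs and task runs instead. Because the hosted tools are read-only, any fix would be made outside the plugin.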

Only use plugins from developers you trust. Anthropic does not control which tools developers make available and cannot verify that they will work as intended or that they won’t change.

Vercel

Auto-connect

Analyze, debug, and manage projects and deployments

By Vercel

Supabase

Auto-connect

Manage databases, authentication, and storage

By Supabase

Context7

Up-to-date docs for LLMs and AI code editors

By Context7

Zapier

Automate workflows across 10k+ apps. Run one-off actions or build automations with triggers and actions for Facebook Lead Ads, Typeform, LinkedIn, Instagram, YouTube, Google Ads, Telegram, and webhooks.

By Zapier

Datadog

Auto-connect

Debug and resolve issues using Datadog telemetry

By Datadog

Netlify

Create, deploy, manage, and secure websites on Netlify

By Netlify
