Presentations & Slides Design - Automations.app

23 original presentation design skills for PowerPoint, Google Slides and other decks: story structure, slide layouts, typography, visual systems, charts, accessible design, investor and sales decks, marketing strategy, research, speaking notes, redesign and export QA.

What’s included

  • executive-board-update-deck: Prepare concise executive and board review presentations with decision-focused metrics, risks and follow-through.
  • marketing-strategy-deck: Create actionable marketing strategy and campaign presentations grounded in audience, objectives, channel choices and measurement.
  • pitch-deck-story: Build or revise investor pitch decks with a coherent proposition, evidence, market, business model, milestones and precise ask.
  • presentation-brief: Turn a rough presentation request into a decision-ready brief, with audience, purpose, context, deck type, output format and scope.
  • presentation-story-architecture: Build a coherent slide narrative, story arc and action-oriented slide outline from authorized notes, research or a brief.
  • product-roadmap-deck: Create product strategy, roadmap and release-readiness slides with dependencies, milestones, tradeoffs and honest commitments.

Other plugins

Adobe

Design, combine, and edit with Adobe pro tools

Small Business

Pre-built small business workflows to help you run and grow your business. Supports most of the tools you already use. You approve every step that touches money or customers. Install it, then ask Claude to help you get onboarded.

Miro

Access and create new content on Miro boards

Google Drive

Search, read, and upload files instantly

Microsoft 365

Access SharePoint, OneDrive, Outlook, and Teams directly in Claude

Canva

Auto-connect

Search, create, autofill, and export Canva designs
