Preset CLI Skills

Preset CLI skills for shell, scripting, and CI/CD workflows that are explicitly driven by the `sup` CLI (PyPI package `superset-sup`). Use them only for CLI workflows; do not use them for MCP-only work, or as a substitute for direct API calls when the user wants HTTP/SDK code.
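
As a rough picture of a CLI-driven scripting or CI/CD step, here is a minimal sketch that checks that an executable is on the PATH and then shells out to it. The helper name `run_cli` is hypothetical and is not part of `sup` or of this plugin; no `sup` subcommands are assumed.

```python
import shutil
import subprocess


def run_cli(executable: str, args: list[str]) -> str:
    """Hypothetical helper: run a CLI tool and return its standard output."""
    # Resolve the executable first so a missing install gives a clear error.
    path = shutil.which(executable)
    if path is None:
        raise FileNotFoundError(f"{executable} not found on PATH")
    # check=True raises CalledProcessError on a non-zero exit status,
    # so an uncaught failure also fails the surrounding CI step.
    result = subprocess.run(
        [path, *args], capture_output=True, text=True, check=True
    )
    return result.stdout
```

After `pip install superset-sup`, a script might call `run_cli("sup", args)` with its own list of arguments. Passing arguments as a list avoids shell quoting problems.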

  • Installs: 301

Other plugins

Frontend Design

Frontend design skill for UI/UX implementation

Superpowers

Core skills library for Claude Code: TDD, debugging, collaboration patterns, and proven techniques

Code Review

Automated pull request review that uses multiple specialized agents and confidence-based scoring
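
With confidence-based scoring, each finding is scored on a 0 to 100 confidence scale and only high-confidence issues (default threshold: 80) are posted as comments. The sketch here illustrates that idea only; the `Finding` record is the sketch's own, not the plugin's code.

```python
from dataclasses import dataclass


@dataclass(frozen=True)
class Finding:
    """Example record for one review finding."""
    agent: str
    location: str
    message: str
    confidence: int  # scale: 0 to 100


def filter_findings(findings: list[Finding], threshold: int = 80) -> list[Finding]:
    """Keep confident findings. The default threshold is 80."""
    return [f for f in findings if f.confidence >= threshold]
```

Raising the threshold trades coverage for fewer false positives.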

Context7

Upstash Context7 MCP server for up-to-date documentation lookup. Connects to Context7's hosted remote MCP server (https://mcp.context7.com/mcp) to pull version-specific documentation and code examples directly from source repositories into your LLM context. No local Node.js or npx is required. Authenticate with Context7 when prompted.
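
To show why no local runtime is needed, this minimal sketch builds a client entry that points at the hosted URL instead of launching a local process. Only the URL comes from the description; the `mcpServers`, `type`, and `url` keys, the server name `context7`, and the helper `remote_server_config` are assumptions, so check your MCP client's documentation for its exact schema.

```python
import json

CONTEXT7_URL = "https://mcp.context7.com/mcp"


def remote_server_config(name: str, url: str) -> dict:
    """Hypothetical helper: describe a remote MCP server by URL."""
    # Assumed schema: the key names may differ between MCP clients.
    # There is no local command here, so nothing is started via npx.
    return {"mcpServers": {name: {"type": "http", "url": url}}}


config_text = json.dumps(remote_server_config("context7", CONTEXT7_URL), indent=2)
print(config_text)
```

No credentials appear in the entry, since authentication happens when Context7 prompts for it.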

Code Simplifier

Agent that simplifies and refines code for clarity, consistency, and maintainability while preserving functionality

Playwright

Browser automation and end-to-end testing MCP server by Microsoft. Enables Claude to interact with web pages, take screenshots, fill forms, click elements, and perform automated browser testing workflows.
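
The fill, click, and screenshot actions can be sketched with the Playwright Python library, swapped in here for illustration rather than going through the MCP server. The HTML page, the selectors, the file name `result.png`, and both function names are hypothetical, and running it assumes the `playwright` package and its Chromium build are installed.

```python
# Hypothetical page: the button copies the input value into a paragraph.
PAGE_HTML = """
<input id="name">
<button id="go" onclick="document.getElementById('out').textContent =
    document.getElementById('name').value">Go</button>
<p id="out"></p>
"""


def fill_and_submit(page, value: str) -> str:
    """Hypothetical flow: load, fill, click, screenshot, read the result."""
    page.set_content(PAGE_HTML)
    page.fill("#name", value)
    page.click("#go")
    page.screenshot(path="result.png")  # assumed output file name
    return page.inner_text("#out")


def run_in_browser() -> str:
    """Hypothetical entry point: run the flow in headless Chromium."""
    # Imported here so fill_and_submit can be loaded without Playwright.
    from playwright.sync_api import sync_playwright

    with sync_playwright() as p:
        browser = p.chromium.launch()
        try:
            return fill_and_submit(browser.new_page(), "hello")
        finally:
            browser.close()
```

An end-to-end test could call `run_in_browser()` and assert that the returned text matches the value that was typed.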