Print on Demand Listings for Etsy

Write Etsy titles, 13 tags and descriptions for print on demand products. Works with your Printify shop: Claude reads the product, researches keywords, writes the text and, after you approve it, saves it back to the product in Printify.

What’s included

  • Makebox: Connects to mcp.makebox.ai

  • check-design-rights: Check a print on demand design or quote for brands, characters, song lyrics, teams and famous people before listing it on Etsy. Use when a seller asks whether they can sell a design, quote or fan art,…
  • check-pod-products: Check print on demand products in Printify for standard titles, missing tags, thin descriptions and copied text, and list what to fix first. Use when a seller asks which POD products need better text,…
  • find-pod-keywords: Find Etsy keywords and tags for a print on demand design or theme, with estimated searches and competition. Use when a seller plans a new T-shirt, mug or poster design, looks for a POD niche, or needs…
  • write-many-pod-listings: Write Etsy listing text for a group of print on demand products at once, up to 20 Printify products, each with its own title and tags. Use when a seller has many POD products, a new collection or a bu…
  • write-pod-listing: Write an Etsy title, 13 tags and description for one print on demand product, such as a Printify T-shirt, mug or poster, and save it to Printify after approval. Use when a seller wants better listing…

Other plugins

Small Business

Pre-built small business workflows to help you run and grow your business. Supports most of the tools you already use. You approve every step that touches money or customers. Install it, then ask Claude to help you get onboarded.

Adobe

Design, combine, and edit with Adobe pro tools

Miro

Access and create new content on Miro boards

Google Drive

Search, read, and upload files instantly

Microsoft 365

Access SharePoint, OneDrive, Outlook, and Teams directly in Claude

Canva

Search, create, autofill, and export Canva designs
