Print.com BV

Get inspired, configure and price print products from our full catalogue, and manage Print.com orders without leaving Claude.

Print.com brings its full online-print platform into Claude. Get inspired by the product catalogue, configure any product down to its finishing options, and get real-time pricing and shipping estimates, all through natural conversation. Whether you're a print reseller pricing a job, a franchise business ordering a run of flyers, or a creative professional ordering a banner, the connector turns "what would this cost and when could it arrive?" into an answer you can act on in a couple of messages.

Key features

- Get inspired. Explore the full product catalogue and ready-made presets to discover what's possible and find the right starting point for your project.

- Full catalogue access. Browse every product available to your account and drill into details, including the complete set of configuration options for each SKU.

- Accessories & finishing. Discover relevant add-ons and include them with any product.

- Real-time pricing. Get an exact price for any specific product configuration, so quotes are accurate before you commit.

- Shipping estimates. See available shipping options with carrier, service, price, and delivery date.

- Shareable product links. Generate a shareable selector URL for a configured product (the same link the website uses) to pass to a colleague or customer.

- Manage orders. Ask for the details of a specific order or for information about your order history at Print.com.
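
The pricing and shipping features above together answer "what would this cost and when could it arrive?". Here is a minimal sketch of that reasoning, assuming you already have a product price and a list of shipping options with carrier, service, price, and delivery date. The ShippingOption class, the cheapest_quote helper, and all carriers, prices, and dates are hypothetical placeholders, not Print.com's data format or real quotes.

```python
from dataclasses import dataclass
from datetime import date
from decimal import Decimal
from typing import List, Optional, Tuple


# Hypothetical record mirroring the four fields named in the feature list.
@dataclass(frozen=True)
class ShippingOption:
    carrier: str
    service: str
    price: Decimal
    delivery_date: date


# Hypothetical helper, not part of the connector.
def cheapest_quote(
    product_price: Decimal, options: List[ShippingOption], deadline: date
) -> Optional[Tuple[Decimal, ShippingOption]]:
    """Return (total, option) for the cheapest option arriving by the deadline."""
    on_time = [o for o in options if o.delivery_date <= deadline]
    if not on_time:
        return None  # Nothing arrives in time.
    # Lowest shipping price wins; ties go to the earlier delivery date.
    best = min(on_time, key=lambda o: (o.price, o.delivery_date))
    # Assumption: total is product price plus shipping, ignoring taxes.
    return product_price + best.price, best


# Placeholder values for illustration only.
options = [
    ShippingOption("Carrier A", "Standard", Decimal("5.00"), date(2030, 3, 10)),
    ShippingOption("Carrier B", "Express", Decimal("15.00"), date(2030, 3, 6)),
]

quote = cheapest_quote(Decimal("40.00"), options, deadline=date(2030, 3, 7))
if quote is not None:
    total, option = quote
    print(total, option.carrier, option.service, option.delivery_date)
    # prints: 55.00 Carrier B Express 2030-03-06
```

With a later deadline the cheaper standard service would qualify instead. Decimal is used rather than float so that money amounts add up exactly.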

Tools

- get_orders
- get_product_accessories
- get_product_info
- get_product_presets
- get_product_price
- get_product_share_url
- get_shipping_possibilities
- list_products
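
The tools above could be chained to go from browsing to a shareable quote. The sketch below uses the Model Context Protocol (MCP), where a tool is invoked with a JSON-RPC "tools/call" request. It only builds the request messages and sends nothing. The tool names come from the list above; the call order and the tool_call helper are the sketch's own, and the arguments are left empty.

```python
import json
from itertools import count

# Tool names as listed for the connector.
TOOLS = {
    "get_orders",
    "get_product_accessories",
    "get_product_info",
    "get_product_presets",
    "get_product_price",
    "get_product_share_url",
    "get_shipping_possibilities",
    "list_products",
}

_request_ids = count(1)  # JSON-RPC ids match each response to its request.


# Helper for this sketch.
def tool_call(name: str, arguments: dict) -> dict:
    """Build (but do not send) an MCP tools/call request."""
    if name not in TOOLS:
        raise ValueError(f"unknown tool: {name}")
    return {
        "jsonrpc": "2.0",
        "id": next(_request_ids),
        "method": "tools/call",
        "params": {"name": name, "arguments": arguments},
    }


# One plausible order: browse, inspect, price, ship, share.
# Arguments are left empty; fill them in from each tool's input schema.
calls = [
    tool_call("list_products", {}),
    tool_call("get_product_info", {}),
    tool_call("get_product_price", {}),
    tool_call("get_shipping_possibilities", {}),
    tool_call("get_product_share_url", {}),
]

for call in calls:
    print(json.dumps(call))
```

In normal use Claude chooses and issues these calls during the conversation. The actual argument schema for each tool comes from the server's "tools/list" response.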

Only use plugins from developers you trust. Anthropic does not control which tools developers make available and cannot verify that they will work as intended or that they won’t change.
