Revalidata Contracts

Revalidata – Contract Deadline Reader

Give your AI agent a contract reader. Revalidata reads leases, mortgages, insurance policies, HOA documents, purchase agreements, construction contracts and loan modifications, and lists each deadline and critical date it finds. Each entry gives the date, what happens if it is missed, and, when one was captured, the passage the date was read from.

It can miss dates; how often it does is measured and published at https://revalidata.com/accuracy.

Revalidata runs as a remote MCP server with OAuth sign-in. The first 3 contracts are free; each one after that costs $0.50.
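
A minimal sketch of how an agent might model those entries and estimate what a batch will cost. The Deadline class, its field names, both helper functions and the sample entries are hypothetical, not Revalidata's actual response format.

```python
from dataclasses import dataclass
from datetime import date
from decimal import Decimal
from typing import List, Optional

FREE_CONTRACTS = 3                     # from the listing
PRICE_PER_CONTRACT = Decimal("0.50")   # $0.50 each, from the listing


@dataclass(frozen=True)
class Deadline:
    """Hypothetical shape of one entry; field names are the sketch's own."""
    due: date                      # the date itself
    consequence: str               # what happens if it is missed
    passage: Optional[str] = None  # source passage, None if none was captured


def without_source(deadlines: List[Deadline]) -> List[Deadline]:
    """Hypothetical helper: entries that have no captured passage."""
    return [d for d in deadlines if d.passage is None]


def estimated_cost(total_contracts: int) -> Decimal:
    """Hypothetical helper: cost once the free contracts are used up."""
    billable = max(0, total_contracts - FREE_CONTRACTS)
    return billable * PRICE_PER_CONTRACT


# Placeholder entries, for illustration only.
sample = [
    Deadline(date(2030, 1, 15), "placeholder consequence A", "placeholder passage"),
    Deadline(date(2030, 3, 1), "placeholder consequence B"),
]

print(len(without_source(sample)))  # prints 1
print(estimated_cost(10))           # prints 3.50 (7 billable contracts)
```

An entry with no passage cannot be traced back to the text, so it is a natural candidate for a manual check. That check does not cover dates the reader missed entirely, since those never appear in the list.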

Tools

  • prism_buy_credits
  • prism_get_account
  • prism_get_contract
  • prism_list_contracts
  • prism_review_contract
  • prism_send_feedback
  • prism_unlock_contract
  • prism_upcoming_deadlines
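
These tools are reached through MCP, which carries requests as JSON-RPC 2.0 messages. The sketch below only builds the message bodies for the standard tools/list and tools/call methods; it sends nothing and leaves out the initialization handshake, the transport and the OAuth token. The helper names are hypothetical, and the sketch builds no call to a specific tool, since the listing does not document any tool's parameters.

```python
import itertools
import json
from typing import Any, Dict, Optional

_ids = itertools.count(1)  # each JSON-RPC request gets its own id


def rpc_request(method: str, params: Optional[Dict[str, Any]] = None) -> Dict[str, Any]:
    """Hypothetical helper: wrap a method and its params in a JSON-RPC 2.0 request."""
    message: Dict[str, Any] = {"jsonrpc": "2.0", "id": next(_ids), "method": method}
    if params is not None:
        message["params"] = params
    return message


def call_tool(name: str, arguments: Dict[str, Any]) -> Dict[str, Any]:
    """Hypothetical helper: build a tools/call request for one named tool."""
    return rpc_request("tools/call", {"name": name, "arguments": arguments})


# Ask the server which tools it offers and what input each one accepts.
list_request = rpc_request("tools/list")

print(json.dumps(list_request))
```

Calling tools/list first is the safer order: its response includes an inputSchema for each tool, so the real parameters can be read from the server instead of guessed from the tool names.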

Only use plugins from developers you trust. Anthropic does not control which tools developers make available and cannot verify that they will work as intended or that they won’t change.
