Prisma

Prisma MCP integration for Postgres database management, schema migrations, SQL queries, and connection string management. Provision Prisma Postgres databases, run migrations, and interact with your data directly.

  • Installs: 7,867

The Prisma MCP integration brings natural-language database management to Claude Code. Through conversational prompts, you can provision new Prisma Postgres databases, connect to existing ones, run schema migrations, execute SQL queries, analyze data, and manage connection strings. The plugin configures two MCP servers: a local one (started with npx prisma mcp) for local development and a remote hosted one at mcp.prisma.io for cloud workflows.

Key capabilities include creating and configuring databases, executing queries and analyzing results, managing schema migrations, handling backups and connection strings, and opening Prisma Studio to browse your data. The integration supports OAuth authentication and is compliant with GDPR, HIPAA, ISO 27001, and SOC 2.
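A Postgres connection string usually bundles credentials, host, port, and database name into one URL, so it helps to know what you are handling. This minimal sketch splits such a URL into its parts and masks the password before display. It assumes the standard postgresql:// URL form; the describeConnection helper and all sample values are hypothetical and not part of the plugin, and strings issued by Prisma Postgres may use a different format.

```typescript
interface ConnectionInfo {
  host: string;
  port: string;
  database: string;
  redacted: string;
}

// Hypothetical helper: parse a postgresql:// URL and mask its password.
function describeConnection(connectionString: string): ConnectionInfo {
  const url = new URL(connectionString);
  const database = url.pathname.slice(1); // drop the leading "/"
  if (url.password !== "") {
    url.password = "REDACTED"; // replace the secret before serializing
  }
  return {
    host: url.hostname,
    port: url.port || "5432", // fall back to the Postgres default port
    database,
    redacted: url.toString(),
  };
}

// Hypothetical sample value, not a real database.
const connectionInfo = describeConnection(
  "postgresql://app_user:s3cret@db.example.com:5432/app?sslmode=require",
);
console.log(connectionInfo.redacted);
// postgresql://app_user:REDACTED@db.example.com:5432/app?sslmode=require
```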

How to use: Once the plugin is installed, interact with your Postgres databases using natural-language prompts such as:

  • "Set up this project with a new database in us-east-1"
  • "Show me all users who signed up this week and their activity levels"
  • "Check my migration status and create a new user preferences table"
  • "Create a new database from the most recent backup"
  • "Open Prisma Studio and show me the data in my users table"
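As a rough illustration of what a prompt can resolve to, here is a minimal sketch of a query that would answer the weekly signups request. The users and activity tables, their columns, and both helper functions are hypothetical. Treating "this week" as starting Monday 00:00 UTC and "activity level" as a row count are also assumptions; the SQL generated in practice depends on your schema.

```typescript
// Hypothetical helper. Assumption: a week starts on Monday at 00:00 UTC.
function startOfWeekUtc(now: Date): Date {
  // getUTCDay() returns 0 for Sunday; shift so that Monday maps to 0.
  const daysSinceMonday = (now.getUTCDay() + 6) % 7;
  return new Date(
    Date.UTC(
      now.getUTCFullYear(),
      now.getUTCMonth(),
      now.getUTCDate() - daysSinceMonday,
    ),
  );
}

// Hypothetical helper: build a parameterized Postgres query.
// Assumed schema: users(id, email, created_at), activity(id, user_id).
function weeklySignupsQuery(now: Date): { text: string; values: string[] } {
  const text = `
    SELECT u.id, u.email, COUNT(a.id) AS activity_count
    FROM users u
    LEFT JOIN activity a ON a.user_id = u.id
    WHERE u.created_at >= $1
    GROUP BY u.id, u.email
    ORDER BY activity_count DESC`;
  // The cutoff is bound to $1 instead of being spliced into the SQL text.
  return { text, values: [startOfWeekUtc(now).toISOString()] };
}

// Wednesday 2024-01-03 falls in the week starting Monday 2024-01-01.
const signupsQuery = weeklySignupsQuery(new Date("2024-01-03T15:30:00Z"));
console.log(signupsQuery.values[0]); // 2024-01-01T00:00:00.000Z
```

The LEFT JOIN keeps new users who have no activity yet, and COUNT(a.id) reports 0 for them because it skips NULL values.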

Other plugins

Frontend Design

Frontend design skill for UI/UX implementation

Superpowers

Core skills library for Claude Code: TDD, debugging, collaboration patterns, and proven techniques

Code Review

Automated code review for pull requests using multiple specialized agents with confidence-based scoring

Context7

Upstash Context7 MCP server for up-to-date documentation lookup. Connects to Context7's hosted remote MCP server (https://mcp.context7.com/mcp) to pull version-specific documentation and code examples directly from source repositories into your LLM context. No local Node.js or npx is required. Authenticate with Context7 when prompted.

Code Simplifier

Agent that simplifies and refines code for clarity, consistency, and maintainability while preserving functionality

Playwright

Browser automation and end-to-end testing MCP server by Microsoft. Enables Claude to interact with web pages, take screenshots, fill forms, click elements, and perform automated browser testing workflows.