Privacy.com

Manage virtual cards and track your spending patterns

Create Merchant-Locked and Single-Use virtual cards, manage card settings in bulk, and track your spending patterns directly from Claude. An AI-powered virtual card agent helps you make changes programmatically and at scale, giving you more control over your payments through spend limits, card pausing, and card closing.

Tools

  • get_card
  • get_pan
  • list_cards
  • list_transactions
  • close_card
  • create_card
  • pause_card
  • unpause_card
  • update_card_memo
  • update_card_spend_limit

Only use plugins from developers you trust. Anthropic does not control which tools developers make available and cannot verify that they will work as intended or that they won’t change.

Stripe

Payment processing and financial infrastructure tools

By Stripe

[Retiring] Intuit QuickBooks

Retiring January 2027. Send QuickBooks invoices, estimates, and payment links; get reports, bills, customers, leads, payroll, benchmarks, and loans. Move to Intuit QuickBooks to keep working in Claude.

By Intuit QuickBooks

Interactive Brokers (IBKR)

Trade, invest, analyze, and manage global markets

By Interactive Brokers

Era Context

Manage your personal finances using Claude

By Tinwell Labs Inc, DBA Era

PocketSmith Complete Access

Search and categorise transactions, track your budgets, analyse spending trends, forecast your net worth and monitor your cashflow! Work with your live PocketSmith data in plain language.

By PocketSmith Ltd

Intuit Credit Karma

Credit score factors & insights

By Intuit Credit Karma
