Privacy Legal

Triages processing activities, generates Privacy Impact Assessments (PIAs), reviews Data Processing Agreements (DPAs) as controller or processor, drafts Data Subject Access Request (DSAR) responses within statutory timelines, and monitors drift between policy and practice.

What’s included

  • cold-start-interview: Run the cold-start interview, which learns your privacy practice and writes CLAUDE.md from your policy, DPA template, and a reference PIA. Use on first run, when CLAUDE.md is missing or has placeholders, o…
  • customize: Guided customization of your privacy practice profile. Change one thing without re-running the whole cold-start interview. Adjust risk posture, escalation contacts, DPA playbook, privacy policy commi…
  • dpa-review: Review a Data Processing Agreement against your DPA playbook. Auto-detects whether you're the processor or the controller and applies the matching half of the playbook. Use when the user says "review this DPA",…
  • dsar-response: Walk through a Data Subject Access Request (or a deletion, portability, or correction request) and draft the response. Verify identity, locate data system by system, assess exemptions, draft the acknowled…
  • matter-workspace: Manage matter workspaces by creating, listing, switching, closing, or detaching them (practice-level). Keeps each client's or engagement's context separate from every other for multi-client practitioners. Use when the user…
  • pia-generation: Generate a Privacy Impact Assessment in house format for a new feature, product, or processing activity, using the structure learned from your seed PIA. Use when the user says "write a PIA", "privacy…
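
A DSAR response has to land within a statutory timeline, and the date arithmetic differs by regime. Here is a minimal sketch, assuming two example regimes that this listing does not name: GDPR (one month from receipt, extendable by two further months) and CCPA (45 days, extendable by another 45). The functions add_months and response_deadline and the regime labels are hypothetical and are not part of the plugin. The sketch ignores weekends, public holidays, and any rule that shifts when the clock starts.

```python
import calendar
from datetime import date, timedelta


def add_months(start: date, months: int) -> date:
    """Hypothetical helper: add calendar months, clamping to month end."""
    index = start.month - 1 + months
    year, month = start.year + index // 12, index % 12 + 1
    last_day = calendar.monthrange(year, month)[1]
    return date(year, month, min(start.day, last_day))


def response_deadline(received: date, regime: str, extended: bool = False) -> date:
    """Hypothetical helper: latest response date for a request.

    Assumption: the clock starts on the date of receipt, and no
    weekend or holiday adjustment is applied.
    """
    if regime == "gdpr":
        # One month, or three in total when the extension is used.
        return add_months(received, 3 if extended else 1)
    if regime == "ccpa":
        # 45 days, or 90 in total when the extension is used.
        return received + timedelta(days=90 if extended else 45)
    raise ValueError(f"unknown regime: {regime}")


print(response_deadline(date(2025, 1, 31), "gdpr"))  # 2025-02-28
print(response_deadline(date(2025, 1, 31), "ccpa"))  # 2025-03-17
```

Month-based periods need the clamping step because a request received on January 31 has no matching day in February, while day-based periods are a plain offset.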

Atlassian

Auto-connect

Search, read and update Jira, Confluence, Bitbucket, Loom and other Atlassian apps with your existing Atlassian permissions.

Linear

Auto-connect

Manage issues, projects, and team workflows in Linear.

ClickUp

Auto-connect

Project management and collaboration for teams and agents.

monday.com

Auto-connect

monday.com project management & CRM for projects, tasks, portfolios, boards, workflows, milestones, dependencies, forms, dashboards, cross-project portfolio status, and critical paths.

Small Business

Pre-built workflows to help you run and grow your small business. Supports most of the tools you already use. You approve every step that touches money or customers. Install it, then ask Claude to help you get onboarded.

Google Drive

Search, read, and upload files instantly.
