Private Equity

Private equity deal sourcing and workflow tools: company discovery, CRM integration, and founder outreach

Screen deals, run due diligence, build IC memos, and track portfolio performance for private equity workflows.

You can use Private Equity for tasks like these:

Deal Sourcing:
"Source acquisition targets in the healthcare IT space with $20-50M revenue"

IC Memo:
"Draft an investment committee memo for our Series C investment in Acme Corp"

Due Diligence:
"Generate a due diligence checklist for a mid-market manufacturing acquisition"

Portfolio Monitoring:
"Build a quarterly portfolio monitoring dashboard for our Fund III companies"

What’s included

  • ai-readiness: Scan the portfolio for the highest-leverage AI opportunities and rank where to deploy operating-partner time. Ingests quarterly updates and financials across multiple portfolio companies, identifies q…
  • dd-checklist: Generate and track comprehensive due diligence checklists tailored to the target company's sector, deal type, and complexity. Covers all major workstreams with request lists, status tracking, and red…
  • dd-meeting-prep: Prepare for due diligence meetings (management presentations, expert network calls, customer references, and advisor sessions). Generates targeted question lists, benchmarks to reference, and red flag…
  • deal-screening: Quickly screen inbound deal flow (CIMs, teasers, and broker materials) against the fund's investment criteria. Extracts key deal metrics, runs a pass/fail framework, and outputs a one-page screening…
  • deal-sourcing: PE deal sourcing workflow to discover target companies, check CRM for existing relationships, and draft personalized founder outreach emails. Use when sourcing new deals, prospecting companies in a sec…
  • ic-memo: Draft a structured investment committee memo for PE deal approval. Synthesizes due diligence findings, financial analysis, and deal terms into a professional IC-ready document. Use when preparing for…
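
To illustrate the kind of pass/fail framework that deal-screening describes, here is a minimal sketch, not the plugin's actual logic. The sector and the $20-50M revenue band are borrowed from the Deal Sourcing prompt above; the Deal fields, the screen function, the 15% EBITDA margin floor, and the sample figures are hypothetical.

```python
from dataclasses import dataclass


@dataclass
class Deal:
    """Hypothetical key metrics extracted from a CIM or teaser ($M)."""
    name: str
    sector: str
    revenue_m: float
    ebitda_m: float


# Each criterion maps a label to a check that returns True (pass) or False (fail).
CRITERIA = {
    "sector": lambda d: d.sector == "healthcare IT",
    "revenue": lambda d: 20 <= d.revenue_m <= 50,
    # Assumption: a 15% margin floor, chosen only for illustration.
    "ebitda_margin": lambda d: d.revenue_m > 0 and d.ebitda_m / d.revenue_m >= 0.15,
}


def screen(deal, criteria=CRITERIA):
    """Hypothetical helper: return the overall verdict and per-criterion results."""
    results = {label: check(deal) for label, check in criteria.items()}
    return all(results.values()), results


# Made-up target: right sector and size, but a 12.5% margin (4 / 32).
passed, results = screen(Deal("Target A", "healthcare IT", 32.0, 4.0))
print("PASS" if passed else "FAIL", results)
```

Returning the per-criterion results alongside the verdict shows why a deal failed, which is what a one-page screening summary would likely need to report.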

  • /ai-readiness: Scan the portfolio for the highest-leverage AI opportunities
  • /dd-checklist: Generate a due diligence checklist
  • /dd-prep: Prep for a diligence meeting or expert call
  • /ic-memo: Draft an investment committee memo
  • /portfolio: Review portfolio company performance
  • /returns: Build IRR/MOIC sensitivity tables
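
The arithmetic behind an IRR/MOIC sensitivity table like the one /returns builds can be sketched as follows. This is a simplified example rather than the command's implementation. It assumes one equity outflow at entry and one inflow at exit (no interim distributions or fees), so IRR reduces to MOIC^(1/years) - 1. The function name, the choice of axes, and all dollar figures are hypothetical.

```python
def returns_table(equity_in, exit_ebitda, net_debt, multiples, hold_years):
    """Hypothetical helper: map (exit multiple, years held) to (MOIC, IRR)."""
    table = {}
    for multiple in multiples:
        # Exit equity = enterprise value minus net debt, floored at zero.
        exit_equity = max(multiple * exit_ebitda - net_debt, 0.0)
        moic = exit_equity / equity_in
        for years in hold_years:
            # Closed-form IRR, valid only with a single entry and exit cash flow.
            irr = moic ** (1 / years) - 1
            table[(multiple, years)] = (moic, irr)
    return table


# Assumption: made-up inputs in $M; exit EBITDA and net debt are held
# constant across holding periods to keep the example short.
table = returns_table(
    equity_in=100.0,
    exit_ebitda=25.0,
    net_debt=50.0,
    multiples=[8, 10, 12],
    hold_years=[3, 5, 7],
)

for (multiple, years), (moic, irr) in table.items():
    print(f"{multiple}x exit, {years}y hold: MOIC {moic:.2f}x, IRR {irr:.1%}")
```

With these inputs, a 10x exit returns $200M on $100M invested: a 2.0x MOIC, or roughly a 14.9% IRR over five years. Deals with interim cash flows would need a numerical IRR solver instead of the closed form.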

Small Business

Pre-built small business workflows to help you run and grow your business. Supports most of the tools you already use. You approve every step that touches money or customers. Install it, then ask Claude to help you get onboarded.

HubSpot

Auto-connect

CRM context for every answer, insight, and action

monday.com

Auto-connect

monday.com project management & CRM for projects, tasks, portfolios, boards, workflows, milestones, dependencies, forms, dashboards, cross-project portfolio status, and critical paths.

[Retiring] Intuit QuickBooks

Retiring January 2027. Send QuickBooks invoices, estimates, and payment links; get reports, bills, customers, leads, payroll, benchmarks, and loans. Move to Intuit QuickBooks to keep working in Claude.

Notion

Auto-connect

Connect your Notion workspace to search, update, and power workflows across tools

Atlassian

Auto-connect

Search, read and update Jira, Confluence, Bitbucket, Loom and other Atlassian apps with your existing Atlassian permissions.
