PrivCo Data

PrivCo private-company intelligence: 17 MCP tools (company/people/funding/deal search, profiles, financials, contacts) plus a skill that teaches Claude the filter semantics and workflows.

What’s included

  • Privco Data MCP: Runs on your computer

  • privco-mcp-search: Use the PrivCo MCP tools (`mcp__privco-data-mcp__*`) correctly for company / people / funding queries. Covers the non-obvious filter semantics (full state name, industry vs keyword, sorting enum, summ…

HubSpot

Auto-connect

CRM context for every answer, insight, and action

Small Business

Pre-built workflows to help you run and grow your small business. Supports most of the tools you already use. You approve every step that touches money or customers. Install it, then ask Claude to walk you through onboarding.

Shopify

Build, manage, and analyze your Shopify store

monday.com

Auto-connect

monday.com project management & CRM for projects, tasks, portfolios, boards, workflows, milestones, dependencies, forms, dashboards, cross-project portfolio status, and critical paths.

Stripe

Payment processing and financial infrastructure tools

Claude for Financial Advisors

Ready-to-run workflows for financial advisors in Claude Cowork, drawing live data through third-party connectors from the tools their firm already uses. The plugin holds no client data, and the advisor approves any write-back to an external system. Claude gathers, organizes, summarizes, compares, and presents information, while the advisor exercises judgment, makes the recommendation, and gives the advice. For financial professional use only; not investment, legal, or tax advice.