Process Street

Explore and update your Process Street data

Ask questions about your workflows, runs, tasks, users, and data sets, and safely act on them. You can retrieve workflow details, inspect run history, check task status, update form fields, trigger new runs, and complete tasks. Answers draw on your real operational data, and actions stay controllable and auditable inside your existing processes, so teams can get answers and act on them directly within Process Street.

Tools

  • assignTask
  • assignWorkflowRun
  • createDataSetRecord
  • createWorkflowRun
  • deleteDataSetRecord
  • deleteWorkflowRun
  • getDataSetRecord
  • getTask
  • getWorkflowRun
  • listApprovals
  • listDataSetRecords
  • listDataSets
  • listFormFieldOptions
  • listFormFieldValues
  • listFormFieldValuesByTask
  • listFormFields
  • listTaskAssignees
  • listTasks
  • listTasksByWorkflowRun
  • listUsers
  • listWorkflowRunAssignees
  • listWorkflowRuns
  • listWorkflowTasksByWorkflow
  • listWorkflows
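
Judging by their names, these tools fall into two groups: get and list tools, and assign, create, and delete tools. The sketch that follows shows one way a caller could use that split to keep actions controllable and auditable: get and list calls pass through, all other calls need confirmation, and every outcome is logged. The AuditedGateway class and its callbacks are hypothetical.

```python
from dataclasses import dataclass, field
from typing import Any, Callable


@dataclass
class AuditedGateway:
    """Hypothetical wrapper; not part of Process Street or Claude."""

    call_tool: Callable[[str, dict], Any]  # sends the call to the plugin
    confirm: Callable[[str, dict], bool]  # asks a person to approve a call
    log: list = field(default_factory=list)

    def run(self, tool: str, args: dict) -> Any:
        # This gateway's rule: tools named get* or list* skip confirmation.
        pass_through = tool.startswith(("get", "list"))
        if not pass_through and not self.confirm(tool, args):
            self.log.append((tool, args, "denied"))
            return None
        result = self.call_tool(tool, args)
        self.log.append((tool, args, "executed"))
        return result


# Stub callbacks: echo the tool name, and reject any delete* tool.
gateway = AuditedGateway(
    call_tool=lambda tool, args: f"called {tool}",
    confirm=lambda tool, args: not tool.startswith("delete"),
)
gateway.run("listWorkflows", {})
gateway.run("createWorkflowRun", {})
gateway.run("deleteWorkflowRun", {})

outcomes = [(tool, status) for tool, _, status in gateway.log]
print(outcomes)
```

Checking for the get and list prefixes, rather than for the assign, create, and delete prefixes, means any tool with an unrecognized prefix requires confirmation by default.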

Only use plugins from developers you trust. Anthropic does not control which tools developers make available and cannot verify that they will work as intended or that they won’t change.
