Product Hunt

Explore over a decade of Product Hunt launches, compare tools using community reviews, and discover startups worth researching. Create and manage your own launches in Claude.

Discover and research software using more than a decade of Product Hunt launch history. Compare tools using community ratings and reviews, browse past leaderboards, and shortlist recent startups for investment research.

Built something new? Found a tool the world needs to know about? Share it with the Product Hunt community. Create and manage launches for your own products, and hunts for products you discover, directly from your assistant.

Tools

  • find_alternatives
  • find_investable_startups
  • get_categories
  • get_launch
  • get_launch_context
  • get_leaderboard
  • get_my_account
  • get_product_profile
  • get_products
  • list_my_launches
  • open_launch_editor
  • prepare_launch_asset
  • search_launches
  • semantic_product_search
  • start_launch
  • submit_feedback
  • submit_launch
  • update_launch

Only use plugins from developers you trust. Anthropic does not control which tools developers make available and cannot verify that they will work as intended or that they won’t change.
