Product Legal

Reviews product launches against your risk calibration, answers "is this a problem?" questions in minutes, checks marketing copy for claims that need substantiation, and flags upcoming launches that need legal eyes before anyone asks.

What’s included

  • cold-start-interview: Cold-start interview that connects to your launch tracker, reads past reviews, and learns your risk calibration. Use on fresh install, when onboarding product counsel, or when the plugin config has placehold…
  • customize: Guided customization of your product counsel practice profile, so you can change one thing without re-running the whole cold-start interview. Adjust risk calibration, escalation contacts, launch review framewor…
  • feature-risk-assessment: Deeper risk assessment for a single feature or product area when the launch review found something that needs more than a line item. Structured analysis: what could go wrong, how likely, how bad, what…
  • is-this-a-problem: Fast "is this a problem?" answer for the quick Slack question, pattern-matched against your calibration. Use when the user says "is this a problem", "quick question", "can we do X", "do I need legal…
  • launch-review: Full launch review against your framework and risk calibration. Use when the user says "review this launch", "legal review for [feature]", "can we ship this", "what are the legal issues with [product]…
  • marketing-claims-review: Review marketing copy for claims that need substantiation, reframing, or cutting. Use when the user says "review this marketing copy", "check these claims", "can we say this", "is this puffery or a pr…
  • matter-workspace: Manage matter workspaces with new, list, switch, close, or detach (practice-level). Use when working across multiple clients or matters in private practice and you need to create, list, switch, close, or…

  • launch-watcher: Monitors the launch tracker (Jira/Linear) for upcoming launches that likely need legal review and flags them before product counsel gets surprised. Runs daily. Trigger: "what launches are coming", "what…

Atlassian

Auto-connect

Search, read and update Jira, Confluence, Bitbucket, Loom and other Atlassian apps with your existing Atlassian permissions.

Linear

Auto-connect

Manage issues, projects, and team workflows in Linear.

ClickUp

Auto-connect

Project management and collaboration for teams and agents.

monday.com

Auto-connect

monday.com project management & CRM for projects, tasks, portfolios, boards, workflows, milestones, dependencies, forms, dashboards, cross-project portfolio status, and critical paths.

Small Business

Pre-built small business workflows to help you run and grow your business. Supports a majority of the tools you already use. You approve every step that touches money or customers. Install and then ask Claude to help you get onboarded.

Google Drive

Search, read, and upload files instantly.
