Product Management

Write feature specs, plan roadmaps, and synthesize user research faster. Keep stakeholders updated and stay ahead of the competitive landscape.

Product Management covers the full PM workflow: writing feature specs, managing roadmaps, communicating with stakeholders, synthesizing user research, analyzing competitors, and tracking product metrics.

Use /write-spec to turn a problem statement or feature idea into a structured product requirements document (PRD), complete with user stories, prioritized requirements, and success metrics. Plan and reprioritize your roadmap with /roadmap-update, which supports Now/Next/Later, quarterly-theme, and OKR-aligned formats.
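
To show what a Now/Next/Later roadmap looks like, here is a minimal sketch that groups items by horizon and then reprioritizes one of them. It illustrates the format only, not how /roadmap-update works internally. The Item fields, the build_roadmap helper, the numeric priority scheme, and the sample items are all hypothetical.

```python
from dataclasses import dataclass

HORIZONS = ("Now", "Next", "Later")


@dataclass
class Item:
    """Hypothetical roadmap item; these fields are assumptions."""
    title: str
    horizon: str   # one of HORIZONS
    priority: int  # assumption: a lower number means more important


def build_roadmap(items):
    """Hypothetical helper: group titles by horizon, most important first."""
    roadmap = {horizon: [] for horizon in HORIZONS}
    for item in sorted(items, key=lambda i: i.priority):
        roadmap[item.horizon].append(item.title)
    return roadmap


# Made-up sample items, for illustration only.
items = [
    Item("SSO login", "Next", 1),
    Item("Onboarding checklist", "Now", 2),
    Item("Export to CSV", "Now", 1),
    Item("Mobile app", "Later", 1),
]
before = build_roadmap(items)

# Reprioritize: move "SSO login" to the top of Now, then rebuild the view.
items[0].horizon = "Now"
items[0].priority = 0
after = build_roadmap(items)

for horizon, titles in after.items():
    print(f"{horizon}: {', '.join(titles) or '(empty)'}")
```

Because the view is rebuilt from the items each time, reprioritizing only means editing an item's horizon or priority.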

Generate stakeholder updates tailored to executives, engineering, or customers with /stakeholder-update. Turn interview notes and survey data into structured insights with /synthesize-research, create competitive analysis briefs with /competitive-brief, and review product metrics with /metrics-review.

To get the most out of these commands, connect your project tracker, chat, knowledge base, design tools, analytics, and user feedback platforms via the Model Context Protocol (MCP).

Other plugins

Slack

Slack AI tools for users and developers: interact with your workspace via the Slack MCP server and use skills to develop Slack apps.

Data

Write SQL, explore datasets, and generate insights faster. Build visualizations and dashboards, and turn raw data into clear stories for stakeholders.

Adobe

Brings together Adobe Creative Cloud tools for images, vectors, design, and video. Edit multiple assets at once, adapt for different platforms, and complete multi-step creative workflows for polished results.

ZoomInfo

Search companies and contacts, enrich leads, find lookalikes, and get AI-ranked contact recommendations. Pre-built skills chain multiple ZoomInfo tools into complete B2B sales workflows.

Apollo

Prospect, enrich leads, load outreach sequences, and query sales analytics with Apollo.io through a one-click MCP server integration for Claude Code and Cowork.

BigQuery

Connect to BigQuery, query your datasets, and generate insights from the data.