Product Pricing for Etsy

Price your Etsy products: see every Etsy fee for your country, how much you keep, and the price you need to charge for the profit you want. Check what free shipping and Offsite Ads do to your profit, or connect your shop and work from the prices of your own listings.

What’s included

  • Makebox: Connects to mcp.makebox.ai

  • calculate-etsy-fees: Calculate all Etsy fees and the profit for an order by country: listing, transaction, payment processing, regulatory and Offsite Ads. Use when a seller asks what Etsy takes, how much they keep, or wan…
  • explain-etsy-bill: Explain the fees and charges on an Etsy payment account or monthly statement, add them up by type, and show what is left. Use when a seller asks why Etsy charged them, what a fee line means, or sends…
  • free-shipping-price: Work out the Etsy price when shipping is included in it, and show what free shipping does to profit for one item and for several in one order. Use when a seller wants to offer free shipping, add shipp…
  • offsite-ads-check: Show what the Etsy Offsite Ads fee does to the profit of an order and explain the 12% and 15% rates. Use when a seller asks about Offsite Ads fees, opting out, or why a fee on an order is so high.
  • price-for-target-profit: Work out the Etsy price needed to earn a chosen profit or margin after all fees and costs. Use when a seller asks what to charge, how to price an item, the minimum price, or break-even on Etsy.
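
The arithmetic behind these pricing questions can be sketched in a few lines. This is a minimal sketch, not the plugin's own code: `FeeSchedule`, `profit` and `price_for_profit` are hypothetical names, and every rate and amount is a placeholder except the 15% Offsite Ads rate named above. It assumes each percentage fee applies to the full order total, the listing fee is charged once per unit sold, and taxes, fee caps and per-fee rounding are ignored.

```python
from dataclasses import dataclass, replace
from decimal import Decimal, ROUND_CEILING

CENT = Decimal("0.01")
ZERO = Decimal("0")


@dataclass(frozen=True)
class FeeSchedule:
    """Hypothetical fee model; real rates depend on the seller's country."""
    listing: Decimal           # fixed fee, assumed charged per unit sold
    processing_fixed: Decimal  # fixed fee, assumed charged once per order
    transaction_rate: Decimal
    processing_rate: Decimal
    regulatory_rate: Decimal = ZERO
    offsite_ads_rate: Decimal = ZERO

    @property
    def total_rate(self) -> Decimal:
        # Assumption: all percentage fees share the same base (order total).
        return (self.transaction_rate + self.processing_rate
                + self.regulatory_rate + self.offsite_ads_rate)


def profit(price, cost, fees, shipping_cost=ZERO, quantity=1):
    """Profit on a free-shipping order: the seller pays the postage once."""
    revenue = price * quantity
    fee_total = (revenue * fees.total_rate
                 + fees.listing * quantity + fees.processing_fixed)
    return revenue - fee_total - cost * quantity - shipping_cost


def price_for_profit(target, cost, fees, shipping_cost=ZERO):
    """Lowest one-item price, in whole cents, that earns at least `target`."""
    fixed = cost + shipping_cost + fees.listing + fees.processing_fixed
    # Solve price * (1 - total_rate) - fixed = target for price.
    raw = (target + fixed) / (1 - fees.total_rate)
    # Round up so the target is still met after rounding to cents.
    return raw.quantize(CENT, rounding=ROUND_CEILING)


# Placeholder figures for illustration only; check current rates.
base = FeeSchedule(listing=Decimal("0.20"), processing_fixed=Decimal("0.25"),
                   transaction_rate=Decimal("0.065"),
                   processing_rate=Decimal("0.03"))
with_ads = replace(base, offsite_ads_rate=Decimal("0.15"))

cost, postage, target = Decimal("8"), Decimal("5"), Decimal("10")
price = price_for_profit(target, cost, base, postage)

print(price)                                              # 25.92
print(price_for_profit(target, cost, with_ads, postage))  # 31.06
print(profit(price, cost, with_ads, postage).quantize(CENT))          # 6.12
print(profit(price, cost, base, postage, quantity=2).quantize(CENT))  # 25.27
```

The price is found by dividing by one minus the total rate, because the percentage fees grow with the price itself; a target of zero gives the break-even price. With these placeholder figures, an order that attracts the 15% Offsite Ads fee drops from about 10 to about 6 in profit, while a two-item order earns more than twice the single-item profit because the postage built into each price is paid only once.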

Shopify

Build, manage, and analyze your Shopify store

HubSpot

CRM context for every answer, insight, and action

Small Business

Pre-built workflows to help you run and grow your small business. Supports most of the tools you already use. You approve every step that touches money or customers. Install it, then ask Claude to help you get onboarded.

Stripe

Payment processing and financial infrastructure tools

MakeBox for Etsy

Etsy SEO, listing creation, keyword research and shop management for Etsy sellers. After installing, sign in to MakeBox once (in Codex: Settings, Plugins, MCPs, makebox, Authenticate); your Etsy shop is connected in MakeBox, never through this plugin.

Squarespace

Find a domain name for your next idea, and run your Squarespace store's orders, products and customers, all from Claude.
