Product Tracking Skills

AI agents that make SaaS products data-ready: scan the codebase, build a tracking plan, generate code

A complete AI-powered workflow for product analytics instrumentation. This plugin adds seven slash-command skills and a background watchdog agent that take you from zero to fully instrumented. They scan your codebase, build a tracking plan, and generate production-ready SDK wrapper code for 25+ analytics platforms, including Segment, Amplitude, Mixpanel, and PostHog.

The skills follow a structured lifecycle: start with /product-tracking-business-case to generate a stakeholder-ready justification, then /product-tracking-model-product to scan your codebase and map your product's entities and value flows. Run /product-tracking-audit-current-tracking to inventory what's already instrumented, /product-tracking-design-tracking-plan to produce an opinionated tracking plan with explicit deltas, and /product-tracking-generate-implementation-guide for SDK-specific patterns. Finally, /product-tracking-implement-tracking generates typed wrapper functions, identity management, and integration code ready for your codebase.
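
To make "typed wrapper functions" and "identity management" concrete, here is a minimal sketch of the general pattern, not the plugin's actual output. Every name in it (AnalyticsClient, Tracker, RecordingClient, the "Project Created" event and its properties) is hypothetical, and the two-method client interface is an assumption; real SDK signatures vary by platform.

```python
from dataclasses import asdict, dataclass
from typing import Any, Literal, Optional, Protocol


class AnalyticsClient(Protocol):
    """Assumed minimal interface; not the API of any real analytics SDK."""

    def identify(self, user_id: str, traits: dict[str, Any]) -> None: ...

    def track(self, user_id: str, event: str, properties: dict[str, Any]) -> None: ...


@dataclass(frozen=True)
class ProjectCreated:
    """Hypothetical event properties, as a tracking plan might define them."""

    project_id: str
    source: Literal["blank", "template"]


class Tracker:
    """Hypothetical wrapper: holds the current user, one method per event."""

    def __init__(self, client: AnalyticsClient) -> None:
        self._client = client
        self._user_id: Optional[str] = None

    def identify(self, user_id: str, traits: dict[str, Any]) -> None:
        # Remember the user so later events are attributed consistently.
        self._user_id = user_id
        self._client.identify(user_id, traits)

    def reset(self) -> None:
        # Call on logout so events are not attributed to the previous user.
        self._user_id = None

    def project_created(self, props: ProjectCreated) -> None:
        # Simplifying assumption: this event requires an identified user.
        if self._user_id is None:
            raise RuntimeError("identify() must be called before tracking")
        self._client.track(self._user_id, "Project Created", asdict(props))


class RecordingClient:
    """Hypothetical stand-in that stores calls instead of sending them."""

    def __init__(self) -> None:
        self.calls: list[tuple[Any, ...]] = []

    def identify(self, user_id: str, traits: dict[str, Any]) -> None:
        self.calls.append(("identify", user_id, traits))

    def track(self, user_id: str, event: str, properties: dict[str, Any]) -> None:
        self.calls.append(("track", user_id, event, properties))


client = RecordingClient()
tracker = Tracker(client)
tracker.identify("user_1", {"plan": "pro"})
tracker.project_created(ProjectCreated(project_id="p_1", source="template"))
```

Keeping each event name and its properties in one place lets a type checker catch misspelled properties, and switching platforms mostly means replacing the client rather than every call site.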

As your product evolves, use /product-tracking-instrument-new-feature to update your tracking plan when features ship or change. A background tracking watchdog agent monitors your commits and flags gaps in telemetry coverage automatically, keeping your analytics in sync with your product.
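
One simple way to picture a coverage gap is as a set difference between the events a plan calls for and the events the code actually sends. The sketch below assumes events are sent through calls shaped like track("Event Name", ...) and finds them with a regular expression. The function names, event names, and sample snippets are hypothetical, and the watchdog agent itself may work quite differently.

```python
import re

# Assumption: events are sent as track("Name", ...) with a literal string name.
TRACK_CALL = re.compile(r"""\btrack\(\s*["']([^"']+)["']""")


def find_tracked_events(source: str) -> set[str]:
    """Return the literal event names passed to track() in one source file."""
    return set(TRACK_CALL.findall(source))


def coverage_delta(planned: set[str], sources: list[str]) -> dict[str, list[str]]:
    """Compare planned events with the events found across source files."""
    found: set[str] = set()
    for source in sources:
        found |= find_tracked_events(source)
    return {
        "missing": sorted(planned - found),    # in the plan, not in the code
        "unplanned": sorted(found - planned),  # in the code, not in the plan
    }


# Hypothetical plan and file contents, for illustration only.
planned_events = {"Signed Up", "Project Created", "Invite Sent"}
files = [
    'analytics.track("Signed Up", props)',
    "analytics.track('Project Created', props)\nanalytics.track('Legacy Click')",
]

delta = coverage_delta(planned_events, files)
print(delta)  # {'missing': ['Invite Sent'], 'unplanned': ['Legacy Click']}
```

A pattern match like this misses event names built at runtime or passed through variables, so its results are better treated as hints to review than as a verdict.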

How to use: Try prompts like "model this product for tracking", "audit our current analytics", "design a tracking plan for our app", "generate Segment implementation code from our tracking plan", or "what tracking does this new feature need?" All artifacts are stored in a .telemetry/ directory for version control alongside your code.
