Productboard

Analyze customer feedback, develop your product roadmap, and automate product ops with Claude.

Productboard is the product management platform where teams capture customer feedback, plan features and initiatives, and write specs. This connector lets Claude work directly with that data.

Share a customer email or call notes, and Claude logs them as feedback so Productboard stays current. Ask a question in plain language, and Claude answers from your own product data. Pair it with a scheduled agent, and Claude takes on recurring product ops like creating status updates and flagging stale features. In Claude Code, engineers build from the current spec, so what gets built matches what the team agreed.

Claude sees only what you can see in Productboard. A workspace admin needs to turn on MCP access first.
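To make "flagging stale features" concrete, here is a minimal sketch of the kind of rule a scheduled agent might apply once it has fetched feature data. The Feature record, its field names, the status values, the 30-day threshold, and the sample data are all hypothetical; they are not Productboard's schema or the connector's own logic.

```python
from dataclasses import dataclass
from datetime import date, timedelta


@dataclass(frozen=True)
class Feature:
    # Hypothetical fields, not Productboard's actual schema.
    name: str
    status: str
    last_updated: date


def find_stale(features, today, max_age_days=30):
    """Return unreleased features not updated in max_age_days, oldest first."""
    # Assumption: 30 days is the team's definition of "stale".
    cutoff = today - timedelta(days=max_age_days)
    stale = [
        f for f in features
        if f.status != "released" and f.last_updated < cutoff
    ]
    return sorted(stale, key=lambda f: f.last_updated)


# Made-up sample data for illustration only.
today = date(2025, 3, 31)
features = [
    Feature("SSO login", "in progress", date(2025, 1, 15)),
    Feature("CSV export", "released", date(2024, 12, 1)),
    Feature("Dark mode", "planned", date(2025, 3, 20)),
]

report = [
    f"{f.name}: no update in {(today - f.last_updated).days} days"
    for f in find_stale(features, today)
]
print("\n".join(report))  # SSO login: no update in 75 days
```

Released features are skipped because a shipped item with no recent edits is usually finished rather than neglected.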

Tools

  • documents_create_comment
  • documents_create_document
  • documents_create_folder
  • documents_edit_document
  • documents_get_comments
  • documents_get_document
  • documents_get_document_guide
  • documents_move_item
  • documents_rename_item
  • documents_replace_document_content
  • documents_reply_to_comment
  • documents_resolve_mention
  • documents_search_product_documents
  • entities_describe_entity_hierarchy
  • entities_entity_operations
  • entities_get_entities
  • entities_get_entities_guide
  • entities_get_entity_relationships
  • entities_hybrid_search
  • entities_list_entity_field_names
  • entities_list_field_options
  • entities_list_portals
  • entities_manage_field_options
  • entities_search_entities
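Claude calls these tools for you, but it can help to see roughly what a call looks like. MCP messages use JSON-RPC 2.0, with tools/list to discover tools and tools/call to invoke one. The sketch below only builds those messages; it sends nothing. The helper names are the example's own, and the argument is left as a placeholder, since this page does not list each tool's parameters.

```python
import json


def build_list_request(request_id):
    """Ask the server for its tools and their input schemas."""
    return {"jsonrpc": "2.0", "id": request_id, "method": "tools/list"}


def build_tool_call(request_id, tool_name, arguments):
    """Wrap a tool name and its arguments in a tools/call request."""
    return {
        "jsonrpc": "2.0",
        "id": request_id,
        "method": "tools/call",
        "params": {"name": tool_name, "arguments": arguments},
    }


list_request = build_list_request(1)

# Fill in the argument name and value from the tool's input schema.
search_request = build_tool_call(
    2, "entities_search_entities", {"<argument_name>": "<value>"}
)

print(json.dumps(list_request))
print(json.dumps(search_request, indent=2))
```

The real argument names come from the input schema that tools/list returns for each tool, so a client should read that schema rather than hard-code guesses.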

Only use plugins from developers you trust. Anthropic does not control which tools developers make available and cannot verify that they will work as intended or that they won’t change.

Wispr Flow

Auto-connect

Your meetings, notes, and tasks from Wispr Flow, now native context for Claude.

By Wispr Flow

Notion

Auto-connect

Connect your Notion workspace to search, update, and power workflows across tools.

By Notion

Atlassian

Auto-connect

Search, read, and update Jira, Confluence, Bitbucket, Loom, and other Atlassian apps with your existing Atlassian permissions.

By Atlassian

HubSpot

Auto-connect

CRM context for every answer, insight, and action.

By HubSpot

Linear

Auto-connect

Manage issues, projects, and team workflows in Linear.

By Linear (Linear Orbit, Inc.)

Granola

Auto-connect

The AI notepad for meetings, now in Claude. Ask about your notes, transcripts, and meeting context.

By Granola
