Productised

AI-Powered Inbound for Claude

Create, edit, and manage AI-powered lead magnets and outcomes directly from Claude. Review submissions, surface your hottest leads, and track analytics without leaving the conversation. Custom branding, hosting, and domains are included.

Tools

  • add_brain_memory
  • add_brain_source
  • add_mcp_connection
  • add_node
  • apply_theme
  • brain_ask
  • clone_product
  • create_page
  • create_product
  • delete_brain_item
  • delete_node
  • delete_page
  • delete_product
  • enable_outbound_personalisation
  • generate_outbound_url
  • generate_outbound_urls_from_csv
  • generate_plan
  • generate_product
  • get_analytics
  • get_credits
  • get_design_system
  • get_domain_status
  • get_form_questions
  • get_hot_leads

Only use plugins from developers you trust. Anthropic does not control which tools developers make available and cannot verify that they will work as intended or that they won’t change.

Other plugins

Shopify

Build, manage, and analyze your Shopify store

By Shopify

HubSpot

Auto-connect

CRM context for every answer, insight, and action

By HubSpot

Firecrawl

Search and extract web data

By Firecrawl

Metricool Social Media Management

Schedule posts, and analyze and manage social media with AI

By Metricool

monday.com

Auto-connect

monday.com project management & CRM for projects, tasks, portfolios, boards, workflows, milestones, dependencies, forms, dashboards, cross-project portfolio status, and critical paths.

By monday.com

Windsor.ai

Report on Instagram, Meta Ads, Google Ads, Google Analytics, Google Search Console, Google Business Profile, YouTube, TikTok, LinkedIn & 350+ sources, and manage ads and posts.

By Windsor.ai
