Productive

Run projects, tasks, time tracking, budgets, and invoicing in your Productive workspace, straight from chat.

Productive is an agency management platform that connects sales, projects, resourcing, time tracking, budgeting, and invoicing in one place. This connector gives Claude secure access to your Productive workspace so you can look things up and make changes without switching tabs.

Ask about your open tasks, log time against a project, check where a budget stands, or draft a page. Claude works with your live data and respects the same permissions you have in the app.

What you can do:

Project management. Create and update projects, tasks, and subtasks, including their assignees, due dates, statuses, and dependencies.

Time tracking. Log, update, and delete time entries, start and stop timers, and manage timesheet submissions.

Budgeting and finances. Read and create invoices, expenses, payments, and purchase orders, and check budget and margin status.

Sales CRM. Access and update your deals pipeline, companies, contacts, and proposals.

Resourcing. View team bookings, time off, and service allocations.

People and organization. Look up people, teams, roles, and reporting structure.

Docs. Create, edit, and delete pages and comments.

Reporting. Query reports across budgets, time, financials, projects, and people.

Access and security. Each user connects individually with their own Productive login, and the connection authorizes access only to that account. One connection covers one Productive organization at a time. A separate Sandbox server is available for testing without touching live data.
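
These scoping rules can be pictured as a simple check. This is a minimal sketch, not Productive's implementation: the Connection type, its fields, the in_scope helper, and the example values are all hypothetical.

```python
from dataclasses import dataclass


@dataclass(frozen=True)
class Connection:
    """Hypothetical model of one connection; not Productive's actual schema."""

    user: str  # the login that authorized the connection
    organization: str  # the single organization it covers


def in_scope(conn: Connection, user: str, organization: str) -> bool:
    """Hypothetical check: user and organization must both match."""
    return (
        conn.user == user
        and conn.organization == organization
    )


# Hypothetical example values.
test_conn = Connection("alex@example.com", "example-agency")
print(in_scope(test_conn, "alex@example.com", "example-agency"))  # True
print(in_scope(test_conn, "alex@example.com", "other-agency"))    # False
```

In this sketch, a connection never matches a request for another organization. Your in-app permissions still decide what you can read or change.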

Tools

  • create_resource
  • delete_resource
  • describe_report
  • describe_resource
  • get_current_person_and_organization
  • load_resource
  • load_skills
  • perform_action
  • productive_domain
  • query_report
  • query_resources
  • read_file_from_url
  • search_organization_data
  • search_project_data
  • search_records
  • search_resource
  • update_resource
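
Claude calls these tools for you, but it can help to see what a call might look like. This is a minimal sketch, assuming the connector speaks the Model Context Protocol (MCP), where a tool is invoked with a JSON-RPC 2.0 tools/call request. The build_tool_call helper is hypothetical, and the arguments are left as an empty placeholder, since the tools' input schemas are not listed here.

```python
import json
from typing import Optional

# A subset of the tool names listed for this connector.
KNOWN_TOOLS = {
    "get_current_person_and_organization",
    "query_report",
    "search_records",
}


def build_tool_call(request_id: int, name: str, arguments: Optional[dict] = None) -> str:
    """Hypothetical helper: serialize a tools/call request (assumes MCP)."""
    if name not in KNOWN_TOOLS:
        raise ValueError(f"unknown tool: {name}")
    request = {
        "jsonrpc": "2.0",
        "id": request_id,
        "method": "tools/call",
        "params": {"name": name, "arguments": arguments or {}},
    }
    return json.dumps(request)


# Placeholder: fill in arguments from the tool's input schema.
message = build_tool_call(1, "get_current_person_and_organization")
print(message)
```

The sketch only builds the message and does not send it. In MCP, a client would normally fetch the tool names and their input schemas with a tools/list request rather than hard-coding them.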

Only use plugins from developers you trust. Anthropic does not control which tools developers make available and cannot verify that they will work as intended or that they won’t change.
