Productivity

Manage tasks, plan your day, and build up memory of important context about your work. Syncs with your calendar, email, and chat to keep everything organized and on track.

Productivity gives Claude a persistent understanding of your work through task management, workplace memory, and a visual dashboard. Claude learns your people, projects, and terminology so it acts like a colleague, not a chatbot.

The plugin manages a markdown task list that Claude reads, writes, and executes against. Add tasks naturally in conversation, and Claude tracks their status, triages stale items, and syncs with external tools. A two-tier memory system teaches Claude your shorthand: say "ask todd to do the PSR for oracle" and Claude knows exactly who to ask, what to ask for, and which deal you mean.
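
One way to picture a two-tier memory is a small, frequently used tier that gets checked first, backed by a larger tier for everything else. Here is a minimal sketch under that assumption. The tier layout, the names HOT_MEMORY, DEEP_MEMORY, and resolve, and the stored entries are all hypothetical, not the plugin's actual design.

```python
import re

# Hypothetical tier 1: a small set of frequently used shorthand, checked first.
HOT_MEMORY = {"todd": "person: Todd", "psr": "deliverable: PSR"}

# Hypothetical tier 2: a larger store, checked only when tier 1 has no entry.
DEEP_MEMORY = {"oracle": "deal: Oracle"}


def resolve(request):
    """Hypothetical helper: map each known shorthand word to its stored meaning."""
    found = {}
    for word in re.findall(r"[a-z0-9]+", request.lower()):
        if word in HOT_MEMORY:
            found[word] = HOT_MEMORY[word]
        elif word in DEEP_MEMORY:
            found[word] = DEEP_MEMORY[word]
        # Words found in neither tier ("ask", "the", ...) are ignored.
    return found


resolved = resolve("ask todd to do the PSR for oracle")
print(resolved)
# {'todd': 'person: Todd', 'psr': 'deliverable: PSR', 'oracle': 'deal: Oracle'}
```

Keeping the first tier small means the shorthand you use most stays close at hand, while the second tier can grow as your work does.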

Use /start to initialize tasks, memory, and the visual dashboard. Use /update to quickly triage stale items and check for memory gaps, or /update --comprehensive to run a deep scan of email, calendar, and chat that surfaces missed to-dos and suggests new memories.
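
To get a feel for what triaging stale items can involve, here is a rough sketch that flags open tasks in a markdown list that have been active for 30 or more days, one of the checks that /update uses. The line format, the "active since" date, the sample tasks, and the stale_tasks helper are this sketch's own, for illustration, not how /update is implemented.

```python
import re
from datetime import date

# Hypothetical task list; the "(active since ...)" suffix is this sketch's own format.
TASKS = """\
- [ ] Draft PSR for Oracle (active since 2025-01-02)
- [x] Book planning meeting (active since 2025-01-03)
- [ ] Reply to Todd (active since 2025-01-18)
"""

# Captures the checkbox mark, the task title, and the active-since date.
TASK_RE = re.compile(r"^- \[( |x)\] (.+) \(active since (\d{4}-\d{2}-\d{2})\)$")
STALE_DAYS = 30  # /update flags tasks in Active for 30+ days.


def stale_tasks(markdown, today):
    """Hypothetical helper: return open tasks active for STALE_DAYS or more."""
    stale = []
    for line in markdown.splitlines():
        match = TASK_RE.match(line)
        if match is None:
            continue  # Skip lines that are not tasks.
        mark, title, since = match.groups()
        age_days = (today - date.fromisoformat(since)).days
        if mark == " " and age_days >= STALE_DAYS:
            stale.append(title)
    return stale


stale = stale_tasks(TASKS, today=date(2025, 2, 5))
print(stale)  # ['Draft PSR for Oracle']
```

Completed tasks are skipped no matter how old they are, so only open work comes up for review.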

Connect your chat, email, calendar, knowledge base, and project tracker via MCP (Model Context Protocol) to discover action items and sync tasks automatically.
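
When several tools are connected, the same action item can show up in more than one place. This minimal sketch assumes items have already been pulled from the connected tools and shows one simple way to keep only the ones that are new. The (source, title) pairs, the case- and whitespace-insensitive matching, and the normalize and suggest_new helpers are hypothetical, not the plugin's sync logic.

```python
def normalize(title):
    """Hypothetical matching rule: ignore case and extra whitespace."""
    return " ".join(title.lower().split())


def suggest_new(existing, discovered):
    """Hypothetical helper: format unseen action items as markdown tasks."""
    seen = {normalize(title) for title in existing}
    suggestions = []
    for source, title in discovered:
        key = normalize(title)
        if key not in seen:
            seen.add(key)  # Also drops repeats across different sources.
            suggestions.append(f"- [ ] {title} (from {source})")
    return suggestions


# Hypothetical sample data standing in for results from connected tools.
existing_tasks = ["Reply to Todd"]
discovered_items = [
    ("email", "reply to  todd"),
    ("chat", "Send agenda"),
    ("calendar", "send agenda"),
]

new_tasks = suggest_new(existing_tasks, discovered_items)
print(new_tasks)  # ['- [ ] Send agenda (from chat)']
```

Text matching like this only catches near-identical titles, so differently worded duplicates would need a smarter comparison.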

Other plugins

Slack

Slack AI tools for users and developers: interact with your workspace via the Slack MCP server and use skills to develop Slack apps.

Data

Write SQL, explore datasets, and generate insights faster. Build visualizations and dashboards, and turn raw data into clear stories for stakeholders.

Adobe

Brings together Adobe Creative Cloud tools for images, vectors, design, and video. Edit multiple assets at once, adapt for different platforms, and complete multi-step creative workflows for polished results.

ZoomInfo

Search companies and contacts, enrich leads, find lookalikes, and get AI-ranked contact recommendations. Pre-built skills chain multiple ZoomInfo tools into complete B2B sales workflows.

Apollo

Prospect, enrich leads, load outreach sequences, and query sales analytics with Apollo.io through a one-click MCP server integration for Claude Code and Cowork.

BigQuery

Connect to BigQuery, query your datasets, and generate insights from the data.