Profound

Pull Profound Visibility, Citation, and AI Bot Visit Data

Access all of your Profound data (visibility, citations, and AI bot traffic) directly from Claude. Build automated reports, alerts, and other workflows on top of your marketing data.

Tools

  • search_docs
  • execute

Only use plugins from developers you trust. Anthropic does not control which tools developers make available and cannot verify that they will work as intended or that they won’t change.

Other plugins

Metricool Social Media Management

Schedule posts, and analyze and manage social media with AI.

Windsor.ai

Report on Instagram, Meta Ads, Google Ads, Google Analytics, Google Search Console, Google Business Profile, YouTube, TikTok, LinkedIn, and 350+ sources. Manage ads and posts.

Windsor.ai for Social Media

Analyze and post organic social content across Instagram, Facebook, TikTok, YouTube, LinkedIn, Threads, and Google Business Profile. Reply to comments and reviews, and update videos and listings.

Marketing

Create content, plan campaigns, and analyze performance across marketing channels. Maintain brand voice consistency, track competitors, and report on what's working.

Supermetrics Marketing Analytics

Analyze and manage ad campaigns and social media, with PPC, SEO, ecommerce, and social media analytics. Covers Google Ads, Meta Ads, Facebook Ads, TikTok Ads, LinkedIn Ads, Instagram, Google Analytics, Search Console, and more.

Buffer

Plan, schedule, and analyze your social media posts.
