Project Artifact

Generate and publish a project status artifact: an opinionated, tabbed status page covering the overview and success criteria, the workstream sequence, and next steps, plus background, plan, risks and open questions, and decisions/FAQ when they earn a tab. The page is published via the built-in Artifact tool to a claude.ai page that is private by default and that the user can share with teammates. Each artifact is backed by a per-project config, so "refresh the artifact" re-gathers live state, redeploys to the same URL, and reports only the delta.

  • Installs: 1,034

Generate a polished, tabbed project status page and publish it as a shareable claude.ai artifact. It is designed for migrations, launches, research efforts, and any initiative with multiple workstreams tracked over time. The artifact includes an overview with success criteria, a workstream sequence view, and a persistent "next steps" strip. Optional tabs for background, plan, risks, and decisions appear only when they have substantive content.
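
One way to picture the "only when substantive" rule is as a filter over optional sections. This is a minimal sketch, not the plugin's own logic: it only shows that an optional tab with no content is left out.

```python
# "Next steps" is a persistent strip, so it is not a tab.
CORE_TABS = ["overview", "workstreams"]
OPTIONAL_TABS = ["background", "plan", "risks", "decisions"]


def select_tabs(sections):
    """Return the core tabs plus each optional tab that has content."""
    earned = [
        tab for tab in OPTIONAL_TABS
        if sections.get(tab, "").strip()
    ]
    return CORE_TABS + earned


# Illustrative input: "plan" is empty; "background" and "decisions" are missing.
tabs = select_tabs({
    "plan": "",
    "risks": "Backfill may exceed the maintenance window",
})
print(tabs)  # ['overview', 'workstreams', 'risks']
```

Iterating over a fixed list keeps the tab order stable no matter which optional tabs qualify.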

Each artifact is backed by a per-project config stored on your machine. When you refresh, the plugin re-gathers live state, redeploys to the same URL, and reports only what changed since the last render. Your team sees the most recently refreshed status at a single stable link. Pages are private by default and can be shared from the claude.ai viewer.
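
Reporting only the delta amounts to comparing fresh state against what the last render saw. The sketch below compares two sample mappings from workstream name to status; the function is the example's own, not the plugin's code.

```python
def diff_status(previous, current):
    """Compare two {workstream: status} mappings and return what changed."""
    shared = sorted(previous.keys() & current.keys())
    return {
        "added": sorted(current.keys() - previous.keys()),
        "removed": sorted(previous.keys() - current.keys()),
        "changed": {
            name: (previous[name], current[name])
            for name in shared
            if previous[name] != current[name]
        },
    }


# Illustrative workstreams.
previous = {"schema": "now", "backfill": "next"}
current = {"schema": "done", "backfill": "next", "cutover": "next"}
delta = diff_status(previous, current)

print(delta["added"])    # ['cutover']
print(delta["changed"])  # {'schema': ('now', 'done')}
```

Unchanged workstreams such as backfill drop out of the summary entirely.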

For PR-driven software projects, the plugin automatically orders pull requests by dependency and pulls live PR status, CI check results, and unresolved review threads via the gh CLI. Status pills (done, now, next, warn) give an at-a-glance view of progress. The page supports light and dark mode, is fully responsive, and embeds all styles inline, so it has no external dependencies.

How to use: Run /project-artifact my-project and point it at your project sources (repos, docs, trackers). The plugin gathers context, generates a self-contained HTML page, and publishes it as a private artifact. To update it later, say "refresh the artifact"; the plugin redeploys to the same URL and summarizes what changed. The built-in Artifact tool (claude.ai login) is required. The gh CLI is optional but recommended for GitHub-based projects.
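
To show what "self-contained" can mean in practice, here is a minimal sketch of a one-file page with inline CSS, a dark-mode media query, and status pills. The markup, colors, class names, and function are assumptions for illustration, not the plugin's template.

```python
from html import escape

# Assumed styles, embedded inline so the page loads no external stylesheet.
CSS = """
:root { color-scheme: light dark; --bg: #ffffff; --fg: #1a1a1a; }
@media (prefers-color-scheme: dark) { :root { --bg: #161616; --fg: #eeeeee; } }
body { background: var(--bg); color: var(--fg); font-family: sans-serif;
       max-width: 60rem; margin: 0 auto; padding: 1rem; }
.pill { border-radius: 1rem; padding: 0 0.6rem; color: #ffffff; }
.done { background: #2e7d32; } .now { background: #1565c0; }
.next { background: #616161; } .warn { background: #b45309; }
"""


def render_page(title, statuses):
    """Return one HTML string for a {workstream: pill} mapping."""
    # Escape gathered text so names from repos or trackers cannot inject markup.
    items = "".join(
        f'<li>{escape(name)} <span class="pill {escape(pill)}">{escape(pill)}</span></li>'
        for name, pill in statuses.items()
    )
    return (
        '<!DOCTYPE html><html lang="en"><head><meta charset="utf-8">'
        '<meta name="viewport" content="width=device-width, initial-scale=1">'
        f"<title>{escape(title)}</title><style>{CSS}</style></head>"
        f"<body><h1>{escape(title)}</h1><ul>{items}</ul></body></html>"
    )


# Illustrative workstreams.
page = render_page("my-project", {"Schema & data": "done", "Cutover": "next"})
```

Because the output is a single string with no linked assets, publishing an update means replacing one file.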

Other plugins

Frontend Design

Frontend design skill for UI/UX implementation

Superpowers

Core skills library for Claude Code: TDD, debugging, collaboration patterns, and proven techniques

Code Review

Automated code review for pull requests using multiple specialized agents with confidence-based scoring

Context7

Upstash Context7 MCP server for up-to-date documentation lookup. Connects to Context7's hosted remote MCP server (https://mcp.context7.com/mcp) to pull version-specific documentation and code examples directly from source repositories into your LLM context. No local Node.js or npx is required. Authenticate with Context7 when prompted.

Code Simplifier

Agent that simplifies and refines code for clarity, consistency, and maintainability while preserving functionality

Playwright

Browser automation and end-to-end testing MCP server by Microsoft. Enables Claude to interact with web pages, take screenshots, fill forms, click elements, and perform automated browser testing workflows.