Promptless

Search, read, and edit your documentation

Connect Promptless to Claude to keep your documentation accurate and up to date without leaving the conversation. Claude can search across every page, read and edit content directly, and ship changes. Use it to fix outdated pages after a product change, draft new content alongside the code it documents, or reorganize sections as your product grows.

Tools

  • answer_task_question
  • close_suggestion
  • connect_integration
  • edit_documentation_file
  • get_account_status
  • get_suggestion_diff
  • get_task_status
  • list_doc_collections
  • list_documentation_files
  • list_recent_tasks
  • read_documentation_file
  • request_changes
  • search_documentation
  • search_suggestions
  • send_task_message
  • submit_documentation_task
  • update_suggestion
  • wait_for_task_update
  • write_documentation_file

Only use plugins from developers you trust. Anthropic does not control which tools developers make available and cannot verify that they will work as intended or that they won’t change.

Other plugins

Atlassian

Auto-connect

Search, read, and update Jira, Confluence, Bitbucket, Loom, and other Atlassian apps with your existing Atlassian permissions.

By Atlassian

HubSpot

Auto-connect

CRM context for every answer, insight, and action

By HubSpot

Linear

Auto-connect

Manage issues, projects & team workflows in Linear

By Linear (Linear Orbit, Inc.)

Wispr Flow

Auto-connect

Your meetings, notes, and tasks from Wispr Flow, now available as native context for Claude.

By Wispr Flow

Notion

Auto-connect

Connect your Notion workspace to search, update, and power workflows across tools

By Notion

Supabase

Auto-connect

Manage databases, authentication, and storage

By Supabase
