PropertyMe
Anthropic verified
Connect PropertyMe to Claude to access deeper insights and get more from your portfolios. Connected data includes properties, jobs, tasks, inspections, contacts and more.
Other plugins
Frontend Design
Anthropic verified
Frontend design skill for UI/UX implementation
Superpowers
Anthropic verified
Core skills library for Claude Code: TDD, debugging, collaboration patterns, and proven techniques
Code Review
Anthropic verified
Automated code review for pull requests using multiple specialized agents with confidence-based scoring
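
One way confidence-based scoring across several agents could work is sketched here: merge duplicate findings, then report only those at or above a cutoff. This is not the plugin's implementation. The 0 to 100 scale and the threshold of 80 match the plugin's confidence scale and default threshold. The Finding type, the merge_findings helper, and the sample data are all hypothetical.

```python
from dataclasses import dataclass

THRESHOLD = 80  # The plugin's default threshold on its 0-100 scale.


@dataclass(frozen=True)
class Finding:
    """Hypothetical record of one issue reported by one review agent."""
    agent: str
    location: str
    message: str
    confidence: int


def merge_findings(findings, threshold=THRESHOLD):
    """Hypothetical helper: deduplicate, filter, and rank findings."""
    best = {}
    for finding in findings:
        # Treat the same message at the same location as one issue and
        # keep the report with the highest confidence.
        key = (finding.location, finding.message)
        if key not in best or finding.confidence > best[key].confidence:
            best[key] = finding
    kept = [f for f in best.values() if f.confidence >= threshold]
    # Highest-confidence findings come first.
    return sorted(kept, key=lambda f: f.confidence, reverse=True)


# Made-up sample input from three hypothetical agents.
reports = [
    Finding("bugs", "app.py:10", "possible None dereference", 90),
    Finding("style", "app.py:22", "unclear variable name", 40),
    Finding("history", "app.py:10", "possible None dereference", 70),
]
results = merge_findings(reports)
for item in results:
    print(item.location, item.message, item.confidence)
# prints: app.py:10 possible None dereference 90
```

A higher threshold reduces noise on the pull request at the cost of hiding some real but low-confidence issues.
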
Context7
Anthropic verified
Upstash Context7 MCP server for up-to-date documentation lookup. Connects to Context7's hosted remote MCP server (https://mcp.context7.com/mcp) to pull version-specific documentation and code examples directly from source repositories into your LLM context. No local Node.js or npx installation is required. Authenticate with Context7 when prompted.
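
A minimal sketch of what a client entry for the hosted server might look like, showing why no local runtime is needed: the entry holds a URL rather than a command to launch. Only the URL comes from the listing. The mcpServers, type, and url keys, the "context7" entry name, and the remote_server_config helper are assumptions, so check them against your client's documentation.

```python
import json

CONTEXT7_URL = "https://mcp.context7.com/mcp"  # URL from the listing.


def remote_server_config(name, url):
    """Hypothetical helper: build a config entry for a remote MCP server."""
    # Assumption: the client expects "mcpServers", "type", and "url" keys.
    # There is no "command" key because no local process is started.
    return {"mcpServers": {name: {"type": "http", "url": url}}}


# Assumption: "context7" is an arbitrary entry name.
config = remote_server_config("context7", CONTEXT7_URL)
print(json.dumps(config, indent=2))
```

The sketch stores no credentials, since authentication happens when Context7 prompts for it.
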
Code Simplifier
Anthropic verified
Agent that simplifies and refines code for clarity, consistency, and maintainability while preserving functionality
Playwright
Anthropic verified
Browser automation and end-to-end testing MCP server by Microsoft. Enables Claude to interact with web pages, take screenshots, fill forms, click elements, and perform automated browser testing workflows.
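
MCP clients invoke a server's tools with JSON-RPC 2.0 "tools/call" requests, so a browser workflow amounts to a sequence of such calls. The rough sketch here only builds the messages and does not send them. The tool names (browser_navigate, browser_take_screenshot), their arguments, the example URL, and the build_calls helper are assumptions; a server's actual tools can be discovered with a "tools/list" request.

```python
import json


def build_calls(steps):
    """Hypothetical helper: turn (tool, arguments) pairs into requests."""
    return [
        {
            "jsonrpc": "2.0",
            "id": request_id,  # Unique id used to match each response.
            "method": "tools/call",
            "params": {"name": tool, "arguments": arguments},
        }
        for request_id, (tool, arguments) in enumerate(steps, start=1)
    ]


# Assumption: these tool names and arguments are illustrative only.
workflow = [
    ("browser_navigate", {"url": "https://example.com"}),
    ("browser_take_screenshot", {}),
]
calls = build_calls(workflow)
for call in calls:
    print(json.dumps(call))  # One serialized request per line.
```

In practice a client would usually wait for each response before choosing the next step, because filling a form or clicking an element depends on what the page currently shows.
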