Proposal & eSign Proposals - Automations.app

Write business and marketing proposals, draft contracts and client documents, and prepare them for e-signature. Plan signature fields and signing order, review signed PDFs, and identify when eIDAS requirements need a closer look.

  • Developer tier: Verified. Verified plugins come from developers whose identity Anthropic has verified.
  • Made by Automations.app

What’s included

  • contracts-and-client-documents: Turn confirmed proposal terms into drafts for contracts, client documents, renewals, handoffs, or changes.
  • creative-and-digital-proposals: Write client proposals for design, UX, web builds, IT, cybersecurity, CRM, software, and other digital services.
  • esign-proposals-and-documents: Prepare proposals, contracts, and documents for e-signature, plan signer order and signature fields, review signed PDF evidence, and identify eIDAS questions.
  • events-and-field-services-proposals: Write event, photography, catering, construction, field services, facilities, and logistics proposals.
  • marketing-proposals: Write marketing proposals for paid ads, SEO, CRO, social, PR, email, copywriting, and content programs.
  • pricing-and-proposal-options: Build quote tables, commercial options, milestone invoices, and assumptions for proposals.

Google Drive

Search, read, and upload files instantly

Microsoft 365

Access SharePoint, OneDrive, Outlook, and Teams directly in Claude

Slack

Auto-connect

Send messages, create canvases, and fetch Slack data

Notion

Auto-connect

Connect your Notion workspace to search, update, and power workflows across tools

Atlassian

Auto-connect

Search, read, and update Jira, Confluence, Bitbucket, Loom, and other Atlassian apps with your existing Atlassian permissions

HubSpot

Auto-connect

CRM context for every answer, insight, and action
