Propper

Create, send, and track agreements for e-signature — generate documents from templates, place signature fields, route for signing, and monitor status.

What’s included

  • Propper: Connects to mcp.propper.ai

  • agreement-starter-pack: Install a library of ready-to-use agreement templates (mutual and one-way NDA, contractor and consulting agreements, SOW, MSA, offer letter, waiver, and settlement release). Use when someone needs a t…
  • agreement-workflows: Shared vocabulary for agreement work, covering recipient roles and signing order, the confirmation wording required before anything that emails a signer or destroys data, and the boundary between extracting f…
  • build-gen-template: Turn a document that gets rewritten for every customer into a reusable template. Find the values that change between copies, replace them with merge fields, declare the data behind them, and embed si…
  • compare-contract-versions: Compare two versions of the same agreement and report exactly what changed, including clauses added, removed or reworded, altered amounts, dates and party names, renumbered sections, and changes to the signatu…
  • embed-signing-in-your-app: Build e-signature into an application. Authenticate against the API, create an agreement and place fields from code, let a user sign inside your own UI instead of leaving for email, and receive signe…
  • extract-contract-dates: Pull every date, deadline and notice window out of an agreement and turn them into a dated list, including effective date, term and expiry, auto-renewal with the notice deadline that precedes it, termination r…
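
The dated list that extract-contract-dates describes involves some date arithmetic, because an auto-renewal notice deadline falls before the expiry date. Here is a minimal sketch of that one step, assuming the terms have already been read out of the agreement and the notice period counts calendar days back from expiry. AgreementTerms, dated_list, the field names, and the sample values are all hypothetical and are not part of Propper's API.

```python
from dataclasses import dataclass
from datetime import date, timedelta


@dataclass(frozen=True)
class AgreementTerms:
    """Hypothetical container for terms already extracted from an agreement."""
    effective: date
    expiry: date
    auto_renews: bool
    notice_days: int  # assumption: calendar days counted back from expiry


def dated_list(terms: AgreementTerms) -> list[tuple[date, str]]:
    """Hypothetical helper: return (date, label) pairs in chronological order."""
    events = [
        (terms.effective, "Effective date"),
        (terms.expiry, "Term expires"),
    ]
    if terms.auto_renews:
        # The notice deadline precedes expiry by the notice period.
        deadline = terms.expiry - timedelta(days=terms.notice_days)
        events.append((deadline, "Last day to give non-renewal notice"))
    return sorted(events)


# Illustrative values only.
sample = AgreementTerms(
    effective=date(2025, 1, 1),
    expiry=date(2025, 12, 31),
    auto_renews=True,
    notice_days=60,
)

for day, label in dated_list(sample):
    print(day.isoformat(), label)
# 2025-01-01 Effective date
# 2025-11-01 Last day to give non-renewal notice
# 2025-12-31 Term expires
```

Sorting by date puts the notice deadline ahead of the expiry it depends on. An agreement that counts business days, or measures notice from a different date, would need a different calculation.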

Google Drive

Search, read, and upload files instantly

Microsoft 365

Access SharePoint, OneDrive, Outlook, and Teams directly in Claude

Slack

Auto-connect

Send messages, create canvases, and fetch Slack data

Notion

Auto-connect

Connect your Notion workspace to search, update, and power workflows across tools

Atlassian

Auto-connect

Search, read, and update Jira, Confluence, Bitbucket, Loom, and other Atlassian apps with your existing Atlassian permissions

Linear

Auto-connect

Manage issues, projects & team workflows in Linear
