Proxy Mail QA

Test inboxes for your app's sign-up, login-code, magic-link and password-reset emails. Get a test address, receive the code or link the moment it arrives (never the rest of the email), and find out why when an email doesn't come.
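
A test that uses an inbox like this roughly amounts to polling an address and keeping only the code or link. Here is a minimal sketch of that pattern, not Proxy Mail QA's actual API: the `fetch` callback, the `wait_for_secret` helper, the six-digit code format, the https link pattern and the timeout values are all hypothetical.

```python
import re
import time
from typing import Callable, Optional

# Assumption: codes are six digits and links are https URLs.
PATTERNS = {
    "code": re.compile(r"\b\d{6}\b"),
    "link": re.compile(r"https://\S+"),
}


def wait_for_secret(
    fetch: Callable[[str], Optional[str]],  # hypothetical: latest email body, or None
    address: str,
    kind: str,
    timeout: float = 30.0,
    interval: float = 1.0,
) -> str:
    """Poll an inbox and return only the first matching code or link."""
    pattern = PATTERNS[kind]
    deadline = time.monotonic() + timeout
    saw_email = False
    while True:
        body = fetch(address)
        if body is not None:
            saw_email = True
            match = pattern.search(body)
            if match:
                return match.group(0)  # the rest of the email is discarded
        if time.monotonic() >= deadline:
            # Separate "nothing arrived" from "arrived without a match".
            reason = f"email had no {kind}" if saw_email else "no email arrived"
            raise TimeoutError(f"{address}: {reason}")
        time.sleep(interval)


# Fake inbox: empty on the first poll, then the email shows up.
replies = iter([None, "Your code is 482913. Thanks for signing up!"])
secret = wait_for_secret(lambda _: next(replies), "tester@example.com", "code", interval=0)
print(secret)  # 482913
```

The caller names the kind of secret it expects, so a footer link in a login-code email is not mistaken for the answer.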

What’s included

  • Proxymail QaConnects to api.proxymail.qa

  • account-email-audit: Audits every account email an app sends (sign-up verification and its resend, password reset, sign-in code or magic link, invite, email change) with Proxy Mail QA. Triggers each one in the app, chec…
  • age-and-region-testing: Tests an app's age gate, parental consent, 18+ or 21+ content and country rules with Proxy Mail QA test accounts that each have an exact age or a country: under 13, teenagers, someone who turns 18 to…
  • auth-regression-pack: Runs a repeatable check of an app's sign-up, password-reset and invitation emails and links with Proxy Mail QA, including link reuse and replaced links, ending in a report that says what changed since…
  • email-delivery-troubleshooting: Finds out why an app's sign-up, verification, login-code, magic-link, password-reset or invite emails aren't arriving, and fixes the cause. Covers email providers in sandbox or test mode (Amazon SES,…
  • marketing-email-testing: Tests an app's marketing and offer emails with Proxy Mail QA: welcome coupons and checkout, one offer per person, unsubscribing that sticks, consent rules by country, welcome series timing and spam ri…
  • mobile-sign-up-testing: Tests sign-up, email verification codes, magic links and password resets in iOS, Android, React Native, Expo and Flutter apps with disposable Proxy Mail QA inboxes, either by driving the iOS Simulator…
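
Testing an age gate with accounts of an exact age, as age-and-region-testing describes, comes down to picking birthdates on either side of each threshold (13, 18, 21). A minimal sketch of that arithmetic follows; the function names and the fixed test date are hypothetical, and it is not how Proxy Mail QA necessarily builds its test accounts.

```python
from datetime import date, timedelta


def age_on(birth: date, today: date) -> int:
    """Whole years of age; subtract one if this year's birthday is still ahead."""
    not_yet = (today.month, today.day) < (birth.month, birth.day)
    return today.year - birth.year - not_yet


def latest_birthdate(years: int, today: date) -> date:
    """Latest birthdate whose owner is at least `years` old on `today`."""
    try:
        return today.replace(year=today.year - years)
    except ValueError:
        # today is 29 February and the target year is not a leap year.
        return date(today.year - years, 2, 28)


def boundary_cases(threshold: int, today: date) -> dict:
    """One birthdate that just meets the threshold, one that misses by a day."""
    just_old_enough = latest_birthdate(threshold, today)
    return {
        "allowed": just_old_enough,
        "blocked": just_old_enough + timedelta(days=1),
    }


# Assumption: a fixed date keeps the cases repeatable between runs.
TODAY = date(2025, 6, 15)
cases = {t: boundary_cases(t, TODAY) for t in (13, 18, 21)}
print(cases[18]["allowed"], cases[18]["blocked"])  # 2007-06-15 2007-06-16
```

The two birthdates sit one day apart, so an off-by-one error in the app's age check shows up as a wrong allow or a wrong block.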

Superpowers

Core skills library for Claude Code: TDD, debugging, collaboration patterns, and proven techniques

Supabase

Auto-connect

Manage databases, authentication, and storage

Cloudflare

Build websites and applications, and manage your Cloudflare account

Playwright

Browser automation and end-to-end testing MCP server by Microsoft. Enables Claude to interact with web pages, take screenshots, fill forms, click elements, and perform automated browser testing workflows.

Gmail

Draft replies, summarize threads, and search your inbox

Microsoft 365

Access SharePoint, OneDrive, Outlook, and Teams directly in Claude
