Public Holdings

View your Public portfolio and market data, and preflight trades.

Bring your Public investment portfolio directly into Claude. With this connector, you can check your holdings, research assets, and preflight trades across equities, options, bonds, and crypto, all from inside Claude. There are no commissions, and you can earn rebates on every stock and ETF options contract you trade. Skip the friction of switching apps and execute your entire investing strategy with simple, plain-English prompts.

Tools

  • check_setup
  • get_accounts
  • get_all_instruments
  • get_bond_details
  • get_current_event
  • get_event_categories
  • get_event_contract_bars
  • get_event_details
  • get_event_summary
  • get_history
  • get_instrument
  • get_option_chain
  • get_option_expirations
  • get_option_greek
  • get_option_greeks
  • get_order
  • get_orders
  • get_portfolio
  • get_price_history
  • get_quotes
  • get_strategy_quote
  • get_tax_lots
  • get_tax_lots_csv
  • get_tax_lots_for_symbol

Only use plugins from developers you trust. Anthropic does not control which tools developers make available and cannot verify that they will work as intended or that they won’t change.

Intuit Accountant Suite

Beta

Categorize, reconcile, close, and report on QuickBooks client books. Built for accounting and bookkeeping firms.

Intuit QuickBooks

Categorize bank transactions, reconcile accounts, send invoices, and run reports with QuickBooks in Claude.

Pennylane

Ask Claude about your Pennylane data (read-only): invoices, bank transactions, ledger, financial statements, and VAT.

AnythingMCP

Connect Claude to SAP, weclapp, DATEV, Odoo, Etsy, Shopware, Billbee, Sendcloud, Deutsche Bahn, Telegram, Bundesbank, and 180+ business APIs, or turn any REST, SOAP, GraphQL, or SQL API into MCP tools.

Gemini

Connect AI assistants to live crypto markets, prediction markets, and your trading accounts, all through our secure, read-only plugin.

etoro

etoro. Where Our Collective Intelligence Meets Your Claude
