PubMatic

Manage campaigns, deals, reporting, and inventory in PubMatic directly from Claude using natural language.

The PubMatic MCP connector brings agentic AdTech into Claude. Connect your PubMatic account to run reporting, troubleshoot and manage deals, and configure inventory through conversational prompts.

Available tools depend on your PubMatic account type. The connector shows only the tools your authenticated account is entitled to.

Key capabilities:

Reporting and insights (Publisher): report on publisher performance and troubleshoot deals

Fee transparency (Buyer or Activate Advertiser): get visibility into advertiser fees

Campaign and media-buy management (Buyer or Activate Advertiser): create, update, and monitor Activate media buys, and set up brand lift studies

Deal and PMP (private marketplace) operations (Publisher): create, update, pause, and resume deals

Catalog and targeting (Buyer or Activate Advertiser): geo-locations, devices, ad sizes, creatives, audiences, products, and deal lists

DSP onboarding (Demand Partner): submit demand-side platform (DSP) details and go-live configuration

Inventory (Publisher): create sites and ad tags
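
The account-based gating above can be pictured as a lookup from capability to eligible account types. This is a minimal sketch, not PubMatic's implementation: the capability and account-type labels come from the list above, while the names CAPABILITIES and visible_capabilities are hypothetical.

```python
# Hypothetical table: capability -> account types listed for it above.
CAPABILITIES = {
    "Reporting and insights": {"Publisher"},
    "Fee transparency": {"Buyer", "Activate Advertiser"},
    "Campaign and media-buy management": {"Buyer", "Activate Advertiser"},
    "Deal and PMP operations": {"Publisher"},
    "Catalog and targeting": {"Buyer", "Activate Advertiser"},
    "DSP onboarding": {"Demand Partner"},
    "Inventory": {"Publisher"},
}


def visible_capabilities(account_type):
    """Hypothetical helper: list the capabilities listed above for an account type."""
    return [
        name
        for name, allowed in CAPABILITIES.items()
        if account_type in allowed
    ]


print(visible_capabilities("Publisher"))
# ['Reporting and insights', 'Deal and PMP operations', 'Inventory']
```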

Tools

  • deal_management
  • deal_troubleshooting
  • publisher_reporting
  • sites_and_adtags
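
MCP clients discover a server's tools with a JSON-RPC tools/list request. The sketch below builds that request and reads the tool names out of a reply. The reply is a hypothetical sample assembled from the four names above, not real connector output; it omits fields such as descriptions and input schemas, and the helper tool_names is also hypothetical.

```python
import json

# JSON-RPC 2.0 request an MCP client sends to discover available tools.
request = json.dumps({"jsonrpc": "2.0", "id": 1, "method": "tools/list"})

# Hypothetical, trimmed reply: only the tool names are kept.
sample_reply = json.dumps({
    "jsonrpc": "2.0",
    "id": 1,
    "result": {
        "tools": [
            {"name": "deal_management"},
            {"name": "deal_troubleshooting"},
            {"name": "publisher_reporting"},
            {"name": "sites_and_adtags"},
        ]
    },
})


def tool_names(raw_reply):
    """Hypothetical helper: extract tool names from a tools/list reply."""
    return [tool["name"] for tool in json.loads(raw_reply)["result"]["tools"]]


print(tool_names(sample_reply))
```

Because availability depends on your account type, the list you actually receive may differ from this sample.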

Only use plugins from developers you trust. Anthropic does not control which tools developers make available and cannot verify that they will work as intended or that they won’t change.
