PubMed

PubMed MCP server for searching biomedical literature and research articles

Developer tier: Verified
Verified plugins come from developers whose identity Anthropic has verified.

Categories: Data, Research, Health and life sciences, Medicine, Papers and articles, Reference docs

What’s included

Connectors (1)
PubMed: Connects to pubmed.mcp.claude.com

Related plugins

PubMed (Anthropic verified): Search biomedical literature from PubMed
Vercel (Anthropic verified, Auto-connect): Analyze, debug, and manage projects and deployments
Firecrawl (Anthropic verified): Search and extract web data
Context7 (Anthropic verified): Up-to-date docs for LLMs and AI code editors
Stripe (Anthropic verified): Payment processing and financial infrastructure tools
Consensus (Anthropic verified): Explore scientific research