PubMed

Search biomedical literature from PubMed

Provides access to PubMed's biomedical citations and the full-text archive of PubMed Central (PMC). Search articles, retrieve metadata and abstracts, read full text (when available in PMC), find related research, look up articles by citation, convert article IDs, and check copyright status.
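
Because full text is available only for articles held in PMC, a caller needs a fallback for the rest. A minimal sketch of that choice follows, assuming each citation carries a PubMed ID (PMID), an abstract, and an optional PMC ID (PMCID). The Citation class, best_available_text, fetch_full_text, and the sample IDs are all hypothetical and are not part of this connector's interface.

```python
from dataclasses import dataclass
from typing import Callable, Optional, Tuple


@dataclass(frozen=True)
class Citation:
    """Hypothetical record shape; the connector's real fields may differ."""
    pmid: str
    abstract: str
    pmcid: Optional[str] = None  # None when the article is not in PMC


def best_available_text(
    citation: Citation,
    fetch_full_text: Callable[[str], Optional[str]],  # hypothetical fetcher
) -> Tuple[str, str]:
    """Return (source, text), preferring PMC full text over the abstract."""
    if citation.pmcid is not None:
        full_text = fetch_full_text(citation.pmcid)
        if full_text:  # the fetch may come back empty even with a PMCID
            return "full_text", full_text
    return "abstract", citation.abstract


# Placeholder archive and IDs, used only to keep the example offline.
FAKE_PMC = {"PMC-EXAMPLE-1": "Full text of article A."}

in_pmc = Citation("PMID-A", "Abstract of article A.", "PMC-EXAMPLE-1")
not_in_pmc = Citation("PMID-B", "Abstract of article B.")

print(best_available_text(in_pmc, FAKE_PMC.get))
print(best_available_text(not_in_pmc, FAKE_PMC.get))
```

Returning the source label alongside the text lets later steps tell whether a claim came from the full article or only from its abstract.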

Tools

  • search_articles
  • get_article_metadata
  • find_related_articles
  • lookup_article_by_citation
  • convert_article_ids
  • get_full_text_article
  • get_copyright_status
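
To show how these tools might be invoked, here is a minimal sketch that assumes the connector is a Model Context Protocol (MCP) server, where a client calls a tool with a JSON-RPC 2.0 "tools/call" request. The tool names come from the list above; the build_tool_call helper is hypothetical, and the argument name is left as a placeholder, since this page does not document argument schemas.

```python
import itertools
import json

# Tool names as listed on this page.
PUBMED_TOOLS = frozenset({
    "search_articles",
    "get_article_metadata",
    "find_related_articles",
    "lookup_article_by_citation",
    "convert_article_ids",
    "get_full_text_article",
    "get_copyright_status",
})

_request_ids = itertools.count(1)  # gives each request a distinct id


def build_tool_call(name: str, arguments: dict) -> str:
    """Hypothetical helper: serialize an MCP tools/call request (assumed protocol)."""
    if name not in PUBMED_TOOLS:
        raise ValueError(f"unknown tool: {name}")
    return json.dumps({
        "jsonrpc": "2.0",
        "id": next(_request_ids),
        "method": "tools/call",
        "params": {"name": name, "arguments": arguments},
    })


# Replace <argument_name> with the name from the tool's input schema.
request = build_tool_call("search_articles", {"<argument_name>": "asthma biomarkers"})
print(request)
```

Under the same MCP assumption, a "tools/list" request returns each tool's input schema, which is the place to confirm the real argument names before sending a call.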

Other plugins

Firecrawl

Search and extract web data

By Firecrawl

Consensus

Explore scientific research

By Consensus

Amass Connector

Life sciences intelligence, unified: publications, trials, drugs, genes, regulatory approvals, and patents in one cross-linked connector

By Amass Technologies ApS

bioRxiv

Access bioRxiv and medRxiv preprint data

By Anthropic

Elicit

Search and analyze scientific papers

By Elicit, Inc.

Maven Bio

Biopharma catalysts, pipelines, trials, deals, and the citable primary sources behind them

By Maven Bio
