Pulumi

Build cloud infrastructure with Pulumi. Includes skills for writing infrastructure as code, troubleshooting deployments, managing secrets, and migrating from Terraform, CloudFormation, AWS CDK, or Azure Resource Manager (ARM).

What’s included

  • cloudformation-to-pulumi: Convert, migrate, or import AWS CloudFormation stacks or templates into Pulumi programs. Load this skill whenever a user wants to move from CloudFormation to Pulumi, convert a CFN template, import exi…
  • package-usage: Track which stacks across a Pulumi organization use a specific package and at what versions. Use for cross-stack audits, identifying outdated or unmaintained package versions across many stacks, findi…
  • provider-upgrade: Upgrade any Pulumi provider to a newer version and reconcile the resulting diff. Use when users want to upgrade or update a provider (including editing package.json, requirements.txt, pyproject.toml,…
  • pulumi-arm-to-pulumi: Convert or migrate Azure ARM (Azure Resource Manager) templates, Bicep templates, or code to Pulumi, including importing existing Azure resources. This skill MUST be loaded whenever a user requests mi…
  • pulumi-automation-api: Load this skill when a user asks how to run Pulumi programmatically, embed Pulumi in an application, orchestrate multiple stacks in code, build a self-service infrastructure portal, replace pulumi CLI…
  • pulumi-best-practices: Load when the user is writing, reviewing, or debugging Pulumi TypeScript/Python programs; asks about Output<T> or apply() usage; wants to create ComponentResource classes; needs to refactor resources…
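
The kind of cross-stack audit that package-usage describes can be pictured with a minimal sketch, assuming the package versions for each stack have already been collected into a dictionary. The stack names, package names, versions, and helper functions here are all hypothetical; this is not the skill's own code and it calls no Pulumi API.

```python
from collections import defaultdict

# Assumption: hypothetical inventory of stack name -> {package: version}.
STACKS = {
    "web/dev": {"example-provider": "1.10.0", "example-utils": "0.3.0"},
    "web/prod": {"example-provider": "1.9.1"},
    "data/prod": {"example-utils": "0.3.0"},
}


def parse_version(version):
    """Hypothetical helper; assumes purely numeric versions like 1.10.0."""
    return tuple(int(part) for part in version.split("."))


def usage_by_version(stacks, package):
    """Hypothetical helper: group the stacks that use `package` by version."""
    usage = defaultdict(list)
    for stack, packages in sorted(stacks.items()):
        if package in packages:
            usage[packages[package]].append(stack)
    return dict(usage)


def lagging_stacks(stacks, package):
    """Hypothetical helper: stacks behind the newest version in the inventory."""
    usage = usage_by_version(stacks, package)
    if not usage:
        return []
    newest = max(usage, key=parse_version)
    return sorted(
        stack
        for version, names in usage.items()
        if version != newest
        for stack in names
    )


print(usage_by_version(STACKS, "example-provider"))
print(lagging_stacks(STACKS, "example-provider"))  # ['web/prod']
```

Versions are compared as integer tuples because a plain string comparison would rank "1.9.1" above "1.10.0". "Newest" here means the newest version seen in the inventory, not the latest published release.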

Supabase

Auto-connect

Manage databases, authentication, and storage

Vercel

Auto-connect

Analyze, debug, and manage projects and deployments

Cloudflare

Build websites and applications, and manage your Cloudflare account

Netlify

Create, deploy, manage, and secure websites on Netlify

Superpowers

Core skills library for Claude Code: test-driven development (TDD), debugging, collaboration patterns, and proven techniques

Playwright

Browser automation and end-to-end testing MCP server by Microsoft. Enables Claude to interact with web pages, take screenshots, fill forms, click elements, and perform automated browser testing workflows.
