Pursuit

Find & Win Public Sector Opportunities Early

By the time a government request for proposals (RFP) posts, it's usually wired for a vendor who has been in the room for months, a process that favors relationships over merit. Pursuit helps sellers generate more pipeline by surfacing verifiable buying intent 6 to 18 months before a solicitation exists. We monitor council meetings, budget documents, strategic plans, and Freedom of Information Act (FOIA) procurement data across 170,000+ public sector entities to deliver buying signals to go-to-market (GTM) teams. And we don't just flag opportunities; we route them into your workflows so you're constantly generating pipeline.

Tools

  • create-product
  • create-worksheet
  • get-document
  • get-entity-research
  • get-radar-profile
  • invite-user
  • list-authority-level-filter
  • list-entity-research
  • list-filter-options
  • list-persona-filter
  • list-products
  • manage-authority-level-filter
  • manage-persona-filter
  • preview-signals
  • query-graphql
  • radar-action
  • research-column
  • run-play
  • run-research
  • search-api
  • search-contacts
  • search-documents
  • search-entities
  • update-product

Only use plugins from developers you trust. Anthropic does not control which tools developers make available and cannot verify that they will work as intended or that they won’t change.

HubSpot

Auto-connect

CRM context for every answer, insight, and action

By HubSpot

Metricool Social Media Management

Schedule posts, analyze, and manage social media with AI

By Metricool

Windsor.ai

Report on Instagram, Meta Ads, Google Ads, Google Analytics, Google Search Console, Google Business Profile, YouTube, TikTok, LinkedIn & 350+ sources, and manage ads and posts.

By Windsor.ai

Windsor.ai for Social Media

Analyze and post organic social content across Instagram, Facebook, TikTok, YouTube, LinkedIn, Threads, and Google Business Profile. Reply to comments and reviews, and update videos and listings.

By Windsor.ai

Apollo.io

Auto-connect

Find leads by hiring and funding signals, enrich contacts, and manage outreach sequences

By Apollo.io

Jotform

Create forms, surveys, and quizzes, and analyze submissions

By Jotform
