Pushwoosh ManyMoney

Drive your Pushwoosh project in natural language: build segments, presets, and Customer Journeys, diagnose delivery problems, and analyze campaign performance, right from your AI client.

Pushwoosh ManyMoney connects your AI client to your Pushwoosh project so you can plan, build, launch, and analyze cross-channel messaging with natural-language prompts. Without leaving your chat or writing SQL, you can create audience segments and events; draft push, email, SMS, and in-app presets; build and adjust Customer Journeys; diagnose why a message failed; and generate revenue and campaign analytics. The plugin also manages apps, API tokens, access, and integrations such as Stripe, Meta, Segment, and Shopify.

Every action runs under your own Pushwoosh permissions. To prevent accidental broadcasts, the plugin intentionally does not expose a way to send live messages.

Tools

  • archive_journey
  • archive_journey_v2
  • cancel_message
  • check_device
  • clone_email_template
  • clone_filter
  • clone_journeys
  • clone_line_preset
  • clone_push_preset
  • clone_rich_media
  • compile_filter
  • connect_legacy_email_template
  • connect_meta_ad_accounts
  • connect_meta_integration
  • connect_stripe_integration
  • create_account_group
  • create_account_invite
  • create_api_token
  • create_application
  • create_application_group
  • create_campaign
  • create_cloud_page
  • create_dashboard
  • create_dashboard_widget
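
The tool names above follow a verb_object pattern, which makes them easier to review by action. A minimal sketch: the names come from the list, but the helper function is hypothetical and is not part of the plugin.

```python
from collections import defaultdict

# A subset of the tool names listed for the plugin.
TOOLS = [
    "archive_journey",
    "cancel_message",
    "check_device",
    "clone_filter",
    "create_campaign",
    "create_dashboard",
]


def group_by_verb(names):
    """Hypothetical helper: map each leading verb to its tool names."""
    groups = defaultdict(list)
    for name in names:
        verb = name.split("_", 1)[0]  # text before the first underscore
        groups[verb].append(name)
    return dict(groups)


print(group_by_verb(TOOLS)["create"])  # ['create_campaign', 'create_dashboard']
```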

Only use plugins from developers you trust. Anthropic does not control which tools developers make available and cannot verify that they will work as intended or that they won’t change.
