Pydantic AI

  • Installs: 5,251

Write accurate Pydantic AI code from the start. Covers up-to-date patterns, decision trees, and common gotchas for agents, tools, structured output, streaming, and multi-agent apps.

Other plugins

Frontend Design

Frontend design skill for UI/UX implementation

Superpowers

Core skills library for Claude Code: test-driven development (TDD), debugging, collaboration patterns, and proven techniques

Code Review

Automated pull request review by multiple specialized agents, with confidence-based scoring

Context7

Upstash Context7 MCP server for up-to-date documentation lookup. Connects to Context7's hosted remote MCP server (https://mcp.context7.com/mcp) to pull version-specific documentation and code examples directly from source repositories into your LLM context. No local Node.js or npx is required. Authenticate with Context7 when prompted.
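
A minimal sketch of why no local runtime is needed: a remote MCP server entry points at a URL instead of launching a local command. Only the URL comes from the listing. The "mcpServers", "type", and "url" keys assume a Claude Code style config file, and the "context7" entry name is hypothetical; the plugin's own config may differ.

```python
import json

# Assumption: the client reads a Claude Code style "mcpServers" config.
config = {
    "mcpServers": {
        # Hypothetical entry name, chosen for illustration.
        "context7": {
            # Assumed keys for a remote server: a transport type and a URL.
            # There is no "command" key, so no local process is launched.
            "type": "http",
            "url": "https://mcp.context7.com/mcp",
        }
    }
}

# Serialize the entry so it can be pasted into a config file.
config_json = json.dumps(config, indent=2)
print(config_json)
```

The sketch stores no credentials, since authentication happens when Context7 prompts for it.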

Code Simplifier

Agent that simplifies and refines code for clarity, consistency, and maintainability while preserving functionality

Playwright

Microsoft's MCP server for browser automation and end-to-end testing. Lets Claude interact with web pages, take screenshots, fill forms, click elements, and run automated browser testing workflows.