Pylon

Search and manage Pylon support issues

Access Pylon's customer support platform directly from Claude to search, manage, and resolve customer issues. Stay on top of your support queue while connecting Claude's insights to real customer conversations.

Tools

  • create_issue
  • get_account
  • get_contact
  • get_issue
  • get_issue_messages
  • get_user
  • search_accounts
  • search_issues
  • update_account
  • update_issue
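
The tool names follow a verb_noun pattern, which suggests a rough way to separate lookups from actions that change support data. This is a minimal sketch, assuming that get and search tools only read data and that every other verb may write. The listing gives tool names only and does not confirm that behavior. READ_VERBS and needs_confirmation are hypothetical names, not part of Pylon or Claude.

```python
# Tool names as they appear in the Pylon listing.
TOOLS = [
    "create_issue",
    "get_account",
    "get_contact",
    "get_issue",
    "get_issue_messages",
    "get_user",
    "search_accounts",
    "search_issues",
    "update_account",
    "update_issue",
]

# Assumption: tools starting with these verbs only read data (hypothetical name).
READ_VERBS = {"get", "search"}


def needs_confirmation(tool_name: str) -> bool:
    """Hypothetical helper: True unless the leading verb is assumed read-only."""
    verb = tool_name.split("_", 1)[0]  # text before the first underscore
    return verb not in READ_VERBS


# Split the listing into assumed read-only tools and possible write tools.
read_tools = [name for name in TOOLS if not needs_confirmation(name)]
write_tools = [name for name in TOOLS if needs_confirmation(name)]

print(write_tools)  # ['create_issue', 'update_account', 'update_issue']
```

The check allows known read verbs rather than blocking known write verbs, so a tool with an unfamiliar verb is flagged for confirmation by default.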

Only use plugins from developers you trust. Anthropic does not control which tools developers make available and cannot verify that they will work as intended or that they won’t change.

Other plugins

ClickUp

Auto-connect

Project management & collaboration for teams & agents

By ClickUp

Gmail

Draft replies, summarize threads, and search your inbox

By Google

Microsoft 365

Access SharePoint, OneDrive, Outlook, and Teams directly in Claude

By Anthropic

Slack

Auto-connect

Send messages, create canvases, and fetch Slack data

By Slack

Atlassian

Auto-connect

Search, read, and update Jira, Confluence, Bitbucket, Loom, and other Atlassian apps with your existing Atlassian permissions

By Atlassian

HubSpot

Auto-connect

CRM context for every answer, insight, and action

By HubSpot
