Pyright LSP

Python language server (Pyright) for type checking and code intelligence

  • Installs: 109,778

Pyright LSP integrates Pyright, Microsoft's high-performance static type checker for Python, into Claude Code. It provides real-time type checking, error detection, and code intelligence for Python projects of any size, and it supports both .py source files and .pyi stub files.
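
To illustrate how the two file types relate, here is a minimal sketch that writes an unannotated .py module next to a .pyi stub. The module name geometry and the function area are hypothetical. The interpreter runs only the .py file, while a type checker such as Pyright reads the signatures in the stub.

```python
import importlib.util
import pathlib
import tempfile

# Hypothetical module: the implementation has no annotations.
SOURCE = "def area(w, h):\n    return w * h\n"
# Hypothetical stub: signatures only, with "..." as the body.
STUB = "def area(w: float, h: float) -> float: ...\n"

with tempfile.TemporaryDirectory() as tmp:
    root = pathlib.Path(tmp)
    (root / "geometry.py").write_text(SOURCE)
    (root / "geometry.pyi").write_text(STUB)

    # Load the .py file; the interpreter never reads the .pyi stub.
    spec = importlib.util.spec_from_file_location("geometry", root / "geometry.py")
    assert spec is not None and spec.loader is not None
    geometry = importlib.util.module_from_spec(spec)
    spec.loader.exec_module(geometry)

print(geometry.area(2, 3))            # 6
print(geometry.area.__annotations__)  # {} (the stub's types do not exist at runtime)
print(geometry.area("ab", 2))         # abab (runs, but violates the stub's signature)
```

In a project that contains both files and uses a plain import geometry, a call like area("ab", 2) should be flagged by the type checker because the stub declares w as float, even though Python executes it without complaint.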

Key features include static type analysis (code is checked without being executed), real-time detection and reporting of type errors, code diagnostics and quality feedback, and type inference for unannotated code. Pyright is designed for performance, so it can analyze large Python codebases efficiently.
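
The sketch below shows the kind of bug that static analysis and type inference can catch before the code runs. All function and variable names are hypothetical, and the comments describe expected checker behavior, which may vary with Pyright's version and configuration.

```python
# All names in this example are hypothetical.

def next_port_unsafe(ports: dict[str, int], name: str) -> int:
    port = ports.get(name)  # no annotation needed: inferred as int | None
    # A static checker should flag this line, since None + 1 is invalid.
    # At runtime it fails only when the key happens to be missing.
    return port + 1


def next_port(ports: dict[str, int], name: str) -> int:
    port = ports.get(name)
    if port is None:
        raise KeyError(name)
    return port + 1  # the None check narrows port to int


def label(port: int):
    # No return annotation: the return type can be inferred as str.
    return f"port-{port}"


ports = {"web": 80}
print(next_port_unsafe(ports, "web"))  # 81 (the bug stays hidden for this input)
print(label(next_port(ports, "web")))  # port-81
```

A test suite that only looks up existing keys would never trigger the bug in next_port_unsafe. Static analysis considers every type the value could have, so it does not depend on which inputs get exercised.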

How to use: Once the plugin is installed, the language server activates automatically when you open Python files. Claude uses Pyright's diagnostics to identify type errors and make more accurate code suggestions. To run a type check on demand, ask Claude something like "check this file for type errors" or "what type issues are in my Python code?"
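
To inspect Pyright's diagnostics yourself, one option is the standalone pyright command-line tool rather than the language server the plugin uses. This is a rough sketch, assuming pyright is installed separately and on your PATH, and that its --outputjson report lists diagnostics under generalDiagnostics with zero-based line numbers. The helpers format_errors and check_file are hypothetical.

```python
import json
import shutil
import subprocess
import sys


def format_errors(report: dict) -> list[str]:
    """Hypothetical helper: turn error diagnostics into file:line: message strings."""
    lines = []
    # Assumption: diagnostics are listed under "generalDiagnostics".
    for diag in report.get("generalDiagnostics", []):
        if diag.get("severity") != "error":
            continue  # skip warnings and informational messages
        start = diag.get("range", {}).get("start", {})
        line = start.get("line", 0) + 1  # assumption: reported lines are zero-based
        lines.append(f"{diag['file']}:{line}: {diag['message']}")
    return lines


def check_file(path: str) -> list[str]:
    """Hypothetical helper: run the pyright CLI on one file and collect its errors."""
    exe = shutil.which("pyright")
    if exe is None:
        raise RuntimeError("pyright was not found on PATH")
    # check=False because pyright exits with a nonzero status when it finds errors.
    result = subprocess.run(
        [exe, "--outputjson", path], capture_output=True, text=True, check=False
    )
    return format_errors(json.loads(result.stdout))


if __name__ == "__main__" and len(sys.argv) > 1:
    for message in check_file(sys.argv[1]):
        print(message)
```

Saved as, say, check_types.py (a hypothetical name), it can be run as python check_types.py your_file.py. Results may differ from what Claude sees if the command line and the language server use different Pyright versions or settings.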

Other plugins

Frontend Design

Frontend design skill for UI/UX implementation

Superpowers

Core skills library for Claude Code: TDD, debugging, collaboration patterns, and proven techniques

Code Review

Automated code review for pull requests using multiple specialized agents with confidence-based scoring

Context7

Upstash Context7 MCP server for up-to-date documentation lookup. Connects to Context7's hosted remote MCP server (https://mcp.context7.com/mcp) to pull version-specific documentation and code examples directly from source repositories into your LLM context. No local Node.js or npx is required. Authenticate with Context7 when prompted.

Code Simplifier

Agent that simplifies and refines code for clarity, consistency, and maintainability while preserving functionality

Playwright

Microsoft's MCP server for browser automation and end-to-end testing. Enables Claude to interact with web pages, take screenshots, fill forms, click elements, and run automated browser testing workflows.