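Pyvar ALM

33 functions: duration gap, net interest income (NII) and economic value of equity (EVE), the six IRRBB shocks, repricing, non-maturity deposits (NMD), funds transfer pricing (FTP)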

What’s included

pyvar-alm (Skill): Run pyvar's 33 ALM and balance-sheet functions on the live pyvar.com API: duration gap, NII and EVE simulation, the six BCBS IRRBB shocks, repricing gap, non-maturity deposit and prepayment models, fu…
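
To give a feel for the first item in that list, here is a minimal sketch of the textbook duration gap and the first-order EVE change it implies under a parallel rate move. It does not call the pyvar.com API and is not pyvar's implementation: the function names, parameters, and balance-sheet figures are hypothetical, and it assumes Macaulay durations and a single flat yield.

```python
def duration_gap(assets, liabilities, dur_assets, dur_liabilities):
    """Hypothetical helper: asset duration minus leverage-weighted liability duration."""
    return dur_assets - (liabilities / assets) * dur_liabilities


def eve_change(gap, assets, rate, shock):
    """Hypothetical helper: first-order EVE change for a parallel rate shift.

    Assumes Macaulay durations and a flat yield, hence the 1 / (1 + rate) factor.
    """
    return -gap * assets * shock / (1 + rate)


# Illustrative figures only (assumed): 1000 in assets, 900 in liabilities,
# durations of 4 and 2 years, a 4% yield, and a +200 bp parallel shift.
gap = duration_gap(1000.0, 900.0, 4.0, 2.0)
delta_eve = eve_change(gap, 1000.0, 0.04, 0.02)

print(f"duration gap: {gap:.2f} years")  # duration gap: 2.20 years
print(f"EVE change: {delta_eve:.2f}")    # EVE change: -42.31
```

A positive gap means EVE falls when rates rise. This linear estimate ignores convexity and covers only parallel shifts, so non-parallel scenarios such as the IRRBB steepener and flattener shocks would need cash flows revalued across the curve.
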

Stripe

Payment processing and financial infrastructure tools

Small Business

Pre-built workflows to help you run and grow your small business. Supports most of the tools you already use. You approve every step that touches money or customers. Install it, then ask Claude to help you get onboarded.

Intuit QuickBooks

Do your QuickBooks Online bookkeeping in Claude. New to QuickBooks? Create your company right in Claude and connect your bank to get started. Categorize and match transactions, reconcile accounts, and run reports like P&L, balance sheet, cash flow, and A/R and A/P aging. Create and send invoices, estimates and payment links, and record bills, expenses and payments, always with a preview and your confirmation first. Switch between companies in one conversation.

Intuit Accountant Suite [Beta]

Bring your client books and firm permissions into Claude. Don't have an Intuit Accountant Suite account? Create a free account to get started. Switch between clients in one conversation with the same role-based access. Categorize and match transactions, reconcile accounts, close the books, and run reports like P&L, balance sheet and A/R and A/P aging. You choose which actions need your approval, with a full audit log of completed work. Running a small business? Use Intuit QuickBooks instead.

[Retiring] Intuit QuickBooks

This connector is retiring. It leaves the directory on Dec 22, 2026 and stops working in January 2027. To keep using QuickBooks in Claude, connect Intuit QuickBooks, or Intuit Accountant Suite [Beta] if you're an accountant. Then move your automations and skills over and disconnect this connector. Until it retires, you can still send invoices, estimates and payment links, and get reports, bills, customers, payroll and loan details.

freee

Official freee plugin for working with freee Accounting, HR, Invoice and other freee products through the freee Remote MCP server, with API references and task recipes. Its skill operates the freee API via MCP and provides a detailed API reference and a guide to making API calls with freee-mcp.
