Pyvar Arch API Gateway

Architecture: FastAPI, Pydantic v2, JWT and API-key authentication, orjson, rate limiting, OpenAPI

  • Developer tier: Verified (verified plugins come from developers whose identity Anthropic has verified)
  • Categories: Engineering, APIs, Code
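
The listing names JWT and API-key authentication and rate limiting without saying how they fit together. One common arrangement resolves either credential to a single caller identity and then rate-limits per identity. This is a minimal standard-library sketch of that arrangement, not pyvar's code: the HS256 algorithm, the token-bucket limiter, the `X-API-Key` header, the in-memory stores, and every function name are assumptions made for illustration.

```python
import base64
import hashlib
import hmac
import json
from typing import Dict, Optional, Tuple

# Assumptions: an HS256 shared secret and an in-memory key table (hypothetical values).
JWT_SECRET = b"example-secret"
API_KEYS = {"example-key": "service-a"}


def _b64encode(raw: bytes) -> str:
    # JWT segments use URL-safe base64 without padding.
    return base64.urlsafe_b64encode(raw).rstrip(b"=").decode()


def _b64decode(part: str) -> bytes:
    # Restore the stripped padding before decoding.
    return base64.urlsafe_b64decode(part + "=" * (-len(part) % 4))


def _sign(signing_input: str) -> str:
    digest = hmac.new(JWT_SECRET, signing_input.encode(), hashlib.sha256).digest()
    return _b64encode(digest)


def issue_jwt(subject: str, expires_at: int) -> str:
    """Hypothetical helper: build an HS256 token with `sub` and `exp` claims."""
    header = _b64encode(json.dumps({"alg": "HS256", "typ": "JWT"}).encode())
    payload = _b64encode(json.dumps({"sub": subject, "exp": expires_at}).encode())
    signing_input = f"{header}.{payload}"
    return f"{signing_input}.{_sign(signing_input)}"


def verify_jwt(token: str, now: float) -> Optional[str]:
    """Hypothetical helper: return the subject of a valid, unexpired token, else None."""
    parts = token.split(".")
    if len(parts) != 3:
        return None
    expected = _sign(f"{parts[0]}.{parts[1]}")
    # Constant-time comparison; claims are parsed only after the signature matches.
    if not hmac.compare_digest(expected.encode(), parts[2].encode()):
        return None
    claims = json.loads(_b64decode(parts[1]))
    return claims["sub"] if now < claims["exp"] else None


def authenticate(headers: Dict[str, str], now: float) -> Optional[str]:
    """Hypothetical helper: use the bearer token if present, otherwise the API key."""
    auth = headers.get("Authorization", "")
    if auth.startswith("Bearer "):
        return verify_jwt(auth[len("Bearer "):], now)
    return API_KEYS.get(headers.get("X-API-Key", ""))  # header name is an assumption


class TokenBucketLimiter:
    """Assumed strategy: one token bucket per caller, refilled continuously."""

    def __init__(self, capacity: float, refill_per_second: float) -> None:
        self.capacity = capacity
        self.refill_per_second = refill_per_second
        self._buckets: Dict[str, Tuple[float, float]] = {}  # caller -> (tokens, last seen)

    def allow(self, caller: str, now: float) -> bool:
        tokens, last = self._buckets.get(caller, (self.capacity, now))
        tokens = min(self.capacity, tokens + (now - last) * self.refill_per_second)
        allowed = tokens >= 1
        self._buckets[caller] = (tokens - 1 if allowed else tokens, now)
        return allowed


def gate(headers: Dict[str, str], limiter: TokenBucketLimiter, now: float) -> int:
    """Hypothetical entry point: 401 if unauthenticated, 429 if over the limit, else 200."""
    caller = authenticate(headers, now)
    if caller is None:
        return 401
    return 200 if limiter.allow(caller, now) else 429
```

Authenticating first lets the limit follow the caller rather than the client address. A production gateway would more likely use a maintained JWT library and a shared store, so that limits hold across worker processes.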

What’s included

pyvar-arch-api-gateway (Skill)

Architecture notes for contributors to the pyvar codebase (github.com/fibtecltd/pyvar), covering how the pyvar API gateway is built: FastAPI routers and route conventions, Pydantic v2 request models, session-t…

Other plugins

Superpowers

Core skills library for Claude Code: TDD, debugging, collaboration patterns, and proven techniques

Supabase (Auto-connect)

Manage databases, authentication, and storage

Cloudflare

Build websites and applications, and manage your Cloudflare account

Playwright

Browser automation and end-to-end testing MCP server by Microsoft. Enables Claude to interact with web pages, take screenshots, fill forms, click elements, and perform automated browser testing workflows.

Atlassian (Auto-connect)

Search, read and update Jira, Confluence, Bitbucket, Loom and other Atlassian apps with your existing Atlassian permissions.

Figma (Auto-connect)

Generate diagrams and better code from Figma context
