Pyvar Arch Compute

Architecture: NumPy/Numba JIT, SciPy, Dask, Ray, and Celery + Redis task dispatch

  • Developer tier: Verified (verified plugins come from developers whose identity Anthropic has verified)
  • Categories: Engineering, Code

What’s included

pyvar-arch-compute (Skill)
Architecture notes for contributors to the pyvar codebase (github.com/fibtecltd/pyvar), covering how the pyvar compute workers are built: the Numba Monte Carlo kernel, SciPy GARCH fitting and Celery task dispa…

Other plugins

Superpowers

Core skills library for Claude Code: TDD, debugging, collaboration patterns, and proven techniques

Supabase

Auto-connect

Manage databases, authentication, and storage

Cloudflare

Build websites and applications, and manage your Cloudflare account

Playwright

Browser automation and end-to-end testing MCP server by Microsoft. Enables Claude to interact with web pages, take screenshots, fill forms, click elements, and perform automated browser testing workflows.

Atlassian

Auto-connect

Search, read and update Jira, Confluence, Bitbucket, Loom and other Atlassian apps with your existing Atlassian permissions.

Figma

Auto-connect

Generate diagrams and better code from Figma context
