Pyvar Arch Data Ingestion
Anthropic verified
Arch: Polars lazy scan, PyArrow, Parquet, Arrow IPC, schema validation
Other plugins
Frontend Design
Anthropic verified
Frontend design skill for UI/UX implementation
Superpowers
Anthropic verified
Core skills library for Claude Code: TDD, debugging, collaboration patterns, and proven techniques
Code Review
Anthropic verified
Automated code review for pull requests, using multiple specialized agents and confidence-based scoring
Context7
Anthropic verified
Upstash Context7 MCP server for up-to-date documentation lookup. Connects to Context7's hosted remote MCP server (https://mcp.context7.com/mcp) to pull version-specific documentation and code examples directly from source repositories into your LLM context. No local Node.js or npx is required. Authenticate with Context7 when prompted.
Code Simplifier
Anthropic verified
Agent that simplifies and refines code for clarity, consistency, and maintainability while preserving functionality
Playwright
Anthropic verified
Browser automation and end-to-end testing MCP server by Microsoft. Lets Claude interact with web pages, take screenshots, fill forms, click elements, and run automated browser testing workflows.