Pyvar Arch Observability
Anthropic verified
Arch: Prometheus, Grafana, Sentry, Bandit, input validation security
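
The listing names its topics without showing how they fit together. Here is a minimal sketch of one way two of them, input validation and Prometheus metrics, might connect: validate input against an allowlist, count the outcomes, and render the counts in the Prometheus text exposition format. It uses only the standard library and is not the plugin's code. The validation rule, the metric name input_validation_total, and the functions validate_name and render_metrics are all hypothetical.

```python
import re
from collections import Counter

# Hypothetical allowlist rule: 1 to 32 ASCII letters, digits, or underscores,
# not starting with a digit.
NAME_PATTERN = re.compile(r"[A-Za-z_][A-Za-z0-9_]{0,31}")

# Tally of validation outcomes, keyed by "accepted" or "rejected".
results = Counter()


def validate_name(value):
    """Hypothetical helper: return True if value matches the allowlist."""
    # fullmatch anchors both ends, so a trailing newline is rejected too.
    ok = isinstance(value, str) and NAME_PATTERN.fullmatch(value) is not None
    results["accepted" if ok else "rejected"] += 1
    return ok


def render_metrics():
    """Hypothetical helper: format the tally as Prometheus exposition text."""
    # The metric name input_validation_total is an assumption.
    lines = [
        "# HELP input_validation_total Inputs checked, by result.",
        "# TYPE input_validation_total counter",
    ]
    for result in ("accepted", "rejected"):
        lines.append(f'input_validation_total{{result="{result}"}} {results[result]}')
    # The exposition format requires a final newline.
    return "\n".join(lines) + "\n"


if __name__ == "__main__":
    for candidate in ("user_id", "1; DROP TABLE users"):
        validate_name(candidate)
    print(render_metrics(), end="")
```

The label takes one of two fixed values and never the raw input, which keeps the number of time series bounded and keeps untrusted text out of the metrics. A real service would more likely use a Prometheus client library and serve this text over HTTP for Prometheus to scrape and Grafana to chart.
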
Other plugins
Frontend Design
Anthropic verified
Frontend design skill for UI/UX implementation
Superpowers
Anthropic verified
Core skills library for Claude Code: TDD, debugging, collaboration patterns, and proven techniques
Code Review
Anthropic verified
Automated code review for pull requests using multiple specialized agents with confidence-based scoring
Context7
Anthropic verified
Upstash Context7 MCP server for up-to-date documentation lookup. Connects to Context7's hosted remote MCP server (https://mcp.context7.com/mcp) to pull version-specific documentation and code examples directly from source repositories into your LLM context. No local Node.js or npx is required. Authenticate with Context7 when prompted.
Code Simplifier
Anthropic verified
Agent that simplifies and refines code for clarity, consistency, and maintainability while preserving functionality
Playwright
Anthropic verified
Browser automation and end-to-end testing MCP server by Microsoft. Enables Claude to interact with web pages, take screenshots, fill forms, click elements, and run automated browser tests.
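
Two of the plugins above, Context7 and Playwright, are MCP servers, and the Context7 entry stresses that it is remote. The sketch below builds a client configuration that contrasts a remote entry with a local one. Only the Context7 URL comes from the listing. The mcpServers layout (type, url, command, args), running Playwright locally through npx, and the package name @playwright/mcp are assumptions, not necessarily how these plugins are configured. The helpers remote_server and local_server are hypothetical.

```python
import json


def remote_server(url):
    """Hypothetical helper: entry for a hosted server reached over HTTP."""
    return {"type": "http", "url": url}


def local_server(command, *args):
    """Hypothetical helper: entry for a server launched as a local process."""
    return {"command": command, "args": list(args)}


# Assumption: the client reads a top-level "mcpServers" mapping.
config = {
    "mcpServers": {
        # URL taken from the Context7 listing; no local process is started.
        "context7": remote_server("https://mcp.context7.com/mcp"),
        # Assumption: Playwright runs locally via npx under this package name.
        "playwright": local_server("npx", "@playwright/mcp@latest"),
    }
}

if __name__ == "__main__":
    print(json.dumps(config, indent=2))
```

The remote entry has no command to launch, which is why it needs no local Node.js or npx. It also carries no credentials here, since the listing says to authenticate with Context7 when prompted.
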