Pyvar Arch Storage

Architecture: Redis cache, PostgreSQL via SQLAlchemy, and a Parquet object store on S3/MinIO

What’s included

pyvar-arch-storage (Skill)

Architecture notes for contributors to the pyvar codebase (github.com/fibtecltd/pyvar) on how pyvar stores results: the fail-open Redis result cache, SQLAlchemy async models and the VaRJob audit table,…
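
"Fail-open" generally means that a cache outage is treated as a cache miss rather than as a failed request. The following is a minimal sketch of that pattern, not pyvar's actual code. The class names, the `get_or_compute` method, the JSON encoding, the 300-second TTL and the key names are all hypothetical. It assumes a synchronous client with `get(key)` and `set(key, value, ex=seconds)` calls, and uses two stand-in clients so it runs without a Redis server.

```python
import json
import logging

log = logging.getLogger(__name__)


class FailOpenCache:
    """Hypothetical wrapper: cache errors are logged, never raised to the caller."""

    def __init__(self, client, errors, ttl_seconds=300):
        self._client = client
        self._errors = errors    # exception types that signal a cache outage
        self._ttl = ttl_seconds  # assumed TTL, chosen only for illustration

    def get_or_compute(self, key, compute):
        try:
            cached = self._client.get(key)
        except self._errors as exc:
            log.warning("cache read failed, treating as a miss: %s", exc)
            cached = None
        if cached is not None:
            return json.loads(cached)

        # Errors from compute() are not cache errors, so they propagate.
        value = compute()
        try:
            # Assumption: results are JSON-serializable.
            self._client.set(key, json.dumps(value), ex=self._ttl)
        except self._errors as exc:
            log.warning("cache write failed, result not cached: %s", exc)
        return value


class MemoryClient:
    """Hypothetical stand-in for a healthy cache (ignores the TTL)."""

    def __init__(self):
        self.data = {}

    def get(self, key):
        return self.data.get(key)

    def set(self, key, value, ex=None):
        self.data[key] = value


class DownClient:
    """Hypothetical stand-in for an unreachable cache."""

    def get(self, key):
        raise ConnectionError("cache unreachable")

    def set(self, key, value, ex=None):
        raise ConnectionError("cache unreachable")


healthy = FailOpenCache(MemoryClient(), errors=(ConnectionError,))
first = healthy.get_or_compute("demo:1", lambda: {"value": 42})   # miss, stored
second = healthy.get_or_compute("demo:1", lambda: {"value": -1})  # hit, not recomputed

broken = FailOpenCache(DownClient(), errors=(ConnectionError,))
fallback = broken.get_or_compute("demo:1", lambda: {"value": 42})  # computed anyway

print(first, second, fallback)  # {'value': 42} {'value': 42} {'value': 42}
```

With redis-py, `errors` would be `(redis.exceptions.RedisError,)`. Catching only cache errors keeps bugs in the computation visible; the trade-off is that every request pays the full compute cost while the cache is down.
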