Pyvar Credit Risk

55 functions: PD/LGD/EAD, IRB/SA, full XVA suite, IFRS 9 ECL, CDS, SA-CCR, and scoring

What’s included

pyvar-credit-risk (Skill)

Run pyvar's 55 credit-risk functions on the live pyvar.com API: expected loss, PD/LGD/EAD, Vasicek and Monte Carlo credit VaR, IRB and standardised capital, SA-CCR and XVA (CVA/DVA/FVA), CDS pricing,…
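
To show what two of these calculations involve, here is a minimal sketch of expected loss (PD × LGD × EAD) and Vasicek credit VaR, using their textbook formulas. It runs locally and does not call the pyvar.com API. The function names, parameters, and sample inputs are hypothetical, and pyvar's own functions may use different names and conventions.

```python
# Illustrative sketch only: all names and inputs below are hypothetical,
# not pyvar's API.
from math import sqrt
from statistics import NormalDist

_N = NormalDist()  # standard normal distribution


def expected_loss(pd: float, lgd: float, ead: float) -> float:
    """Expected loss: probability of default x loss given default x exposure."""
    return pd * lgd * ead


def vasicek_conditional_pd(pd: float, rho: float, confidence: float) -> float:
    """Default rate when the single systematic factor is at its stress quantile.

    Assumes 0 < pd < 1, 0 <= rho < 1, and 0 < confidence < 1,
    where rho is the asset correlation.
    """
    shifted = _N.inv_cdf(pd) + sqrt(rho) * _N.inv_cdf(confidence)
    return _N.cdf(shifted / sqrt(1.0 - rho))


def vasicek_credit_var(pd: float, lgd: float, ead: float,
                       rho: float, confidence: float = 0.999) -> float:
    """Loss quantile for a large, homogeneous, fine-grained portfolio."""
    return vasicek_conditional_pd(pd, rho, confidence) * lgd * ead


if __name__ == "__main__":
    # Assumed sample inputs: 2% PD, 45% LGD, 1,000,000 EAD, 15% correlation.
    el = expected_loss(0.02, 0.45, 1_000_000)
    var = vasicek_credit_var(0.02, 0.45, 1_000_000, rho=0.15)
    print(f"Expected loss:   {el:,.0f}")
    print(f"Credit VaR:      {var:,.0f}")
    print(f"Unexpected loss: {var - el:,.0f}")  # VaR in excess of EL
```

This sketch reports credit VaR as the full loss quantile. Some conventions subtract expected loss first, so check which definition a given function uses before comparing results.
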

Other plugins

Stripe

Payment processing and financial infrastructure tools

Small Business

Pre-built workflows to help you run and grow your small business. Supports most of the tools you already use. You approve every step that touches money or customers. Install it, then ask Claude to help you get onboarded.

Intuit QuickBooks

Do your QuickBooks Online bookkeeping in Claude. New to QuickBooks? Create your company right in Claude and connect your bank to get started. Categorize and match transactions, reconcile accounts, and run reports like P&L, balance sheet, cash flow, and A/R and A/P aging. Create and send invoices, estimates, and payment links, and record bills, expenses, and payments, always with a preview and your confirmation first. Switch between companies in one conversation.

Intuit Accountant Suite [Beta]

Bring your client books and firm permissions into Claude. Don't have an Intuit Accountant Suite account? Create a free one to get started. Switch between clients in one conversation with the same role-based access. Categorize and match transactions, reconcile accounts, close the books, and run reports like P&L, balance sheet, and A/R and A/P aging. You choose which actions need your approval, with a full audit log of completed work. Running a small business? Use Intuit QuickBooks instead.

[Retiring] Intuit QuickBooks

This connector is retiring. It leaves the directory on Dec 22, 2026 and stops working in January 2027. To keep using QuickBooks in Claude, connect Intuit QuickBooks, or Intuit Accountant Suite [Beta] if you're an accountant. Then move your automations and skills over and disconnect this connector. Until it retires, you can still send invoices, estimates, and payment links, and retrieve reports, bills, customers, payroll, and loan details.

freee

Official freee plugin for working with freee Accounting, HR, Invoice, and other freee products through the freee Remote MCP server, with API references and task recipes. Its skill operates the freee API via MCP and provides a detailed API reference and a guide to making API calls with freee-mcp.
