Pyvar Derivatives

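62 functions covering Black-Scholes (BS), Heston, SABR, Dupire and least-squares Monte Carlo (LSM) pricing, exotic options, bonds, interest rate and credit default swaps (IRS/CDS), and FX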

What’s included

pyvar-derivatives (Skill)

Run pyvar's 62 derivatives-pricing functions on the live pyvar.com API: Black-Scholes and tree options, Heston/SABR/Dupire/rough-vol models, exotic Monte Carlo options, bonds and duration, yield curve…
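
To illustrate the first two items in that list, here is a minimal local sketch of Black-Scholes and tree pricing. It does not call pyvar.com and is not pyvar's API: the function names, parameters and sample inputs are hypothetical. It assumes a non-dividend-paying underlying with a constant rate and volatility, and it uses a Cox-Ross-Rubinstein (CRR) binomial tree as one common choice of tree model.

```python
import math

# Hypothetical helpers for illustration only; these are not pyvar functions.
# Assumptions: no dividends, constant continuously compounded rate r,
# constant annualized volatility sigma, time to expiry t in years.


def norm_cdf(x: float) -> float:
    """Standard normal cumulative distribution function."""
    return 0.5 * (1.0 + math.erf(x / math.sqrt(2.0)))


def black_scholes(s: float, k: float, r: float, sigma: float, t: float,
                  is_call: bool = True) -> float:
    """Closed-form price of a European call or put."""
    d1 = (math.log(s / k) + (r + 0.5 * sigma ** 2) * t) / (sigma * math.sqrt(t))
    d2 = d1 - sigma * math.sqrt(t)
    discounted_strike = k * math.exp(-r * t)
    if is_call:
        return s * norm_cdf(d1) - discounted_strike * norm_cdf(d2)
    return discounted_strike * norm_cdf(-d2) - s * norm_cdf(-d1)


def crr_tree(s: float, k: float, r: float, sigma: float, t: float,
             steps: int = 500, is_call: bool = True,
             american: bool = False) -> float:
    """Price on a CRR binomial tree, with optional early exercise."""
    dt = t / steps
    up = math.exp(sigma * math.sqrt(dt))
    down = 1.0 / up
    p = (math.exp(r * dt) - down) / (up - down)  # risk-neutral up probability
    discount = math.exp(-r * dt)
    sign = 1.0 if is_call else -1.0

    def payoff(step: int, ups: int) -> float:
        # Exercise value at the node reached after `ups` up moves in `step` steps.
        spot = s * up ** ups * down ** (step - ups)
        return max(sign * (spot - k), 0.0)

    # Start from the payoffs at expiry and roll back one step at a time.
    values = [payoff(steps, j) for j in range(steps + 1)]
    for step in range(steps - 1, -1, -1):
        values = [discount * (p * values[j + 1] + (1.0 - p) * values[j])
                  for j in range(step + 1)]
        if american:
            # The holder takes the larger of continuing or exercising now.
            values = [max(v, payoff(step, j)) for j, v in enumerate(values)]
    return values[0]


if __name__ == "__main__":
    # Hypothetical inputs: spot 100, strike 100, 5% rate, 20% vol, one year.
    args = (100.0, 100.0, 0.05, 0.20, 1.0)
    print(f"BS call:          {black_scholes(*args):.4f}")  # 10.4506
    print(f"CRR call:         {crr_tree(*args):.4f}")
    print(f"CRR American put: {crr_tree(*args, is_call=False, american=True):.4f}")
```

For a European option the tree price converges to the Black-Scholes price as the step count grows. The tree is useful mainly because it can also handle early exercise, which the closed form cannot.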

Other plugins and connectors

Stripe

Payment processing and financial infrastructure tools

Small Business

Pre-built workflows to help you run and grow your small business. Supports most of the tools you already use. You approve every step that touches money or customers. Install it, then ask Claude to help you get onboarded.

FXMacroData

Official economic data, release calendars and actual release times, with source-linked charts, release replays and FX backtests.

Intuit QuickBooks

Do your QuickBooks Online bookkeeping in Claude. New to QuickBooks? Create your company right in Claude and connect your bank to get started. Categorize and match transactions, reconcile accounts, and run reports such as P&L, balance sheet, cash flow, and A/R and A/P aging. Create and send invoices, estimates and payment links, and record bills, expenses and payments, always with a preview and your confirmation first. Switch between companies in one conversation.

Intuit Accountant Suite [Beta]

Bring your client books and firm permissions into Claude. Don't have an Intuit Accountant Suite account? Create a free one to get started. Switch between clients in one conversation with the same role-based access. Categorize and match transactions, reconcile accounts, close the books, and run reports such as P&L, balance sheet, and A/R and A/P aging. You choose which actions need your approval, with a full audit log of completed work. Running a small business? Use Intuit QuickBooks instead.

[Retiring] Intuit QuickBooks

This connector is retiring. It leaves the directory on Dec 22, 2026 and stops working in January 2027. To keep using QuickBooks in Claude, connect Intuit QuickBooks, or Intuit Accountant Suite [Beta] if you're an accountant. Then move your automations and skills over and disconnect this connector. Until it retires, you can still send invoices, estimates and payment links, and get reports, bills, customers, payroll and loan details.