Pyvar Liquidity Risk

40 functions: LCR, NSFR, HQLA, cash flow, ILAAP, intraday, LiqVaR

What’s included

pyvar-liquidity-risk (Skill): Run pyvar's 40 liquidity-risk functions on the live pyvar.com API: LCR and NSFR, HQLA classification, cash-flow ladders, stress scenarios, survival horizon, intraday liquidity, funding concentration a…
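
As a rough illustration of what some of these measures compute, here is a minimal sketch of HQLA (high-quality liquid assets), LCR (liquidity coverage ratio), NSFR (net stable funding ratio) and survival horizon, assuming simplified Basel III definitions. It does not call the pyvar.com API and is not pyvar's implementation: every function name, parameter and amount is hypothetical. It also skips the unwinding of short-term secured transactions that the full HQLA cap calculation requires.

```python
# Hypothetical helpers and made-up amounts; not pyvar's API.
# Assumes simplified Basel III definitions.

def hqla_stock(level1, level2a, level2b, level2b_haircut=0.50):
    """HQLA after haircuts and the 15% (Level 2B) and 40% (Level 2) caps."""
    l2a = level2a * 0.85                   # 15% haircut on Level 2A
    l2b = level2b * (1 - level2b_haircut)  # assumed 50% haircut on Level 2B
    # Amount of Level 2B above 15% of the total stock
    adj_15 = max(l2b - 15 / 85 * (level1 + l2a), l2b - 15 / 60 * level1, 0.0)
    # Amount of all Level 2 assets above 40% of the total stock
    adj_40 = max(l2a + l2b - adj_15 - 2 / 3 * level1, 0.0)
    return level1 + l2a + l2b - adj_15 - adj_40


def lcr(hqla, outflows, inflows):
    """HQLA divided by 30-day stressed net outflows."""
    # Inflows can offset at most 75% of outflows
    net_outflows = outflows - min(inflows, 0.75 * outflows)
    return hqla / net_outflows


def nsfr(funding, assets):
    """Available over required stable funding, from (amount, factor) pairs."""
    available = sum(amount * factor for amount, factor in funding)
    required = sum(amount * factor for amount, factor in assets)
    return available / required


def survival_days(buffer, daily_net_flows):
    """Full days survived before the buffer goes negative."""
    for day, flow in enumerate(daily_net_flows):
        buffer += flow
        if buffer < 0:
            return day
    return len(daily_net_flows)  # survived the whole cash-flow ladder


stock = hqla_stock(level1=600, level2a=200, level2b=100)
funding = [(500, 1.00), (800, 0.95)]
assets = [(1000, 0.85), (600, 0.05), (200, 1.00)]

print(f"LCR  {lcr(stock, outflows=1000, inflows=400):.1%}")  # LCR  136.7%
print(f"NSFR {nsfr(funding, assets):.1%}")                   # NSFR 116.7%
print(survival_days(100, [-30, -30, -30, -30]))              # 3
```

Under Basel III, both ratios are expected to stay at or above 100%. National rules may set different haircuts and factors than the ones assumed here.
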

Stripe

Payment processing and financial infrastructure tools

Small Business

Pre-built workflows to help you run and grow your small business. Supports most of the tools you already use. You approve every step that touches money or customers. Install it, then ask Claude to help you get onboarded.

Intuit QuickBooks

Do your QuickBooks Online bookkeeping in Claude. New to QuickBooks? Create your company right in Claude and connect your bank to get started. Categorize and match transactions, reconcile accounts, and run reports like P&L, balance sheet, cash flow, and A/R and A/P aging. Create and send invoices, estimates and payment links, and record bills, expenses and payments, always with a preview and your confirmation first. Switch between companies in one conversation.

Intuit Accountant Suite [Beta]

Bring your client books and firm permissions into Claude. Don't have an Intuit Accountant Suite account? Create a free one to get started. Switch between clients in one conversation with the same role-based access. Categorize and match transactions, reconcile accounts, close the books, and run reports like P&L, balance sheet, and A/R and A/P aging. You choose which actions need your approval, and completed work is recorded in a full audit log. Running a small business? Use Intuit QuickBooks instead.

[Retiring] Intuit QuickBooks

This connector is retiring. It leaves the directory on Dec 22, 2026 and stops working in January 2027. To keep using QuickBooks in Claude, connect Intuit QuickBooks, or Intuit Accountant Suite [Beta] if you're an accountant. Then move your automations and skills over and disconnect this connector. Until it retires, you can still send invoices, estimates and payment links, and get reports, bills, customers, payroll and loan details.

freee

Official freee plugin for working with freee Accounting, HR, Invoice and other freee products through the freee Remote MCP server, with API references and task recipes. A skill for operating the freee API via MCP. Provides a detailed API reference and a guide to making API calls with freee-mcp.
