Pyvar Market Risk

71 functions: VaR, ES, stress, Greeks, P&L attribution, backtesting, GARCH, FRTB SA/IMA

What’s included

pyvar-market-risk (Skill)

Run pyvar's 71 market-risk functions on the live pyvar.com API: historical, parametric and filtered VaR, Expected Shortfall, stress tests, Greeks, P&L attribution, Basel backtesting (traffic light, Ku…
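
To show what a few of these measures compute, here is a minimal local sketch of historical VaR, Expected Shortfall, parametric (normal) VaR and the Basel traffic-light zones. It does not call the pyvar.com API. All function names, parameters and sample data are hypothetical, and the tail convention (take the k worst losses, with k rounded up) is an assumption that may differ from pyvar's.

```python
import math
from statistics import NormalDist, mean, stdev

# All names below are hypothetical illustrations, not pyvar's API.
# Sign convention (assumption): P&L is negative for a loss; VaR/ES are positive losses.


def tail_losses(pnl, confidence):
    """Return the k worst losses, largest first, with k = ceil(n * (1 - confidence))."""
    losses = sorted((-x for x in pnl), reverse=True)
    # Round first so float noise (e.g. 5.000000000000004) does not inflate k.
    k = max(1, math.ceil(round(len(losses) * (1 - confidence), 9)))
    return losses[:k]


def historical_var(pnl, confidence=0.99):
    """Smallest loss inside the empirical tail."""
    return tail_losses(pnl, confidence)[-1]


def expected_shortfall(pnl, confidence=0.99):
    """Average loss inside the empirical tail."""
    return mean(tail_losses(pnl, confidence))


def parametric_var(pnl, confidence=0.99):
    """VaR assuming normally distributed P&L: z * sigma - mu."""
    z = NormalDist().inv_cdf(confidence)
    return z * stdev(pnl) - mean(pnl)


def basel_zone(pnl, var_forecasts):
    """Traffic-light zone; thresholds apply to 250 days of 99% one-day VaR."""
    exceptions = sum(1 for p, v in zip(pnl, var_forecasts) if -p > v)
    if exceptions <= 4:
        return "green"
    return "yellow" if exceptions <= 9 else "red"


# Made-up sample: 100 evenly spaced P&L values from -50 to 49.
sample = [float(x) for x in range(-50, 50)]
print(historical_var(sample, 0.95))      # 46.0
print(expected_shortfall(sample, 0.95))  # 48.0

# Made-up backtest: 6 of 250 daily losses exceed a flat VaR forecast of 1.0.
print(basel_zone([-2.0] * 6 + [0.5] * 244, [1.0] * 250))  # yellow
```

Under this convention, Expected Shortfall averages the same tail whose edge defines historical VaR, so it is never smaller than VaR at the same confidence level.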

Other plugins and connectors

Stripe

Payment processing and financial infrastructure tools

Small Business

Pre-built workflows to help you run and grow your small business. Supports most of the tools you already use. You approve every step that touches money or customers. Install it, then ask Claude to help you get onboarded.

Intuit QuickBooks

Do your QuickBooks Online bookkeeping in Claude. New to QuickBooks? Create your company right in Claude and connect your bank to get started. Categorize and match transactions, reconcile accounts, and run reports like P&L, balance sheet, cash flow, and A/R and A/P aging. Create and send invoices, estimates and payment links, and record bills, expenses and payments, always with a preview and your confirmation first. Switch between companies in one conversation.

Intuit Accountant Suite [Beta]

Bring your client books and firm permissions into Claude. Don't have an Intuit Accountant Suite account? Create a free one to get started. Switch between clients in one conversation with the same role-based access. Categorize and match transactions, reconcile accounts, close the books, and run reports like P&L, balance sheet, and A/R and A/P aging. You choose which actions need your approval, with a full audit log of completed work. Running a small business? Use Intuit QuickBooks instead.

[Retiring] Intuit QuickBooks

This connector is retiring. It leaves the directory on Dec 22, 2026 and stops working in January 2027. To keep using QuickBooks in Claude, connect Intuit QuickBooks, or Intuit Accountant Suite [Beta] if you're an accountant. Then move your automations and skills over and disconnect this connector. Until it retires, you can still send invoices, estimates and payment links, and get reports, bills, customers, payroll and loan details.

freee

Official freee plugin for working with freee Accounting, HR, Invoice and other freee products through the freee Remote MCP server, with API references and task recipes. A skill for operating the freee API via MCP, it provides a detailed API reference and a guide to making API calls with freee-mcp.
