Pyvar Operational Risk

44 functions: LDA, AMA, SMA, RCSA, KRI, scenario analysis, BEICF, cyber/model/IT risk

What’s included

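pyvar-operational-risk (Skill)

Run pyvar's 44 operational-risk functions on the live pyvar.com API: Basel standardised measurement approach (SMA) capital, loss distribution approach (LDA) under the advanced measurement approach (AMA) and OpVaR, risk and control self-assessment (RCSA) scoring, key risk indicator (KRI) breach detection, scenario analysis, business environment and internal control factors (BEICF) and…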
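
For a sense of what an LDA/OpVaR calculation involves, here is a minimal local sketch. It does not call the pyvar.com API and may differ from how pyvar computes these figures. The Poisson frequency, lognormal severity, 99.9% confidence level, nearest-rank quantile, function names, and parameter values are all assumptions chosen for illustration.

```python
import math
import random


def simulate_annual_losses(lam, mu, sigma, n_years, seed=0):
    """Hypothetical helper (not a pyvar function): simulate aggregate annual losses.

    Assumes Poisson(lam) event counts and lognormal(mu, sigma) severities.
    """
    rng = random.Random(seed)
    losses = []
    for _ in range(n_years):
        total = 0.0
        # Exponential gaps between events give a Poisson count per one-year window.
        t = rng.expovariate(lam)
        while t < 1.0:
            total += rng.lognormvariate(mu, sigma)
            t += rng.expovariate(lam)
        losses.append(total)
    return losses


def op_var(losses, confidence=0.999):
    """Hypothetical helper: nearest-rank quantile of the simulated annual losses."""
    ordered = sorted(losses)
    rank = max(1, math.ceil(confidence * len(ordered)))
    return ordered[rank - 1]


if __name__ == "__main__":
    # Illustrative parameters only; these are not calibrated to any loss data.
    annual = simulate_annual_losses(lam=5.0, mu=10.0, sigma=1.5, n_years=50_000)
    expected_loss = sum(annual) / len(annual)
    var_999 = op_var(annual)
    print(f"Expected loss:   {expected_loss:,.0f}")
    print(f"OpVaR (99.9%):   {var_999:,.0f}")
    print(f"Unexpected loss: {var_999 - expected_loss:,.0f}")
```

At 99.9% only about one simulated year in a thousand falls beyond the quantile, so the estimate is noisy unless the number of simulated years is large.
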

Notion

Auto-connect

Connect your Notion workspace to search, update, and power workflows across tools

Supabase

Auto-connect

Manage databases, authentication, and storage

Small Business

Pre-built workflows to help you run and grow your small business. Supports most of the tools you already use. You approve every step that touches money or customers. Install it, then ask Claude to help you get onboarded.

Cloudflare

Build websites and applications, and manage your Cloudflare account

Airtable

Bring your structured data to Claude

Lovable

Auto-connect

Build, iterate, inspect, and deploy Lovable apps
