Pyvar Portfolio Analytics

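50 functions: Markowitz, Black-Litterman (BL) and risk-parity optimisation, Sharpe/Sortino ratios, Brinson attribution, Fama-French five-factor model (FF5), principal component analysis (PCA), hidden Markov models (HMM), ESG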

  • Developer tier: Verified (verified plugins come from developers whose identity Anthropic has verified)
  • Categories: Finance, Finances

What’s included

pyvar-portfolio-analytics (Skill): Run pyvar's 50 portfolio-analytics functions on the live pyvar.com API: Markowitz, Black-Litterman and risk-parity optimisation, Sharpe/Sortino/drawdown, Brinson attribution, Fama-French factor models…
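
To show what the Sharpe/Sortino/drawdown metrics measure, here is a minimal sketch using common textbook definitions. It does not call the pyvar.com API, and pyvar's own conventions may differ. The function names, the monthly sampling (12 periods per year), the zero risk-free and target rates, and the sample returns are all assumptions made for illustration.

```python
import math
from statistics import mean, stdev

# Hypothetical helpers, not pyvar functions. Returns are simple per-period
# returns; periods=12 assumes monthly data.


def sharpe(returns, risk_free=0.0, periods=12):
    """Annualised mean excess return divided by its sample standard deviation."""
    excess = [r - risk_free for r in returns]
    return mean(excess) / stdev(excess) * math.sqrt(periods)


def sortino(returns, target=0.0, periods=12):
    """Like Sharpe, but only shortfalls below the target count as risk."""
    excess = [r - target for r in returns]
    # Root mean square of shortfalls, averaged over all periods.
    downside = math.sqrt(mean([min(e, 0.0) ** 2 for e in excess]))
    return mean(excess) / downside * math.sqrt(periods)


def max_drawdown(returns):
    """Largest peak-to-trough loss of compounded wealth, as a fraction."""
    wealth = peak = 1.0
    worst = 0.0
    for r in returns:
        wealth *= 1.0 + r
        peak = max(peak, wealth)
        worst = max(worst, 1.0 - wealth / peak)
    return worst


# Made-up monthly returns, for illustration only.
sample = [0.02, -0.01, 0.03, -0.02, 0.015, 0.01]
print(sharpe(sample), sortino(sample), max_drawdown(sample))
```

Sharpe penalises all volatility, while Sortino penalises only returns below the target, so a series with no shortfall makes this sketch's Sortino ratio undefined (division by zero).
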

Other plugins

Stripe

Payment processing and financial infrastructure tools

Small Business

Pre-built small business workflows to help you run and grow your business. Supports a majority of the tools you already use. You approve every step that touches money or customers. Install and then ask Claude to help you get onboarded.

[Retiring] Intuit QuickBooks

Retiring January 2027. Send QuickBooks invoices, estimates and payment links; get reports, bills, customers, leads, payroll, benchmarks and loans. Move to Intuit QuickBooks to keep working in Claude.

Xero

Access your Xero financials from any conversation

NetSuite

Connect Claude to NetSuite data for analysis & insights

freee

Draft data, register it automatically, and analyze registered data across freee products
