Pyvar Regulatory

30 functions: Basel III/IV, FRTB, ICAAP/SREP, MiFID II, EMIR, Solvency II, CRR2

What’s included

pyvar-regulatory (Skill)

Run pyvar's 30 regulatory-capital functions on the live pyvar.com API: Basel III/IV ratios and output floor, ICAAP/SREP Pillar 2, FRTB, MiFID II, EMIR/SFTR, AIFMD/UCITS/Solvency II and CRR2 buffers. U…

Stripe

Payment processing and financial infrastructure tools

Small Business

Pre-built workflows to help you run and grow your small business. Supports most of the tools you already use. You approve every step that touches money or customers. Install it, then ask Claude to help you get set up.

Intuit QuickBooks

Do your QuickBooks Online bookkeeping in Claude. New to QuickBooks? Create your company right in Claude and connect your bank to get started. Categorize and match transactions, reconcile accounts, and run reports like P&L, balance sheet, cash flow and A/R and A/P aging. Create and send invoices, estimates and payment links, and record bills, expenses and payments, always with a preview and your confirmation first. Switch between companies in one conversation.

Intuit Accountant Suite [Beta]

Bring your client books and firm permissions into Claude. Don't have an Intuit Accountant Suite account? Create a free account to get started. Switch between clients in one conversation with the same role-based access. Categorize and match transactions, reconcile accounts, close the books, and run reports like P&L, balance sheet and A/R and A/P aging. You choose which actions need your approval, with a full audit log of completed work. Running a small business? Use Intuit QuickBooks instead.

[Retiring] Intuit QuickBooks

This connector is retiring. It leaves the directory on Dec 22, 2026 and stops working in January 2027. To keep using QuickBooks in Claude, connect Intuit QuickBooks, or Intuit Accountant Suite [Beta] if you're an accountant. Then move your automations and skills over and disconnect this connector. Until it retires, you can still send invoices, estimates and payment links, and get reports, bills, customers, payroll and loan details.

freee

Official freee plugin for working with freee Accounting, HR, Invoice and other freee products through the freee Remote MCP server, with API references and task recipes. A skill for operating the freee API via MCP, providing a detailed API reference and a guide to making API calls with freee-mcp.
