Qase Test Management

Comprehensive integration with the Qase Test Management Platform. Manage test cases, runs, plans, suites, environments, and milestones.

Tools

  • qase_api
  • qase_case_upsert
  • qase_ci_report
  • qase_defect_upsert
  • qase_discover_tools
  • qase_get
  • qase_project_context
  • qase_regression_run
  • qase_result_record
  • qase_run_upsert
  • qase_triage_defect
  • qql_help
  • qql_search
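
The list gives tool names only, so here is a minimal sketch of how a client might address one of them. It assumes the plugin exposes these tools over the Model Context Protocol (MCP), where a tool is invoked with a JSON-RPC 2.0 "tools/call" request; this page does not state the transport. The build_tool_call helper is this sketch's own, and the argument name and value are placeholders, not Qase's documented schema.

```python
import itertools
import json

# Tool names copied from the plugin listing.
QASE_TOOLS = frozenset({
    "qase_api",
    "qase_case_upsert",
    "qase_ci_report",
    "qase_defect_upsert",
    "qase_discover_tools",
    "qase_get",
    "qase_project_context",
    "qase_regression_run",
    "qase_result_record",
    "qase_run_upsert",
    "qase_triage_defect",
    "qql_help",
    "qql_search",
})

# Each request gets its own id so a response can be matched to it.
_request_ids = itertools.count(1)


def build_tool_call(name, arguments=None):
    """Hypothetical helper: build (but do not send) a tools/call request.

    Assumption: the plugin is reached over MCP (JSON-RPC 2.0).
    """
    if name not in QASE_TOOLS:
        # Reject misspelled or unlisted names before anything is sent.
        raise ValueError(f"unknown tool: {name}")
    return {
        "jsonrpc": "2.0",
        "id": next(_request_ids),
        "method": "tools/call",
        "params": {"name": name, "arguments": dict(arguments or {})},
    }


# The argument name and value are placeholders; the listing gives no schemas.
request = build_tool_call("qql_search", {"<argument name>": "<value>"})
print(json.dumps(request, indent=2))
```

The hard-coded set keeps the sketch self-contained. Under the same MCP assumption, a real client would read the current names and argument schemas from the server's "tools/list" response, since the available tools can change.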

Only use plugins from developers you trust. Anthropic does not control which tools developers make available and cannot verify that they will work as intended or that they won’t change.

Other plugins

Google Drive

Search, read, and upload files instantly

By Google

Gmail

Draft replies, summarize threads, and search your inbox

By Google

Google Calendar

Manage your schedule and coordinate meetings effortlessly

By Google

Microsoft 365

Access SharePoint, OneDrive, Outlook, and Teams directly in Claude

By Anthropic

Canva

Auto-connect

Search, create, autofill, and export Canva designs

By Canva

Slack

Auto-connect

Send messages, create canvases, and fetch Slack data

By Slack
