Qdrant Skills

  • Made by Qdrant
  • Installs: 1,542

Agent skills for Qdrant vector search. They cover scaling, performance optimization, search quality, monitoring, deployment, model migration, and version upgrades, as well as SDK usage in Python, TypeScript, Rust, Go, .NET, and Java.

Google Drive

Search, read, and upload files instantly

Gmail

Draft replies, summarize threads, and search your inbox

Google Calendar

Manage your schedule and coordinate meetings effortlessly

Microsoft 365

Access SharePoint, OneDrive, Outlook, and Teams directly in Claude

Canva

Auto-connect

Search, create, autofill, and export Canva designs

Slack

Auto-connect

Send messages, create canvases, and fetch Slack data
