Qlane

AI QA that runs your app in a browser on every pull request: set up a test target, read what it found on a pull request, and plan tests for a local diff.

What’s included

  • bugs: Show what Qlane found on a pull request or a recent test run (defects, failing and blocked cases, the steps to reproduce them, and their evidence), then locate the likely cause in this repository and…
  • setup-env: Set up Qlane testing for this repository. Find or create its Qlane project, create or fix a test target, have the developer enter its variables and test credentials on a Qlane page, run a configurati…
  • test-local-changes: Test uncommitted local changes before opening a pull request. Asks Qlane to plan what should be tested for the current diff, then exercises those cases against the running app: driving the browser, r…
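
The planning step of test-local-changes and the reporting step of bugs can be sketched roughly as follows. This is a minimal sketch, not Qlane's planner or API: it swaps in simple glob matching for the AI planning, and the RULES table, the CaseResult fields, the status strings, and both function names are hypothetical.

```python
from dataclasses import dataclass, field
from fnmatch import fnmatchcase

# Hypothetical mapping from path globs to browser test cases.
# Assumption: glob matching stands in for Qlane's actual planning.
RULES = [
    ("src/auth/*", "Log in with test credentials"),
    ("src/cart/*", "Add an item to the cart"),
]


@dataclass
class CaseResult:
    """Hypothetical shape of one test-case result."""
    name: str
    status: str  # assumed values: "passed", "failed", "blocked"
    repro_steps: list[str] = field(default_factory=list)


def plan_cases(changed_paths: list[str]) -> list[str]:
    """Return each case whose glob matches at least one changed path."""
    return [
        case
        for pattern, case in RULES
        if any(fnmatchcase(path, pattern) for path in changed_paths)
    ]


def needs_attention(results: list[CaseResult]) -> list[CaseResult]:
    """Keep only failing and blocked cases, in their original order."""
    return [r for r in results if r.status in ("failed", "blocked")]


# Illustrative input: only the auth rule matches these paths.
planned = plan_cases(["src/auth/login.ts", "README.md"])
print(planned)  # ['Log in with test credentials']
```

The changed paths could come from `git diff --name-only HEAD`, which lists uncommitted changes to tracked files but leaves out untracked ones.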

Supabase

Auto-connect

Manage databases, authentication, and storage

Superpowers

Core skills library for Claude Code: TDD, debugging, collaboration patterns, and proven techniques

Vercel

Auto-connect

Analyze, debug, and manage projects and deployments

Cloudflare

Build websites and applications, and manage your Cloudflare account

Playwright

Browser automation and end-to-end testing MCP server by Microsoft. Enables Claude to interact with web pages, take screenshots, fill forms, click elements, and perform automated browser testing workflows.
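
As a rough picture of how a client asks an MCP server for a browser action, this sketch builds the JSON-RPC `tools/call` requests that MCP uses to invoke a tool. The tool names, their arguments, and the local URL are assumptions, and the tool_call helper is hypothetical; the server's own tool list is the authority.

```python
import json
from itertools import count

# Each JSON-RPC request needs its own id so replies can be matched to it.
_ids = count(1)


def tool_call(name: str, arguments: dict) -> str:
    """Hypothetical helper: serialize one MCP tools/call request."""
    return json.dumps({
        "jsonrpc": "2.0",
        "id": next(_ids),
        "method": "tools/call",
        "params": {"name": name, "arguments": arguments},
    })


# Assumed tool names, arguments, and URL: open a page, then capture it.
messages = [
    tool_call("browser_navigate", {"url": "http://localhost:3000"}),
    tool_call("browser_take_screenshot", {}),
]

for message in messages:
    print(message)
```

The sketch only builds the messages. A real client would first complete the MCP initialization handshake and then send them over a transport such as stdio.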

Datadog

Auto-connect

Debug and resolve issues using Datadog telemetry
