Qlane

AI writes your code. Qlane runs the app and tests it.

Qlane tests your app in a real browser. From a conversation, you can set up testing for a repository and check that the app starts. You can turn a diff into a test plan, start a test run, or start a QA baseline that explores the app and writes test cases for it. Then read what a run found: for each failed case, what went wrong, the steps to reproduce it, and the supporting evidence. Runs start on a pull request or whenever you ask.
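
To make the failure report concrete, here is a minimal sketch of how a run's findings could be summarized. This page does not give Qlane's result schema, so `CaseResult`, its fields, `summarize_failures`, and the sample data are all hypothetical; only the three kinds of detail (what went wrong, steps, evidence) come from the description.

```python
from dataclasses import dataclass, field


# Assumption: hypothetical shape, not Qlane's actual result schema.
@dataclass
class CaseResult:
    title: str
    passed: bool
    problem: str = ""
    steps: list[str] = field(default_factory=list)
    evidence: list[str] = field(default_factory=list)


def summarize_failures(results: list[CaseResult]) -> str:
    """Hypothetical helper: render only the failed cases as plain text."""
    lines = []
    for case in results:
        if case.passed:
            continue  # Passing cases are left out of the report.
        lines.append(f"FAILED: {case.title}")
        lines.append(f"  What went wrong: {case.problem}")
        for number, step in enumerate(case.steps, start=1):
            lines.append(f"  Step {number}: {step}")
        for item in case.evidence:
            lines.append(f"  Evidence: {item}")
    return "\n".join(lines)


# Made-up sample data for illustration only.
sample = [
    CaseResult("Home page loads", passed=True),
    CaseResult(
        "User can log in",
        passed=False,
        problem="Submit button did nothing",
        steps=["Open the login page", "Click Submit"],
        evidence=["login.png"],
    ),
]
report = summarize_failures(sample)
print(report)
```

Keeping the steps numbered and next to the evidence lets a reader reproduce a failure without opening the full run.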

Tools

  • archive_test_case
  • create_environment
  • create_project
  • create_test_cases
  • create_test_plan
  • draft_test_cases
  • get_boot_check
  • get_environment
  • get_project
  • get_qa_baseline
  • get_test_case
  • get_test_case_drafts
  • get_test_plan
  • get_test_result
  • get_test_session
  • list_defects
  • list_environments
  • list_projects
  • list_source_repositories
  • list_test_cases
  • list_test_sessions
  • request_environment_variables
  • request_test_credentials
  • resolve_project

Only use plugins from developers you trust. Anthropic does not control which tools developers make available and cannot verify that they will work as intended or that they won’t change.
