Qlik

Unlock the power of your trusted data from Qlik

Connect to your Qlik Cloud tenant to work with trusted, governed data and analytics.

Search and explore apps, datasets, and data products; inspect schemas, profiles, and trust scores; query and filter data with natural language; and build dashboards by creating sheets, charts, and KPIs. You can also manage governed assets such as glossary terms and master dimensions and measures, and trace lineage end to end.

Qlik MCP combines Claude's reasoning with Qlik's analytics engine so that decisions are grounded in your organization's approved data.

Tools

  • qlik_add_chart
  • qlik_add_filter
  • qlik_cancel_app_reload
  • qlik_clear_selections
  • qlik_create_app
  • qlik_create_automation
  • qlik_create_bookmark
  • qlik_create_data_object
  • qlik_create_data_product
  • qlik_create_dimension
  • qlik_create_glossary
  • qlik_create_glossary_category
  • qlik_create_glossary_term
  • qlik_create_glossary_term_links
  • qlik_create_measure
  • qlik_create_sheet
  • qlik_delete_automation
  • qlik_delete_bookmark
  • qlik_delete_data_product
  • qlik_delete_dimension
  • qlik_delete_glossary_term
  • qlik_delete_measure
  • qlik_describe_app
  • qlik_describe_exclusion
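
The tool names above all follow a qlik_<verb>_<object> pattern. This minimal sketch uses that pattern to group a sample of the tools by verb and flag the ones a client might want to confirm before running. The helper names and the choice of "delete" and "cancel" as verbs that need confirmation are assumptions, not behavior defined by Qlik or Claude.

```python
from collections import defaultdict

# A sample of tool names taken from the list above.
TOOLS = [
    "qlik_add_chart",
    "qlik_cancel_app_reload",
    "qlik_create_glossary_term",
    "qlik_create_sheet",
    "qlik_delete_measure",
    "qlik_describe_app",
]

# ASSUMPTION: a hypothetical policy for which verbs warrant a confirmation prompt.
CONFIRM_VERBS = {"delete", "cancel"}


def split_tool(name):
    """Hypothetical helper: return (verb, object) for a qlik_<verb>_<object> name."""
    # Split at most twice so multi-word objects such as glossary_term stay whole.
    _prefix, verb, obj = name.split("_", 2)
    return verb, obj


def needs_confirmation(name):
    """Hypothetical helper: True if the tool's verb is in the assumed policy set."""
    return split_tool(name)[0] in CONFIRM_VERBS


# Map each verb to the objects it acts on, in list order.
by_verb = defaultdict(list)
for tool in TOOLS:
    verb, obj = split_tool(tool)
    by_verb[verb].append(obj)

print(dict(by_verb))
print([tool for tool in TOOLS if needs_confirmation(tool)])
# → ['qlik_cancel_app_reload', 'qlik_delete_measure']
```

A name is only a hint about what a tool does, so a check like this supplements reading each tool's description rather than replacing it.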

Only use plugins from developers you trust. Anthropic does not control which tools developers make available and cannot verify that they will work as intended or that they won’t change.
