Qodo

Bring Qodo's codebase intelligence, coding standards, and code review into your coding agent.

  • Installs: 11,807

Qodo brings shift-left code review (review that starts while code is being written, not only after a pull request is opened) directly into your Claude Code workflow. It connects to Qodo's AI-powered code quality platform to retrieve relevant coding rules before you write or refactor code, and to resolve PR review feedback without leaving your agent session. The plugin enforces your organization's coding standards consistently across the development lifecycle.

The qodo-get-rules skill uses semantic search to automatically fetch the coding rules most relevant to your current task. When you're about to write, edit, or refactor code, it queries Qodo's rules database and returns the applicable standards ranked by relevance. Each rule carries a severity level (error, warning, or recommendation), so you know which rules are strict requirements and which are advisory.
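
To make "ranked by relevance, with severity levels" concrete, here is a minimal sketch of the idea, not Qodo's implementation. It assumes that rules and tasks are compared as embedding vectors using cosine similarity (one common way to do semantic search) and that only "error" counts as a strict requirement. The Rule class, the helper functions, the sample rules, and the three-dimensional vectors are all hypothetical.

```python
from dataclasses import dataclass
from math import sqrt


@dataclass(frozen=True)
class Rule:
    """Hypothetical shape of a coding rule; not Qodo's actual schema."""
    text: str
    severity: str  # "error", "warning", or "recommendation"
    embedding: tuple[float, ...]


def cosine(a, b):
    """Cosine similarity of two equal-length vectors (0.0 if either is all zeros)."""
    dot = sum(x * y for x, y in zip(a, b))
    norm = sqrt(sum(x * x for x in a)) * sqrt(sum(y * y for y in b))
    return dot / norm if norm else 0.0


def rank_rules(task_embedding, rules, top_k=2):
    """Return the top_k rules closest to the task, most relevant first."""
    ordered = sorted(
        rules, key=lambda r: cosine(task_embedding, r.embedding), reverse=True
    )
    return ordered[:top_k]


def split_by_strictness(rules):
    """Assumption: only "error" rules are strict; everything else is advisory."""
    required = [r for r in rules if r.severity == "error"]
    advisory = [r for r in rules if r.severity != "error"]
    return required, advisory


# Made-up rules and vectors; a real system would get vectors from an embedding model.
rules = [
    Rule("Prefer semantic HTML elements", "recommendation", (0.0, 0.2, 0.9)),
    Rule("Keep database calls out of loops", "warning", (0.7, 0.3, 0.1)),
    Rule("Parameterize all SQL queries", "error", (0.9, 0.1, 0.0)),
]
task = (1.0, 0.2, 0.0)  # stands in for a task such as "add a user lookup query"

ranked = rank_rules(task, rules)
required, advisory = split_by_strictness(ranked)
for rule in ranked:
    print(f"[{rule.severity}] {rule.text}")
```

Keeping relevance and severity separate means an unrelated rule drops out no matter how severe it is, while a relevant one still tells you whether it is mandatory.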

The qodo-pr-resolver skill fetches Qodo's AI-generated review comments on your current branch's pull request, then lets you fix the issues interactively or in batch mode. It supports GitHub, GitLab, Bitbucket, Azure DevOps, and Gerrit. Its safety features include oscillation prevention (detecting when a fix would reverse a prior decision) and automatic deduplication of findings across review rounds.
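
The two safety features can be sketched roughly as follows. This is an illustration under simple assumptions, not the skill's actual logic: it treats findings as duplicates when they share a file path and a normalized title, and it flags oscillation when a proposed fix is the exact inverse of an earlier one. The Finding and Fix classes, the function names, and the sample data are hypothetical.

```python
from dataclasses import dataclass


@dataclass(frozen=True)
class Finding:
    """Hypothetical review comment; not Qodo's actual schema."""
    path: str
    title: str


@dataclass(frozen=True)
class Fix:
    """Hypothetical record of one edit: the code before and after the change."""
    path: str
    before: str
    after: str


def dedupe(review_rounds):
    """Keep the first occurrence of each finding across all review rounds."""
    seen = set()
    unique = []
    for findings in review_rounds:
        for finding in findings:
            # Assumption: same path plus same title (ignoring case and spacing) is a duplicate.
            key = (finding.path, " ".join(finding.title.lower().split()))
            if key not in seen:
                seen.add(key)
                unique.append(finding)
    return unique


def reverses_prior(fix, history):
    """True if fix swaps the before/after text of an earlier fix in the same file."""
    return any(
        old.path == fix.path and old.before == fix.after and old.after == fix.before
        for old in history
    )


# Made-up findings: the second round repeats one finding with different formatting.
review_rounds = [
    [Finding("app.py", "Missing null check")],
    [Finding("app.py", "missing  null check"), Finding("db.py", "Unclosed cursor")],
]
unique_findings = dedupe(review_rounds)

history = [Fix("app.py", before="timeout = 30", after="timeout = 5")]
proposed = Fix("app.py", before="timeout = 5", after="timeout = 30")
if reverses_prior(proposed, history):
    print("Skipping fix: it would undo an earlier decision.")
```

Exact text matching only catches literal reversals; spotting a reworded finding or an equivalent reversal would need a looser comparison.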

How to use: Run /qodo-get-rules before starting a coding task to load the relevant coding standards; the skill also triggers automatically during code generation and refactoring. Run /qodo-pr-resolver to pull in Qodo's review comments on your current branch's PR and fix them one by one or all at once. The plugin requires a Qodo API key configured in ~/.qodo/config.json (get one at app.qodo.ai).
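
As a quick sanity check before running either command, a small script like this one can confirm that the config file is in place. It is a minimal sketch: the check_qodo_config helper is hypothetical and not part of the plugin, and it assumes the file holds a JSON object. It does not look for a specific field name or verify that the key is valid.

```python
import json
from pathlib import Path


def check_qodo_config(path=None):
    """Hypothetical helper: report whether the config file looks usable."""
    if path is None:
        path = Path.home() / ".qodo" / "config.json"
    if not path.is_file():
        return "missing"
    try:
        data = json.loads(path.read_text(encoding="utf-8"))
    except json.JSONDecodeError:
        return "invalid JSON"
    # Assumption: the file is a non-empty JSON object; field names are not checked.
    if not isinstance(data, dict) or not data:
        return "empty or not a JSON object"
    return "ok"


if __name__ == "__main__":
    # Prints only a status, so the API key never appears in the terminal.
    print(f"~/.qodo/config.json: {check_qodo_config()}")
```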

Other plugins

Frontend Design

Frontend design skill for UI/UX implementation

Superpowers

Core skills library for Claude Code: TDD, debugging, collaboration patterns, and proven techniques

Code Review

Automated code review for pull requests using multiple specialized agents with confidence-based scoring

Context7

Upstash Context7 MCP server for up-to-date documentation lookup. Connects to Context7's hosted remote MCP server (https://mcp.context7.com/mcp) to pull version-specific documentation and code examples directly from source repositories into your LLM context. No local Node.js or npx is required. Authenticate with Context7 when prompted.

Code Simplifier

Agent that simplifies and refines code for clarity, consistency, and maintainability while preserving functionality

Playwright

Browser automation and end-to-end testing MCP server by Microsoft. Enables Claude to interact with web pages, take screenshots, fill forms, click elements, and perform automated browser testing workflows.