Qodo Skills

Qodo Skills: AI agents that integrate code quality, testing, security, and compliance checks into your SDLC.

  • Installs: 1,160

Qodo Skills brings shift-left code review into your development workflow, moving checks earlier in the cycle. It connects Claude Code to the Qodo platform so you can fetch and enforce repository-specific coding rules before you commit and resolve Qodo PR review issues directly from your terminal. Each rule has a severity of ERROR (mandatory), WARNING (recommended), or RECOMMENDATION (optional), and rules are scoped hierarchically across the organization, repository, and path levels.

The plugin includes two core skills:

  • get-qodo-rules fetches your team's coding standards from the Qodo API and applies them during code generation, refactoring, and review tasks.
  • qodo-pr-resolver pulls Qodo review comments from open pull requests and lets you fix issues interactively or in batch mode, with automatic commits and PR summary comments.

Supported platforms are GitHub, GitLab, Bitbucket, and Azure DevOps.
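
The difference between the resolver's interactive and batch modes can be sketched as a single loop with an optional approval step. This is a rough illustration, not the plugin's implementation: the Issue type, the resolve_issues function, its callbacks, and the summary wording are all hypothetical.

```python
from dataclasses import dataclass


@dataclass(frozen=True)
class Issue:
    """Hypothetical shape of one review comment."""
    file: str
    message: str


def resolve_issues(issues, apply_fix, approve=None):
    """Hypothetical resolver loop that returns a summary string.

    Passing an approve callback models interactive mode;
    leaving it as None models batch mode.
    """
    fixed = 0
    for issue in issues:
        if approve is not None and not approve(issue):
            continue  # interactive mode: the user declined this fix
        if apply_fix(issue):
            fixed += 1
    return f"Fixed {fixed} of {len(issues)} issues"


# Hypothetical sample data and stand-in callbacks.
ISSUES = [
    Issue("app.py", "unused import"),
    Issue("db.py", "missing timeout"),
]

# Batch mode: every issue is attempted without prompting.
print(resolve_issues(ISSUES, lambda issue: True))
# Fixed 2 of 2 issues

# Interactive mode: this stand-in approves only the db.py fix.
print(resolve_issues(ISSUES, lambda issue: True,
                     approve=lambda issue: issue.file == "db.py"))
# Fixed 1 of 2 issues
```

Passing the fix step in as a callback keeps the loop independent of the hosting platform, which matters when several Git providers are supported.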

How to use: To enforce your team's standards, say "get qodo rules" or "load coding rules" before writing or modifying code. To resolve PR feedback, say "resolve pr", "qodo fix", or "fix qodo issues" while on a branch with an open pull request. The resolver displays outstanding issues and lets you choose between manual review and auto-fix mode.
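
As a quick reference, the sketch here pairs each trigger phrase with the skill it appears to invoke and encodes the open pull request precondition. The phrases and skill names come from this listing; the select_skill helper and its has_open_pr parameter are hypothetical.

```python
# Trigger phrases from the listing, paired with the skill each one describes.
TRIGGERS = {
    "get qodo rules": "get-qodo-rules",
    "load coding rules": "get-qodo-rules",
    "resolve pr": "qodo-pr-resolver",
    "qodo fix": "qodo-pr-resolver",
    "fix qodo issues": "qodo-pr-resolver",
}


def select_skill(phrase, has_open_pr):
    """Hypothetical helper: return the matching skill name, or None."""
    skill = TRIGGERS.get(phrase.strip().lower())
    if skill == "qodo-pr-resolver" and not has_open_pr:
        raise ValueError("switch to a branch with an open pull request")
    return skill


print(select_skill("Load coding rules", has_open_pr=False))  # get-qodo-rules
print(select_skill("qodo fix", has_open_pr=True))            # qodo-pr-resolver
```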

Other plugins

Frontend Design

Frontend design skill for UI/UX implementation

Superpowers

Core skills library for Claude Code: TDD, debugging, collaboration patterns, and proven techniques

Code Review

Automated code review for pull requests using multiple specialized agents with confidence-based scoring

Context7

Upstash Context7 MCP server for up-to-date documentation lookup. Connects to Context7's hosted remote MCP server (https://mcp.context7.com/mcp) to pull version-specific documentation and code examples directly from source repositories into your LLM context. No local Node.js or npx is required. Authenticate with Context7 when prompted.

Code Simplifier

Agent that simplifies and refines code for clarity, consistency, and maintainability while preserving functionality

Playwright

Browser automation and end-to-end testing MCP server by Microsoft. Lets Claude interact with web pages, take screenshots, fill forms, click elements, and run automated browser testing workflows.