Qodo Standards

Optional workflows for discovering Qodo rules and administering standards.

  • Developer tier: Verified (verified plugins come from developers whose identity Anthropic has verified)
  • Categories: Engineering, Code

What’s included

  • qodo-get-rules: Retrieve and apply Qodo coding rules relevant to implementation, planning, refactoring, or code review. Use on "get rules", "load qodo rules", or "relevant standards" and when starting a concrete codi…
  • qodo-manage-standards: Discover, configure, and manage Qodo Review Standards using managed tools through MCP or the CLI. Use to set up a skills/plugin repository for reviews, map review skills to target repositories, change…

Other plugins

Superpowers

Core skills library for Claude Code: TDD, debugging, collaboration patterns, and proven techniques

Supabase

Auto-connect

Manage databases, authentication, and storage

Cloudflare

Build websites and applications, and manage your Cloudflare account

Playwright

Browser automation and end-to-end testing MCP server by Microsoft. Enables Claude to interact with web pages, take screenshots, fill forms, click elements, and perform automated browser testing workflows.

Atlassian

Auto-connect

Search, read and update Jira, Confluence, Bitbucket, Loom and other Atlassian apps with your existing Atlassian permissions.

Figma

Auto-connect

Generate diagrams and better code from Figma context
