Qonto

Manage your Qonto business finances from Claude

Qonto MCP brings your business account into Claude. Once connected, Claude can browse your transactions, statements, and bank accounts; manage clients, products, and quotes; issue and track client invoices and credit notes; review pending supplier invoices; manage debit, virtual, and flash cards; and handle team expense requests. Every action runs with the same access you already have in the Qonto app.

Tools

  • approve_request
  • change_card_status
  • change_client_invoice_status
  • change_supplier_invoice_status
  • create_card
  • create_card_request
  • create_client
  • create_client_invoice
  • create_credit_note
  • create_membership
  • create_multi_transfer_request
  • create_product
  • create_quote
  • create_team
  • decline_request
  • delete_client
  • delete_client_invoice
  • delete_quote
  • get_attachment
  • get_authenticated_membership
  • get_card_iframe_url
  • get_client
  • get_client_invoice
  • get_credit_note
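
As a rough illustration of how these tools are reached, the sketch below builds a standard MCP `tools/call` message (JSON-RPC 2.0) for one of them. The tool name comes from the list above. The helper function is hypothetical, and the argument name and its value are placeholders.

```python
import json


def build_tool_call(request_id, name, arguments):
    """Hypothetical helper: wrap a tool name and arguments in an MCP tools/call request."""
    return {
        "jsonrpc": "2.0",
        "id": request_id,
        "method": "tools/call",
        "params": {"name": name, "arguments": arguments},
    }


# The argument name and its value are placeholders,
# not Qonto's documented input schema.
request = build_tool_call(1, "get_client_invoice", {"<argument_name>": "<value>"})
print(json.dumps(request, indent=2))
```

The actual argument names for each tool come from the input schema that the server returns for `tools/list`.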

Only use plugins from developers you trust. Anthropic does not control which tools developers make available and cannot verify that they will work as intended or that they won’t change.

[Retiring] Intuit QuickBooks

Retiring January 2027. Send QuickBooks invoices, estimates, and payment links; get reports, bills, customers, leads, payroll, benchmarks, and loans. Move to Intuit QuickBooks to keep working in Claude.

By Intuit QuickBooks

Stripe

Payment processing and financial infrastructure tools

By Stripe

Shopify

Build, manage, and analyze your Shopify store

By Shopify

HubSpot

Auto-connect

CRM context for every answer, insight, and action

By HubSpot

monday.com

Auto-connect

Project management and CRM covering projects, tasks, portfolios, boards, workflows, milestones, dependencies, forms, dashboards, cross-project portfolio status, and critical paths

By monday.com

Apollo.io

Auto-connect

Find leads by hiring and funding signals, enrich contacts, and manage outreach sequences

By Apollo.io
