Qrp

A local cryptographic inventory for developers and AI agents. It records verifiable coverage and its own limits inside the CBOM (Cryptography Bill of Materials).

What’s included

  • Qrp: Runs on your computer

  • pqc-scan: Inventory the cryptography in a codebase that a quantum computer would break, and report what the scan could not read. Use when asked about post-quantum readiness, cryptographic inventory, a CBOM, or…
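
The idea of an inventory that also reports what it could not read can be shown with a minimal sketch. It is not Qrp's implementation or output format: the function name build_inventory, the output fields, the short algorithm list, the plain text matching, and the use of SHA-256 digests as coverage evidence are all assumptions made for illustration.

```python
import hashlib
import json
import os
import re
import tempfile
from pathlib import Path

# Assumption: a short, illustrative list of public-key algorithms that a
# sufficiently large quantum computer could break. It is not exhaustive.
ALGORITHMS = ["RSA", "ECDSA", "ECDH", "Ed25519", "X25519"]

# Match a name only when no letter or digit touches it, so "RSA_sign"
# matches RSA but "versatile" does not.
PATTERNS = {
    name: re.compile(rf"(?<![A-Za-z0-9]){name}(?![A-Za-z0-9])", re.IGNORECASE)
    for name in ALGORITHMS
}


def build_inventory(root):
    """Hypothetical scanner returning findings, coverage, and stated limits."""
    findings, scanned, unread = [], [], []

    def record_unread(path, exc):
        unread.append({
            "path": Path(os.path.relpath(path, root)).as_posix(),
            "reason": type(exc).__name__,
        })

    # onerror records directories that could not be listed instead of
    # silently skipping them.
    walker = os.walk(root, onerror=lambda exc: record_unread(exc.filename, exc))
    for directory, subdirs, filenames in walker:
        subdirs.sort()  # visit directories in a stable order
        for filename in sorted(filenames):
            path = Path(directory, filename)
            try:
                data = path.read_bytes()
                text = data.decode("utf-8")
            except (OSError, UnicodeDecodeError) as exc:
                record_unread(path, exc)
                continue
            name = Path(os.path.relpath(path, root)).as_posix()
            # The digest lets a reader confirm which bytes were scanned.
            scanned.append({"path": name, "sha256": hashlib.sha256(data).hexdigest()})
            for number, line in enumerate(text.splitlines(), start=1):
                for algorithm, pattern in PATTERNS.items():
                    if pattern.search(line):
                        findings.append(
                            {"path": name, "line": number, "algorithm": algorithm}
                        )

    # Hypothetical output shape, not a standard CBOM schema.
    return {
        "findings": findings,
        "coverage": {"scanned": scanned, "unread": unread},
        "limits": [
            "Text matching only: mentions in comments are also reported.",
            "Algorithms outside the pattern list are not detected.",
            "Only UTF-8 text files are scanned.",
        ],
    }


if __name__ == "__main__":
    # Demo on a throwaway directory with one text file and one binary file.
    with tempfile.TemporaryDirectory() as demo:
        Path(demo, "auth.c").write_text("RSA_sign(a, b);\n", encoding="utf-8")
        Path(demo, "blob.bin").write_bytes(b"\xff\xfe\x00")
        print(json.dumps(build_inventory(demo), indent=2))
```

Keeping the unread paths and limits next to the findings means an empty findings list can be told apart from a scan that skipped part of the codebase.
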

Other plugins

Superpowers

Core skills library for Claude Code: TDD, debugging, collaboration patterns, and proven techniques

Supabase

Auto-connect

Manage databases, authentication, and storage

Playwright

Browser automation and end-to-end testing MCP server by Microsoft. Enables Claude to interact with web pages, take screenshots, fill forms, click elements, and perform automated browser testing workflows.

Cloudflare

Build websites and applications, and manage your Cloudflare account

Atlassian

Auto-connect

Search, read and update Jira, Confluence, Bitbucket, Loom and other Atlassian apps with your existing Atlassian permissions.

Figma

Auto-connect

Generate diagrams and better code from Figma context
