Qt Development Skills

Agentic engineering skills for Qt software development, including Qt C++/QML code review, QML coding, and Qt C++/QML code documentation. These skills use AI and can make mistakes. Always double-check the output carefully.

  • Installs: 2,629

Other plugins

Frontend Design

Frontend design skill for UI/UX implementation

Superpowers

Core skills library for Claude Code: TDD, debugging, collaboration patterns, and proven techniques

Code Review

Automated code review for pull requests using multiple specialized agents with confidence-based scoring

Context7

Upstash Context7 MCP server for up-to-date documentation lookup. Connects to Context7's hosted remote MCP server (https://mcp.context7.com/mcp) to pull version-specific documentation and code examples directly from source repositories into your LLM context. No local Node.js or npx is required. Authenticate with Context7 when prompted.
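
To show why a hosted server needs no local runtime, here is a minimal sketch that builds a client entry for it. Only the URL comes from the listing. The helper remote_mcp_config is hypothetical, and the server name "context7" and the "mcpServers"/"type"/"url" layout are assumptions about a typical MCP client configuration, not the plugin's actual files.

```python
import json

# Context7's hosted remote MCP endpoint, as given in the listing.
CONTEXT7_URL = "https://mcp.context7.com/mcp"


def remote_mcp_config(name: str, url: str) -> dict:
    """Hypothetical helper: describe a remote MCP server by name and URL."""
    # Assumption: the client reads a "mcpServers" map whose remote entries
    # use "type" and "url" keys. Check your client's documentation.
    # The entry has no "command" key, so no local process is launched.
    return {"mcpServers": {name: {"type": "http", "url": url}}}


# "context7" is an assumed, freely chosen server name.
config = remote_mcp_config("context7", CONTEXT7_URL)
print(json.dumps(config, indent=2))
```

The entry holds only an address and no credentials, which is consistent with authentication happening later, when the client prompts for it.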

Code Simplifier

Agent that simplifies and refines code for clarity, consistency, and maintainability while preserving functionality

Playwright

Browser automation and end-to-end testing MCP server by Microsoft. Enables Claude to interact with web pages, take screenshots, fill forms, click elements, and perform automated browser testing workflows.