Qualia Connect

Your closings, in conversation

Qualia Connect is where real estate agents, lenders and other parties to a closing work with their title company. This plugin links your assistant to your Connect account. You can see which orders need attention; check an order's status, tasks and messages; read the documents your title company shared; message the people on the order; and place new title orders with a title company you work with. Messages and orders are shown to you in full and sent only after you confirm.

Tools

  • ask_document_question
  • draft_message
  • get_current_user
  • get_document
  • get_order_details
  • list_orders
  • list_title_companies
  • missing_functionality
  • place_order
  • send_message
  • show_order_progress
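
The rule that messages are shown in full and sent only after you confirm can be sketched as a small gate between drafting and sending. This is a minimal sketch, not the plugin's implementation. The listing gives tool names only, so every function, field and value here (fake_draft_message, fake_send_message, send_if_confirmed, order_id, recipient, body) is hypothetical.

```python
from typing import Callable

# These are hypothetical local stand-ins. The real tools'
# parameters and return values are not given in the listing.


def fake_draft_message(order_id: str, recipient: str, body: str) -> dict:
    """Build a draft without sending anything."""
    return {"order_id": order_id, "recipient": recipient, "body": body}


def fake_send_message(draft: dict, outbox: list) -> None:
    """Record the draft in a list that stands in for actual delivery."""
    outbox.append(draft)


def send_if_confirmed(
    draft: dict, confirm: Callable[[str], bool], outbox: list
) -> bool:
    """Show the full draft, then send it only if the user approves."""
    preview = (
        f"Order: {draft['order_id']}\n"
        f"To: {draft['recipient']}\n\n"
        f"{draft['body']}"
    )
    if not confirm(preview):
        return False  # Declined: the outbox is left unchanged.
    fake_send_message(draft, outbox)
    return True


# Hypothetical sample values; the lambdas simulate the user's answer.
outbox: list = []
draft = fake_draft_message("ORDER-1", "Escrow officer", "Is the closing date set?")
declined = send_if_confirmed(draft, lambda preview: False, outbox)
accepted = send_if_confirmed(draft, lambda preview: True, outbox)
print(declined, accepted, len(outbox))  # False True 1
```

Keeping drafting separate from sending means a declined preview has no side effects. The same kind of gate could sit in front of placing an order.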

Only use plugins from developers you trust. Anthropic does not control which tools developers make available and cannot verify that they will work as intended or that they won’t change.

Wispr Flow

Auto-connect

Your meetings, notes, and tasks from Wispr Flow, now native context for Claude.

Notion

Auto-connect

Connect your Notion workspace to search, update, and power workflows across tools.

Atlassian

Auto-connect

Search, read and update Jira, Confluence, Bitbucket, Loom and other Atlassian apps with your existing Atlassian permissions.

HubSpot

Auto-connect

CRM context for every answer, insight, and action.

Linear

Auto-connect

Manage issues, projects, and team workflows in Linear.

Granola

Auto-connect

The AI notepad for meetings, now in Claude. Ask about your notes, transcripts and meeting context.
