Quality Supervisor

Agentic QA quality intelligence for Qase: coverage-gap analysis, failure triage and root-cause analysis, separating flakiness from regressions, release-readiness gating, a visual quality pulse for any period, branch impact analysis with a regression checklist, and linking autotests to Qase cases by meaning. All of it runs through the Qase MCP server, with Qase as the system of record.

What’s included

  • Qase: Connects to mcp.qase.io

  • analyzing-change-impact: Analyze what a feature branch changes and produce a QA-facing impact analysis plus a regression/new checklist, grounded in the project's existing Qase cases. Use when the user asks for an impact analy…
  • analyzing-test-coverage: Find where a Qase project's test coverage is thin. Use when the user asks about test coverage or coverage gaps; what isn't tested, untested areas, or what is missing tests; which cases are still manua…
  • analyzing-test-flakiness: Find genuinely flaky tests in a Qase project (cases that both pass and fail) and separate them from tests that are simply broken. Use when the user asks which tests are flaky, unreliable, unstable,…
  • assessing-release-readiness: Produce an evidence-backed go / no-go assessment for a Qase release scope: a milestone, a test plan, or a set of runs. Use when the user asks whether they are ready to ship, release, or cut a version…
  • linking-test-cases: Link a repository's autotests to Qase test cases by meaning: propose a mapping for confirmation, write the confirmed case IDs into the test code in each Qase reporter's own syntax, and mark the linked…
  • prioritizing-automation-candidates: Rank a Qase project's manual test cases by how much manual QA time automating them would save, recommend at which layer to automate each (e2e, API, unit), and, with the team's own effort figures, co…
  • reporting-quality-pulse: Build a visual "Quality Pulse" report card for a Qase project over any period the user chooses: daily, weekly, biweekly, monthly, sprint, or a custom date range. A styled HTML card summarizing test e…
  • triaging-test-failures: Triage the failures in a Qase test run: cluster them by error signature, separate real product bugs from automation, environment, and flaky noise, and file defects. Use when the user asks to triage a…
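Three of these ideas can be sketched in a few lines: telling flaky cases from broken or regressed ones, clustering failures by error signature, and ranking manual cases by the time automation would save. This is a minimal sketch, not the plugin's actual logic or the Qase API. The function names, status strings, field names, the two-flip threshold, the number-masking rule, and the sample data are all hypothetical.

```python
import re
from collections import defaultdict


def classify(statuses):
    """Label one case from its results, oldest first (hypothetical heuristic)."""
    # Assumption: only "passed" and "failed" count; other statuses are ignored.
    verdicts = [s for s in statuses if s in ("passed", "failed")]
    if not verdicts:
        return "no-data"
    # Count how often the verdict changes between consecutive runs.
    flips = sum(a != b for a, b in zip(verdicts, verdicts[1:]))
    if flips == 0:
        return "stable" if verdicts[0] == "passed" else "broken"
    if flips == 1:
        # One change looks like a regression or a fix rather than noise.
        return "regression" if verdicts[-1] == "failed" else "fixed"
    # Assumption: two or more flips mark a case as flaky.
    return "flaky"


def signature(message):
    """Reduce an error message to a signature (hypothetical masking rule)."""
    first_line = message.strip().split("\n", 1)[0]
    # Mask hex addresses first, then any remaining digit runs.
    masked = re.sub(r"0x[0-9a-fA-F]+", "ADDR", first_line)
    return re.sub(r"\d+", "N", masked)


def cluster(failures):
    """Group case IDs by signature; failures maps case ID to error message."""
    groups = defaultdict(list)
    for case_id, message in failures.items():
        groups[signature(message)].append(case_id)
    return dict(groups)


def rank_candidates(cases):
    """Sort manual cases by monthly minutes spent, largest first."""
    # Assumption: both field names are hypothetical, team-supplied estimates.
    return sorted(
        cases,
        key=lambda c: c["minutes_per_run"] * c["runs_per_month"],
        reverse=True,
    )


if __name__ == "__main__":
    # Hypothetical sample data.
    print(classify(["passed", "failed", "passed"]))  # flaky
    print(cluster({"A": "Timeout after 3000 ms", "B": "Timeout after 5000 ms"}))
    # {'Timeout after N ms': ['A', 'B']}
```

Counting flips, rather than only checking that both outcomes occur, keeps a pass-then-fail regression out of the flaky bucket. Masking every number is coarse: it would also merge an HTTP 404 with an HTTP 500, so a real triage step would likely preserve status codes.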

  • /quality-report: Run a full Quality Supervisor sweep on a Qase project and produce a consolidated quality report.

  • quality-supervisor: Autonomous QA quality supervisor for Qase. Routes quality questions to the right analysis (coverage gaps, failure triage, flakiness, or release readiness) and produces evidence-backed reports. Invok…

  • PreToolUse: Runs before a tool call

Other plugins

Supabase

Auto-connect

Manage databases, authentication, and storage

Vercel

Auto-connect

Analyze, debug, and manage projects and deployments

Superpowers

Core skills library for Claude Code: TDD, debugging, collaboration patterns, and proven techniques

Cloudflare

Build websites and applications, and manage your Cloudflare account

Playwright

Browser automation and end-to-end testing MCP server by Microsoft. Enables Claude to interact with web pages, take screenshots, fill forms, click elements, and perform automated browser testing workflows.

Netlify

Create, deploy, manage, and secure websites on Netlify.
