QuanterLab

Through your QuanterLab account, test trading rules described in plain words, check them on years of data they never saw, scan an index for candidates, run your saved strategies, and follow one as a simulated paper trade.
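
Checking a rule on years it never saw is commonly done with a holdout split: tune on earlier years, then score once on later ones. Here is a minimal sketch of that general idea, not QuanterLab's implementation or API. The trailing-mean rule, the function names (`backtest`, `holdout_check`), and the prices are all hypothetical, and costs and slippage are ignored.

```python
from statistics import mean


def backtest(prices, lookback):
    """Hypothetical rule: hold for one period when the latest price is
    above the mean of the previous `lookback` prices. Returns total return."""
    equity = 1.0
    for t in range(lookback, len(prices) - 1):
        # The signal uses only prices up to t; the return is earned from t to t+1.
        if prices[t] > mean(prices[t - lookback:t]):
            equity *= prices[t + 1] / prices[t]
    return equity - 1.0


def holdout_check(series, split_year, lookbacks):
    """Pick a lookback on years before `split_year`, then score it on the rest."""
    train = [price for year, price in series if year < split_year]
    unseen = [price for year, price in series if year >= split_year]
    # Parameter selection never looks at the unseen years.
    best = max(lookbacks, key=lambda n: backtest(train, n))
    return best, backtest(train, best), backtest(unseen, best)


# Made-up (year, price) pairs, for illustration only.
series = [
    (2020, 100), (2020, 102), (2021, 104), (2021, 106), (2021, 108),
    (2022, 107), (2022, 105), (2022, 106), (2023, 104), (2023, 103),
]
best, in_sample, out_of_sample = holdout_check(series, 2022, [1, 2])
print(best, round(in_sample, 4), round(out_of_sample, 4))
```

On these made-up prices the chosen rule gains on the years it was tuned on and loses on the held-out years, which is the kind of gap a holdout check is meant to expose.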

Other plugins

Frontend Design

Frontend design skill for UI/UX implementation

Superpowers

Core skills library for Claude Code: TDD, debugging, collaboration patterns, and proven techniques

Code Review

Automated code review for pull requests using multiple specialized agents with confidence-based scoring

Context7

Upstash Context7 MCP server for up-to-date documentation lookup. Connects to Context7's hosted remote MCP server (https://mcp.context7.com/mcp) to pull version-specific documentation and code examples directly from source repositories into your LLM context. No local Node.js or npx is required. Authenticate with Context7 when prompted.

Code Simplifier

Agent that simplifies and refines code for clarity, consistency, and maintainability while preserving functionality

Playwright

Browser automation and end-to-end testing MCP server by Microsoft. Enables Claude to interact with web pages, take screenshots, fill forms, click elements, and perform automated browser testing workflows.