Quarkus Agent

  • Made by Quarkus
  • Installs: 1,076

MCP server that lets AI coding agents create, manage, and interact with Quarkus applications. Provides tools for project scaffolding, dev mode lifecycle management, extension skills, Dev MCP proxying, and documentation search.
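
To make "provides tools" concrete, here is a minimal sketch of the JSON-RPC 2.0 messages an MCP client sends to discover and invoke a server's tools, using the protocol's tools/list and tools/call methods. The tool name search_docs, its query argument, and the jsonrpc_request helper are hypothetical and not taken from this plugin. The sketch only builds the messages; the initialization handshake and transport are left out.

```python
import itertools
import json

# Each JSON-RPC request needs an id so the response can be matched to it.
_ids = itertools.count(1)


def jsonrpc_request(method, params=None):
    """Hypothetical helper: serialize one JSON-RPC 2.0 request to a string."""
    message = {"jsonrpc": "2.0", "id": next(_ids), "method": method}
    if params is not None:
        message["params"] = params
    return json.dumps(message)


# Step 1: ask the server which tools it offers.
list_request = jsonrpc_request("tools/list")

# Step 2: invoke one tool by name.
# Assumption: "search_docs" and "query" are hypothetical placeholders,
# not the plugin's actual tool or argument names.
call_request = jsonrpc_request(
    "tools/call",
    {"name": "search_docs", "arguments": {"query": "dev mode"}},
)

print(list_request)
print(call_request)
```

In practice an agent would take the real tool names and input schemas from the tools/list response rather than hard-coding them.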

Other plugins

Frontend Design

Frontend design skill for UI/UX implementation

Superpowers

Core skills library for Claude Code: TDD, debugging, collaboration patterns, and proven techniques

Code Review

Automated code review for pull requests using multiple specialized agents with confidence-based scoring

Context7

Upstash Context7 MCP server for up-to-date documentation lookup. Connects to Context7's hosted remote MCP server (https://mcp.context7.com/mcp) to pull version-specific documentation and code examples directly from source repositories into your LLM context. No local Node.js or npx is required. Authenticate with Context7 when prompted.
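
As a rough illustration of why no local Node.js or npx is needed, this sketch builds a client configuration entry that points at the hosted URL instead of launching a local command. Only the URL comes from the listing; the mcpServers, type, and url keys assume a Claude Code style .mcp.json layout, and the entry name context7 and the remote_server helper are hypothetical.

```python
import json


def remote_server(url):
    """Hypothetical helper: describe a server reached over HTTP, with no local process."""
    # Assumption: "type" and "url" follow a Claude Code style .mcp.json layout.
    return {"type": "http", "url": url}


# Assumption: the "mcpServers" key and the entry name "context7" are illustrative.
config = {"mcpServers": {"context7": remote_server("https://mcp.context7.com/mcp")}}

# Serialize the entry as indented JSON and print it.
config_text = json.dumps(config, indent=2)
print(config_text)
```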

Code Simplifier

Agent that simplifies and refines code for clarity, consistency, and maintainability while preserving functionality

Playwright

Browser automation and end-to-end testing MCP server by Microsoft. Enables Claude to interact with web pages, take screenshots, fill forms, click elements, and perform automated browser testing workflows.