Quartr

Financial data and AI infrastructure for company research.

Quartr is the first-party data layer for institutional finance: everything public companies say and publish, structured for AI and delivered in real time. Access live and historical earnings calls, transcripts with speaker identification, slide presentations, filings, reports, and event summaries from public companies across 65+ markets, with best-in-class reliability and timeliness. Quartr is ideal for financial research, investment analysis, and building data-driven workflows on institutional-grade public company data.

Tools

  • search_companies
  • get_company
  • list_companies
  • list_related_companies
  • list_events
  • get_event
  • list_event_types
  • list_documents
  • read_document
  • read_live_transcript
  • search_documents
  • get_financials
  • get_document_summary
  • get_event_summary
  • list_watchlists
  • get_watchlist
  • create_watchlist
  • rename_watchlist
  • delete_watchlist
  • add_to_watchlist
  • remove_from_watchlist
  • list_keywords
  • create_keyword
  • update_keyword

Only use plugins from developers you trust. Anthropic does not control which tools developers make available and cannot verify that they will work as intended or that they won’t change.

Microsoft 365

Access SharePoint, OneDrive, Outlook, and Teams directly in Claude

By Anthropic

Google Drive

Search, read, and upload files instantly

By Google

Google Calendar

Manage your schedule and coordinate meetings effortlessly

By Google

Slack

Auto-connect

Send messages, create canvases, and fetch Slack data

By Slack

Notion

Auto-connect

Connect your Notion workspace to search, update, and power workflows across tools

By Notion

Atlassian

Auto-connect

Search, read, and update Jira, Confluence, Bitbucket, Loom, and other Atlassian apps with your existing Atlassian permissions

By Atlassian
