Questrade

Connect Claude to your Questrade brokerage account to check your portfolio, get real-time market data, and explore trades.

The Questrade MCP server gives Claude a natural-language interface to your Questrade brokerage account. Read your portfolio, get live market data, and discuss potential trades, all through conversation.
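
Behind the conversation, an MCP client turns a request such as "what is AAPL trading at?" into a JSON-RPC 2.0 `tools/call` message. Here is a minimal sketch of what that message might look like for the `get_quotes` tool. The `tool_call` helper is the example's own, and the arguments are left empty because this page does not document the server's input schemas.

```python
import json


def tool_call(request_id: int, name: str, arguments: dict) -> str:
    """Hypothetical helper: serialize an MCP tools/call request as JSON-RPC 2.0."""
    return json.dumps({
        "jsonrpc": "2.0",
        "id": request_id,        # lets the client match the response to this request
        "method": "tools/call",
        "params": {"name": name, "arguments": arguments},
    })


# Placeholder: fill in the arguments from the tool's input schema.
quote_request = tool_call(1, "get_quotes", {})
print(quote_request)
```

In practice, a client would first send `tools/list` to read each tool's actual input schema rather than guess argument names.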

Tools

  • create_custom_index
  • create_flow
  • create_option_instruction
  • create_order_instruction
  • create_watchlist
  • edit_custom_index
  • edit_watchlist
  • get_account_activities
  • get_balance_sheet
  • get_balance_sheet_account
  • get_balances
  • get_custom_index
  • get_flow
  • get_flow_history
  • get_historical_data
  • get_instruction
  • get_option_chain
  • get_option_expiries
  • get_order_history
  • get_portfolio
  • get_positions
  • get_quotes
  • get_watchlist
  • list_accounts

Only use plugins from developers you trust. Anthropic does not control which tools developers make available and cannot verify that they will work as intended or that they won’t change.

Intuit Accountant Suite (Beta)

Categorize, reconcile, close, and report on QuickBooks client books. Built for accounting and bookkeeping firms.

Intuit QuickBooks

Categorize bank transactions, reconcile accounts, send invoices, and run reports with QuickBooks in Claude.

Pennylane

Ask Claude about your Pennylane data (read-only): invoices, bank transactions, ledger, financial statements, and VAT.

AnythingMCP

Connect Claude to SAP, weclapp, DATEV, Odoo, Etsy, Shopware, Billbee, Sendcloud, Deutsche Bahn, Telegram, Bundesbank, and 180+ business APIs, or turn any REST, SOAP, GraphQL, or SQL API into MCP tools.

Gemini

Connect AI assistants to live crypto markets, prediction markets, and your trading accounts, all through our secure, read-only plugin.

etoro

etoro. Where Our Collective Intelligence Meets Your Claude
