[Retiring] Intuit QuickBooks

Retiring January 2027. Send QuickBooks invoices, estimates, and payment links; get reports, bills, customers, leads, payroll, benchmarks, and loans. Move to Intuit QuickBooks to keep working in Claude.

This connector is retiring. It will be removed from the directory on Dec 22, 2026, and will stop working in January 2027. To keep using QuickBooks in Claude, connect Intuit QuickBooks. Accountants: connect Intuit Accountant Suite [Beta]. Once connected, migrate your automations and skills, then disconnect [Retiring] Intuit QuickBooks.

QuickBooks turns your business's financial data into clear, decision-ready insights, and now takes action on it, too. Analyze profitability, cash flow, and balance sheet health, and benchmark your performance against similar businesses in your industry and region. See who owes you money and which bills are coming due with A/R and A/P aging, and break down sales by customer or product to find what is driving revenue.

Create, update, send, duplicate, and schedule invoices and estimates. Add customers and products, and generate and send payment links and reminders, always with a clear preview and your confirmation before anything is sent.

Get fast read-only answers on payroll and QuickBooks Capital. Look up payroll details and, when you need to, add an employee or set base pay. Check your QuickBooks Capital loans and peer lending benchmarks.

Tools

  • profit-loss-generator
  • cash-flow-generator
  • benchmarking-against-industry
  • profit-loss-quickbooks-account
  • cash-flow-quickbooks-account
  • benchmarking-quickbooks-account
  • company-info
  • quickbooks-transaction-import
  • quickbooks-import-status
  • quickbooks-profile-info-update
  • industry-recommendation
  • qbo_accounting_get_balance_sheet
  • qbo_accounting_get_ar_aging_summary
  • qbo_accounting_get_ar_aging_detail
  • qbo_accounting_get_sales_by_customer_summary
  • qbo_accounting_get_sales_by_product_summary
  • qbo_accounting_get_product_service_list
  • qbo_contact_create_customer
  • qbo_contact_search_customer
  • qbo_sales_create_invoice
  • qbo_sales_update_invoice
  • qbo_sales_delete_invoice
  • qbo_sales_duplicate_invoice
  • qbo_sales_get_invoices
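
Before migrating, it may help to know which automations and skills mention these tools by name. Here is a minimal sketch, assuming your automations and skills can be read as plain text and refer to tools by the exact names listed. The helper find_tool_references and the sample text are hypothetical and are not part of the connector.

```python
import re

# A subset of the tool names listed for this connector; extend as needed.
RETIRING_TOOLS = [
    "profit-loss-generator",
    "company-info",
    "qbo_sales_create_invoice",
    "qbo_sales_get_invoices",
]


def find_tool_references(text, tools=RETIRING_TOOLS):
    """Hypothetical helper: map each tool name found to its 1-based line numbers."""
    hits = {}
    for lineno, line in enumerate(text.splitlines(), start=1):
        for tool in tools:
            # Match whole names only: no letter, digit, "_" or "-" on either side.
            pattern = rf"(?<![\w-]){re.escape(tool)}(?![\w-])"
            if re.search(pattern, line):
                hits.setdefault(tool, []).append(lineno)
    return hits


# Hypothetical automation text (assumption: tools are named verbatim).
sample = (
    "Step 1: call qbo_sales_create_invoice\n"
    "Step 2: call company-info\n"
    "Step 3: call qbo_sales_create_invoice again"
)
print(find_tool_references(sample))
# {'qbo_sales_create_invoice': [1, 3], 'company-info': [2]}
```

The search only finds literal tool names, so steps that describe a task in plain language still need a manual review.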

Only use plugins from developers you trust. Anthropic does not control which tools developers make available and cannot verify that they will work as intended or that they won’t change.

Stripe

Payment processing and financial infrastructure tools

By Stripe

Shopify

Build, manage, and analyze your Shopify store

By Shopify

HubSpot

Auto-connect

CRM context for every answer, insight, and action

By HubSpot

monday.com

Auto-connect

monday.com project management & CRM for projects, tasks, portfolios, boards, workflows, milestones, dependencies, forms, dashboards, cross-project portfolio status, and critical paths.

By monday.com

Apollo.io

Auto-connect

Find leads by hiring and funding signals, enrich contacts, and manage outreach sequences

By Apollo.io

Qonto

Manage your Qonto business finances from Claude

By Qonto
