Intuit QuickBooks

Do your QuickBooks Online bookkeeping in Claude. New to QuickBooks? Create your company right in Claude and connect your bank to get started. Categorize and match transactions, reconcile accounts, and run reports such as profit and loss (P&L), balance sheet, cash flow, and accounts receivable (A/R) and accounts payable (A/P) aging. Create and send invoices, estimates, and payment links, and record bills, expenses, and payments, always with a preview and your confirmation first. Switch between companies in one conversation.

Other plugins

Frontend Design

Frontend design skill for UI/UX implementation

Superpowers

Core skills library for Claude Code: TDD, debugging, collaboration patterns, and proven techniques

Code Review

Automated code review for pull requests using multiple specialized agents with confidence-based scoring

Context7

Upstash Context7 MCP server for up-to-date documentation lookup. Connects to Context7's hosted remote MCP server (https://mcp.context7.com/mcp) to pull version-specific documentation and code examples directly from source repositories into your LLM context. No local Node.js or npx is required. Authenticate with Context7 when prompted.

Code Simplifier

Agent that simplifies and refines code for clarity, consistency, and maintainability while preserving functionality

Playwright

Browser automation and end-to-end testing MCP server by Microsoft. Enables Claude to interact with web pages, take screenshots, fill forms, click elements, and run automated browser testing workflows.
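
Context7 and Playwright are both MCP servers, but a hosted server like Context7 is reached by URL, while a local server is launched as a process on your machine. Here is a minimal sketch of that difference as a client configuration. Only the Context7 URL comes from its listing. The `mcpServers` layout, the `type`, `url`, `command`, and `args` keys, the server names, and the idea of running Playwright locally through the `@playwright/mcp` package are assumptions, and the plugins themselves may be wired up differently.

```python
import json

# Assumption: the client reads an "mcpServers" object keyed by server name.
config = {
    "mcpServers": {
        # Hosted server: only a URL is needed, so no local Node.js or npx.
        # The URL is from the listing; the key names are assumptions.
        "context7": {
            "type": "http",
            "url": "https://mcp.context7.com/mcp",
        },
        # Local server: the client starts a process with this command.
        # The command and package name are assumptions, not from the listing.
        "playwright": {
            "command": "npx",
            "args": ["@playwright/mcp@latest"],
        },
    }
}

# Serialize to JSON, since JSON itself cannot carry the comments above.
config_json = json.dumps(config, indent=2)
print(config_json)
```

No credentials appear in the Context7 entry because authentication happens when you are prompted. Check your client's documentation for the exact file name and schema it expects.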