Quickchat AI

Build a customer support AI Agent from your website, test it with a real customer question, and put it live on your site, WhatsApp, Discord, Telegram, Instagram, Slack or email. Without leaving Claude, review its conversations, customer satisfaction (CSAT) scores and handoffs, triage what needs a human, and improve its knowledge, settings, AI Actions and Procedures. When you first connect, sign in to Quickchat or create a free account.

Other plugins

Frontend Design

Frontend design skill for UI/UX implementation

Superpowers

Core skills library for Claude Code: test-driven development (TDD), debugging, collaboration patterns, and proven techniques

Code Review

Automated code review for pull requests using multiple specialized agents with confidence-based scoring
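
As a rough illustration of what confidence-based scoring across several agents can look like, here is a minimal sketch. It is not the plugin's implementation: the Finding fields, the filter_findings helper, the agent names, and the sample findings are all hypothetical. The 0 to 100 scale and the default threshold of 80 are the plugin's own.

```python
from dataclasses import dataclass


@dataclass(frozen=True)
class Finding:
    # Hypothetical shape of one issue reported by one review agent.
    agent: str
    location: str
    message: str
    confidence: int  # Scale: 0 to 100.


def filter_findings(findings, threshold=80):
    """Hypothetical helper: merge duplicates, then drop low-confidence findings."""
    best = {}
    for finding in findings:
        # Treat the same message at the same location as one issue.
        key = (finding.location, finding.message)
        if key not in best or finding.confidence > best[key].confidence:
            best[key] = finding
    # The default threshold of 80 matches the plugin's default.
    kept = [f for f in best.values() if f.confidence >= threshold]
    # Highest confidence first.
    return sorted(kept, key=lambda f: f.confidence, reverse=True)


# Made-up sample input from three hypothetical agents.
sample = [
    Finding("bugs", "app.py:10", "possible None dereference", 92),
    Finding("history", "app.py:10", "possible None dereference", 70),
    Finding("style", "app.py:42", "variable name is unclear", 40),
]

for f in filter_findings(sample):
    print(f.location, f.message, f.confidence)
```

In a design like this, raising the threshold trades fewer false positives for a higher chance of missing a real issue.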

Context7

Upstash Context7 MCP server for up-to-date documentation lookup. Connects to Context7's hosted remote MCP server (https://mcp.context7.com/mcp) to pull version-specific documentation and code examples directly from source repositories into your LLM context. No local Node.js or npx is required. Authenticate with Context7 when prompted.
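
To show why a hosted server needs no local runtime, here is a minimal sketch that builds a client config entry for it. Only the URL comes from this listing. The server name "context7", the remote_server_config helper, and the mcpServers/type/url layout are assumptions, so check your MCP client's documentation for the exact format it expects.

```python
import json

# The hosted endpoint named in the listing.
CONTEXT7_URL = "https://mcp.context7.com/mcp"


def remote_server_config(name, url):
    """Hypothetical helper: describe a remote MCP server by URL alone."""
    # Assumed layout; the key names may differ between MCP clients.
    # There is no command to launch, because the server runs remotely.
    return {"mcpServers": {name: {"type": "http", "url": url}}}


# "context7" is an arbitrary local label for the server.
config = remote_server_config("context7", CONTEXT7_URL)
print(json.dumps(config, indent=2))
```

The sketch stores no credentials, on the assumption that authentication happens when Context7 prompts for it.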

Code Simplifier

Agent that simplifies and refines code for clarity, consistency, and maintainability while preserving functionality

Playwright

MCP server from Microsoft for browser automation and end-to-end testing. Lets Claude interact with web pages, take screenshots, fill forms, click elements, and run automated browser testing workflows.