QuickNode

Manage blockchain infrastructure right in Claude

QuickNode brings enterprise blockchain infrastructure management into Claude through a single connector. Using natural language, you can manage endpoints across 80+ chains and 135+ networks, monitor logs and usage, configure rate limits and security controls, and view billing information.

Tools

  • list-endpoints
  • get-endpoint
  • create-endpoint
  • delete-endpoint
  • list-endpoint-security
  • update-endpoint-security-options
  • create-security-rule
  • delete-security-rule
  • update-endpoint-rate-limits
  • list-endpoint-method-rate-limits
  • create-endpoint-method-rate-limit
  • update-endpoint-method-rate-limit
  • delete-endpoint-method-rate-limit
  • list-endpoint-logs
  • get-endpoint-log-details
  • get-endpoint-metrics
  • get-rpc-usage
  • get-billing
  • list-chains
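
The tool names above follow a verb-first pattern, which hints at which ones only read data and which ones change your infrastructure. Here is a minimal sketch of how a client might use that pattern, assuming the connector speaks the Model Context Protocol (MCP) and accepts JSON-RPC "tools/call" requests. The read-only rule is inferred from the names alone, and the helper functions are hypothetical, not QuickNode's documented schema.

```python
import json

# Tool names copied from the list above.
TOOLS = [
    "list-endpoints", "get-endpoint", "create-endpoint", "delete-endpoint",
    "list-endpoint-security", "update-endpoint-security-options",
    "create-security-rule", "delete-security-rule",
    "update-endpoint-rate-limits", "list-endpoint-method-rate-limits",
    "create-endpoint-method-rate-limit", "update-endpoint-method-rate-limit",
    "delete-endpoint-method-rate-limit", "list-endpoint-logs",
    "get-endpoint-log-details", "get-endpoint-metrics",
    "get-rpc-usage", "get-billing", "list-chains",
]

# Assumption: tools starting with "list" or "get" do not modify anything.
READ_ONLY_VERBS = {"list", "get"}


def is_read_only(tool_name):
    """Hypothetical helper: classify a tool by the verb before its first hyphen."""
    return tool_name.split("-", 1)[0] in READ_ONLY_VERBS


def build_tool_call(request_id, tool_name, arguments=None, confirmed=False):
    """Hypothetical helper: serialize an MCP-style tools/call request.

    Tools that create, update, or delete are refused unless confirmed is True.
    """
    if tool_name not in TOOLS:
        raise ValueError(f"unknown tool: {tool_name}")
    if not is_read_only(tool_name) and not confirmed:
        raise PermissionError(f"{tool_name} needs explicit confirmation")
    # Assumption: the connector accepts MCP's JSON-RPC 2.0 request shape.
    return json.dumps({
        "jsonrpc": "2.0",
        "id": request_id,
        "method": "tools/call",
        "params": {"name": tool_name, "arguments": arguments or {}},
    })


# A read-only call goes straight through.
print(build_tool_call(1, "list-chains"))

# A destructive call needs confirmation.
print(build_tool_call(2, "delete-endpoint", confirmed=True))
```

Under this rule, 10 of the 19 tools count as read-only and the other 9 require confirmation. Allowing only known read verbs means any tool with an unfamiliar verb is treated as a change by default.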

Only use plugins from developers you trust. Anthropic does not control which tools developers make available and cannot verify that they will work as intended or that they won’t change.

Other plugins

monday.com

monday.com project management & CRM for projects, tasks, portfolios, boards, workflows, milestones, dependencies, forms, dashboards, cross-project portfolio status, and critical paths.

By monday.com

ElevenLabs

Manage your ElevenAgents voice agents in your chat

By ElevenLabs

Convex

Get Convex setup instructions, integration guidance, and scaling advice directly in Claude.

By Convex

Microsoft Learn

Search trusted Microsoft docs to power your development

By Microsoft

WordPress

Build & publish with WordPress

By Automattic (WordPress.com)

Netlify

Create, deploy, manage, and secure websites on Netlify.

By Netlify
