QuickStart

AI-powered accounting

Spend less time managing your finances and more time building your company. QuickStart brings your accounting, banking, subscriptions, SaaS metrics, and reporting into Claude, so you can understand what’s happening in your business, get answers from your financial data, and take action without jumping between tools. It is built for early-stage tech startups, with a path to NetSuite as you grow.

Tools

  • configure_report
  • create_record
  • delete_record
  • describe_report
  • discover_preferences
  • execute_record_action
  • execute_record_transform
  • get_record_apply_candidates
  • get_record_model
  • list_record_attachments
  • list_records
  • notifications
  • read_preferences
  • read_record
  • read_record_sublist
  • report_catalog
  • report_filter_values
  • run_report
  • set_preferences
  • set_record_attachment
  • submit_contact_support_request
  • todo_list
  • update_record
  • upload_temporary_file

Only use plugins from developers you trust. Anthropic does not control which tools developers make available and cannot verify that they will work as intended or that they won’t change.

Other plugins

Gemini

Connect AI assistants to live crypto markets, prediction markets, and your trading accounts, all through our secure read-only plugin

By Gemini Space Station, LLC

NetSuite

Connect Claude to NetSuite data for analysis and insights

By Oracle NetSuite

Polywhaler

Whale trades, trade scores and Smart Money rankings for Polymarket and Kalshi, so Claude can research prediction market flow for you.

By Polywhaler

[Retiring] Intuit QuickBooks

Retiring January 2027. Send QuickBooks invoices, estimates, and payment links; get reports, bills, customers, leads, payroll, benchmarks, and loans. Move to Intuit QuickBooks to keep working in Claude.

By Intuit QuickBooks

Xero

Access your Xero financials from any conversation

By Xero Limited

Interactive Brokers (IBKR)

Trade, invest, analyze, and manage global markets

By Interactive Brokers
