Quinbook

Talk to your quinbook ticketing system in plain language. Bookings, slots, calendar, contacts, coupons and cart/order operations are exposed as tools for Claude.

This MCP server exposes the quinbook API. Read tools cover slots, orders, coupons and contacts. Write tools cover the cart, the order lifecycle and contacts; they execute immediately, so the bundled skills require confirming with the user first. You log in via OAuth with your own quinbook credentials, and me_switch_company provides multi-tenant support.
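
Because write tools execute immediately, the confirmation has to happen before the request is sent. The following is a minimal sketch of such a gate in a custom MCP client, not how the bundled skills implement it. It builds a standard MCP tools/call request and asks first for anything not known to be read-only. The tool names are placeholders, and the helper functions are the example's own.

```python
import itertools
from typing import Any, Callable, Dict, List, Optional

# Placeholder: replace with the server's read-only tool names.
READ_ONLY_TOOLS = {"example_read_tool"}

_request_ids = itertools.count(1)


def build_call(name: str, arguments: Dict[str, Any]) -> Dict[str, Any]:
    """Build a JSON-RPC 2.0 request for the MCP tools/call method."""
    return {
        "jsonrpc": "2.0",
        "id": next(_request_ids),
        "method": "tools/call",
        "params": {"name": name, "arguments": arguments},
    }


def gated_call(
    name: str,
    arguments: Dict[str, Any],
    send: Callable[[Dict[str, Any]], Any],
    confirm: Callable[[str, Dict[str, Any]], bool],
) -> Optional[Any]:
    """Send read-only calls directly; send anything else only if confirmed."""
    if name not in READ_ONLY_TOOLS and not confirm(name, arguments):
        return None  # The user declined, so nothing is sent.
    return send(build_call(name, arguments))


# Stand-in transport: records requests instead of contacting a server.
sent: List[Dict[str, Any]] = []


def record(request: Dict[str, Any]) -> int:
    sent.append(request)
    return request["id"]


# Read-only call: sent without consulting the confirm callback.
gated_call("example_read_tool", {}, record, lambda name, args: False)
# Write tool, declined by the user: never sent.
gated_call("example_write_tool", {}, record, lambda name, args: False)
# Write tool, approved by the user: sent.
gated_call("example_write_tool", {}, record, lambda name, args: True)
```

Listing the read-only tools, rather than the write tools, means any tool the client does not recognize needs confirmation by default.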

Other plugins

Google Drive

Search, read, and upload files instantly

By Google

Gmail

Draft replies, summarize threads, and search your inbox

By Google

Google Calendar

Manage your schedule and coordinate meetings effortlessly

By Google

Microsoft 365

Access SharePoint, OneDrive, Outlook, and Teams directly in Claude

By Anthropic

Canva

Auto-connect

Search, create, autofill, and export Canva designs

By Canva

Slack

Auto-connect

Send messages, create canvases, and fetch Slack data

By Slack
