Quizlet

Flashcards, instantly

Turn any prompt, file, or set of notes into flashcards right inside Claude. Ask for a flashcard set on any topic, and Quizlet handles the rest.

Cramming for an exam or doing a quick review between classes? Instantly generate flashcards to review within Claude, or open the full set in Quizlet to use its different study modes. Teaching a class? Review the flashcards, then turn them into a free in-class or at-home activity in seconds.

Tools

  • generate-flashcards
  • get-flashcards-generation-status

Only use plugins from developers you trust. Anthropic does not control which tools developers make available and cannot verify that they will work as intended or that they won’t change.

Jotform

Create forms, surveys, and quizzes, and analyze submissions

By Jotform

OpenAlex

Search 250M+ research papers, citations and authors

By OurResearch

Claude Academy

Search, read, and work through Claude Academy courses and tutorials

By Anthropic

Kahoot!

Create kahoots instantly

By Kahoot! ASA

Menti

Make Mentimeter presentations

By Mentimeter

Lacuna Research

Literature search over 2.3M ML and AI papers with full text, author profiles and research directions

By Tiptree Systems
