Quo

Surface call insights and missed opportunities

Quo is a next-generation business phone system that helps teams engage customers, collaborate internally, and scale communication with AI without losing the personal touch. Connecting Quo gives Claude access to your customer conversations across calls, text messages, and contacts. You can ask questions about those interactions to uncover patterns in what customers are saying and see where opportunities may be lost. Claude can search, analyze, and summarize conversations to answer questions like "Why are we losing deals?", "What do customers love about our service?", and "What complaints show up most often?"

Tools

  • send-message
  • create-contact
  • update-contact
  • fetch-call-transcripts
  • fetch-messages
  • list-users
  • list-inboxes
  • list-contacts
  • get-contact
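To show how these tools might combine on a question like "What complaints show up most often?", here is a minimal sketch that pulls text from calls and messages and ranks recurring themes. Only the tool names fetch-call-transcripts and fetch-messages come from the list above. The call_tool helper, its return shape (a list of strings), the sample text, and the theme keywords are all hypothetical, and simple keyword matching stands in for the analysis Claude would actually perform.

```python
from collections import Counter

# Hypothetical stand-in for invoking a Quo tool. The real arguments and
# response format are not documented here; the sample text is made up.
def call_tool(name):
    sample = {
        "fetch-call-transcripts": [
            "I was on hold for twenty minutes.",
            "The price is too high for our team.",
        ],
        "fetch-messages": [
            "Still waiting on a callback.",
            "Thanks, the setup went smoothly.",
        ],
    }
    return sample[name]

# Hypothetical complaint themes, each with substrings that signal it.
THEMES = {
    "pricing": ("price", "expensive"),
    "wait time": ("on hold", "wait"),
}

def tally_complaints(texts, themes):
    """Count how many texts mention each theme (at most once per text)."""
    counts = Counter()
    for text in texts:
        lowered = text.lower()
        for theme, keywords in themes.items():
            if any(keyword in lowered for keyword in keywords):
                counts[theme] += 1
    return counts

# Combine both channels, then rank themes from most to least frequent.
texts = call_tool("fetch-call-transcripts") + call_tool("fetch-messages")
ranking = tally_complaints(texts, THEMES).most_common()
print(ranking)  # [('wait time', 2), ('pricing', 1)]
```

Counting each theme once per conversation keeps a single long, repetitive call from dominating the ranking.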

Only use plugins from developers you trust. Anthropic does not control which tools developers make available and cannot verify that they will work as intended or that they won’t change.

Other plugins

Gmail

Draft replies, summarize threads, & search your inbox

By Google

Microsoft 365

Access SharePoint, OneDrive, Outlook, and Teams directly in Claude

By Anthropic

Slack

Auto-connect

Send messages, create canvases, and fetch Slack data

By Slack

Shopify

Build, manage, and analyze your Shopify store

By Shopify

HubSpot

Auto-connect

CRM context for every answer, insight, and action

By HubSpot

ClickUp

Auto-connect

Project management & collaboration for teams & agents

By ClickUp
