Quora Ads Optimizer - Automations.app

Quora Ads skills for question, topic and keyword targeting, Promoted Answers, creative, bidding, conversion tracking, attribution, reporting, and campaign optimization.

  • Developer tier: Verified (verified plugins come from developers whose identity Anthropic has verified)
  • Made by: Automations.app
  • Categories: Marketing, APIs

What’s included

  • quora-ads-account-review: Audit Quora Ads accounts before reallocating budget, diagnosing underperformance, or onboarding a new advertiser.
  • quora-ads-bidding-pacing: Diagnose Quora Ads bids, targets, and pacing, keeping recommendations within the approved budget.
  • quora-ads-campaign-plan: Plan Quora Ads campaign objectives, ad-set structure, budgets, and measurement without creating anything.
  • quora-ads-contextual-targeting: Choose among Quora Question Targeting, Topic Targeting, and Keyword Targeting; separate contextual reach from interest and history.
  • quora-ads-conversion-measurement: Review Quora Pixel and CAPI measurement, event mapping, deduplication, consent, and conversion attribution.
  • quora-ads-creative-brief: Draft and review Quora Ads text, image, and video concepts by question intent and verified landing-page claims.

Other plugins

Metricool Social Media Management

Schedule posts, and analyze and manage social media with AI.

Windsor.ai

Report on 350+ sources, including Instagram, Meta Ads, Google Ads, Google Analytics, Google Search Console, Google Business Profile, YouTube, TikTok, and LinkedIn, and manage ads and posts.

Small Business

Pre-built workflows to help you run and grow your small business. Supports most of the tools you already use. You approve every step that touches money or customers. Install it, then ask Claude to help you get onboarded.

Windsor.ai for Social Media

Analyze and post organic social content across Instagram, Facebook, TikTok, YouTube, LinkedIn, Threads and Google Business Profile. Reply to comments and reviews, update videos and listings.

Windsor.ai Ads and Marketing Data

Analyze Instagram, Meta Ads (Facebook Ads), Google Ads, Google Analytics 4, YouTube, Search Console, TikTok, Google Business Profile and Facebook Pages in Claude, Cowork and Claude Code through Windsor.ai. You can also analyze LinkedIn, Shopify, Google Merchant Center, Amazon, Threads, Microsoft Ads, GoHighLevel, HubSpot, Salesforce, Stripe and the rest of Windsor.ai's 350+ sources, and make changes on many of them. Report on campaigns, keywords, search terms, quality score, impression share, ROAS and

Adspirer

Cross-platform ad management for Google Ads, Meta Ads, TikTok Ads, and LinkedIn Ads. 91 tools for keyword research, campaign creation, performance analysis, and budget optimization.
