Quran.ai

Use quran.ai, the official quran.com AI study companion from Quran Foundation (quran.org), for any question about the Quran. It grounds responses in verified Arabic Quran text, translations, authentic tafsir, and deep Quranic language analysis (grammar, root morphology, word-by-word meaning, and concordance) drawn directly from the canonical sources of quran.com and quran.org. It cites every source, links referenced ayahs, and includes an interactive AI-powered Mushaf reader. Studying does not require an account.
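
To illustrate what linking a referenced ayah might involve, here is a minimal sketch that turns a "surah:ayah" reference into a link. The helper name ayah_link and the URL pattern https://quran.com/{surah}/{ayah} are assumptions for illustration, not the plugin's documented behavior.

```python
def ayah_link(reference: str) -> str:
    """Hypothetical helper: convert a "surah:ayah" reference into a link."""
    surah_text, separator, ayah_text = reference.partition(":")
    if not separator:
        raise ValueError(f"expected 'surah:ayah', got {reference!r}")

    surah, ayah = int(surah_text), int(ayah_text)
    # The Quran has 114 surahs. The per-surah ayah count is not checked here.
    if not 1 <= surah <= 114 or ayah < 1:
        raise ValueError(f"reference out of range: {reference!r}")

    # Assumption: this URL pattern resolves to the given ayah on quran.com.
    return f"https://quran.com/{surah}/{ayah}"


print(ayah_link("2:255"))  # prints https://quran.com/2/255
```

Rejecting malformed references early avoids attaching a broken link to a citation.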

Other plugins

Frontend Design

Frontend design skill for UI/UX implementation

Superpowers

Core skills library for Claude Code: test-driven development (TDD), debugging, collaboration patterns, and other proven techniques

Code Review

Automated code review for pull requests using multiple specialized agents with confidence-based scoring
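
One way confidence-based scoring could combine several agents is to merge duplicate findings and drop those below a cutoff. The Code Review plugin scores each finding on a 0 to 100 scale and has a default threshold of 80, and this sketch uses both. The Finding type, the filter_findings helper, and the sample findings are hypothetical and are not taken from the plugin.

```python
from dataclasses import dataclass


@dataclass(frozen=True)
class Finding:
    """Hypothetical record of one issue reported by one review agent."""
    agent: str
    location: str
    message: str
    confidence: int  # scale: 0 to 100


def filter_findings(findings: list[Finding], threshold: int = 80) -> list[Finding]:
    """Hypothetical helper; 80 is the plugin's default threshold."""
    # When several agents report the same issue, keep the highest-scoring report.
    best: dict[tuple[str, str], Finding] = {}
    for finding in findings:
        key = (finding.location, finding.message)
        if key not in best or finding.confidence > best[key].confidence:
            best[key] = finding

    # Drop low-confidence reports and list the strongest ones first.
    kept = [f for f in best.values() if f.confidence >= threshold]
    return sorted(kept, key=lambda f: f.confidence, reverse=True)


# Made-up sample input for illustration only.
sample = [
    Finding("bugs", "app.py:10", "possible None dereference", 85),
    Finding("security", "app.py:10", "possible None dereference", 92),
    Finding("style", "app.py:22", "long function", 40),
]
for item in filter_findings(sample):
    print(item.location, item.message, item.confidence)
```

A higher threshold trades some missed issues for fewer false positives in the pull request comments.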

Context7

Upstash Context7 Model Context Protocol (MCP) server for up-to-date documentation lookup. Connects to Context7's hosted remote MCP server (https://mcp.context7.com/mcp) to pull version-specific documentation and code examples directly from source repositories into your LLM context. No local Node.js or npx is required. Authenticate with Context7 when prompted.
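
Because the server is remote, a client entry for it would likely need a URL rather than a local command to launch. The following minimal sketch prints such an entry as JSON. Only the URL comes from the listing; the mcpServers, type, and url keys, the "http" transport value, the entry name "context7", and the remote_mcp_entry helper are assumptions to check against your client's documentation.

```python
import json

CONTEXT7_URL = "https://mcp.context7.com/mcp"  # URL given in the listing


def remote_mcp_entry(name: str, url: str) -> dict:
    """Hypothetical helper: build a client config entry for a remote MCP server."""
    # Assumption: the client reads "mcpServers" entries with "type" and "url" keys.
    # No command is listed, since nothing is launched on the local machine.
    return {"mcpServers": {name: {"type": "http", "url": url}}}


config = remote_mcp_entry("context7", CONTEXT7_URL)
print(json.dumps(config, indent=2))
```

The entry holds no credentials, since authentication happens when Context7 prompts for it.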

Code Simplifier

Agent that simplifies and refines code for clarity, consistency, and maintainability while preserving functionality
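
As a rough illustration of simplifying code while preserving functionality, this sketch flattens nested conditionals and compares both versions on sample inputs. The function names, the shipping rule, and the numbers are hypothetical; this is not output from the agent.

```python
from itertools import product


def shipping_before(total: float, member: bool) -> int:
    """Hypothetical original: nested branches obscure a simple rule."""
    if member:
        return 0
    else:
        if total >= 50:
            return 0
        else:
            return 5


def shipping_after(total: float, member: bool) -> int:
    """Hypothetical simplified version: the same rule in one expression."""
    return 0 if member or total >= 50 else 5


# Compare both versions on values below, at, and above the boundary of 50.
cases = list(product([0, 49.99, 50, 120], [True, False]))
unchanged = all(shipping_before(t, m) == shipping_after(t, m) for t, m in cases)
print(unchanged)  # prints True
```

Including the boundary value in the comparison helps catch an accidental change from >= to >.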

Playwright

Browser automation and end-to-end testing MCP server by Microsoft. Enables Claude to interact with web pages, take screenshots, fill forms, click elements, and perform automated browser testing workflows.
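
MCP clients invoke server tools with JSON-RPC 2.0 "tools/call" requests, so a short browser workflow can be pictured as a sequence of such messages. This minimal sketch only builds the messages and does not send them. The tool names browser_navigate and browser_take_screenshot, their arguments, the example URL, and the tool_call helper are assumptions; a client should read the actual names from the server's tool list.

```python
import json
from itertools import count

_ids = count(1)  # each JSON-RPC request gets its own id


def tool_call(name: str, arguments: dict) -> dict:
    """Hypothetical helper: build one MCP "tools/call" request."""
    return {
        "jsonrpc": "2.0",
        "id": next(_ids),
        "method": "tools/call",
        "params": {"name": name, "arguments": arguments},
    }


# Assumption: these tool names and arguments are exposed by the server.
workflow = [
    tool_call("browser_navigate", {"url": "https://example.com"}),
    tool_call("browser_take_screenshot", {}),
]
for request in workflow:
    print(json.dumps(request))
```

A real client would complete the MCP initialization handshake first and would typically wait for each result before sending the next step.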