Radix Underwriting

Skills for the Radix Underwriting MCP server, with the server connection bundled.

What’s included

  • Radix Underwriting: Connects to underwriting-mcp.radix.com

  • create-deal-from-docs: Create and fill in a Radix deal from whatever the user provides about a property - an offering memorandum (OM), flyer, broker teaser or email, a property website, or just a rent roll and/or T12 - and…
  • expense-benchmark: Benchmark a Radix deal's operating expenses against its 10 closest comparable deals in the same account (matched on year built, building type, asset class and quality, then market and size) - each exp…
  • occupancy-forecast: Build a forward 30/60/90-day occupancy view for a Radix deal from its latest rent roll, using only committed changes - signed future leases (scheduled move-ins), notices to vacate (confirmed move-outs…
  • rent-roll-compare: Compare two rent rolls for the same Radix deal (two as-of dates) and report what changed - occupancy, move-ins and move-outs, renewals vs. new leases, lease trade-out, rents vs. market, concessions, m…
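
The "committed changes only" idea behind occupancy-forecast can be sketched in a few lines. This is a minimal illustration, not the skill's actual logic or the Radix API: the Unit record, its fields, the function names, and the sample data are all hypothetical. It assumes at most one scheduled move-out and one scheduled move-in per unit, and it covers only the two kinds of change visible in the skill's truncated description.

```python
from dataclasses import dataclass
from datetime import date, timedelta
from typing import Optional


@dataclass
class Unit:
    """Hypothetical rent-roll row; not a Radix data model."""
    occupied: bool                   # status on the rent roll's as-of date
    move_out: Optional[date] = None  # from a notice to vacate
    move_in: Optional[date] = None   # from a signed future lease


def occupied_on(unit: Unit, day: date) -> bool:
    """Replay the unit's committed events up to and including `day`."""
    events = []
    if unit.move_out is not None:
        events.append((unit.move_out, False))
    if unit.move_in is not None:
        events.append((unit.move_in, True))

    state = unit.occupied
    # False sorts before True, so a same-day move-out is applied before
    # the move-in (assumption: a same-day turnover counts as occupied).
    for when, new_state in sorted(events):
        if when <= day:
            state = new_state
    return state


def forecast(units, as_of, horizons=(30, 60, 90)):
    """Map each horizon in days to the share of units occupied on that date."""
    if not units:
        raise ValueError("rent roll is empty")
    result = {}
    for days in horizons:
        day = as_of + timedelta(days=days)
        result[days] = sum(occupied_on(u, day) for u in units) / len(units)
    return result


# Made-up sample data, for illustration only.
rent_roll = [
    Unit(occupied=True),                               # no committed change
    Unit(occupied=True, move_out=date(2025, 1, 20)),   # leaving, not re-leased
    Unit(occupied=False, move_in=date(2025, 2, 15)),   # vacant but pre-leased
    Unit(occupied=True, move_out=date(2025, 2, 10),    # turnover with a gap
         move_in=date(2025, 3, 20)),
]
print(forecast(rent_roll, date(2025, 1, 1)))  # {30: 0.5, 60: 0.5, 90: 0.75}
```

Because this sketch applies only dated, committed events, a unit with no notice and no signed lease keeps its current status at every horizon. No leasing pace or renewal rate is estimated.
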