RailCore

Live Indian Railways answers in Claude: train running status, station boards, trains between stations, seats, fares, coach position and PNR (Passenger Name Record) status, with saved trips and alerts. The plugin connects to the RailCore server and adds skills for planning a journey, handling the day of travel and tracking a trip.

  • Developer tier: Verified (verified plugins come from developers whose identity Anthropic has verified)
  • Made by: RailCore
  • Categories: Travel, Trips

What’s included

  • plan-train-journeyPlan an Indian Railways train journey between two places on a date with RailCore. Use when someone asks which train to take, how to get from one Indian city or station to another by train, or wants tr…
  • track-my-tripTrack an Indian Railways PNR with RailCore so the person gets alerts when its status, chart or platform changes, list the trips they track, or stop tracking one. Use when someone asks to watch, follow…
  • travel-dayHelp a passenger on the day they travel on an Indian Railways train, from their PNR, with RailCore. Use when someone says they are travelling today or tomorrow, asks where their train is, which platfo…

Other plugins

Booking.com

Find hotels, homes and more

Expedia

Plan travel: search flights and hotels with real-time prices and maps

Kiwi.com

Search flights in Claude

AccuWeather®

Hyper-local forecasts & alerts

lastminute.com

Search, compare and book flights, dynamic packages (flight + hotel) and hotels across global airlines and hotel suppliers.

SlickTrip

Search flights, hotels and seats, then get alerted the moment a price drops.
