Rails Query

  • Made by Lewis Buckley
  • Installs: 76

Run read-only queries against a Ruby on Rails 8.2+ app's database via `rails query`. Supports ActiveRecord or SQL queries, schema and model introspection, EXPLAIN, pagination, and remote execution via Kamal.
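
To give a rough sense of what read-only access, schema introspection, EXPLAIN, and pagination can look like at the database level, here is a minimal sketch. It does not use Rails or `rails query`, and it is not how the plugin is implemented: it swaps in Python's built-in `sqlite3` module and SQLite's `query_only` pragma as stand-ins. The `users` table, its rows, and the `read_page` helper are hypothetical.

```python
import sqlite3


def read_page(conn, sql, page=1, per_page=2):
    """Hypothetical helper: return one page of rows using LIMIT/OFFSET."""
    offset = (page - 1) * per_page
    return conn.execute(f"{sql} LIMIT ? OFFSET ?", (per_page, offset)).fetchall()


# Hypothetical sample data in an in-memory SQLite database.
conn = sqlite3.connect(":memory:")
conn.execute("CREATE TABLE users (id INTEGER PRIMARY KEY, name TEXT)")
conn.executemany(
    "INSERT INTO users (name) VALUES (?)", [("Ada",), ("Linus",), ("Grace",)]
)
conn.commit()

# Assumption: read-only access is modeled with SQLite's query_only pragma.
conn.execute("PRAGMA query_only = ON")

# Schema introspection: the column name is the second field of each row.
columns = [row[1] for row in conn.execute("PRAGMA table_info(users)")]

# EXPLAIN: ask for the query plan instead of the query's results.
plan = conn.execute(
    "EXPLAIN QUERY PLAN SELECT name FROM users WHERE id = 1"
).fetchall()

# Pagination: ORDER BY keeps page boundaries stable between calls.
page_two = read_page(conn, "SELECT name FROM users ORDER BY id", page=2)

# Writes are rejected while query_only is on.
try:
    conn.execute("DELETE FROM users")
    write_blocked = False
except sqlite3.OperationalError:
    write_blocked = True

print(columns)        # ['id', 'name']
print(page_two)       # [('Grace',)]
print(write_blocked)  # True
```

In this sketch the database engine itself refuses the write, which tends to be more reliable than scanning the SQL text for keywords such as DELETE or UPDATE.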
