Railway

Railway agent skills and hosted MCP server for deploying, configuring, monitoring, and troubleshooting apps and infrastructure on Railway from Claude Code. Manage services, environments, deployments, databases, object storage, networking, and observability.

  • Installs: 6,884

Deploy and manage apps, databases, and infrastructure on Railway directly from Claude Code. This plugin provides a skill that covers the full Railway lifecycle: creating projects, provisioning databases, deploying code, configuring environments, and debugging production issues. It supports Postgres, Redis, MySQL, MongoDB, S3-compatible storage buckets, custom domains, private networking, and multi-region deployments.

The plugin is CLI-first: it uses the railway CLI with JSON output for reliable automation and falls back to Railway's GraphQL API for advanced operations. A built-in hook auto-approves Railway CLI and API commands, so you don't need to confirm each one manually. Destructive actions still require explicit confirmation.
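
To make that flow concrete, here is a minimal sketch of the pattern: prefer the CLI and parse its JSON, use GraphQL when no CLI command is given, and ask for confirmation only when an action looks destructive. This is not the plugin's actual hook. The function names, the list of destructive words, the rule that every GraphQL mutation needs confirmation, and the confirm and post_graphql callbacks are all hypothetical. It also assumes the subcommand you call accepts a --json flag.

```python
import json
import subprocess

# Assumption: hypothetical list; the plugin's real rules may differ.
DESTRUCTIVE_WORDS = {"delete", "down", "remove"}


def is_destructive(cli_args, query):
    """Hypothetical check for actions that should not be auto-approved."""
    if cli_args is not None:
        return bool(DESTRUCTIVE_WORDS & set(cli_args))
    # Assumption: conservatively treat every GraphQL mutation as destructive.
    return query.lstrip().startswith("mutation")


def execute(cli_args=None, query=None, *, confirm, post_graphql, run=subprocess.run):
    """Run one operation, CLI first. Returns None if the user declines.

    confirm and post_graphql are hypothetical callbacks supplied by the caller.
    """
    if is_destructive(cli_args, query) and not confirm(cli_args or query):
        return None
    if cli_args is not None:
        # Assumption: the subcommand supports --json and prints JSON to stdout.
        result = run(
            ["railway", *cli_args, "--json"],
            capture_output=True,
            text=True,
            check=True,  # raise CalledProcessError on a non-zero exit code
        )
        return json.loads(result.stdout)
    # No CLI command was given for this operation, so use the GraphQL API.
    return post_graphql(query)
```

Passing the arguments as a list rather than a shell string means an approved railway command cannot have a second shell command chained onto it.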

Five reference modules cover Railway management: project and service setup; code deployment with build log streaming; environment and variable configuration (including template syntax); operational monitoring with metrics and log queries; and direct access to Railway's API and documentation.
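
As a rough illustration of what template syntax does for variable configuration, the sketch below expands references to other variables. It assumes references look like ${{Service.VARIABLE}} for another service and ${{VARIABLE}} for the same service; check Railway's documentation for the exact grammar. The resolve helper, the service names, and all values are hypothetical, and this is a single-pass substitution for explanation only, not Railway's resolver.

```python
import re

# Assumption: references take the form ${{Service.VARIABLE}} or ${{VARIABLE}}.
REFERENCE = re.compile(r"\$\{\{\s*(?:([\w-]+)\.)?(\w+)\s*\}\}")


def resolve(value, service, variables):
    """Hypothetical helper: expand each reference in value once (no nesting)."""

    def substitute(match):
        # With no service prefix, look the name up on the current service.
        owner = match.group(1) or service
        return variables[owner][match.group(2)]  # KeyError if undefined

    return REFERENCE.sub(substitute, value)


# Hypothetical services and values.
variables = {
    "Postgres": {"DATABASE_URL": "postgresql://db.example:5432/app"},
    "api": {"PORT": "8080"},
}

database_url = resolve("${{Postgres.DATABASE_URL}}", "api", variables)
health_url = resolve("http://localhost:${{PORT}}/health", "api", variables)
print(database_url)  # postgresql://db.example:5432/app
print(health_url)  # http://localhost:8080/health
```

Referencing a value instead of copying it keeps one source of truth, so a changed database URL only needs updating on the service that owns it.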

How to use: Ask Claude to manage your Railway infrastructure using natural language. Example prompts:

  • "Deploy my app to Railway"
  • "Create a new Postgres database for my project"
  • "Show me the logs for my API service from the last hour"
  • "Set up a custom domain for my frontend"
  • "Check why my deployment is failing"
  • "Add a Redis cache to my project"
  • "Show CPU and memory metrics for my service"
  • "Create an S3 bucket in the Amsterdam region"

Other plugins

Frontend Design

Frontend design skill for UI/UX implementation

Superpowers

Core skills library for Claude Code: TDD, debugging, collaboration patterns, and proven techniques

Code Review

Automated code review for pull requests using multiple specialized agents with confidence-based scoring

Context7

Upstash Context7 MCP server for up-to-date documentation lookup. Connects to Context7's hosted remote MCP server (https://mcp.context7.com/mcp), so no local Node.js or npx is required, and pulls version-specific documentation and code examples directly from source repositories into your LLM context. Authenticate with Context7 when prompted.

Code Simplifier

Agent that simplifies and refines code for clarity, consistency, and maintainability while preserving functionality

Playwright

Browser automation and end-to-end testing MCP server by Microsoft. Enables Claude to interact with web pages, take screenshots, fill forms, click elements, and run automated browser tests.