Railway

Deploy, manage, and debug your apps and infrastructure on Railway

The Railway connector lets Claude work with your Railway workspaces directly.

Claude can act on your infrastructure: create projects, deploy services from your connected GitHub repositories, redeploy services, manage feature flags, and publish self-contained artifacts (a static page, a React component, a diagram) to a public URL in seconds via Railway Functions.

Claude can also list your projects, services, and deployments, check the live status of an environment, and pull build, deploy, and HTTP logs, so you can debug production issues without leaving the conversation.

For complex, multi-step operations, the connector includes railway-agent, a conversational bridge to Railway's own infrastructure agent, which can inspect services, diagnose failures, and apply configuration changes on your behalf. Destructive actions require explicit confirmation, and every operation is scoped to the projects and workspaces your Railway account can access.

Tools

  • accept-deploy
  • create-deployment
  • create-project
  • delete-feature-flag
  • deploy-artifact
  • get-feature-flag
  • get-logs
  • get-status
  • list-deployments
  • list-feature-flags
  • list-projects
  • list-services
  • railway-agent
  • redeploy
  • set-feature-flag
  • whoami
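
Assuming the connector exposes these tools over the Model Context Protocol (MCP), a client would invoke one with a JSON-RPC 2.0 tools/call request. The sketch below builds such a request; build_call is a hypothetical helper, and the empty arguments object is a placeholder, since this page does not list each tool's input schema.

```python
import json
from typing import Any

# Tool names as listed above.
TOOLS = {
    "accept-deploy", "create-deployment", "create-project",
    "delete-feature-flag", "deploy-artifact", "get-feature-flag",
    "get-logs", "get-status", "list-deployments", "list-feature-flags",
    "list-projects", "list-services", "railway-agent", "redeploy",
    "set-feature-flag", "whoami",
}


def build_call(request_id: int, tool: str, arguments: dict[str, Any]) -> str:
    """Hypothetical helper: serialize an MCP tools/call request as JSON."""
    if tool not in TOOLS:
        raise ValueError(f"unknown tool: {tool}")
    return json.dumps({
        "jsonrpc": "2.0",
        "id": request_id,
        "method": "tools/call",
        "params": {"name": tool, "arguments": arguments},
    })


# Placeholder arguments: fill these in from the tool's input schema.
request = build_call(1, "whoami", {})
print(request)
```

An MCP client would normally discover each tool's real argument schema with a tools/list request rather than hard-coding it.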

Only use plugins from developers you trust. Anthropic does not control which tools developers make available and cannot verify that they will work as intended or that they won’t change.
