Raindrop

Monitor your Agent

Raindrop’s MCP server puts your whole Raindrop organization in your coding assistant. Query events, signals, issues, conversations, and memory directly, or hand the investigation to Raindrop Triage (our expert investigator for AI applications). Either way, you can go from “something looks off” to a code fix without leaving your editor.

Tools

  • add_dataset_rows
  • annotate_dashboard
  • annotate_items
  • apply_auto_tune_run
  • ask_agent_question
  • auto_tune_code_signal
  • clear_eval_label
  • compare_eval_runs
  • count_matches
  • create_dashboard
  • create_dataset
  • create_eval
  • create_eval_suite
  • create_memory
  • create_rql_signal
  • create_signal
  • delete_eval
  • delete_eval_runs
  • delete_memory
  • dismiss_stumble
  • edit_dashboard
  • export_eval_labels
  • get_agent_conversation
  • get_agent_progress
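
Your coding assistant normally calls these tools for you, but it can help to see what a call looks like underneath. MCP clients discover tools with a JSON-RPC 2.0 `tools/list` request and invoke one with `tools/call`. Below is a minimal sketch that only builds those messages and sends nothing. The tool `your_tool` and its `your_argument` field are placeholders, and the helper functions are hypothetical, so check the server's actual `tools/list` response for each tool's real parameters.

```python
import json


def list_tools_request(request_id):
    """Hypothetical helper: build the MCP request that lists a server's tools."""
    return {"jsonrpc": "2.0", "id": request_id, "method": "tools/list"}


def call_tool_request(request_id, tools, name, arguments):
    """Hypothetical helper: build an MCP tools/call request.

    Rejects unknown tools and missing required arguments; it does not
    perform full JSON Schema validation.
    """
    schemas = {tool["name"]: tool["inputSchema"] for tool in tools}
    if name not in schemas:
        raise ValueError(f"unknown tool: {name}")
    missing = [key for key in schemas[name].get("required", []) if key not in arguments]
    if missing:
        raise ValueError(f"missing required arguments: {missing}")
    return {
        "jsonrpc": "2.0",
        "id": request_id,
        "method": "tools/call",
        "params": {"name": name, "arguments": arguments},
    }


# Placeholder for one entry of a tools/list result.
advertised_tools = [
    {
        "name": "your_tool",
        "inputSchema": {
            "type": "object",
            "properties": {"your_argument": {"type": "string"}},
            "required": ["your_argument"],
        },
    }
]

request = call_tool_request(
    2, advertised_tools, "your_tool", {"your_argument": "example value"}
)
print(json.dumps(list_tools_request(1)))
print(json.dumps(request))
```

Checking each call against the schema the server currently advertises, rather than a hard-coded copy, helps a client notice when a developer changes or removes a tool.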

Only use plugins from developers you trust. Anthropic does not control which tools developers make available and cannot verify that they will work as intended or that they won’t change.

Other plugins

Notion

Auto-connect

Connect your Notion workspace to search it, update it, and power workflows across tools.

By Notion

Atlassian

Auto-connect

Search, read, and update Jira, Confluence, Bitbucket, Loom, and other Atlassian apps with your existing Atlassian permissions.

By Atlassian

Supabase

Auto-connect

Manage databases, authentication, and storage.

By Supabase

Linear

Auto-connect

Manage issues, projects, and team workflows in Linear.

By Linear (Linear Orbit, Inc.)

Cloudflare

Build websites and applications, and manage your Cloudflare account.

By Cloudflare

Wispr Flow

Auto-connect

Bring your meetings, notes, and tasks from Wispr Flow into Claude as native context.

By Wispr Flow
