RainFocus

Manage attendees, sessions, exhibitors, and meetings for your RainFocus-powered events, all from Claude.

RainFocus™ is the enterprise platform for event marketing and management, powering large-scale conferences, trade shows, and field events. This connector gives Claude access to your RainFocus event data through MCP Profiles, the OAuth-secured AI agent connectivity layer within RainFocus Nexus. MCP Profiles are configured through the Integration Suite.

With this connector, Claude can look up attendees and speakers, query session schedules and room assignments, check session and room capacity, monitor on-site check-in status, and review exhibitor and booth records. All of this data comes live from your event, without CSV exports or manual API wiring. Your RainFocus admin enables write actions one tool at a time, so Claude gets only the write access a given use case needs.

What you can do with this connector:

- Look up attendees by name, email, company, or custom attribute

- Query session schedules, speaker rosters, and room or session capacity

- Review and update exhibitor and booth records, including staff assignments

- Check session attendance and interest data to spot demand patterns across sessions

- Identify scheduling conflicts across speakers or sessions

- Create and manage meetings, add participants, and check availability for meeting programs

- Create and update accounts, and manage registration codes
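
Identifying a speaker's scheduling conflicts comes down to checking whether time intervals overlap. Below is a minimal sketch, assuming the schedule data has already been reduced to session, speaker, start, and end values. The `Slot` type, its field names, the `speaker_conflicts` helper, and the sample rows are hypothetical and do not reflect the RainFocus schema.

```python
from collections import defaultdict
from datetime import datetime
from itertools import combinations
from typing import NamedTuple


class Slot(NamedTuple):
    # Hypothetical record shape; real RainFocus fields may differ.
    session: str
    speaker: str
    start: datetime
    end: datetime


def speaker_conflicts(slots):
    """Return (speaker, session_a, session_b) for each overlapping pair."""
    by_speaker = defaultdict(list)
    for slot in slots:
        by_speaker[slot.speaker].append(slot)

    conflicts = []
    for speaker, items in by_speaker.items():
        for a, b in combinations(items, 2):
            # Strict comparisons: back-to-back sessions do not count as overlap.
            if a.start < b.end and b.start < a.end:
                conflicts.append((speaker, a.session, b.session))
    return conflicts


def at(hour, minute=0):
    # Illustrative fixed date for the sample rows.
    return datetime(2030, 1, 1, hour, minute)


sample = [
    Slot("S1", "speaker-a", at(9), at(10)),
    Slot("S2", "speaker-a", at(9, 30), at(10, 30)),
    Slot("S3", "speaker-a", at(10, 30), at(11)),
    Slot("S4", "speaker-b", at(9), at(10)),
]
print(speaker_conflicts(sample))  # [('speaker-a', 'S1', 'S2')]
```

Grouping by room instead of speaker would apply the same overlap test to double-booked rooms.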

Requires a RainFocus™ account with Integration Suite access and a configured MCP Profile.

Tools

  • get_account_load
  • get_attendee_load
  • get_attribute_load
  • get_attribute_search
  • get_attributevalue_load
  • get_boothDataDump
  • get_booth_load
  • get_entityDataDump_attendee
  • get_entityDataDump_exhibitor
  • get_entityDataDump_session
  • get_exhibitorInterestDataDump
  • get_exhibitor_load
  • get_interestDataDump
  • get_meetingProgram
  • get_meeting_load
  • get_room_load
  • get_rooms
  • get_scheduleDataDump
  • get_sessionAttendance
  • get_session_attendance
  • get_session_load
  • post_room_store
  • post_sessionTime_store
  • post_session_store
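
MCP clients discover and invoke tools with JSON-RPC 2.0 messages, using the `tools/list` and `tools/call` methods. This sketch builds both requests for one of the tools above. The `rpc` helper is for illustration; the actual arguments for each tool come from the input schema the server returns. Transport, session initialization, and OAuth are omitted.

```python
import json
from itertools import count

_request_ids = count(1)


def rpc(method, params=None):
    """Hypothetical helper: serialize a JSON-RPC 2.0 request with a unique id."""
    message = {"jsonrpc": "2.0", "id": next(_request_ids), "method": method}
    if params is not None:
        message["params"] = params
    return json.dumps(message)


# Ask the server which tools it exposes, along with their input schemas.
list_request = rpc("tools/list")

# Invoke one tool. Fill in "arguments" from the input schema that tools/list returns.
call_request = rpc(
    "tools/call",
    {"name": "get_session_load", "arguments": {}},
)

print(list_request)
print(call_request)
```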

Only use plugins from developers you trust. Anthropic does not control which tools developers make available and cannot verify that they will work as intended or that they won’t change.
