Rally's MCP server connects Rally to your agentic recruitment workflow. Search your participant pool in natural language, manage studies and interview sessions, access recorded transcripts and survey responses, and draft new studies through conversation. All access respects your existing Rally permissions: your assistant sees only what your account is authorized to view. The server is designed for research teams who want to speed up synthesis, recruiting, and study planning without leaving their AI environment.
Tools
- add_interview_guest
- add_people_to_study
- append_note_to_participant
- build_external_panel_audience
- build_recruiting
- build_screener
- build_study
- build_survey
- cancel_incentive
- cancel_interview
- cancel_message_campaign
- change_interview_host
- check_recruiting_feasibility
- close_study
- create_population
- decide_external_panel_applicants
- draft_message
- edit_study_message_template
- get_consent_forms
- get_current_user
- get_interview
- get_interview_brief
- get_my_availability
- get_participant_email_activity
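
An MCP client reaches tools like these through JSON-RPC 2.0 messages: `tools/list` returns the available tools with their input schemas, and `tools/call` invokes one by name. Here is a minimal sketch that only builds those two messages. The helpers `mcp_request` and `call_tool` are hypothetical, `your_tool` and its arguments are placeholders, and transport, authentication, and the MCP initialization handshake are left out.

```python
import itertools
import json

# Each JSON-RPC request gets its own id so responses can be matched to it.
_ids = itertools.count(1)


def mcp_request(method, params=None):
    """Hypothetical helper: serialize one JSON-RPC 2.0 request."""
    message = {"jsonrpc": "2.0", "id": next(_ids), "method": method}
    if params is not None:
        message["params"] = params
    return json.dumps(message)


def call_tool(name, arguments=None):
    """Hypothetical helper: build a tools/call request for a named tool."""
    return mcp_request("tools/call", {"name": name, "arguments": arguments or {}})


# Ask the server which tools it offers and what inputs they accept.
list_msg = mcp_request("tools/list")

# Placeholder tool name and arguments.
call_msg = call_tool("your_tool", {"your_argument": "value"})

print(list_msg)
print(call_msg)
```

In practice, a client would read each tool's input schema from the `tools/list` response rather than guess argument names.
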
Only use plugins from developers you trust. Anthropic does not control which tools developers make available and cannot verify that they will work as intended or that they won’t change.
