Ralph Loop

Continuous, self-referential AI loops for interactive, iterative development, implementing the Ralph Wiggum technique. Run Claude in a while-true loop with the same prompt until the task is complete.

  • Installs: 196,527

Ralph Loop has Claude work on the same task repeatedly until it is complete. The plugin intercepts each session exit with a stop hook and automatically re-feeds your prompt, while all file modifications and git history carry over between iterations. The prompt stays the same but the project state changes, so Claude can refine its work autonomously based on test failures and previous attempts.
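
The cycle can be pictured with a minimal sketch, assuming a stand-in agent in place of Claude. It shows a stop hook that blocks the exit by returning the same prompt while files persist on disk. The names fake_agent, stop_hook, run_loop, and notes.txt, along with the three-line completion check, are hypothetical and are not the plugin's actual code or hook interface.

```python
import tempfile
from pathlib import Path
from typing import List, Optional

# Hypothetical task used only for illustration.
PROMPT = "Add one line to notes.txt per attempt until it has three lines."


def fake_agent(prompt: str, workspace: Path) -> None:
    """Hypothetical stand-in for Claude: ignores the prompt text,
    reads earlier work from disk, and appends one line to it."""
    notes = workspace / "notes.txt"
    lines = notes.read_text().splitlines() if notes.exists() else []
    lines.append(f"attempt {len(lines) + 1}")
    notes.write_text("\n".join(lines) + "\n")


def stop_hook(prompt: str, workspace: Path) -> Optional[str]:
    """Hypothetical hook: None allows the exit, a string re-feeds the prompt."""
    line_count = len((workspace / "notes.txt").read_text().splitlines())
    return None if line_count >= 3 else prompt  # assumed completion check


def run_loop(prompt: str, workspace: Path) -> List[str]:
    """Run the agent until the hook allows an exit; return the prompts sent."""
    sent = []
    next_prompt: Optional[str] = prompt
    while next_prompt is not None:
        sent.append(next_prompt)
        fake_agent(next_prompt, workspace)
        next_prompt = stop_hook(prompt, workspace)
    return sent


with tempfile.TemporaryDirectory() as tmp:
    ws = Path(tmp)
    prompts = run_loop(PROMPT, ws)
    final_notes = (ws / "notes.txt").read_text().splitlines()

print(len(prompts), final_notes)
# prints: 3 ['attempt 1', 'attempt 2', 'attempt 3']
```

In this sketch the stand-in agent keeps no memory between calls, so the workspace is its only record of earlier attempts.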

The technique is best suited to well-defined projects with clear success criteria, greenfield development with automated verification, and other tasks that benefit from iterative refinement. On each pass, Claude reads its own past work and uses it to decide what to improve next, which creates a feedback loop for autonomous problem-solving.
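
One way to make a success criterion clear is to express it as an executable check whose failure messages can guide the next attempt. This is a sketch under assumed details: the slug-generation task, the test cases, and the names verify, attempt_one, and attempt_two are all hypothetical and do not come from the plugin.

```python
import re
from typing import Callable, List

# Hypothetical acceptance cases: (input, expected slug).
CASES = [
    ("Hello World", "hello-world"),
    ("  Trim Me  ", "trim-me"),
    ("A, B", "a-b"),
]


def verify(slugify: Callable[[str], str]) -> List[str]:
    """Return one message per failing case; an empty list means success."""
    failures = []
    for text, expected in CASES:
        actual = slugify(text)
        if actual != expected:
            failures.append(f"{text!r}: expected {expected!r}, got {actual!r}")
    return failures


def attempt_one(text: str) -> str:
    """Hypothetical first try: keeps punctuation and converts every space."""
    return text.lower().replace(" ", "-")


def attempt_two(text: str) -> str:
    """Hypothetical revision: joins only the alphanumeric runs with hyphens."""
    return "-".join(re.findall(r"[a-z0-9]+", text.lower()))


first_failures = verify(attempt_one)
second_failures = verify(attempt_two)
print(len(first_failures), len(second_failures))  # prints: 2 0
```

A check like this gives the loop a yes-or-no definition of done, and each failure names the input, the expected value, and the actual value.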

How to use: Start an iterative session with /ralph-loop "your prompt here" --max-iterations 10 --completion-promise "DONE". The loop continues until Claude outputs the completion promise or the iteration limit is reached. Cancel at any time with /cancel-ralph. For best results, write prompts with explicit completion criteria and success metrics.
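
The sketch that follows builds a command around a prompt with an explicit completion criterion and models the three ways the loop can end. The command and flag names come from the usage text; the sample prompt and the loop_status helper are illustrative. To signal completion, Claude must output the promise in a `<promise>` tag, which the stop hook looks for.

```python
PROMISE = "DONE"
MAX_ITERATIONS = 10

# Hypothetical prompt with a measurable success criterion.
prompt = (
    "Implement slugify() in slug.py. Success means every test in tests/ passes. "
    f"Output <promise>{PROMISE}</promise> only when that is true."
)
command = (
    f'/ralph-loop "{prompt}" --max-iterations {MAX_ITERATIONS} '
    f'--completion-promise "{PROMISE}"'
)


def loop_status(output: str, iteration: int, cancelled: bool = False) -> str:
    """Hypothetical model of the exit conditions after a 1-indexed iteration."""
    if cancelled:  # the user ran /cancel-ralph
        return "cancelled"
    # The promise must appear inside a <promise> tag.
    if f"<promise>{PROMISE}</promise>" in output:
        return "complete"
    if iteration >= MAX_ITERATIONS:
        return "limit reached"
    return "continue"


print(command)
print(loop_status("2 tests fail, not DONE yet", iteration=3))                # continue
print(loop_status("All tests pass.\n<promise>DONE</promise>", iteration=4))  # complete
print(loop_status("1 test fails", iteration=10))                             # limit reached
```

Matching the `<promise>` tag rather than the bare word keeps a phrase such as "not DONE yet" from ending the loop early, and the iteration limit bounds the run if the criterion is never met.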

Other plugins

Frontend Design

Frontend design skill for UI/UX implementation

Superpowers

Core skills library for Claude Code: TDD, debugging, collaboration patterns, and proven techniques

Code Review

Automated code review for pull requests using multiple specialized agents with confidence-based scoring

Context7

Upstash Context7 MCP server for up-to-date documentation lookup. Connects to Context7's hosted remote MCP server (https://mcp.context7.com/mcp) to pull version-specific documentation and code examples directly from source repositories into your LLM context. No local Node.js or npx is required. Authenticate with Context7 when prompted.

Code Simplifier

Agent that simplifies and refines code for clarity, consistency, and maintainability while preserving functionality

Playwright

Browser automation and end-to-end testing MCP server by Microsoft. Enables Claude to interact with web pages, take screenshots, fill forms, click elements, and perform automated browser testing workflows.