Ramp

Analyze spend and handle expenses, bills and approvals in Ramp

Connect your Ramp account to analyze spend and handle receipts, expenses, bills and more. Admins can also manage approvals, cards and accounting across the company.

Tools

  • execute_query
  • clear_table
  • load_spend_export
  • load_spend_exports
  • load_purchase_orders
  • load_cards
  • load_limits
  • load_entities
  • load_departments
  • load_users
  • load_memos
  • load_locations
  • load_spend_programs
  • load_vendors
  • get_ramp_categories
  • submit_feedback
  • get_current_user

Only use plugins from developers you trust. Anthropic does not control which tools developers make available and cannot verify that they will work as intended or that they won’t change.

Other plugins

Stripe

Payment processing and financial infrastructure tools

By Stripe

[Retiring] Intuit QuickBooks

Retiring January 2027. Send QuickBooks invoices, estimates and payment links; get reports, bills, customers, leads, payroll, benchmarks and loans. Move to Intuit QuickBooks to keep working in Claude.

By Intuit QuickBooks

Xero

Access your Xero financials from any conversation

By Xero Limited

NetSuite

Connect Claude to NetSuite data for analysis and insights

By Oracle NetSuite

freee

Draft data, register it automatically and analyze registered data across freee products

By freee K.K.

Zoho Books

Zoho Books MCP for Smart Finance Ops

By Zoho
