Ramp Data

Search and analyze Ramp spend data across 50,000+ businesses

Ramp Data MCP gives Claude users access to Ramp Data, which draws on billions of dollars in real corporate spend across 50,000+ businesses. It includes Ramp Rate (vendor adoption, pricing, and switching trends) and the AI Index (how businesses are spending on AI). Founders, procurement leads, researchers, investors, and policy analysts use Ramp Data, and leading publications such as the NYT, WSJ, and Bloomberg cite it.

Tools

  • ramp_rate_list_categories
  • ramp_rate_get_category_summary
  • ramp_rate_get_category_vendors
  • ramp_rate_resolve_vendor
  • ramp_rate_get_vendor_profile
  • ramp_rate_compare_vendors
  • ai_index_get_adoption
  • ai_index_get_adoption_by_sector
  • ai_index_get_adoption_by_size
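
To show how an MCP client might address the tools above, here is a minimal sketch that builds the JSON-RPC 2.0 messages MCP uses to discover tools (tools/list) and invoke one (tools/call). It only constructs the messages; transport, session initialization, and authentication are left out. The tool names come from the list above. The helper functions are hypothetical, and the argument name and the "Example Vendor" value are placeholders, since this page does not document the tools' input schemas.

```python
import itertools
import json

# Tool names copied from the list above.
RAMP_TOOLS = {
    "ramp_rate_list_categories",
    "ramp_rate_get_category_summary",
    "ramp_rate_get_category_vendors",
    "ramp_rate_resolve_vendor",
    "ramp_rate_get_vendor_profile",
    "ramp_rate_compare_vendors",
    "ai_index_get_adoption",
    "ai_index_get_adoption_by_sector",
    "ai_index_get_adoption_by_size",
}

# Each JSON-RPC request carries a unique id so responses can be matched to it.
_request_ids = itertools.count(1)


def list_tools_request():
    """Hypothetical helper: build a tools/list request."""
    return {"jsonrpc": "2.0", "id": next(_request_ids), "method": "tools/list"}


def call_tool_request(name, arguments=None):
    """Hypothetical helper: build a tools/call request for a listed tool."""
    if name not in RAMP_TOOLS:
        raise ValueError(f"unknown tool: {name}")
    return {
        "jsonrpc": "2.0",
        "id": next(_request_ids),
        "method": "tools/call",
        "params": {"name": name, "arguments": arguments or {}},
    }


# Ask the server which tools it offers and what inputs they accept.
discover = list_tools_request()

# Replace the placeholder key with an argument name from the tool's inputSchema.
resolve = call_tool_request("ramp_rate_resolve_vendor", {"<argument_name>": "Example Vendor"})

for message in (discover, resolve):
    print(json.dumps(message))
```

In practice, a client would take the real argument names from each tool's inputSchema in the tools/list response rather than hard-coding them.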

Only use plugins from developers you trust. Anthropic does not control which tools developers make available and cannot verify that they will work as intended or that they won’t change.

Other plugins

Intuit QuickBooks

Categorize bank transactions, reconcile accounts, send invoices, and run reports with QuickBooks in Claude.

By Intuit QuickBooks

Intuit Accountant Suite

Beta

Categorize, reconcile, close, and report on QuickBooks client books. Built for accounting and bookkeeping firms.

By Intuit QuickBooks

Pennylane

Ask Claude about your Pennylane data with read-only access: invoices, bank transactions, ledger, financial statements, and VAT.

By Pennylane

AnythingMCP

Connect Claude to SAP, weclapp, DATEV, Odoo, Etsy, Shopware, Billbee, Sendcloud, Deutsche Bahn, Telegram, Bundesbank, and 180+ business APIs, or turn any REST, SOAP, GraphQL, or SQL API into MCP tools.

By helpcode.ai

Gemini

Connect AI assistants to live crypto markets, prediction markets, and your trading accounts, all through our secure, read-only plugin.

By Gemini Space Station, LLC

etoro

etoro. Where Our Collective Intelligence Meets Your Claude

By etoro
