Rampify

SEO and AI search visibility: site audits, keyword research, Search Console insights, and fix-ready specs for your codebase

Rampify brings your content marketing workflow for Google search and AI search into Claude. It is especially suited to sites built in code rather than managed by a CMS. Connect your site once, and Claude can see how it shows up in Google and in AI answers, plan what to write or fix, and measure what changed.

With Rampify in Claude you can:

- Scan your site for SEO issues, or pull every metric for a single page in one call, including Search Console clicks, impressions and queries.

- Run Discovery research: six playbooks (category visibility, comparisons, scenarios, developer workflow, narrative, market opportunity) shape the questions a buyer would ask, and those questions are written fresh in your conversation. Claude answers them, and Rampify records whether your business comes up and which sites get cited.

- Plan content from real demand: research keyword volumes for your market, cluster keywords by the page that should rank, weigh each need against what Google and its AI Overview already show, and file a content spec listing what the page must cover.

- Generate title tags, meta descriptions and JSON-LD schema validated against length and keyword rules, and audit a page's content against its target keywords.

- Turn findings into feature specs your AI coding tool can implement, and link commits back to those specs. You or your coding tool make the change; Rampify checks it on its next scan.

- Measure results: Search Console performance, conversions by goal (with Rampify's tracking script), and tracked links for campaigns.
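
To give a sense of what validating title tags, meta descriptions and JSON-LD against length and keyword rules can look like, here is a minimal sketch. It is not Rampify's implementation or API: the 60 and 160 character limits are assumed rules of thumb, the keyword rule is a simple case-insensitive substring match, and the function names, sample text and URL are hypothetical.

```python
import json

# Assumed limits: common rules of thumb, not Rampify's actual rules.
TITLE_MAX = 60
DESCRIPTION_MAX = 160


def check_meta(title: str, description: str, keyword: str) -> list[str]:
    """Hypothetical helper: return rule violations (an empty list means it passes)."""
    problems = []
    if len(title) > TITLE_MAX:
        problems.append(f"title is {len(title)} chars (max {TITLE_MAX})")
    if len(description) > DESCRIPTION_MAX:
        problems.append(
            f"description is {len(description)} chars (max {DESCRIPTION_MAX})"
        )
    # Assumed keyword rule: the phrase must appear in both fields, ignoring case.
    for field, value in (("title", title), ("description", description)):
        if keyword.lower() not in value.lower():
            problems.append(f"{field} is missing keyword '{keyword}'")
    return problems


def article_json_ld(headline: str, description: str, url: str) -> str:
    """Hypothetical helper: build a schema.org Article as JSON-LD text."""
    data = {
        "@context": "https://schema.org",
        "@type": "Article",
        "headline": headline,
        "description": description,
        "url": url,
    }
    # Escape "<" so page text cannot close the surrounding script element early.
    return json.dumps(data).replace("<", "\\u003c")


# Hypothetical page metadata.
title = "Static Site SEO Checklist"
description = "A short checklist for static site SEO, from title tags to structured data."
problems = check_meta(title, description, "static site seo")
schema = article_json_ld(title, description, "https://example.com/seo-checklist")
print(problems)  # []
```

On a site built in code, a check like this could run at build time, with the JSON-LD text placed in a script element of type application/ld+json.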

Claude can turn what Rampify captures into an exec memo, a slide outline or a Slack update in your company's tone.
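
Such an update might summarize Discovery results, namely how often your business came up and which sites were cited. The sketch below shows one way to tally those two figures. The Answer record, the summarize helper, the whole-word brand match, and the sample brands and URLs are all hypothetical; Rampify's own data format and scoring may differ.

```python
import re
from collections import Counter
from dataclasses import dataclass
from urllib.parse import urlparse


@dataclass
class Answer:
    """Hypothetical record of one answered buyer question."""
    playbook: str
    text: str
    cited_urls: list[str]


def summarize(answers: list[Answer], brand: str) -> tuple[float, Counter]:
    """Hypothetical helper: return (mention rate, answers citing each domain)."""
    # Assumed rule: a mention is a whole-word, case-insensitive match on the brand.
    pattern = re.compile(rf"\b{re.escape(brand)}\b", re.IGNORECASE)
    mentions = sum(1 for a in answers if pattern.search(a.text))

    domains = Counter()
    for a in answers:
        # A set counts each domain at most once per answer.
        domains.update({urlparse(u).netloc.removeprefix("www.") for u in a.cited_urls})

    rate = mentions / len(answers) if answers else 0.0
    return rate, domains


# Made-up sample answers, for illustration only.
answers = [
    Answer("comparisons", "Acme and Globex both offer this.",
           ["https://www.example.com/a", "https://example.com/b"]),
    Answer("scenarios", "Globex is a common choice.",
           ["https://example.org/guide"]),
]
rate, domains = summarize(answers, "Acme")
print(f"Mentioned in {rate:.0%} of answers")  # Mentioned in 50% of answers
```

Counting a domain once per answer keeps a single answer with many links to the same site from dominating the citation tally.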

Requires a Rampify account (free to start) with a site added. Keyword volumes and other data that Rampify buys use data credits: you get 200 free to start, plus a monthly allowance on paid plans. Connecting Google Search Console is optional and adds indexing status, performance data and optimization suggestions.

Tools

  • crawl_site
  • create_campaign
  • create_content_spec
  • create_feature_spec
  • create_keyword_cluster
  • create_product
  • create_project
  • create_spec_criterion
  • create_spec_task
  • create_tracked_link
  • delete_keyword_cluster
  • delete_product
  • delete_spec_criterion
  • delete_spec_task
  • derive_keyword_clusters
  • discovery_record_filed_spec
  • discovery_record_keywords_derived
  • discovery_submit_clarify_answers
  • discovery_submit_profile_enrichment
  • discovery_submit_prompts
  • discovery_submit_subagent_results
  • generate_description
  • generate_meta
  • generate_schema

Only use plugins from developers you trust. Anthropic does not control which tools developers make available and cannot verify that they will work as intended or that they won’t change.
