Rapid7 Bulk Export

Export and analyze Rapid7 InsightVM vulnerability data via SQL queries

Connects to the Rapid7 Bulk Export API to fetch vulnerability and asset data, loads that data into a local DuckDB database, and exposes SQL query tools for AI-powered security analysis. Supports reuse of existing exports, prioritization by EPSS (Exploit Prediction Scoring System) score, and vulnerability tracking across cloud providers.
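
A minimal sketch of the kind of SQL that EPSS-based, cross-cloud prioritization could involve once data is loaded. Python's built-in sqlite3 stands in for DuckDB so the example runs without extra installs. The findings table, its columns, the sample rows, and the 0.1 threshold are all hypothetical; the plugin's real schema may differ.

```python
import sqlite3

# Assumption: sqlite3 stands in for the plugin's local DuckDB database.
conn = sqlite3.connect(":memory:")

# Hypothetical table and columns, one row per vulnerability found on an asset.
conn.execute(
    "CREATE TABLE findings (asset_id TEXT, cloud TEXT, vuln_id TEXT, epss REAL)"
)

# Placeholder rows for illustration only, not real vulnerability data.
conn.executemany(
    "INSERT INTO findings VALUES (?, ?, ?, ?)",
    [
        ("asset-1", "aws", "VULN-A", 0.92),
        ("asset-2", "azure", "VULN-A", 0.92),
        ("asset-3", "aws", "VULN-B", 0.40),
        ("asset-4", "gcp", "VULN-C", 0.02),
    ],
)

# Keep findings at or above the EPSS threshold, then rank each vulnerability
# by score and count how many assets and clouds it affects.
QUERY = """
SELECT vuln_id,
       MAX(epss) AS max_epss,
       COUNT(DISTINCT asset_id) AS assets,
       COUNT(DISTINCT cloud) AS clouds
FROM findings
WHERE epss >= ?
GROUP BY vuln_id
ORDER BY max_epss DESC, assets DESC
"""

MIN_EPSS = 0.1  # hypothetical cutoff
ranked = conn.execute(QUERY, (MIN_EPSS,)).fetchall()
for row in ranked:
    print(row)
```

Sorting by EPSS puts the vulnerabilities most likely to be exploited first, and the clouds count flags those that span more than one provider.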

Tools

  • start_rapid7_export
  • check_rapid7_export_status
  • download_rapid7_export
  • load_rapid7_parquet
  • query_rapid7
  • get_rapid7_schema
  • get_rapid7_stats
  • list_rapid7_exports

Only use plugins from developers you trust. Anthropic does not control which tools developers make available and cannot verify that they will work as intended or that they won’t change.
