Rapid7 Platform MCP

The Model Context Protocol (MCP) plugin for the Rapid7 platform

Connect your AI product to your Rapid7 data through the secure MCP gateway.

Tools

  • mcpidrcore.mcp_idr_core_get_health_metrics
  • mcpidrcore.mcp_idr_core_get_investigation
  • mcpidrcore.mcp_idr_core_list_investigation_alerts
  • mcpidrcore.mcp_idr_core_list_investigations
  • mcplogsearch.mcp_log_search_inspect_log
  • mcplogsearch.mcp_log_search_list_logs
  • mcplogsearch.mcp_log_search_list_pcqs
  • mcplogsearch.mcp_log_search_query_logs_poll
  • mcplogsearch.mcp_log_search_query_logs_start
  • mcplogsearch.mcp_log_search_query_pcq

Only use plugins from developers you trust. Anthropic does not control which tools developers make available and cannot verify that they will work as intended or that they won’t change.

Other plugins

Google Drive

Search, read, and upload files instantly

Gmail

Draft replies, summarize threads, and search your inbox

Google Calendar

Manage your schedule and coordinate meetings effortlessly

Microsoft 365

Access SharePoint, OneDrive, Outlook, and Teams directly in Claude

Canva

Auto-connect

Search, create, autofill, and export Canva designs

Slack

Auto-connect

Send messages, create canvases, and fetch Slack data
