Ratehub Mortgage

Find and compare Canada’s best mortgage rates

Ratehub lets you compare the best mortgage rates in Canada in seconds. Find the lowest fixed and variable rates from the Big Banks and top mortgage lenders.

Customize your results by home price, down payment, and location to see personalized mortgage rates you can actually qualify for. Compare options side by side to find the best rate for your budget.

Whether you’re buying your first home, renewing your mortgage, or refinancing, this tool compares real-time mortgage rates to help you save time and money.

Try asking:

  • What are the lowest mortgage rates in Ontario right now?
  • What is the best 5-year fixed rate from the top 6 banks?
  • Show me the best variable-rate options for a $600K mortgage in B.C.

Tools

  • get_heloc_rates
  • get_purchase_rates
  • get_refinance_rates
  • get_renewal_rates

Only use plugins from developers you trust. Anthropic does not control which tools developers make available and cannot verify that they will work as intended or that they won’t change.

Other plugins

Interactive Brokers (IBKR)

Trade, invest, analyze, and manage global markets

By Interactive Brokers

CoinGecko

Live crypto prices, charts, trends, and sector rankings, powered by CoinGecko.

By Gecko Labs Pte Ltd

Era Context

Manage your personal finances using Claude

By Tinwell Labs Inc, DBA Era

Crypto.com

Real-time prices, orders, charts, and more for crypto

By Crypto.com

PocketSmith Complete Access

Search and categorise transactions, track your budgets, analyse spending trends, forecast your net worth, and monitor your cash flow! Work with your live PocketSmith data in plain language.

By PocketSmith Ltd

Intuit Credit Karma

Credit score factors & insights

By Intuit Credit Karma
