RavenDB

Read-only MCP diagnostics server for RavenDB.

A local, read-only MCP diagnostics server for RavenDB. Point it at a cluster and your AI agent can use 21 read-only tools to inspect cluster, database, index, task, storage, and performance state, as well as logs, support packages, and data. Connection-string secrets are masked in the returned JSON.
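
To illustrate what masking secrets in returned JSON can look like, here is a minimal sketch that walks a JSON payload and redacts sensitive values. It is not the server's actual code: the function name `mask_secrets`, the list of secret key names, the `***` placeholder, and the sample payload are all assumptions made for illustration.

```python
import json
import re

# Assumption: placeholder text and key names are hypothetical, not the server's.
MASK = "***"
SECRET_KEYS = {"password", "pwd", "apikey"}

# Matches "key=value" pairs for secret keys, up to the next semicolon.
SECRET_PAIR = re.compile(
    r"\b(" + "|".join(sorted(SECRET_KEYS)) + r")\s*=\s*[^;]*",
    re.IGNORECASE,
)


def mask_secrets(value):
    """Hypothetical helper: return a copy of a JSON value with secrets masked."""
    if isinstance(value, dict):
        # Mask the whole value when the field name itself is a secret key.
        return {
            key: MASK if key.lower() in SECRET_KEYS else mask_secrets(item)
            for key, item in value.items()
        }
    if isinstance(value, list):
        return [mask_secrets(item) for item in value]
    if isinstance(value, str):
        # Mask secrets embedded inside a connection string, keeping the key name.
        return SECRET_PAIR.sub(lambda match: f"{match.group(1)}={MASK}", value)
    return value


# Hypothetical payload; field names and values are made up.
payload = {
    "Name": "orders-sql",
    "ConnectionString": "Server=db1;User Id=app;Password=hunter2;",
}
print(json.dumps(mask_secrets(payload), indent=2))
```

Keeping the key names and non-secret fields lets an agent still reason about which server and account a connection uses. This sketch does not handle quoted values that contain semicolons, so a real masker would likely parse the connection string rather than rely on a regular expression.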

Other plugins

Google Drive

Search, read, and upload files instantly

By Google

Gmail

Draft replies, summarize threads, and search your inbox

By Google

Google Calendar

Manage your schedule and coordinate meetings effortlessly

By Google

Microsoft 365

Access SharePoint, OneDrive, Outlook, and Teams directly in Claude

By Anthropic

Canva

Auto-connect

Search, create, autofill, and export Canva designs

By Canva

Slack

Auto-connect

Send messages, create canvases, and fetch Slack data

By Slack
