Ravio

Compensation data you can trust, directly in Claude

Ravio gives People and Reward teams trusted compensation benchmarks with a transparent methodology behind every insight. The benchmarks are built from live employee records synced directly from companies' own HR systems.

The Ravio MCP (Model Context Protocol) integration securely connects Claude to that benchmark data and to your own pay data and salary bands, so you can put both to work. Price a role, find flight risks across a team, model band scenarios, or draft an offer letter for your top candidate, all in one conversation.

To use the Ravio MCP, you need an Admin, HR, Market Analyst, or Recruiter role on a paid Ravio plan.

Tools

  • add_geographical_location_to_band_location
  • add_job_titles_to_band_group
  • add_role_to_equal_value_category
  • calculate_equity_upside
  • calculate_hourly_pay
  • calculate_vesting_schedule
  • check_euptd_first_time_setup
  • check_euptd_readiness
  • create_band_group
  • create_band_location
  • create_bands_from_market
  • create_equal_value_categories
  • create_scenario
  • delete_band_group
  • delete_band_location
  • delete_bands
  • delete_scenario
  • explain_band_market_target
  • explain_benchmark_differential
  • explain_category_gender_pay_gap
  • explain_employee_target
  • find_benchmarking_locations
  • find_job_positions
  • get_band_issues

Only use plugins from developers you trust. Anthropic does not control which tools developers make available and cannot verify that they will work as intended or that they won’t change.
