Razorpay

Turn Claude into your Razorpay Dashboard Assistant

Access your Razorpay merchant data directly from Claude. Query payments, orders, refunds, and settlements in natural conversation. Track QR code transactions, monitor payment links, review payout history, and generate settlement reconciliation reports, all without leaving your AI workflow. Claude acts as your merchant dashboard, retrieving real-time business data so you can understand payment trends and reconcile transactions faster.
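
To make settlement reconciliation concrete, here is a minimal sketch of one common check: net each settlement's line items (credits minus debits) and compare the result with the settled amount. The reconcile helper, the field names (id, amount, settlement_id, credit, debit), integer amounts in the smallest currency unit, and the sample records are this example's own, not the plugin's documented output.

```python
from collections import defaultdict


def reconcile(settlements, recon_rows):
    """Return {settlement_id: difference} for settlements that do not balance.

    Example helper; the field names match the sample data below.
    """
    # Net movement per settlement: credits minus debits.
    net = defaultdict(int)
    for row in recon_rows:
        net[row["settlement_id"]] += row["credit"] - row["debit"]

    # Keep only settlements whose amount differs from the line-item net.
    mismatches = {}
    for settlement in settlements:
        difference = settlement["amount"] - net[settlement["id"]]
        if difference != 0:
            mismatches[settlement["id"]] = difference
    return mismatches


# Made-up sample data; amounts are integers in the smallest unit.
settlements = [
    {"id": "setl_A", "amount": 97000},
    {"id": "setl_B", "amount": 50000},
]
recon_rows = [
    {"settlement_id": "setl_A", "credit": 100000, "debit": 0},  # a payment
    {"settlement_id": "setl_A", "credit": 0, "debit": 3000},    # a refund
    {"settlement_id": "setl_B", "credit": 49000, "debit": 0},   # a payment
]

print(reconcile(settlements, recon_rows))  # {'setl_B': 1000}
```

Integer amounts keep the comparison exact, so any nonzero difference flags a settlement worth reviewing rather than a floating-point rounding error.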

Tools

  • fetch_payment
  • fetch_all_payments
  • fetch_payment_card_details
  • fetch_order
  • fetch_all_orders
  • fetch_order_payments
  • fetch_payment_link
  • fetch_all_payment_links
  • fetch_qr_code
  • fetch_all_qr_codes
  • fetch_qr_codes_by_customer_id
  • fetch_qr_codes_by_payment_id
  • fetch_payments_for_qr_code
  • fetch_refund
  • fetch_all_refunds
  • fetch_multiple_refunds_for_payment
  • fetch_specific_refund_for_payment
  • fetch_settlement_with_id
  • fetch_all_settlements
  • fetch_instant_settlement_with_id
  • fetch_all_instant_settlements
  • fetch_settlement_recon_details
  • fetch_payout_with_id
  • fetch_all_payouts

Only use plugins from developers you trust. Anthropic does not control which tools developers make available and cannot verify that they will work as intended or that they won’t change.

Other plugins

Stripe

Payment processing and financial infrastructure tools

By Stripe

[Retiring] Intuit QuickBooks

Retiring January 2027. Send QuickBooks invoices, estimates, and payment links; get reports, bills, customers, leads, payroll, benchmarks, and loans. Move to Intuit QuickBooks to keep working in Claude.

By Intuit QuickBooks

Xero

Access your Xero financials from any conversation

By Xero Limited

NetSuite

Connect Claude to NetSuite data for analysis & insights

By Oracle NetSuite

freee

Draft data, register it automatically, and analyze registered data across freee products

By freee K.K.

Ramp

Auto-connect

Analyze spend and handle expenses, bills and approvals in Ramp

By Ramp
