Shop by Razorpay

Enable Agentic Commerce across a Diverse Set of Merchants in India, from Product Discovery to Payments

Shop thousands of Indian D2C brands through one integration that covers stores on Shopify, Fynd, and other commerce platforms. Browse, compare, add to cart, and check out via Razorpay's secure hosted checkout pages.

Tools

  • add_to_cart
  • apply_offer
  • clear_cart
  • complete_checkout
  • create_checkout
  • get_address
  • get_offers
  • get_order_status
  • get_product_details
  • remove_from_cart
  • remove_offer
  • search_products
  • update_cart_item
  • view_cart

Only use plugins from developers you trust. Anthropic does not control which tools developers make available and cannot verify that they will work as intended or that they won’t change.

Other plugins

Shopify

Build, manage, and analyze your Shopify store

By Shopify

Zillow

Search homes, rentals, neighborhoods, and affordability

By Zillow Inc.

Squarespace

Find a domain name for your next idea, and manage your Squarespace store's orders, products and customers, all from Claude.

By Squarespace

SlickTrip

Search flights, hotels and seats, then get alerted the moment a price drops.

By SlickTrip

Kajabi

Build and grow your Kajabi business with Claude

By Kajabi

Bling MCP

Access and manage Bling directly in Claude.

By Bling
