React Aria

Build accessible UI components with React Aria.

Provides tools for browsing the React Aria documentation, using the content available at https://react-aria.adobe.com.

Tools

  • list_react_aria_pages
  • get_react_aria_page_info
  • get_react_aria_page

Only use plugins from developers you trust. Anthropic does not control which tools developers make available and cannot verify that they will work as intended or that they won’t change.

Other plugins

Google Drive

Search, read, and upload files instantly

By Google

Gmail

Draft replies, summarize threads, and search your inbox

By Google

Google Calendar

Manage your schedule and coordinate meetings effortlessly

By Google

Microsoft 365

Access SharePoint, OneDrive, Outlook, and Teams directly in Claude

By Anthropic

Canva

Auto-connect

Search, create, autofill, and export Canva designs

By Canva

Slack

Auto-connect

Send messages, create canvases, and fetch Slack data

By Slack
