React Spectrum (S2)

Build apps with Adobe's React Spectrum component library.

Provides tools for browsing the React Spectrum (S2) documentation: listing and reading pages, searching the available icons and illustrations, and looking up styling token values. The content comes from the React Spectrum documentation at https://react-spectrum.adobe.com.

Tools

  • list_s2_pages
  • get_s2_page_info
  • get_s2_page
  • search_s2_icons
  • search_s2_illustrations
  • get_style_macro_property_values

Only use plugins from developers you trust. Anthropic does not control which tools developers make available and cannot verify that they will work as intended or that they won’t change.
