Read AI – AI Meeting Notes, Transcripts & Summaries

Meeting notes, transcripts & action items in Claude

Read AI is an AI notetaker and meeting intelligence platform that brings your meeting notes, transcripts, summaries, and action items directly into Claude. Connect Read AI to search, retrieve, and work with meetings from Zoom, Microsoft Teams, Google Meet, and other video conferencing platforms, with no copy-paste required.

Use it to draft follow-up emails from a sales call, turn a customer interview transcript into product requirements, recap a week of standups, prep for your next meeting with context from the last one, or update your CRM with call notes, all inside Claude.

Read AI is built consent-first: participants are notified when meetings are captured, and enterprise-grade privacy, security, and compliance controls (SOC 2 Type II) govern how meeting data is handled. Requires a Read AI account; works with free and paid plans.

Tools

  • get_meeting_by_id
  • list_meetings
  • create_meeting_agent
  • share_meeting_report
  • get_folder
  • list_folder_items
  • list_folders
  • search_meeting_agent
  • add_folder_items
  • create_folder
  • delete_folder
  • remove_folder_items
  • share_folder
  • update_folder
  • open_microphone_recorder
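
The tool names suggest a split between tools that only look data up and tools that create, share, change, delete, or record something. The following is a minimal sketch of that split, assuming a tool's effect can be guessed from the verb that starts its name. The names come from the list above, but the verb rule, READ_VERBS, and needs_confirmation are hypothetical and are not part of Read AI or Claude.

```python
# Tool names as they appear in the listing.
TOOLS = [
    "get_meeting_by_id", "list_meetings", "create_meeting_agent",
    "share_meeting_report", "get_folder", "list_folder_items",
    "list_folders", "search_meeting_agent", "add_folder_items",
    "create_folder", "delete_folder", "remove_folder_items",
    "share_folder", "update_folder", "open_microphone_recorder",
]

# Assumption: these leading verbs indicate a lookup with no side effects.
READ_VERBS = {"get", "list", "search"}


def needs_confirmation(tool_name: str) -> bool:
    """Hypothetical rule: flag any tool whose leading verb is not a read verb."""
    verb = tool_name.split("_", 1)[0]
    return verb not in READ_VERBS


lookup_tools = [t for t in TOOLS if not needs_confirmation(t)]
action_tools = [t for t in TOOLS if needs_confirmation(t)]

print(len(lookup_tools), len(action_tools))  # 6 9
```

Listing the read verbs, rather than the risky ones, means any unfamiliar verb is flagged by default. A name is only a hint, so the actual behavior of each tool still needs checking.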

Only use plugins from developers you trust. Anthropic does not control which tools developers make available and cannot verify that they will work as intended or that they won’t change.
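
Because a developer's tools can change, one simple precaution is to compare the tool names you last reviewed with the names offered now. This is a minimal sketch, assuming you already have both lists; the diff_tools helper and the name example_new_tool are hypothetical, and the sample lists are illustrative only.

```python
def diff_tools(reviewed: list[str], current: list[str]) -> dict[str, list[str]]:
    """Hypothetical helper: report tool names added or removed since review."""
    before, after = set(reviewed), set(current)
    return {
        "added": sorted(after - before),    # offered now, never reviewed
        "removed": sorted(before - after),  # reviewed earlier, no longer offered
    }


# Illustrative inputs; "example_new_tool" is a made-up name.
reviewed = ["list_meetings", "get_folder", "share_folder"]
current = ["list_meetings", "get_folder", "example_new_tool"]

changes = diff_tools(reviewed, current)
print(changes)  # {'added': ['example_new_tool'], 'removed': ['share_folder']}
```

Comparing names catches additions and removals only; a tool that keeps its name but changes its behavior would go unnoticed.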

Other plugins

Notion

Auto-connect

Connect your Notion workspace to search it, update it, and power workflows across tools.

By Notion

Granola

Auto-connect

The AI notepad for meetings, now in Claude. Ask about your notes, transcripts, and meeting context.

By Granola

Zoom for Claude

Auto-connect

Search, recap, and act on your Zoom meetings

By Zoom

Wispr Flow

Auto-connect

Your meetings, notes, and tasks from Wispr Flow, now native context for Claude.

By Wispr Flow

Fathom – Your Meeting Intelligence Layer

Your meeting notes, transcripts, and context, now part of every Claude conversation.

By Fathom

Plaud

Search and extract insights from your Plaud recordings.

By Plaud
