Read and Send iMessages

Send, read, and manage messages through Apple's Messages app

This extension lets Claude send, read, and manage iMessages through the Messages app on macOS. Ask Claude to summarize your recent messages or help you understand which ones are most important.

It uses macOS automation features to interact with the Messages app and requires your explicit permission through macOS security prompts before accessing Messages or Contacts. It is not affiliated with or endorsed by Apple Inc.
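To make "macOS automation features" concrete, here is a minimal sketch of one common way to drive Messages: running AppleScript through osascript. This is an assumption for illustration, not the extension's confirmed implementation. The function names are hypothetical, and the AppleScript terms account and participant assume a recent macOS version (older releases used service and buddy).

```python
import subprocess

# Assumption: recent macOS, where Messages exposes "account" and "participant".
# The recipient and body arrive through argv rather than being pasted into the script.
SEND_SCRIPT = """
on run argv
    set recipientHandle to item 1 of argv
    set messageText to item 2 of argv
    tell application "Messages"
        set targetAccount to first account whose service type is iMessage
        send messageText to participant recipientHandle of targetAccount
    end tell
end run
"""


def build_send_command(handle: str, body: str) -> list:
    """Hypothetical helper: build the osascript argument list without running it."""
    return ["osascript", "-e", SEND_SCRIPT, handle, body]


def send_message(handle: str, body: str) -> None:
    """Hypothetical helper: run the script and report a denied permission clearly."""
    result = subprocess.run(
        build_send_command(handle, body), capture_output=True, text=True
    )
    if result.returncode == 0:
        return
    # Apple event error -1743 means this process is not allowed to control Messages.
    if "-1743" in result.stderr:
        raise PermissionError("Automation access to Messages was not granted")
    raise RuntimeError(result.stderr.strip())
```

Passing the recipient and message as arguments means quotes in a message cannot alter the script. The first time a process tries to control Messages this way, macOS typically shows a permission prompt, and declining it causes the call to fail.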

Tools

  • send_imessage
  • search_contacts
  • read_imessages
  • get_unread_imessages

Only use plugins from developers you trust. Anthropic does not control which tools developers make available and cannot verify that they will work as intended or that they won’t change.

Other plugins

Google Drive

Search, read, and upload files instantly

By Google

Gmail

Draft replies, summarize threads, and search your inbox

By Google

Google Calendar

Manage your schedule and coordinate meetings effortlessly

By Google

Microsoft 365

Access SharePoint, OneDrive, Outlook, and Teams directly in Claude

By Anthropic

Canva

Auto-connect

Search, create, autofill, and export Canva designs

By Canva

Slack

Auto-connect

Send messages, create canvases, and fetch Slack data

By Slack
