Read and Write Apple Notes

Read, write, and manage notes in Apple Notes

This extension lets Claude create, read, update, and list notes in your macOS Notes app.

It uses macOS automation features to interact with the Messages app and requires your explicit permission through macOS security prompts before accessing Messages or Contacts. It is not affiliated with or endorsed by Apple Inc.

Tools

  • list_notes
  • get_note_content
  • add_note
  • update_note_content

Only use plugins from developers you trust. Anthropic does not control which tools developers make available and cannot verify that they will work as intended or that they won’t change.

Other plugins

Google Drive

Search, read, and upload files instantly

By Google

Gmail

Draft replies, summarize threads, and search your inbox

By Google

Google Calendar

Manage your schedule and coordinate meetings effortlessly

By Google

Microsoft 365

Access SharePoint, OneDrive, Outlook, and Teams directly in Claude

By Anthropic

Canva

Auto-connect

Search, create, autofill, and export Canva designs

By Canva

Slack

Auto-connect

Send messages, create canvases, and fetch Slack data

By Slack
