Readwise

Save, read, search, and learn

Access your full library of Readwise highlights and Reader documents: search them semantically, save new documents, create highlights, move and tag documents, and more. With the exposed tools, you can triage and organize your library and give Claude access to every word of everything you've read.

Tools

  • readwise_search_highlights
  • readwise_create_highlights
  • readwise_list_highlights
  • readwise_update_highlight
  • readwise_delete_highlight
  • readwise_get_daily_review
  • reader_search_documents
  • reader_create_document
  • reader_list_documents
  • reader_get_document_details
  • reader_list_tags
  • reader_add_tags_to_document
  • reader_remove_tags_from_document
  • reader_move_documents
  • reader_bulk_edit_document_metadata
  • reader_get_document_highlights
  • reader_add_tags_to_highlight
  • reader_remove_tags_from_highlight
  • reader_set_highlight_notes
  • reader_create_highlight
  • reader_export_documents
  • reader_get_export_documents_status

Only use plugins from developers you trust. Anthropic does not control which tools developers make available and cannot verify that they will work as intended or that they won’t change.

Other plugins

Notion

Auto-connect

Connect your Notion workspace to search, update, and power workflows across tools

By Notion

Granola

Auto-connect

The AI notepad for meetings, now in Claude. Ask about your notes, transcripts and meeting context.

By Granola

PubMed

Search biomedical literature from PubMed

By Anthropic

Firecrawl

Search and extract web data

By Firecrawl

Zoom for Claude

Auto-connect

Search, recap, and act on your Zoom meetings

By Zoom

Wispr Flow

Auto-connect

Your meetings, notes, and tasks from Wispr Flow, now native context for Claude.

By Wispr Flow
