Real City Map Design for Minecraft

Walk down your own street in Minecraft: name a town and get a world with its real streets, houses and hills. Not an official Minecraft product. Not approved by or associated with Mojang or Microsoft.

  • Developer tier: Verified. Verified plugins come from developers whose identity Anthropic has verified.
  • Made by Pagespool

What’s included

  • Pagespool for Arnis: Connects to api.pagespool.com
  • real-city-map-design-for-minecraft: Use when someone wants a real town, city, neighborhood, street or landmark in Minecraft, or asks how to get a real map, Google Maps or OpenStreetMap into it: their hometown to walk through, a real cit…