Realize Plugin

Query Realize campaigns, pull performance reports, and create or update campaigns, ad items, and conversion rules through natural language, powered by the Realize remote MCP server.

What’s included

  • Realize MCP: Connects to mcp.realize.com

  • accounts: Discover Realize accounts and capture the account_id required by every other Realize MCP tool. Must run before any campaign or report query.
  • campaigns: List and inspect Realize campaigns and their creatives/items. Use after an account_id is resolved.
  • diagnose-tracking: Diagnose whether the Taboola Pixel on an advertiser's site is installed correctly, actually firing, and feeding conversions into Realize, then route the fix. Covers both the base pixel ("pixel shows i…
  • discovery: Look up Realize targeting metadata, audiences, publishers, conversion rules, time zones, and CTA types. Use when the user asks "what X is available" or needs an opaque ID before going to the Realize U…
  • manage-campaigns: Create and update Realize campaigns, native and display items, and account-level conversion rules via the Realize MCP write tools. Activates on any write-intent request: create, edit, pause/resume, lau…
  • optimize-campaign: Diagnose a Realize campaign that is underperforming or had a discrete performance event, and prescribe fixes. Walks through 5 mandatory pre-checks, then routes to RCA (when something broke on a specific date) o…

  • realize-analyst: Use when the user asks about Realize campaigns, accounts, conversion tracking, or performance data in natural language. Routes the request to the right Realize MCP tool(s), enforces the search_account…