Receipts

A personal Claude Code impact report for justifying your usage to a manager or in a self-review: what you shipped, which projects it went to, and each project's share of your usage. Reads your ~/.claude/projects transcripts and runs read-only git commands locally. Only counts and project names are sent out to write the report, and the report itself stays on your machine.

  • Installs: 195

Generate a personal Claude Code impact report from your local ~/.claude/projects transcripts, cross-referenced against your local git history. The report covers what you shipped, which projects it went to, and each project's share of your usage, so you can justify that usage to a manager or in a self-review. The plugin reads your session transcripts and runs read-only git commands in the projects they mention. All of this mining happens locally: only a small aggregate summary (counts and project names) is sent out to write the report, which is saved to your home directory and never published.

Other plugins

Frontend Design

Frontend design skill for UI/UX implementation

Superpowers

Core skills library for Claude Code: TDD, debugging, collaboration patterns, and proven techniques

Code Review

Automated code review for pull requests using multiple specialized agents with confidence-based scoring

Context7

Upstash Context7 MCP server for up-to-date documentation lookup. Connects to Context7's hosted remote MCP server (https://mcp.context7.com/mcp) to pull version-specific documentation and code examples directly from source repositories into your LLM context. No local Node.js or npx is required. Authenticate with Context7 when prompted.

Code Simplifier

Agent that simplifies and refines code for clarity, consistency, and maintainability while preserving functionality

Playwright

Browser automation and end-to-end testing MCP server by Microsoft. Enables Claude to interact with web pages, take screenshots, fill forms, click elements, and perform automated browser testing workflows.