Recipe360

Your AI runs your data workflows the same way every time, on any model, with a record of every run. Your data stays on your computer.

What’s included

  • Recipe360: Runs on your computer

  • recipe360: Runs a person's repeatable data workflows (recipes) through Recipe360 so the result is identical every time, on any model, with proof. Use it when the person asks to run, repeat, review or audit a dat…

Google Drive

Search, read, and upload files instantly

Microsoft 365

Access SharePoint, OneDrive, Outlook, and Teams directly in Claude

Slack

Auto-connect

Send messages, create canvases, and fetch Slack data

Notion

Auto-connect

Connect your Notion workspace to search, update, and power workflows across tools

Atlassian

Auto-connect

Search, read, and update Jira, Confluence, Bitbucket, Loom, and other Atlassian apps with your existing Atlassian permissions

Supabase

Auto-connect

Manage databases, authentication, and storage
