Reclaim.ai

Advanced scheduling for personal and work calendars

Reclaim.ai brings intelligent time management directly into Claude, helping you plan, protect, and optimize your schedule. It works with Microsoft Outlook and Google Calendar and handles complex workflows like finding time to meet with coworkers, resolving conflicts on your calendar, and blocking out time to get work done. All calendar changes are drafted so you can review them together, with the option to preview your optimized schedule visually before applying it.
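
To make "finding time to meet with coworkers" concrete, here is a minimal sketch of one common approach: pool everyone's busy intervals, sort them, and keep the gaps that are long enough. It is a generic interval sweep, not Reclaim.ai's scheduling logic. The function `common_free_slots`, the helper `at`, and the sample calendars are hypothetical.

```python
from datetime import datetime, timedelta


def common_free_slots(busy_by_person, window_start, window_end, duration):
    """Hypothetical helper: gaps of at least `duration` when nobody is busy."""
    # Pool all (start, end) busy intervals and order them by start time.
    busy = sorted(iv for ivs in busy_by_person.values() for iv in ivs)
    slots = []
    cursor = window_start  # earliest time not yet known to be busy
    for start, end in busy:
        gap_end = min(start, window_end)  # never look past the window
        if gap_end - cursor >= duration:
            slots.append((cursor, gap_end))
        cursor = max(cursor, end)  # overlapping events extend the busy span
    # Check the remaining time after the last busy interval.
    if window_end - cursor >= duration:
        slots.append((cursor, window_end))
    return slots


def at(hour, minute=0):
    """Hypothetical helper: a time on one arbitrary sample day."""
    return datetime(2025, 1, 6, hour, minute)


# Assumed sample data, for illustration only.
busy = {
    "you": [(at(9), at(10)), (at(13), at(14))],
    "coworker": [(at(9, 30), at(11)), (at(15), at(16, 30))],
}
slots = common_free_slots(busy, at(9), at(17), timedelta(hours=1))
for start, end in slots:
    print(f"{start:%H:%M}-{end:%H:%M}")  # 11:00-13:00, then 14:00-15:00
```

The 16:30 to 17:00 gap is dropped because it is shorter than the requested hour. A real scheduler would likely also account for time zones, working hours, and user preferences, which this sketch ignores.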

Tools

  • add_event
  • add_video_conference
  • apply_changes
  • cancel_event
  • change_rsvp
  • create_reclaim_task
  • delete_reclaim_task
  • find_open_time
  • focus_stats
  • get_at_risk_tasks
  • get_event_details
  • get_org_relationships
  • get_pending_changes
  • get_schedule
  • get_suggested_tasks
  • get_user_preferences
  • get_zoom_meeting_summary
  • log_task
  • reschedule_event
  • search_contacts
  • search_reclaim_tasks
  • start_task
  • stop_task
  • suggested_times
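
Tool names such as get_pending_changes and apply_changes appear to match the draft, review, and apply flow the plugin describes. The sketch below models that flow in memory, assuming edits are queued and only take effect once approved. The class `DraftCalendar`, its methods, and the sample events are hypothetical and do not reflect the real tools' parameters or return values.

```python
from dataclasses import dataclass, field
from typing import Dict, List, Optional, Tuple


@dataclass
class DraftCalendar:
    """Hypothetical model of staged calendar edits (not the plugin's API)."""
    events: Dict[str, str]  # event title -> start time label
    pending: List[Tuple[str, Optional[str]]] = field(default_factory=list)

    def stage(self, title: str, start: Optional[str]) -> None:
        # A time adds or moves the event; None marks it for cancellation.
        self.pending.append((title, start))

    def preview(self) -> Dict[str, str]:
        # Replay pending edits on a copy so the live calendar is untouched.
        result = dict(self.events)
        for title, start in self.pending:
            if start is None:
                result.pop(title, None)
            else:
                result[title] = start
        return result

    def apply(self) -> None:
        # Commit exactly what the preview shows, then clear the queue.
        self.events = self.preview()
        self.pending.clear()


# Assumed sample data, for illustration only.
cal = DraftCalendar({"Standup": "09:00", "1:1": "13:00"})
cal.stage("1:1", "15:00")         # reschedule
cal.stage("Focus time", "13:00")  # block out the freed slot
before = dict(cal.events)         # still the original schedule
proposed = cal.preview()          # what the user would review
cal.apply()
```

Building `apply` on top of `preview` means the schedule you approve is the schedule that gets written, and related edits (moving the 1:1 and reusing its slot) can be judged as a set.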

Only use plugins from developers you trust. Anthropic does not control which tools developers make available and cannot verify that they will work as intended or that they won’t change.

Wispr Flow

Auto-connect

Your meetings, notes, and tasks from Wispr Flow, now available as native context for Claude.

By Wispr Flow

Google Calendar

Manage your schedule and coordinate meetings effortlessly

By Google

Microsoft 365

Access SharePoint, OneDrive, Outlook, and Teams directly in Claude

By Anthropic

Atlassian

Auto-connect

Search, read, and update Jira, Confluence, Bitbucket, Loom, and other Atlassian apps with your existing Atlassian permissions.

By Atlassian

HubSpot

Auto-connect

CRM context for every answer, insight, and action

By HubSpot

Linear

Auto-connect

Manage issues, projects, and team workflows in Linear

By Linear (Linear Orbit, Inc.)
