Reco
Anthropic verified
Other plugins
Frontend Design
Anthropic verified
Frontend design skill for UI/UX implementation.
Superpowers
Anthropic verified
Core skills library for Claude Code: TDD, debugging, collaboration patterns, and proven techniques.
Code Review
Anthropic verified
Automated code review for pull requests using multiple specialized agents with confidence-based scoring.
Context7
Anthropic verified
Upstash Context7 MCP server for up-to-date documentation lookup. Connects to Context7's hosted remote MCP server (https://mcp.context7.com/mcp) to pull version-specific documentation and code examples directly from source repositories into your LLM context. No local Node.js or npx is required. Authenticate with Context7 when prompted.
Code Simplifier
Anthropic verified
Agent that simplifies and refines code for clarity, consistency, and maintainability while preserving functionality.
Playwright
Anthropic verified
Browser automation and end-to-end testing MCP server by Microsoft. Enables Claude to interact with web pages, take screenshots, fill forms, click elements, and perform automated browser testing workflows.
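
Two of the plugins above, Context7 and Playwright, wrap MCP servers. The minimal sketch below shows why a hosted remote server such as Context7 needs no local Node.js or npx, while a locally launched server does need a local runtime. Only the Context7 URL comes from the listing. The config layout (`mcpServers`, `type`, `url`, `command`, `args`), the `@playwright/mcp@latest` package name, and launching Playwright through npx are assumptions, and the helper `needs_local_runtime` is hypothetical. This is not either plugin's actual configuration.

```python
import json

# Assumption: an "mcpServers" config layout; check your client's documentation.
config = {
    "mcpServers": {
        # Remote server: the client only needs a URL (taken from the listing).
        "context7": {
            "type": "http",  # assumed transport name
            "url": "https://mcp.context7.com/mcp",
        },
        # Local server: the client starts a process on this machine.
        # Assumption: the command and package name are not from the listing.
        "playwright": {
            "command": "npx",
            "args": ["@playwright/mcp@latest"],
        },
    }
}


def needs_local_runtime(server: dict) -> bool:
    """Hypothetical helper: True if the entry launches a local command."""
    return "command" in server


# Collect the names of servers that must be started locally.
local_servers = [
    name
    for name, server in config["mcpServers"].items()
    if needs_local_runtime(server)
]

print(json.dumps(config, indent=2))
print(local_servers)  # → ['playwright']
```

The remote entry in this sketch holds no credentials, in line with the listing's instruction to authenticate with Context7 when prompted.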