Reco

SaaS & AI security context for AI-native investigations

Reco's MCP server connects Claude directly to your Reco tenant, so you can query live security data (threat alerts, posture issues, identities, OAuth grants, and discovered agents) in plain language. Connect via OAuth, which mirrors your existing Reco permissions, or with a scoped API key for automated workflows. Either way, access never exceeds what that credential is already authorized to see.

Claude can also take actions, such as adding comments or updating a role. The integration comes with four guided workflows: resolving an identity across systems, investigating recent activity, running a compliance gap analysis, and surfacing your highest-severity open issues.
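
The access rule can be pictured as a subset check: a request succeeds only if the credential already holds every permission it needs. The following is a minimal sketch of that idea, not Reco's implementation. The Credential class, the helper functions, and permission names such as "alerts:read" are all hypothetical.

```python
from dataclasses import dataclass


@dataclass(frozen=True)
class Credential:
    """Hypothetical credential model; not Reco's actual schema."""
    kind: str                    # "oauth" or "api_key"
    permissions: frozenset[str]  # everything this credential may do


def oauth_credential(user_permissions: set[str]) -> Credential:
    """OAuth mirrors the permissions the signed-in user already has."""
    return Credential("oauth", frozenset(user_permissions))


def api_key_credential(scopes: set[str]) -> Credential:
    """An API key carries only the scopes it was issued with."""
    return Credential("api_key", frozenset(scopes))


def is_allowed(credential: Credential, required: set[str]) -> bool:
    """Allow a request only if every required permission is already held."""
    return required <= credential.permissions


# The permission names below are assumptions, used only for illustration.
analyst = oauth_credential({"alerts:read", "posture:read", "comments:write"})
nightly_job = api_key_credential({"alerts:read"})

print(is_allowed(analyst, {"comments:write"}))      # True
print(is_allowed(nightly_job, {"comments:write"}))  # False
```

In this model the check is identical for both connection types; only the source of the permission set differs.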

Tools

  • list_events
  • list_threat_alerts
  • list_posture_issues
  • list_posture_checks
  • list_posture_entities
  • list_posture_issues_comments
  • list_identities
  • list_accounts
  • list_groups
  • list_apps
  • list_app_instances
  • list_apps_comments
  • list_saas_to_saas
  • list_ai_agents
  • list_integrations
  • list_devices
  • list_files
  • list_ip_addresses
  • list_audit_logs
  • list_threat_detection_policies
  • list_exclusions
  • list_external_business_units
  • get_threat_alert
  • list_posture_score_history

Only use plugins from developers you trust. Anthropic does not control which tools developers make available and cannot verify that they will work as intended or that they won’t change.
