Recruiter BFF

A free job search plugin for job seekers. Paste a job posting and Recruiter BFF (RBFF) tells you whether you're a match before you apply: a score from 1 to 5, the key requirements checked against your resume, and a straight answer on whether to apply or skip. Land the interview and RBFF builds your interview guide from your own background. A story bank keeps your best answers. RBFF also finds fresh roles, tracks your applications, and helps with your resume and LinkedIn profile. Free, in plain files you own.

What’s included

  • application-tracker: Keeps the user's job applications in a plain CSV in their own folder and reports on the pipeline. Use when the user says "I applied to X," "add this to my tracker," "what's in my pipeline," "show my a…
  • contacts: Helps the user find and use the people who can help their search: matches their LinkedIn connections export to companies they're pursuing, picks one next move per person, and drafts short, give-first…
  • evaluate-role: Scores one job posting against the user's background and what they want, and gives a straight apply-or-skip answer. Use when the user pastes a job description or a posting link and asks "should I appl…
  • find-jobs: Runs an on-demand job scan against the user's saved searches, company job site searches, and watchlist, filters the results against what they want, and shows the matches. Use when the user says "scan…
  • interview-guide-engine: Builds a role-specific interview guide from a job posting and the user's own background, then keeps it current round by round. Use when the user mentions an upcoming interview or screen, shares a post…
  • job-search-automation: Sets up reminders and scheduled scans, and explains what a fully automatic job search would take. Use when the user says "remind me," "check in with me on Mondays," "set up reminders," "change my remi…
  • job-search-setup: Sets up the user's job search, starting from their resume, and builds the searches every other Recruiter BFF skill reuses. Use when the user says "set up my job search," "help me start a job search,"…
  • your-materials: Improves the user's job-search materials in their own voice: resume bullets and summary, LinkedIn headline and About, and written application answers. Use when the user says "review my resume," "fix t…

monday.com

Auto-connect

monday.com project management & CRM for projects, tasks, portfolios, boards, workflows, milestones, dependencies, forms, dashboards, cross-project portfolio status, and critical paths.

Small Business

Pre-built workflows to help you run and grow your small business. Supports most of the tools you already use. You approve every step that touches money or customers. Install it, then ask Claude to help you get onboarded.

Notion

Auto-connect

Connect your Notion workspace to search, update, and power workflows across tools.

Atlassian

Auto-connect

Search, read and update Jira, Confluence, Bitbucket, Loom and other Atlassian apps with your existing Atlassian permissions.

HubSpot

Auto-connect

CRM context for every answer, insight, and action.

Linear

Auto-connect

Manage issues, projects, and team workflows in Linear.
