Redacta

Pseudonymise patient identifiers and PII in text, then restore them. Runs on-device; nothing leaves your machine.

Redacta replaces patient identifiers and personal data with labelled tokens so that text can be safely shared or processed by AI. It covers NHS numbers (with Modulus-11 validation), names, dates of birth, medical record numbers (MRNs), email addresses, phone numbers and postcodes, plus general PII such as URLs, IP addresses, payment card numbers and account numbers. It includes a HIPAA Safe Harbor mode, and redaction is fully reversible via a token map. All processing happens locally in the server process, which makes no network calls and stores nothing.
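
Modulus-11 validation helps tell a plausible NHS number apart from an arbitrary ten-digit string. Below is a minimal sketch of the standard NHS check-digit rule, not Redacta's own code. The function name, the tolerance for spaces and hyphens, and the sample numbers are all assumptions made for illustration.

```python
import re


def is_valid_nhs_number(candidate: str) -> bool:
    """Hypothetical helper: apply the NHS Modulus-11 check-digit rule."""
    # Assumption: spaces and hyphens are allowed as separators.
    digits = re.sub(r"[ -]", "", candidate)
    if not re.fullmatch(r"[0-9]{10}", digits):
        return False

    # Weight the first nine digits by 10, 9, ..., 2 and sum the products.
    total = sum(int(d) * w for d, w in zip(digits[:9], range(10, 1, -1)))
    check = 11 - total % 11

    if check == 11:
        check = 0  # a result of 11 maps to check digit 0
    if check == 10:
        return False  # no valid number has a computed check value of 10

    return check == int(digits[9])


# Made-up sample numbers, for illustration only.
print(is_valid_nhs_number("999 000 0018"))  # True
print(is_valid_nhs_number("999 000 0019"))  # False
```

Passing the check only shows that the digits are self-consistent; it does not prove that the number was ever issued to a patient.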

Tools

  • redact
  • reinstate
  • self_check
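
Redacta is fully reversible via a token map. The sketch below shows how such a round trip can work in general; it is not Redacta's API. The function names, the two regex patterns, the [LABEL_n] token format and the sample note are all hypothetical, and the NHS pattern matches on shape only, without checksum validation.

```python
import re

# Hypothetical detectors; a real tool would cover many more identifier types.
PATTERNS = {
    "EMAIL": re.compile(r"[A-Za-z0-9._%+-]+@[A-Za-z0-9-]+(?:\.[A-Za-z0-9-]+)+"),
    "NHS": re.compile(r"\b[0-9]{3}[ -]?[0-9]{3}[ -]?[0-9]{4}\b"),
}

# Assumed token format, e.g. [NHS_1].
TOKEN = re.compile(r"\[[A-Z]+_[0-9]+\]")


def pseudonymise(text: str) -> tuple[str, dict[str, str]]:
    """Hypothetical helper: swap matches for tokens, return text and token map."""
    tokens: dict[str, str] = {}  # original value -> token
    counts: dict[str, int] = {}  # label -> number of tokens issued

    for label, pattern in PATTERNS.items():

        def substitute(match: re.Match, label: str = label) -> str:
            value = match.group(0)
            # Reuse the same token when an identical value appears again.
            if value not in tokens:
                counts[label] = counts.get(label, 0) + 1
                tokens[value] = f"[{label}_{counts[label]}]"
            return tokens[value]

        text = pattern.sub(substitute, text)

    # Invert the dictionary so it maps token -> original value.
    return text, {token: value for value, token in tokens.items()}


def restore(text: str, token_map: dict[str, str]) -> str:
    """Hypothetical helper: put originals back, leaving unknown tokens as-is."""
    return TOKEN.sub(lambda m: token_map.get(m.group(0), m.group(0)), text)


# Made-up note, for illustration only.
note = "NHS 999 000 0018, contact jo@example.com. Repeat: 999 000 0018."
safe, token_map = pseudonymise(note)
print(safe)  # NHS [NHS_1], contact [EMAIL_1]. Repeat: [NHS_1].
print(restore(safe, token_map) == note)  # True
```

In a design like this, the token map holds the original values, so only the tokenised text should be shared while the map stays with the caller. The sketch also assumes the input does not already contain text shaped like a token.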

Only use plugins from developers you trust. Anthropic does not control which tools developers make available and cannot verify that they will work as intended or that they won’t change.
