Reddit Ads by Markifact

Create, manage and report on Reddit Ads in Claude. Markifact's Reddit Ads MCP builds campaigns, ad groups and ads (image, video, carousel and text); targets communities, interests and keywords; manages budgets and audiences; and pulls reports. Every change waits for your approval.
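
The approval step can be pictured as a queue that holds each proposed change until a person accepts or rejects it. This is a minimal sketch of that pattern, not Markifact's implementation. The ApprovalGate class, its methods and the fields in the sample changes are all hypothetical.

```python
from dataclasses import dataclass, field
from typing import Callable


@dataclass
class ApprovalGate:
    """Hypothetical gate: holds proposed changes until a person decides."""

    apply: Callable[[dict], None]  # performs the real write once approved
    pending: dict[int, dict] = field(default_factory=dict)
    next_id: int = 1

    def propose(self, change: dict) -> int:
        # Record the change and return its id; nothing is written yet.
        change_id = self.next_id
        self.next_id += 1
        self.pending[change_id] = change
        return change_id

    def approve(self, change_id: int) -> None:
        # Take the change off the queue and apply it.
        self.apply(self.pending.pop(change_id))

    def reject(self, change_id: int) -> None:
        # Discard the change without applying it.
        del self.pending[change_id]


# Assumption: a list stands in for the ad account; change fields are made up.
applied: list[dict] = []
gate = ApprovalGate(apply=applied.append)

budget_id = gate.propose({"action": "set_budget", "campaign": "demo", "daily_usd": 50})
pause_id = gate.propose({"action": "pause", "campaign": "demo"})

gate.approve(budget_id)
gate.reject(pause_id)
print(applied)  # only the approved budget change was applied
```

Because the write function is reachable only through approve, proposing a change can never alter the account on its own.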

Other plugins

Frontend Design

Frontend design skill for UI/UX implementation.

Superpowers

Core skills library for Claude Code: test-driven development (TDD), debugging, collaboration patterns, and proven techniques.

Code Review

Automated code review for pull requests, using multiple specialized agents and confidence-based scoring.
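
One plausible reading of confidence-based scoring is that each agent reports findings with a score and only high-scoring findings reach the reviewer. This is a sketch under that assumption, not the plugin's actual logic. The Finding type, the 0 to 100 scale, the threshold of 80 and the sample findings are hypothetical.

```python
from dataclasses import dataclass


@dataclass(frozen=True)
class Finding:
    """Hypothetical review finding reported by one agent."""

    path: str
    line: int
    message: str
    confidence: int  # assumption: 0 to 100


def merge_findings(reports: list[list[Finding]], threshold: int = 80) -> list[Finding]:
    """Deduplicate findings across agents and drop those below the threshold."""
    best: dict[tuple[str, int, str], Finding] = {}
    for report in reports:
        for finding in report:
            key = (finding.path, finding.line, finding.message)
            # When agents report the same issue, keep the highest-scoring copy.
            if key not in best or finding.confidence > best[key].confidence:
                best[key] = finding
    kept = [f for f in best.values() if f.confidence >= threshold]
    # List the most confident findings first.
    return sorted(kept, key=lambda f: f.confidence, reverse=True)


# Made-up reports from two hypothetical agents.
bug_agent = [Finding("app.py", 12, "unchecked None", 90)]
style_agent = [
    Finding("app.py", 12, "unchecked None", 70),
    Finding("app.py", 30, "long function", 40),
]

results = merge_findings([bug_agent, style_agent])
for finding in results:
    print(finding.path, finding.line, finding.message, finding.confidence)
```

Raising the threshold yields fewer comments at the risk of hiding real issues; lowering it does the opposite.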

Context7

Upstash Context7 MCP server for up-to-date documentation lookup. It connects to Context7's hosted remote MCP server (https://mcp.context7.com/mcp), so no local Node.js or npx is required, and pulls version-specific documentation and code examples directly from source repositories into your LLM context. Authenticate with Context7 when prompted.
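
A remote server entry needs an address rather than a local command to launch. This sketch builds such an entry as JSON. Only the URL comes from the description; the mcpServers layout, the type and url keys and the server name context7 are assumptions modeled on a common MCP client config format, so check them against your client's documentation.

```python
import json

# Assumption: the client reads an "mcpServers" object keyed by server name.
remote_config = {
    "mcpServers": {
        "context7": {  # hypothetical label for the server
            "type": "http",  # assumed transport key for a remote server
            "url": "https://mcp.context7.com/mcp",
        }
    }
}

# There is no "command" key, so the client has no local process to start.
remote_json = json.dumps(remote_config, indent=2)
print(remote_json)
```

The entry holds no credentials, since authentication happens when the client prompts for it.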

Code Simplifier

Agent that simplifies and refines code for clarity, consistency, and maintainability while preserving its functionality.

Playwright

Browser automation and end-to-end testing MCP server by Microsoft. Lets Claude interact with web pages, take screenshots, fill forms, click elements, and run automated browser tests.
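
To show how a client might reach a browser automation server, this sketch builds a config entry that launches it as a local process. None of it comes from the description: the mcpServers layout, the command and args keys, the server name playwright and the npm package @playwright/mcp are assumptions, and the plugin may configure the server differently.

```python
import json

# Assumption: the client reads an "mcpServers" object keyed by server name.
local_config = {
    "mcpServers": {
        "playwright": {  # hypothetical label for the server
            "command": "npx",  # assumes Node.js and npx are installed locally
            "args": ["@playwright/mcp@latest"],  # assumed package name
        }
    }
}

# The client would start this command and send it browser tool calls.
local_json = json.dumps(local_config, indent=2)
print(local_json)
```

Pinning a specific package version in place of latest would keep test runs reproducible.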