Reddit Ads Optimizer – Automations.app

Audit Reddit Ads, review community and keyword targeting, draft transparent Reddit ad creative, and diagnose Reddit Pixel, Conversions API, attribution, CPA, and budget pacing with nine read-only skills.

What’s included

  • reddit-ads-action-plan: Turn Reddit Ads evidence into a prioritized human-reviewed action plan.
  • reddit-ads-ads-policy: Review Reddit paid ad copy, claims, audience context and disclosures against official policy.
  • reddit-ads-budget-pacing: Review Reddit Ads delivery and marginal efficiency without changing spend.
  • reddit-ads-community-targeting: Map Reddit communities, interests and keywords to hypotheses without scraping or inferring personal traits.
  • reddit-ads-landing-page: Review mobile ad destinations, promise match and conversion friction.
  • reddit-ads-objectives-experiments: Choose a measurable Reddit Ads objective and draft a one-variable comparison.

Shopify

Build, manage, and analyze your Shopify store

HubSpot

CRM context for every answer, insight, and action

Firecrawl

Search and extract web data

Metricool Social Media Management

Schedule posts, analyze, and manage social media with AI

Windsor.ai

Instagram, Meta Ads, Google Ads, Google Analytics, Google Search Console, Google Business Profile, YouTube, TikTok, LinkedIn & 350+ sources. Report on them and manage ads and posts.

Playwright

Browser automation and end-to-end testing MCP server by Microsoft. Enables Claude to interact with web pages, take screenshots, fill forms, click elements, and perform automated browser testing workflows.
