Reddit MCP Buddy

Browse Reddit directly in Claude Desktop. Search posts, analyze users, and explore communities, with no API keys needed.

Reddit MCP Buddy brings Reddit browsing, search, and user analysis to Claude Desktop with zero configuration.

**Key Features:**

• Browse any subreddit with sorting options (hot, new, top, rising)

• Search Reddit content across all communities

• Analyze user profiles, including karma and post history

• Get full post details, including comments

• Get explanations of Reddit culture and terminology

**Why Choose Reddit MCP Buddy:**

• **No API Keys Required** - Works instantly in anonymous mode

• **Smart Caching** - Cached results make repeated requests fast

• **Rate-Limit Optimized** - Up to 100 requests per minute when authenticated

• **Clean Data** - Only real Reddit data, no fake metrics

• **Cross-Platform** - Works on Windows, macOS, and Linux

**Perfect for:**

• Market research and trend analysis

• Community sentiment monitoring

• Content discovery and curation

• User behavior analysis

• Real-time discussion tracking

**Tools:**

  • browse_subreddit
  • search_reddit
  • get_post_details
  • user_analysis
  • reddit_explain

Only use plugins from developers you trust. Anthropic does not control which tools developers make available and cannot verify that they will work as intended or that they won’t change.
