Redis Development

Redis development best practices covering data structures, the query engine, vector search, caching, and performance optimization, plus live lookup of the official redis.io documentation

  • Installs: 2,878

Other plugins

Frontend Design

Frontend design skill for UI/UX implementation

Superpowers

Core skills library for Claude Code: test-driven development (TDD), debugging, collaboration patterns, and proven techniques

Code Review

Automated code review for pull requests using multiple specialized agents with confidence-based scoring

Context7

Upstash Context7 MCP server for up-to-date documentation lookup. Connects to Context7's hosted remote MCP server (https://mcp.context7.com/mcp) to pull version-specific documentation and code examples directly from source repositories into your LLM context. No local Node.js or npx is required. Authenticate with Context7 when prompted.

Code Simplifier

Agent that simplifies and refines code for clarity, consistency, and maintainability while preserving functionality

Playwright

MCP server by Microsoft for browser automation and end-to-end testing. Enables Claude to interact with web pages, take screenshots, fill forms, click elements, and run automated browser testing workflows.