Redo

Manage returns, analytics and the rest of your Redo store from Claude.

What’s included

  • Redo: Connects to mcp.getredo.com
  • redo-analytics: Use when a Redo merchant asks for numbers about their store, such as return rates, refunds, exchanges, top returned products, trends over time, or a custom report, or wants to save, schedule or export…
  • redo-process-return: Use when a Redo merchant wants to accept, reject, refund, restock, approve, close or reopen a return, or asks why a return can't be processed. Covers finding the return, confirming each item with the…

Small Business

Pre-built workflows to help you run and grow your small business. Supports most of the tools you already use. You approve every step that touches money or customers. Install it, then ask Claude to help you get onboarded.

Skills · anthropics/knowledge-work-plugins

Atlassian

Auto-connect

Search, read and update Jira, Confluence, Bitbucket, Loom and other Atlassian apps with your existing Atlassian permissions.

By Atlassian

Shopify

Build, manage, and analyze your Shopify store

By Shopify

HubSpot

Auto-connect

CRM context for every answer, insight, and action

By HubSpot

Linear

Auto-connect

Manage issues, projects & team workflows in Linear

By Linear (Linear Orbit, Inc.)

Asana

Auto-connect

Connect to Asana to coordinate tasks, projects, and goals

By Asana
