Redocly

Write, lint, and document APIs with Redocly. Includes skills for Redocly CLI, lint rules, and Redocly docs projects, plus live search across the Redocly documentation through the Redocly MCP server.

What’s included

  • Redocly: Connects to redocly.com

  • recheck-config: Use when you create or tune the recheck block and recheck/* presets in redocly.yaml for a project: choose presets, set severities from measured counts, add exceptions, adopt a baseline, and validate…
  • recheck-lint: Use when you write or edit Markdown in a project whose redocly.yaml has a recheck block or a recheck/* preset in extends: run redocly recheck on the touched files before you commit them or hand them…
  • redocly: Set up, write, preview, and publish documentation with Redocly, and work on existing Redocly projects. Use when the user wants to set up Redocly in a repository, create a docs site, document an API fr…
  • redocly-api-docs: Use when adding or changing API reference docs in a Redocly project: rendering an OpenAPI, AsyncAPI, GraphQL, or SOAP (WSDL) description, its URL and place in the sidebar or navbar, code samples, the…
  • redocly-authoring: Use when writing or changing content in a Redocly project: adding, moving, or renaming pages, choosing file names and URLs, links and images, page titles and front matter, Markdoc tags such as admonit…
  • redocly-cli: Redocly CLI for OpenAPI, AsyncAPI, Arazzo, and Overlay descriptions, and for Markdown docs. Use when the user wants to lint, bundle, split, or join an API description, apply decorators or overlays, bu…
  • redocly-lint-rules: Implement a Redocly CLI lint rule in a user's redocly.yaml or custom plugin for an OpenAPI, AsyncAPI, Arazzo, Overlay, OpenRPC, or GraphQL description. Use when the user wants a convention enforced, a…
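
Several of these skills work on redocly.yaml. Here is a minimal sketch of enforcing a convention in that file, assuming Redocly CLI's built-in recommended ruleset and its configurable-rule syntax. The API alias (main), the path ./openapi.yaml, the rule name operation-summary-length, and the 60-character limit are hypothetical, and this is not necessarily what the skills themselves generate.

```yaml
# redocly.yaml (illustrative sketch)
apis:
  main:                      # hypothetical API alias
    root: ./openapi.yaml     # hypothetical path to the API description

extends:
  - recommended              # start from a built-in ruleset

rules:
  # Set a built-in rule to error: every operation needs an operationId.
  operation-operationId: error

  # Hypothetical configurable rule: keep operation summaries short.
  rule/operation-summary-length:
    subject:
      type: Operation        # node type to check
      property: summary      # property of that node to check
    assertions:
      maxLength: 60          # assumed limit, chosen for illustration
    message: Operation summary should be 60 characters or fewer.
    severity: warn
```

Running redocly lint from the directory that holds this file should check the listed API against these rules. A convention that assertions cannot express would go in a custom plugin instead.
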

Other plugins

Atlassian

Auto-connect

Search, read and update Jira, Confluence, Bitbucket, Loom and other Atlassian apps with your existing Atlassian permissions.

Superpowers

Core skills library for Claude Code: TDD, debugging, collaboration patterns, and proven techniques

Supabase

Auto-connect

Manage databases, authentication, and storage

Vercel

Auto-connect

Analyze, debug, and manage projects and deployments

Linear

Auto-connect

Manage issues, projects, and team workflows in Linear

Context7

Up-to-date docs for LLMs and AI code editors
