Referent

AI-native legal CRM for law firms. Connects Claude to your firm's workspace over MCP: clients, matters, tasks, time tracking, calendar, documents, and billing.

What’s included

  • Referent: Connects to mcp.referent.law

  • billing-prep: Assemble and review a pre-bill in Referent before an invoice goes to a client by collecting unbilled time and disbursements, auditing narratives, flagging write-off candidates, and checking the bill ag…
  • matter-brief: Get up to speed on a matter in Referent, covering status, chronology, upcoming deadlines, recent documents and correspondence, open tasks, and financial position. Use when the user asks what is happening on a…
  • matter-intake: Run new client and new matter intake in Referent, covering the conflicts check, party capture, scope and fee terms, opening the matter, and preparing an engagement letter for the lawyer to sign. Use when the user…
  • time-entry: Capture billable time into Referent and write client-ready narratives. Use when the user wants to log time, bill hours, record what they worked on, reconstruct a timesheet from the day's work, or clea…

Small Business

Pre-built small business workflows to help you run and grow your business. Supports most of the tools you already use. You approve every step that touches money or customers. Install it, then ask Claude to help you get onboarded.

ClickUp

Auto-connect

Project management and collaboration for teams and agents.

monday.com

Auto-connect

monday.com project management & CRM for projects, tasks, portfolios, boards, workflows, milestones, dependencies, forms, dashboards, cross-project portfolio status, and critical paths.

Microsoft 365

Access SharePoint, OneDrive, Outlook, and Teams directly in Claude.

Slack

Auto-connect

Send messages, create canvases, and fetch Slack data.

Atlassian

Auto-connect

Search, read, and update Jira, Confluence, Bitbucket, Loom, and other Atlassian apps with your existing Atlassian permissions.
