Regulatory Legal

Watches regulatory feeds, diffs new rules against your policy library, tracks comment deadlines and open gaps, and writes the digest your team reads Monday morning.
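
To make the deadline tracking concrete, here is a minimal sketch of how a digest might list comment periods that are about to close. It is not the plugin's own code: CommentPeriod, deadline_lines, the 14-day window, and the docket names are all hypothetical.

```python
from dataclasses import dataclass
from datetime import date


@dataclass(frozen=True)
class CommentPeriod:
    """Hypothetical record for one comment window."""
    docket: str
    closes: date


def deadline_lines(periods: list[CommentPeriod], today: date,
                   window_days: int = 14) -> list[str]:
    """Return digest lines for periods closing within the window, soonest first.

    The function name and the 14-day default are assumptions for illustration.
    """
    lines = []
    for period in sorted(periods, key=lambda p: p.closes):
        days_left = (period.closes - today).days
        # Skip periods that have already closed or are beyond the window.
        if 0 <= days_left <= window_days:
            lines.append(
                f"{period.docket}: closes {period.closes.isoformat()} "
                f"({days_left} days left)"
            )
    return lines


# Hypothetical dockets and dates.
sample = [
    CommentPeriod("DOCKET-B", date(2025, 1, 17)),
    CommentPeriod("DOCKET-A", date(2025, 1, 10)),
    CommentPeriod("DOCKET-C", date(2025, 3, 1)),
]
for line in deadline_lines(sample, today=date(2025, 1, 6)):
    print(line)
# DOCKET-A: closes 2025-01-10 (4 days left)
# DOCKET-B: closes 2025-01-17 (11 days left)
```

Passing today in as an argument, rather than reading the clock inside the function, keeps a given week's digest reproducible.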

What’s included

  • cold-start-interview: Cold-start interview that builds your watchlist, indexes the policy library, and learns your materiality threshold so the monitor surfaces signal instead of noise. Use on fresh install, when reconfigurin…
  • comments: Review open NPRM (Notice of Proposed Rulemaking) comment periods, log decisions, and track deadlines. Use when an NPRM has a comment window open and you need to surface deadlines, decide whether to file, or record a filing / not-filing…
  • customize: Guided customization of your regulatory practice profile. Change one thing without re-running the whole cold-start interview. Adjust watched regulators, policy library index, materiality threshold, g…
  • gap-surfacer: Reference for the shared gap- and comment-tracker framework backing /regulatory-legal:gaps and /regulatory-legal:comments. Tracks open policy gaps with remediation status, ingests gaps from policy-diff, surf…
  • gaps: Open gaps tracker showing what's flagged and not yet closed. Use when the user asks "what gaps are open", "gap tracker", or "remediation status", or wants to close (--close GAP-ID) or risk-accept (--accept GAP…
  • matter-workspace: Manage matter workspaces. Create, list, switch, close, or detach the active matter (practice-level). Use when working across multiple clients or matters and you need to keep one engagement's context…

  • reg-change-monitor: Scheduled agent that checks regulatory feeds and posts a filtered digest. Runs on the cadence set in ~/.claude/plugins/config/claude-for-legal/regulatory-legal/CLAUDE.md. Filters by materiality threshold…
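
Two ideas recur in the list above: filtering changes by a materiality threshold, and tracking gaps until they are closed or risk-accepted. The sketch below shows one way they could be modeled, assuming a three-level materiality scale and three gap states. It is not the plugin's implementation; every class, method, level, and ID in it is hypothetical.

```python
from enum import Enum, IntEnum


class Materiality(IntEnum):
    """Hypothetical ordered scale; IntEnum allows >= comparisons."""
    LOW = 1
    MEDIUM = 2
    HIGH = 3


def filter_changes(changes: dict[str, Materiality],
                   threshold: Materiality) -> list[str]:
    """Keep only the changes rated at or above the threshold (assumed rule)."""
    return [name for name, level in changes.items() if level >= threshold]


class GapStatus(Enum):
    """Hypothetical gap states."""
    OPEN = "open"
    CLOSED = "closed"
    RISK_ACCEPTED = "risk-accepted"


class GapTracker:
    """Hypothetical in-memory tracker keyed by gap ID."""

    def __init__(self) -> None:
        self.status: dict[str, GapStatus] = {}

    def ingest(self, gap_id: str) -> None:
        # setdefault leaves an already-resolved gap resolved on re-ingest.
        self.status.setdefault(gap_id, GapStatus.OPEN)

    def close(self, gap_id: str) -> None:
        self._resolve(gap_id, GapStatus.CLOSED)

    def accept(self, gap_id: str) -> None:
        self._resolve(gap_id, GapStatus.RISK_ACCEPTED)

    def open_gaps(self) -> list[str]:
        return [g for g, s in self.status.items() if s is GapStatus.OPEN]

    def _resolve(self, gap_id: str, new_status: GapStatus) -> None:
        # Reject unknown IDs and gaps that were already resolved.
        if self.status.get(gap_id) is not GapStatus.OPEN:
            raise ValueError(f"{gap_id} is not an open gap")
        self.status[gap_id] = new_status


# Hypothetical data.
feed = {"rule-1": Materiality.LOW, "rule-2": Materiality.HIGH}
print(filter_changes(feed, Materiality.MEDIUM))  # ['rule-2']

tracker = GapTracker()
for gap in ("GAP-1", "GAP-2", "GAP-3"):
    tracker.ingest(gap)
tracker.close("GAP-1")
tracker.accept("GAP-2")
print(tracker.open_gaps())  # ['GAP-3']
```

Keeping "closed" and "risk-accepted" as separate states takes both off the open list while preserving the difference between a gap that was fixed and one that was knowingly left in place.
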

Atlassian

Auto-connect

Search, read and update Jira, Confluence, Bitbucket, Loom and other Atlassian apps with your existing Atlassian permissions.

Linear

Auto-connect

Manage issues, projects, and team workflows in Linear.

ClickUp

Auto-connect

Project management and collaboration for teams and agents.

monday.com

Auto-connect

monday.com project management & CRM for projects, tasks, portfolios, boards, workflows, milestones, dependencies, forms, dashboards, cross-project portfolio status, and critical paths.

Small Business

Pre-built small business workflows to help you run and grow your business. Supports a majority of the tools you already use. You approve every step that touches money or customers. Install and then ask Claude to help you get onboarded.

Google Drive

Search, read, and upload files instantly.
