Relativity

Organize Data. Discover the Truth. Act on It.

Stand up matters, manage workspaces, govern access, and analyze usage in RelativityOne.

Tools

  • relone_connection_status
  • relone_list_clients
  • relone_list_matters
  • relone_create_client
  • relone_edit_client
  • relone_create_matter
  • relone_edit_matter
  • relone_list_users
  • relone_list_groups
  • relone_list_workspace_templates
  • relone_add_user_to_group
  • relone_remove_user_from_group
  • relone_list_user_groups
  • relone_list_group_users
  • relone_list_workspaces
  • relone_get_workspace
  • relone_create_workspace
  • relone_get_workspace_create_job
  • relone_wait_for_workspace_create_job
  • relone_add_workspace_group
  • relone_remove_workspace_group
  • relone_list_workspace_groups
  • relone_edit_workspace
  • relone_list_object_types

Only use plugins from developers you trust. Anthropic does not control which tools developers make available and cannot verify that they will work as intended or that they won’t change.

iManage Work

Governed knowledge. AI ready.

By iManage LLC

CoCounsel Legal

Thomson Reuters CoCounsel Legal, in Claude

By Thomson Reuters

Arca FDA, Trials & PubMed

Free biomedical research and regulatory intelligence: FDA guidance, warning letters, drug labels, device approvals & scientific literature, with original-source citations. No account needed.

By Arca

Filevine

Connect Claude to Filevine through the Filevine API to securely access and work with its data and functionality.

By Filevine

8am MyCase

Connect your MyCase practice data to Claude to look up and update matters, contacts, tasks, time, and billing without leaving your AI workspace.

By 8am

NetDocuments

Securely access your documents in NetDocuments.

By NetDocuments
