RelayOrb

Generate RelayOrb gateway configurations, check request reservations against app budgets, and set up local MCP recording.

What’s included

  • Relayorb: Connects to mcp.relayorb.com

  • relayorb: Set up RelayOrb model routes, configure app rates and spending limits, diagnose held reservations, and record or replay a local stdio MCP server.
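
Recording and replaying a stdio MCP server can be sketched as follows. MCP's stdio transport exchanges newline-delimited JSON-RPC messages; the rest is assumed for illustration. The sketch expects exactly one response line per request, skips the MCP initialization handshake and notifications, and uses a hypothetical stand-in server. The helper names and the in-memory recording format are not RelayOrb's.

```python
import json
import subprocess
import sys

# Hypothetical stand-in server: answers each request by echoing its method.
FAKE_SERVER = """
import json, sys
for line in sys.stdin:
    req = json.loads(line)
    reply = {"jsonrpc": "2.0", "id": req["id"], "result": {"echo": req["method"]}}
    print(json.dumps(reply), flush=True)
"""


def request_key(request: dict) -> str:
    # Match on method and params, since IDs can differ between sessions.
    return json.dumps([request["method"], request.get("params")], sort_keys=True)


def record(command: list[str], requests: list[dict]) -> dict[str, dict]:
    """Send each request to a live process and keep its response."""
    tape = {}
    with subprocess.Popen(
        command, stdin=subprocess.PIPE, stdout=subprocess.PIPE, text=True
    ) as server:
        for request in requests:
            server.stdin.write(json.dumps(request) + "\n")
            server.stdin.flush()
            # Assumption: one response line arrives for every request.
            tape[request_key(request)] = json.loads(server.stdout.readline())
    return tape


def replay(tape: dict[str, dict], request: dict) -> dict:
    """Answer from the recording, substituting the caller's request ID."""
    return {**tape[request_key(request)], "id": request["id"]}


tape = record(
    [sys.executable, "-c", FAKE_SERVER],
    [{"jsonrpc": "2.0", "id": 1, "method": "tools/list"}],
)
# The server has exited by now; this reply comes from the recording.
replayed = replay(tape, {"jsonrpc": "2.0", "id": 7, "method": "tools/list"})
print(replayed)
```

Keying on method and params keeps only the latest response for identical calls, so a stateful server would likely need an ordered log instead.
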

Supabase

Auto-connect

Manage databases, authentication, and storage.

Vercel

Auto-connect

Analyze, debug, and manage projects and deployments.

Cloudflare

Build websites and applications, and manage your Cloudflare account.

Datadog

Auto-connect

Debug and resolve issues using Datadog telemetry.

Netlify

Create, deploy, manage, and secure websites on Netlify.

Atlassian

Auto-connect

Search, read, and update Jira, Confluence, Bitbucket, Loom, and other Atlassian apps with your existing Atlassian permissions.
