Remember

Continuous memory for Claude Code: extracts, summarizes, and compresses conversations into tiered daily logs.

This plugin automatically captures your sessions, compresses them with Claude Haiku into tiered daily logs, and reloads that context when you start a new session. Claude remembers what you worked on yesterday (the files you changed, the decisions you made, and where you left off) without any manual effort.

The memory pipeline works in layers. Sessions are extracted and filtered, then summarized by Haiku into daily buffers. Hourly compression merges same-day entries, and daily consolidation sorts everything into "recent" files (the last 7 days) and "archive" files (anything older). On session start, relevant memory is automatically injected into Claude's context. You can also define a persistent identity file so Claude keeps a consistent personality and conventions across sessions. A session save typically costs less than $0.01.
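
The compression and consolidation layers can be pictured with a minimal sketch. Only the 7-day window and the recent/archive split come from the description; the function names, the (date, summary) data shape, the sample entries, and counting today as one of the 7 days are assumptions. Plain string joining stands in for whatever compression the plugin actually performs.

```python
from collections import defaultdict
from datetime import date, timedelta

RECENT_DAYS = 7  # size of the "recent" window


def compress_by_day(entries):
    """Hypothetical helper: merge (date, summary) pairs into one block per day."""
    by_day = defaultdict(list)
    for day, summary in entries:
        by_day[day].append(summary)
    # Assumption: joining lines stands in for the real compression step.
    return {day: "\n".join(parts) for day, parts in by_day.items()}


def consolidate(daily, today):
    """Hypothetical helper: split daily blocks into recent and archive tiers."""
    # Assumption: today counts as one of the 7 recent days.
    cutoff = today - timedelta(days=RECENT_DAYS)
    ordered = sorted(daily.items())
    recent = {day: text for day, text in ordered if day > cutoff}
    archive = {day: text for day, text in ordered if day <= cutoff}
    return recent, archive


# Hypothetical session summaries.
entries = [
    (date(2025, 1, 10), "Refactored the parser"),
    (date(2025, 1, 10), "Added parser tests"),
    (date(2025, 1, 4), "Chose SQLite for storage"),
    (date(2025, 1, 3), "Set up the repository"),
]

recent, archive = consolidate(compress_by_day(entries), today=date(2025, 1, 10))
print([day.isoformat() for day in recent])   # ['2025-01-04', '2025-01-10']
print([day.isoformat() for day in archive])  # ['2025-01-03']
```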

The plugin installs SessionStart and PostToolUse hooks that run automatically in the background. It includes a Python-based processing pipeline for extraction, summarization, and consolidation, along with shell scripts for orchestration with built-in locking and cooldowns.

How to use: Once installed, the plugin saves and restores sessions through its hooks with no manual intervention. Use the /remember slash command to create a concise handoff document that captures your current project state, next steps, and important context for the next session. For example, run /remember to save a handoff before ending a session, or simply start a new session and Claude will already have context from your previous work.
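
To show the kind of information a handoff carries, here is a minimal sketch that lays out its three parts (project state, next steps, and context) as text. The function name, section labels, layout, and sample content are assumptions; the document that /remember actually writes may be formatted differently.

```python
def render_handoff(state, next_steps, context):
    """Hypothetical helper: format a handoff note as plain text."""
    lines = ["State:", f"  {state}", "Next steps:"]
    # Number the steps so the next session can resume in order.
    lines += [f"  {i}. {step}" for i, step in enumerate(next_steps, start=1)]
    lines.append("Context:")
    lines += [f"  - {item}" for item in context]
    return "\n".join(lines)


# Hypothetical project details.
handoff = render_handoff(
    state="Parser refactor complete, tests passing",
    next_steps=["Add error recovery", "Update the README"],
    context=["Storage uses SQLite"],
)
print(handoff)
```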

Other plugins

Frontend Design

Frontend design skill for UI/UX implementation

Superpowers

Core skills library for Claude Code: TDD, debugging, collaboration patterns, and proven techniques

Code Review

Automated code review for pull requests using multiple specialized agents with confidence-based scoring

Context7

Upstash Context7 MCP server for up-to-date documentation lookup. Connects to Context7's hosted remote MCP server (https://mcp.context7.com/mcp) to pull version-specific documentation and code examples directly from source repositories into your LLM context. No local Node.js or npx required. Authenticate with Context7 when prompted.

Code Simplifier

Agent that simplifies and refines code for clarity, consistency, and maintainability while preserving functionality

Playwright

Browser automation and end-to-end testing MCP server by Microsoft. Enables Claude to interact with web pages, take screenshots, fill forms, click elements, and perform automated browser testing workflows.