Remesh

Run research conversations with real people at scale. Design studies, recruit audiences, launch conversations, and explore results without leaving your workflow.

Remesh is a research platform for structured conversations with hundreds of real participants at once, combining open-ended responses with polls, rankings, and audience segmentation.

The Remesh connector securely links your Remesh workspace so you can work across the full research loop:

  • Design and launch. Turn a research objective into a discussion guide, build and refine questions, recruit targeted audiences, and schedule conversations.
  • Analyze and synthesize. Explore results across topics, sentiment, poll statistics, and audience segments. Pull verbatim responses and findings from one or many studies into summaries, briefs, and reports grounded in what participants actually said.

Access follows your Remesh account's permissions, so you see only the workspaces and conversations available to that account. A Remesh subscription is required.

Tools

  • apply_recruit_audience
  • continue_auto_dg_flow
  • create_conversation
  • create_conversation_messages
  • create_sections
  • delete_message
  • delete_section
  • duplicate_conversation
  • duplicate_message
  • duplicate_section
  • estimate_audience_count
  • export_conversation_data
  • get_analysis_result
  • get_basic_question_info
  • get_basic_segment_info
  • get_conversation
  • get_conversation_messages
  • get_conversation_meta_stats
  • get_correlation_matrix
  • get_crosstab_participant_stats
  • get_message
  • get_quantitative_stats
  • get_relevant_insights
  • get_relevant_responses_and_poll_results

Only use plugins from developers you trust. Anthropic does not control which tools developers make available and cannot verify that they will work as intended or that they won’t change.

Other plugins

Google Cloud BigQuery

BigQuery: Advanced analytical insights for agents

By Google

Notion

Auto-connect

Connect your Notion workspace to search, update, and power workflows across tools

By Notion

Supabase

Auto-connect

Manage databases, authentication, and storage

By Supabase

HubSpot

Auto-connect

CRM context for every answer, insight, and action

By HubSpot

Metricool Social Media Management

Schedule posts, analyze, and manage social media with AI

By Metricool

Windsor.ai

Instagram, Meta Ads, Google Ads, Google Analytics, Google Search Console, Google Business Profile, YouTube, TikTok, LinkedIn & 350+ sources. Report on them and manage ads and posts.

By Windsor.ai
