Remote.com

Access Remote's HR, payroll, contractor, time-off, and expense tools directly from Claude Code via the Remote MCP server.

What’s included

  • remote-api-auth: Authenticate to the Remote.com REST API and obtain access tokens for an integration. Use when setting up API access, choosing between customer (API token) and partner (OAuth) auth, implementing the fo…
  • remote-api-forms: Build and validate request bodies for Remote.com's dynamic JSON-Schema form endpoints - the schema-first mechanism behind most REST writes. Use when fetching a form schema (GET /v1/countries/{country_…
  • remote-api-integration: Build integrations that call the Remote.com REST API (developer.remote.com) - global HR/payroll/EOR. Use when finding the right endpoint or scope, reading an endpoint's contract, calling REST endpoint…
  • remote-api-onboarding
  • remote-api-webhooks: Receive and verify Remote.com webhooks in an integration. Use when subscribing to events (POST /v1/webhook-callbacks), building a receiver, verifying the X-Remote-Signature HMAC, parsing the flat even…
  • remote-payroll-and-payslips: View payslips, salary history, and payroll breakdowns in Remote for employees and employers. Use when the user mentions payslips, pay stubs, paychecks, salary, net pay, deductions, payroll period, pay…
  • remote-reporting: Create and download reports via tools for employers. Use when asked about reports, reporting library, report builder, payroll reports, exporting report data, CSV/XLS/XLSX downloads, filtered report ru…
  • remote-time-off-workflow: Submit, approve, decline, or cancel time-off requests, check leave balances, and manage public holidays in Remote. Use when the user mentions PTO, vacation, sick days, leave, days off, time-off balanc…

Small Business

Pre-built small business workflows to help you run and grow your business. Supports most of the tools you already use. You approve every step that touches money or customers. Install it, then ask Claude to help you get onboarded.

HubSpot

Auto-connect

CRM context for every answer, insight, and action

ClickUp

Auto-connect

Project management & collaboration for teams & agents

monday.com

Auto-connect

monday.com project management & CRM for projects, tasks, portfolios, boards, workflows, milestones, dependencies, forms, dashboards, cross-project portfolio status, and critical paths.

Gmail

Draft replies, summarize threads, & search your inbox

Microsoft 365

Access SharePoint, OneDrive, Outlook, and Teams directly in Claude
