Remote

Connect any AI to your Remote employment infrastructure

Remote operates global employment infrastructure: contracts, payroll, compliance, legal entities, org structure, and time off. Remote MCP gives any AI tool a live, secure connection to that infrastructure. Use it to query workforce data in natural language, build compliance dashboards, plan reorgs, audit contracts, and automate HR workflows.

Tools

  • get_personal_information
  • get_home_address
  • get_emergency_contact
  • get_default_bank_account
  • list_bank_accounts
  • get_employee_personal_info
  • get_payroll_calendar
  • list_employee_payslip_files
  • get_payslip_breakdown
  • list_employee_payroll_outputs
  • get_employee_time_balance
  • get_timeoff_leave_policies_summary
  • list_employee_timeoffs
  • get_employee_timeoff
  • list_paid_timeoff_days
  • list_employee_holidays
  • get_work_calendar
  • list_employee_expenses
  • get_employee_expense_stats
  • list_contractor_invoices
  • get_contractor_invoice
  • list_employee_career_goals
  • list_career_feedback
  • list_employee_documents
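
An MCP client invokes any tool in this list by sending a JSON-RPC 2.0 request with the method tools/call. The sketch below builds such a request, assuming Remote MCP follows the standard Model Context Protocol message shape. The names build_tool_call and KNOWN_TOOLS are hypothetical, and the arguments are left empty because this listing does not document each tool's parameters. Transport, authentication, and the initialization handshake are omitted.

```python
import itertools
import json

# Hypothetical local allowlist: a subset of the tool names listed above.
KNOWN_TOOLS = {
    "get_payroll_calendar",
    "get_employee_time_balance",
    "list_employee_timeoffs",
}

# Each JSON-RPC request gets its own id so responses can be matched to it.
_request_ids = itertools.count(1)


def build_tool_call(name, arguments=None):
    """Hypothetical helper: build an MCP tools/call request as a dict."""
    if name not in KNOWN_TOOLS:
        raise ValueError(f"tool not in local allowlist: {name}")
    return {
        "jsonrpc": "2.0",
        "id": next(_request_ids),
        "method": "tools/call",
        "params": {"name": name, "arguments": arguments or {}},
    }


# Assumption: empty arguments are a placeholder; the real tool may require some.
request = build_tool_call("get_payroll_calendar")
print(json.dumps(request))
```

In practice a client would first send tools/list and read each tool's inputSchema to learn which arguments it accepts, rather than hard-coding them.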

Only use plugins from developers you trust. Anthropic does not control which tools developers make available and cannot verify that they will work as intended or that they won’t change.
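
Because tools can change after you review them, one possible safeguard is to save a fingerprint of each tool definition and compare it with what the server reports later. This is a minimal sketch, assuming the standard MCP tools/list result shape (a list of tools with a name, description, and inputSchema). The helpers fingerprint and diff_tools, and the sample descriptions and schemas, are hypothetical and are not Remote's actual definitions.

```python
import hashlib
import json


def fingerprint(tools):
    """Hypothetical helper: map each tool name to a hash of its definition."""
    return {
        tool["name"]: hashlib.sha256(
            # Sorted keys make the hash independent of key order.
            json.dumps(tool, sort_keys=True).encode("utf-8")
        ).hexdigest()
        for tool in tools
    }


def diff_tools(approved, current):
    """Hypothetical helper: report added, removed, and changed tool names."""
    shared = approved.keys() & current.keys()
    return {
        "added": sorted(current.keys() - approved.keys()),
        "removed": sorted(approved.keys() - current.keys()),
        "changed": sorted(n for n in shared if approved[n] != current[n]),
    }


# Assumption: placeholder definitions; only the tool names come from the list.
schema = {"type": "object"}
reviewed = [
    {"name": "get_home_address", "description": "v1", "inputSchema": schema},
    {"name": "get_work_calendar", "description": "v1", "inputSchema": schema},
]
reported = [
    {"name": "get_home_address", "description": "v2", "inputSchema": schema},
    {"name": "list_bank_accounts", "description": "v1", "inputSchema": schema},
]

report = diff_tools(fingerprint(reviewed), fingerprint(reported))
print(report)
```

A check like this only detects changes to the advertised definitions; it cannot tell you whether the behavior behind an unchanged definition has changed.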

Small Business

Pre-built workflows to help you run and grow your small business. Supports most of the tools you already use. You approve every step that touches money or customers. Install it, then ask Claude to help you get onboarded.

Skills · anthropics/knowledge-work-plugins

Stripe

Payment processing and financial infrastructure tools

By Stripe

[Retiring] Intuit QuickBooks

Retiring January 2027. Send QuickBooks invoices, estimates, and payment links; get reports, bills, customers, leads, payroll, benchmarks, and loans. Move to Intuit QuickBooks to keep working in Claude.

By Intuit QuickBooks

Gusto

Query and analyze your Gusto data

By Gusto

Human Resources

Streamline people operations: recruiting, onboarding, performance reviews, compensation analysis, and policy guidance. Maintain compliance and keep your team running smoothly.

Skills · anthropics/knowledge-work-plugins

Deel

Manage your global workforce, right in Claude.

By Deel
