Render

Deploy, debug, and monitor applications on Render. Includes skills, an agent, slash commands, a render.yaml validation hook, and the Render MCP server, preconfigured to authenticate over OAuth.

  • Installs: 331

Other plugins

Frontend Design

Frontend design skill for UI/UX implementation.

Superpowers

Core skills library for Claude Code: TDD, debugging, collaboration patterns, and proven techniques.

Code Review

Automated code review for pull requests, using multiple specialized agents and confidence-based scoring.
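
The listing does not describe the scoring scheme. The plugin's README gives confidence scores from 0 to 100 and a threshold of 80. In the sketch here, each finding carries a confidence score and only findings at or above the threshold are reported. The `Finding` fields, `select_findings`, and the sample data are all hypothetical.

```python
from dataclasses import dataclass


@dataclass(frozen=True)
class Finding:
    """Hypothetical record for one issue reported by one review agent."""
    agent: str
    location: str
    message: str
    confidence: int  # A score from 0 to 100.


def select_findings(findings, threshold=80):  # Cutoff of 80.
    """Keep findings at or above the threshold."""
    kept = [f for f in findings if f.confidence >= threshold]
    # Order the surviving findings from most to least confident.
    return sorted(kept, key=lambda f: f.confidence, reverse=True)


# Hypothetical reports from three agents.
reports = [
    Finding("bugs", "app.py:10", "possible null access", 70),
    Finding("security", "app.py:10", "possible null access", 90),
    Finding("style", "app.py:22", "long function", 40),
]
for finding in select_findings(reports):
    print(finding.location, finding.message, finding.confidence)
```

A higher threshold trades recall for fewer false positives in the review comments.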

Context7

Upstash Context7 MCP server for up-to-date documentation lookup. Connects to Context7's hosted remote MCP server (https://mcp.context7.com/mcp) to pull version-specific documentation and code examples directly from source repositories into your LLM context. No local Node.js or npx is required. Authenticate with Context7 when prompted.
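
Because the server is hosted, a client entry needs only a URL rather than a local launch command. A minimal sketch that builds such an entry follows. The URL comes from the listing; the `mcpServers`, `type`, and `url` keys, the `context7` label, and the helper `remote_server_config` are assumptions and may differ from the configuration the plugin ships.

```python
import json

# URL taken from the plugin description.
CONTEXT7_URL = "https://mcp.context7.com/mcp"


def remote_server_config(name, url):
    """Hypothetical helper: describe one remote MCP server as a dictionary."""
    # Assumption: the client reads these key names. No launch command is
    # included because nothing runs locally.
    return {"mcpServers": {name: {"type": "http", "url": url}}}


# "context7" is an assumed label for the server entry.
config = remote_server_config("context7", CONTEXT7_URL)
print(json.dumps(config, indent=2))
```

The sketch stores no credentials, since authentication happens when Context7 prompts for it.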

Code Simplifier

Agent that simplifies and refines code for clarity, consistency, and maintainability while preserving functionality.

Playwright

Microsoft's MCP server for browser automation and end-to-end testing. Enables Claude to interact with web pages, take screenshots, fill forms, click elements, and run automated browser testing workflows.