Render

Create, deploy, and manage your Render cloud infrastructure with natural language.

Render's official MCP server lets AI apps and agents manage your Render infrastructure through natural language. Within a workspace you choose, it can create and deploy web services, static sites, and cron jobs; provision Render Postgres and Key Value instances; trigger and inspect deploys; update environment variables and compute plans; stream logs; analyze performance metrics; and run read-only SQL against your Postgres databases.

Render hosts the server at https://mcp.render.com/mcp. It connects over OAuth (or a Render API key) and is designed to keep secrets such as connection strings out of your AI app's context.
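
For the API key route, here is a minimal sketch of the first message a client might send: the MCP server/discover request. Only the URL comes from this listing. The request body and the MCP headers follow the 2026-07-28 MCP specification and its Streamable HTTP transport, the API key goes in a bearer-token header, and the RENDER_API_KEY variable, the client name, and the helper function are hypothetical. The sketch builds the request without sending it.

```python
import json
import os
import urllib.request

MCP_URL = "https://mcp.render.com/mcp"
PROTOCOL_VERSION = "2026-07-28"


def build_discover_request(api_key):
    """Hypothetical helper: build (but do not send) an MCP server/discover request."""
    body = {
        "jsonrpc": "2.0",
        "id": 1,
        "method": "server/discover",
        "params": {
            "_meta": {
                # Every request declares its protocol version in _meta.
                "io.modelcontextprotocol/protocolVersion": PROTOCOL_VERSION,
                "io.modelcontextprotocol/clientCapabilities": {},
                # Hypothetical client name and version.
                "io.modelcontextprotocol/clientInfo": {"name": "example-client", "version": "0.1.0"},
            },
        },
    }
    return urllib.request.Request(
        MCP_URL,
        data=json.dumps(body).encode("utf-8"),
        headers={
            # The API key is sent as a bearer token.
            "Authorization": f"Bearer {api_key}",
            "Content-Type": "application/json",
            # Streamable HTTP, where a reply may be JSON or an SSE stream.
            "Accept": "application/json, text/event-stream",
            "MCP-Protocol-Version": PROTOCOL_VERSION,
            "Mcp-Method": "server/discover",
        },
        method="POST",
    )


# RENDER_API_KEY is a hypothetical variable name; the fallback is a dummy value.
request = build_discover_request(os.environ.get("RENDER_API_KEY", "placeholder-key"))
print(request.get_method(), request.full_url)  # POST https://mcp.render.com/mcp
```

Reading the key from the environment and placing it in a header keeps it out of the JSON message body.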

Tools

  • create_cron_job
  • create_key_value
  • create_postgres
  • create_static_site
  • create_web_service
  • get_deploy
  • get_key_value
  • get_metrics
  • get_postgres
  • get_selected_workspace
  • get_service
  • list_deploys
  • list_key_value
  • list_log_label_values
  • list_logs
  • list_postgres_instances
  • list_services
  • list_workspaces
  • query_render_postgres
  • select_workspace
  • trigger_deploy
  • update_cron_job
  • update_environment_variables
  • update_static_site
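
Some of these tools read state and others change it, so a client may want to confirm the latter before calling them. The sketch below wraps a tool name in an MCP tools/call message and gates it on approval. The gate lets get_ and list_ tools through without approval, and treats query_render_postgres as safe because its SQL is described as read-only. The helper functions are hypothetical; a real client would take argument names from the server's tools/list response.

```python
# This client lets tools with these prefixes run without approval.
READ_ONLY_PREFIXES = ("get_", "list_")
# The listing describes Postgres queries as read-only SQL.
READ_ONLY_TOOLS = {"query_render_postgres"}


def needs_approval(name):
    """Hypothetical helper: True for any tool not on the lists above."""
    return not (name.startswith(READ_ONLY_PREFIXES) or name in READ_ONLY_TOOLS)


def build_tool_call(request_id, name, arguments, approved=False):
    """Hypothetical helper: build a JSON-RPC tools/call message."""
    if needs_approval(name) and not approved:
        raise PermissionError(f"{name} requires user approval")
    return {
        "jsonrpc": "2.0",
        "id": request_id,
        "method": "tools/call",
        "params": {
            "_meta": {
                "io.modelcontextprotocol/protocolVersion": "2026-07-28",
                "io.modelcontextprotocol/clientCapabilities": {},
                # Hypothetical client name and version.
                "io.modelcontextprotocol/clientInfo": {"name": "example-client", "version": "0.1.0"},
            },
            "name": name,
            "arguments": arguments,
        },
    }


# A list_ tool passes the gate without approval.
workspaces_call = build_tool_call(1, "list_workspaces", {})

# A state-changing tool needs approved=True.
# Fill in the arguments from the server's tools/list response.
deploy_arguments = {}
deploy_call = build_tool_call(
    2, "trigger_deploy", deploy_arguments, approved=True
)
```

The gate defaults to asking: any name not on its lists, including a tool added later under a new prefix, requires approval.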

Only use plugins from developers you trust. Anthropic does not control which tools developers make available and cannot verify that they will work as intended or that they won’t change.

Other plugins

Supabase

Auto-connect

Manage databases, authentication, and storage

By Supabase

Vercel

Auto-connect

Analyze, debug, and manage projects and deployments

By Vercel

Netlify

Create, deploy, manage, and secure websites on Netlify

By Netlify

Cloudflare

Build websites and applications, and manage your Cloudflare account

By Cloudflare

Datadog

Auto-connect

Debug and resolve issues using Datadog telemetry

By Datadog

Lovable

Auto-connect

Build, iterate, inspect, and deploy Lovable apps

By Lovable
