Replicant MCP

Android MCP server for AI-assisted Android development. Build APKs, launch emulators, manage devices, automate UI, and analyze logs.

Replicant MCP provides 14 tools across 6 categories for automating Android development. Through natural conversation with Claude, you can build and test with Gradle, manage emulators and devices via ADB, automate UI interactions through accessibility services, capture screenshots, and analyze logcat output.
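
Behind the conversation, an MCP client reaches a server's tools through JSON-RPC 2.0 requests such as tools/list and tools/call. Here is a minimal sketch of what those messages might look like for the gradle-build tool, assuming the newline-delimited stdio transport and skipping the initialization handshake. The make_request helper is hypothetical, and the arguments object is left empty; the real argument names come from the input schema the server returns for tools/list.

```python
import json


def make_request(request_id, method, params=None):
    """Hypothetical helper: encode one JSON-RPC 2.0 request as a single line."""
    message = {"jsonrpc": "2.0", "id": request_id, "method": method}
    if params is not None:
        message["params"] = params
    # Assumption: stdio transport, where each message ends with a newline.
    return json.dumps(message) + "\n"


# Ask the server which tools it exposes and what arguments they accept.
list_line = make_request(1, "tools/list")

# Invoke one tool by name. Fill in "arguments" from the tool's input schema.
call_line = make_request(
    2,
    "tools/call",
    {"name": "gradle-build", "arguments": {}},
)

print(list_line, end="")
print(call_line, end="")
```

Each request carries its own id so the client can match every response to the call that produced it.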

Tools

  • adb-device
  • adb-app
  • adb-logcat
  • adb-shell
  • emulator-device
  • gradle-build
  • gradle-test
  • gradle-list
  • gradle-get-details
  • ui-query
  • ui-action
  • ui-capture
  • cache
  • rtfm

Only use plugins from developers you trust. Anthropic does not control which tools developers make available and cannot verify that they will work as intended or that they won’t change.
