Replit

Turn ideas into apps and websites instantly

Replit's MCP server lets users create, update, and manage full-stack web and mobile applications directly from Claude using natural language. Powered by Replit Agent, it turns prompts into live, deployed apps, complete with databases, authentication, and custom domains. Users can iterate on their apps conversationally, ask the Agent questions about a project, and open a live preview URL while the app builds. No coding experience is required. The server supports OAuth 2.0 authentication and the Streamable HTTP transport, and it connects to Replit's cloud development platform.
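
For readers curious how OAuth 2.0 and Streamable HTTP fit together, here is a minimal sketch of a request an MCP client would send: a JSON-RPC tools/call message in the format of the 2026-07-28 MCP specification, POSTed with a bearer token. The endpoint URL, token, client name, tool name, and build_request helper are placeholders for illustration, not values published by Replit. The request is built but not sent.

```python
import json
import urllib.request

# Hypothetical placeholders: not Replit's real endpoint or a real token.
MCP_URL = "https://mcp.example.com/mcp"
ACCESS_TOKEN = "example-access-token"  # placeholder for the result of a completed OAuth 2.0 flow
PROTOCOL_VERSION = "2026-07-28"


def build_request(url, token, message):
    """Hypothetical helper: wrap one JSON-RPC message in an HTTP POST."""
    return urllib.request.Request(
        url,
        data=json.dumps(message).encode("utf-8"),
        headers={
            "Authorization": f"Bearer {token}",
            "Content-Type": "application/json",
            # The server may answer with plain JSON or with an event stream.
            "Accept": "application/json, text/event-stream",
            "MCP-Protocol-Version": PROTOCOL_VERSION,
            "Mcp-Method": message["method"],
            "Mcp-Name": message["params"]["name"],
        },
        method="POST",
    )


tool_call = {
    "jsonrpc": "2.0",
    "id": 1,
    "method": "tools/call",
    "params": {
        "_meta": {
            "io.modelcontextprotocol/protocolVersion": PROTOCOL_VERSION,
            "io.modelcontextprotocol/clientInfo": {"name": "example-client", "version": "0.1.0"},  # placeholder
            "io.modelcontextprotocol/clientCapabilities": {},
        },
        "name": "example_tool",  # placeholder
        "arguments": {},
    },
}

request = build_request(MCP_URL, ACCESS_TOKEN, tool_call)
print(request.get_method(), request.full_url)  # POST https://mcp.example.com/mcp
```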

Tools

  • create_app_from_prompt
  • resolve_app_by_name
  • update_app_using_prompt
  • ask_question
  • import-claude-design-from-url

Only use plugins from developers you trust. Anthropic does not control which tools developers make available and cannot verify that they will work as intended or that they won’t change.

Other plugins

Lovable

Auto-connect

Build, iterate, inspect, and deploy Lovable apps

By Lovable

Figma

Auto-connect

Generate diagrams and better code from Figma context

By Figma

Supabase

Auto-connect

Manage databases, authentication, and storage

By Supabase

Shopify

Build, manage, and analyze your Shopify store

By Shopify

HubSpot

Auto-connect

CRM context for every answer, insight, and action

By HubSpot

Firecrawl

Search and extract web data

By Firecrawl
