Reply.io MCP for Claude

Run your Reply.io outreach from Claude: build sequences, manage contacts, approve Jason AI SDR drafts, and track performance.

Reply MCP connects your Reply.io account to Claude, so you can run outreach without opening the dashboard. Sign in with your Reply account, and Claude works with the same data you already have access to.

What you can do:

- Build sequences from scratch: create them, add email and LinkedIn steps and A/B variants, and set schedules and sending accounts

- Start, pause, and archive sequences, and figure out why one isn't sending

- Add and update contacts and companies, enroll them in sequences, mark them as replied or opted out

- Pull sequence stats and compare performance across sequences

- Read and reply to inbox threads

- Work with Jason AI SDR: approve, reject, or regenerate drafts, and manage playbooks, offers, and knowledge bases

- Manage mailboxes, warm-up, signatures, sending limits, and domain blacklists

- Set up automation triggers, tasks, call settings, and CRM integrations

Claude checks with you before high-impact actions like archiving a sequence or changing its owner, so those changes happen only with your OK.
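One way to picture that check is as a confirmation gate in front of each tool call. This is a minimal sketch, not how Claude or Reply MCP actually implements it. The two tool names come from this listing, and run_tool, call, and confirm are hypothetical.

```python
from typing import Any, Callable

# The two actions the listing gives as examples of high-impact actions.
HIGH_IMPACT_TOOLS = {"reply_archive_sequence", "reply_change_sequence_owner"}


def run_tool(
    name: str,
    arguments: dict[str, Any],
    call: Callable[[str, dict[str, Any]], Any],  # hypothetical: performs the tool call
    confirm: Callable[[str], bool],  # hypothetical: asks the user a yes/no question
) -> dict[str, Any]:
    """Run a tool, asking the user first if it is marked high-impact."""
    if name in HIGH_IMPACT_TOOLS and not confirm(f"Run {name} with {arguments}?"):
        # The user declined, so the tool is never called.
        return {"status": "skipped"}
    return {"status": "done", "result": call(name, arguments)}


# Stand-ins for illustration: the call returns "ok" and the user says no.
outcome = run_tool(
    "reply_archive_sequence",
    {},  # placeholder for the tool's arguments
    call=lambda name, args: "ok",
    confirm=lambda question: False,
)
print(outcome)
```

Because the question is asked before the call is made, declining leaves the sequence untouched.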

Tools

  • reply_add_account_note
  • reply_add_blacklist_domains
  • reply_add_contact_note
  • reply_add_contact_to_sequence
  • reply_add_knowledge_base_source
  • reply_add_sequence_steps
  • reply_approve_message
  • reply_archive_sequence
  • reply_assign_email_account_to_sequence
  • reply_assign_email_account_to_sequence_contacts
  • reply_assign_schedule_to_sequence
  • reply_attach_knowledge_base_to_sequence
  • reply_attach_offer_to_sequence
  • reply_attach_playbook_to_sequence
  • reply_blacklist_contact
  • reply_bulk_approve_messages
  • reply_bulk_tag_email_accounts
  • reply_change_contact_owner
  • reply_change_inbox_category
  • reply_change_sequence_owner
  • reply_change_status_in_sequence
  • reply_compare_sequence_performance
  • reply_complete_task
  • reply_connect_email_account_warmup

Only use plugins from developers you trust. Anthropic does not control which tools developers make available and cannot verify that they will work as intended or that they won’t change.
