Reprise

Build product tours & live sales demos

Inject demo data and capture screens to create interactive product demos. Present your demos live on a call, or share them externally with an AI-powered avatar as the tour guide.

Tools

  • clone_debug_errors
  • clone_debug_routes
  • clone_debug_start
  • clone_debug_stop
  • clone_get
  • clone_list
  • clone_path_get
  • clone_request_analyze
  • clone_request_content
  • clone_request_content_write
  • clone_request_get
  • clone_request_search
  • clone_request_set_active
  • clone_session_end
  • clone_snippet_compare_routes
  • clone_snippet_read
  • clone_snippet_write
  • injection_adapter_read
  • injection_adapter_write
  • injection_capture_analyze
  • injection_capture_build
  • injection_capture_inspect
  • injection_dataset_add_sources
  • injection_dataset_create

Only use plugins from developers you trust. Anthropic does not control which tools developers make available and cannot verify that they will work as intended or that they won’t change.

Other plugins

HubSpot

Auto-connect

CRM context for every answer, insight, and action

By HubSpot

Apollo.io

Auto-connect

Find leads by hiring and funding signals, enrich contacts, and manage outreach sequences

By Apollo.io

Salesforce - Beta

Sell, serve, and operate at scale with Salesforce.

By Salesforce

Pipedrive

Find deals, update records, manage activities, and work with your live CRM data using natural language.

By Pipedrive

Jotform

Create forms, surveys, and quizzes, and analyze submissions

By Jotform

Tally

Create beautiful forms

By Tally Forms
