Research Report Writer

Ask a question and get a short report with the source beside each figure. Claude takes your links or finds sources, reads the text of the most important PDFs and web pages, shows where they disagree and lists what it could not read.
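
As a rough picture of that report shape, here is a minimal sketch, assuming each source has already been reduced to one figure per topic (or to nothing, if it could not be read). It keeps the source beside each figure, flags topics where the figures differ and lists the unread sources. This is not the plugin's code: the names Finding and build_report, their fields, the file names and the sample values are all hypothetical placeholders.

```python
from collections import defaultdict
from dataclasses import dataclass
from typing import Optional


# Hypothetical record, not part of the plugin: one figure from one source.
@dataclass(frozen=True)
class Finding:
    topic: str
    source: str
    figure: Optional[str]  # None means the source could not be read


# Hypothetical helper: groups findings into the three parts of the report.
def build_report(findings):
    figures = defaultdict(list)
    unread = []
    for finding in findings:
        if finding.figure is None:
            # List each unreadable source once, in the order first seen.
            if finding.source not in unread:
                unread.append(finding.source)
        else:
            # Keep the source next to the figure it supplied.
            figures[finding.topic].append((finding.figure, finding.source))

    # Assumption: sources disagree when a topic has more than one distinct figure.
    disagreements = [
        topic
        for topic, pairs in figures.items()
        if len({figure for figure, _ in pairs}) > 1
    ]
    return {
        "figures": dict(figures),
        "disagreements": disagreements,
        "unread": unread,
    }


# Placeholder inputs for illustration only, not real data.
report = build_report([
    Finding("topic one", "source-a.pdf", "10"),
    Finding("topic one", "source-b.html", "12"),
    Finding("topic two", "source-a.pdf", "7"),
    Finding("topic two", "source-c.pdf", None),
])
print(report["disagreements"])  # ['topic one']
print(report["unread"])         # ['source-c.pdf']
```

Comparing figures as exact strings is a simplification: two sources that give the same quantity in different units would be flagged as disagreeing here.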

What’s included

  • Pagespool for MarkItDown: Connects to api.pagespool.com

  • research-report: Answers a research question with figures and quotes taken from the text of the sources. Use whenever someone asks for a report, briefing, literature review, comparison or fact check, or wants real num…

Google Drive

Search, read, and upload files instantly

Microsoft 365

Access SharePoint, OneDrive, Outlook, and Teams directly in Claude

Slack

Auto-connect

Send messages, create canvases, and fetch Slack data

Notion

Auto-connect

Connect your Notion workspace to search, update, and power workflows across tools

Atlassian

Auto-connect

Search, read, and update Jira, Confluence, Bitbucket, Loom, and other Atlassian apps with your existing Atlassian permissions

Vercel

Auto-connect

Analyze, debug, and manage projects and deployments
