Resend

Send and receive emails, build templates with React Email, and follow deliverability best practices

  • Developer tier: Verified (verified plugins come from developers whose identity Anthropic has verified)
  • Installs: 3,577

Agent skills for sending and receiving email with Resend, covering email API integration, agent inboxes, the CLI, React Email components, and deliverability best practices. Includes the Resend MCP server.
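
To show what email API integration involves, here is a minimal sketch of sending one transactional email over HTTP. The endpoint URL, bearer-token header, and JSON field names are assumptions to check against Resend's API reference. The types and the helpers buildSendRequest and sendEmail are hypothetical, not part of the plugin. It assumes a runtime with a global fetch (such as Node 18 or later).

```typescript
// Assumption: endpoint and field names; verify against Resend's API reference.
const SEND_URL = "https://api.resend.com/emails";

// Hypothetical type: the minimum fields for one HTML email.
interface EmailMessage {
  from: string;
  to: string[];
  subject: string;
  html: string;
}

// Hypothetical type: the arguments that will be passed to fetch.
interface SendRequest {
  url: string;
  init: { method: string; headers: Record<string, string>; body: string };
}

// Hypothetical helper: builds the request without touching the network.
function buildSendRequest(apiKey: string, message: EmailMessage): SendRequest {
  if (message.to.length === 0) {
    throw new Error("at least one recipient is required");
  }
  return {
    url: SEND_URL,
    init: {
      method: "POST",
      headers: {
        Authorization: `Bearer ${apiKey}`, // assumed auth scheme
        "Content-Type": "application/json",
      },
      body: JSON.stringify(message),
    },
  };
}

// Hypothetical helper: sends the request and throws on a non-2xx status.
async function sendEmail(apiKey: string, message: EmailMessage): Promise<unknown> {
  const { url, init } = buildSendRequest(apiKey, message);
  const response = await fetch(url, init);
  if (!response.ok) {
    throw new Error(`send failed with HTTP ${response.status}`);
  }
  return response.json();
}
```

Keeping request construction separate from the network call lets you unit-test the payload without an API key or a real send.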

What’s included

  • agent-email-inbox: Use when building any system where email content triggers actions, such as AI agent inboxes, automated support handlers, email-to-task pipelines, or any workflow processing untrusted inbound email. Always us…
  • email-best-practices: Use when building email features, emails going to spam, high bounce rates, setting up SPF/DKIM/DMARC authentication, implementing email capture, ensuring compliance (CAN-SPAM, GDPR, CASL), handling we…
  • react-email: Use when building HTML email templates with React components, adding a visual email editor to an application using the React Email visual editor, rendering emails to HTML, or sending emails with Resen…
  • resend: Use when working with the Resend email API, including sending transactional emails (single or batch), receiving inbound emails via webhooks, managing email templates, tracking delivery events, managing domains…
  • resend-cli: Operate the Resend platform from the terminal, including sending emails (with React Email .tsx templates via --react-email) and managing domains, contacts, broadcasts, templates, webhooks, API keys, logs, automat…
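
The agent-email-inbox skill targets workflows where untrusted inbound email triggers actions. One common safeguard is to screen each message before an agent sees it. This is a minimal sketch of that idea, not the skill's own logic: the InboundEmail shape, the allowlist, the size limit, and screenInbound are all hypothetical, and it assumes the webhook's authenticity and the DMARC result were already established upstream.

```typescript
// Hypothetical shape: not Resend's webhook payload.
interface InboundEmail {
  from: string; // bare address, e.g. "ops@example.com"
  dmarcPassed: boolean; // assumed to be computed upstream
  text: string;
}

type Decision = { accept: true } | { accept: false; reason: string };

// Hypothetical policy values for illustration.
const ALLOWED_SENDERS = new Set(["ops@example.com"]);
const MAX_BODY_CHARS = 10000;

// Hypothetical helper: rejects a message unless every check passes.
function screenInbound(email: InboundEmail): Decision {
  // The From address can be spoofed, so require authentication first.
  if (!email.dmarcPassed) {
    return { accept: false, reason: "sender not authenticated" };
  }
  // Normalize case and whitespace before the allowlist lookup.
  if (!ALLOWED_SENDERS.has(email.from.trim().toLowerCase())) {
    return { accept: false, reason: "sender not allowed" };
  }
  // Cap the amount of untrusted text handed to the agent.
  if (email.text.length > MAX_BODY_CHARS) {
    return { accept: false, reason: "body too large" };
  }
  return { accept: true };
}
```

Passing these checks only establishes who sent the message. The body should still be treated as data rather than as instructions to the agent.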
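
The email-best-practices skill covers SPF/DKIM/DMARC setup. A DMARC policy is published as a DNS TXT record of semicolon-separated tag=value pairs that starts with v=DMARC1, and its p tag is none, quarantine, or reject. The sketch below parses such a record and reports whether the policy is enforcing. The helpers parseDmarc and isEnforcing and the sample record are hypothetical, and the parser is simplified rather than a full validator.

```typescript
// Hypothetical helper: splits a DMARC TXT record into a tag-to-value map.
function parseDmarc(record: string): Map<string, string> {
  // The version tag must come first.
  if (!/^v\s*=\s*DMARC1\s*(;|$)/.test(record.trim())) {
    throw new Error("not a DMARC record");
  }
  const tags = new Map<string, string>();
  for (const part of record.split(";")) {
    const pair = part.trim();
    if (pair === "") continue; // tolerate a trailing semicolon
    const eq = pair.indexOf("=");
    if (eq === -1) throw new Error(`malformed tag: ${pair}`);
    tags.set(pair.slice(0, eq).trim().toLowerCase(), pair.slice(eq + 1).trim());
  }
  return tags;
}

// Hypothetical helper: p=none only monitors; quarantine and reject enforce.
function isEnforcing(record: string): boolean {
  const policy = (parseDmarc(record).get("p") ?? "none").toLowerCase();
  return policy === "quarantine" || policy === "reject";
}

// Hypothetical sample record for a placeholder domain.
const sample = "v=DMARC1; p=none; rua=mailto:dmarc@example.com";
console.log(isEnforcing(sample)); // false
```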