Resend

Email for developers. The best way to reach humans instead of spam folders. Deliver transactional and marketing emails at scale.

Resend's MCP server connector gives your AI agent native access to the full Resend platform through a single integration, so you can manage every part of your email infrastructure in natural language.

Emails: Send, batch-send, list, get, update, and cancel emails. Supports HTML, plain text, attachments (local file, URL, or base64), CC/BCC, reply-to, scheduling, tags, and topic-based sending.

Received Emails: List and read inbound emails. List and download received email attachments.

Templates: Create, list, get, update, publish, duplicate, and remove email templates. Supports composing template content and using {{{VARIABLE}}} placeholders.

Contacts: Create, list, get, update, and remove contacts. Manage segment memberships, topic subscriptions, and CSV contact imports. Supports custom contact properties.

Broadcasts: Create, send, list, get, update, and remove broadcast campaigns. Supports scheduling, personalization placeholders, and preview text.

Automations: Create, list, get, update, and remove automations. Review an automation's runs.

Events: Send events to trigger automations for a contact. Create, update, and remove event definitions.

Domains: Create, list, get, update, remove, and verify sender domains. Configure tracking, TLS, and sending/receiving capabilities. Create and verify domain claims.

Segments: Create, list, get, and remove audience segments.

Topics: Create, list, get, update, and remove subscription topics.

Contact Properties: Create, list, get, update, and remove custom contact attributes.

API Keys: Create, list, and remove API keys.

Webhooks: Create, list, get, update, and remove webhooks for event notifications.

Logs: List and inspect API request logs, including full request and response bodies.

Editor: Connect to (and disconnect from) the visual editor in the Resend dashboard, and read a draft's content while collaborating on broadcasts and templates.
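
The {{{VARIABLE}}} placeholders listed under Templates mark the spots where a value is filled in later. Here is a minimal sketch of previewing that substitution locally. It is not Resend's renderer: the helper functions, the names FIRST_NAME and ORDER_ID, and the choice to fail on a missing value are all hypothetical.

```python
import re

# Matches the text between triple braces.
PLACEHOLDER = re.compile(r"\{\{\{([^{}]+)\}\}\}")


def find_placeholders(template: str) -> list[str]:
    """Hypothetical helper: return the distinct placeholder names, sorted."""
    return sorted(set(PLACEHOLDER.findall(template)))


def preview_template(template: str, values: dict[str, str]) -> str:
    """Hypothetical helper: replace each placeholder with its value."""
    missing = [name for name in find_placeholders(template) if name not in values]
    if missing:
        # This helper fails loudly on a missing value.
        raise ValueError(f"missing values for: {', '.join(missing)}")
    # A function replacement inserts each value literally, backslashes included.
    return PLACEHOLDER.sub(lambda match: values[match.group(1)], template)


# FIRST_NAME and ORDER_ID are hypothetical variable names.
template = "Hi {{{FIRST_NAME}}}, your order {{{ORDER_ID}}} has shipped."
preview = preview_template(template, {"FIRST_NAME": "Ada", "ORDER_ID": "A-17"})
print(preview)  # Hi Ada, your order A-17 has shipped.
```

Checking for missing names before substituting helps catch a mistyped variable before a template is published.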

Tools

  • add-contact-to-segment
  • cancel-email
  • compose-broadcast
  • compose-template
  • connect-to-editor
  • create-api-key
  • create-automation
  • create-broadcast
  • create-contact
  • create-contact-import
  • create-contact-property
  • create-domain
  • create-domain-claim
  • create-segment
  • create-template
  • create-topic
  • create-webhook
  • disconnect-from-editor
  • duplicate-template
  • get-automation
  • get-automation-runs
  • get-broadcast
  • get-contact
  • get-contact-import
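
An MCP client invokes a tool by name with a JSON-RPC 2.0 tools/call request. Here is a minimal sketch of building such a request for cancel-email, without sending it. The helper build_tool_call is hypothetical, and the argument name and value are placeholders; the real argument names come from the input schema the server returns for tools/list.

```python
import json


def build_tool_call(request_id: int, tool: str, arguments: dict) -> str:
    """Hypothetical helper: serialize an MCP tools/call request as JSON."""
    request = {
        "jsonrpc": "2.0",
        "id": request_id,  # lets the client match the response to this request
        "method": "tools/call",
        "params": {"name": tool, "arguments": arguments},
    }
    return json.dumps(request)


# Replace the placeholders with the arguments from the tool's input schema.
message = build_tool_call(1, "cancel-email", {"<argument_name>": "<value>"})
print(message)
```

In practice the agent's MCP client assembles this message from your natural-language request, so you would not normally write it by hand.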

Only use plugins from developers you trust. Anthropic does not control which tools developers make available and cannot verify that they will work as intended or that they won’t change.

Other plugins

Supabase

Auto-connect

Manage databases, authentication, and storage

By Supabase

Vercel

Auto-connect

Analyze, debug, and manage projects and deployments

By Vercel

Small Business

Pre-built workflows to help you run and grow your small business. Supports most of the tools you already use. You approve every step that touches money or customers. Install it, then ask Claude to help you get onboarded.

Skills · anthropics/knowledge-work-plugins

Datadog

Auto-connect

Debug and resolve issues using Datadog telemetry

By Datadog

Sentry

Search, query, and debug errors intelligently

By Sentry.io

Gmail

Draft replies, summarize threads, and search your inbox

By Google
