Resolume Arena MCP Server

Control Resolume Arena using natural language

The official Resolume MCP server lets AI assistants control Arena in real time. Use it to build and manage your compositions through natural language: load sources, apply or remove effects, and add or remove layers, columns, and groups. Requires Resolume Arena 7.26 or later.

Other plugins

Google Drive

Search, read, and upload files instantly

Gmail

Draft replies, summarize threads, and search your inbox

Google Calendar

Manage your schedule and coordinate meetings effortlessly

Microsoft 365

Access SharePoint, OneDrive, Outlook, and Teams directly in Claude

Canva (Auto-connect)

Search, create, autofill, and export Canva designs

Slack (Auto-connect)

Send messages, create canvases, and fetch Slack data
