Resolume Wire MCP Server

Control Resolume Wire using natural language

The official Resolume MCP server lets AI assistants control Wire in real time. Use it to build and manage your node-based patches through natural language. Requires Resolume Wire 7.26 or later.

Other plugins

Google Drive

Search, read, and upload files instantly

By Google

Gmail

Draft replies, summarize threads, and search your inbox

By Google

Google Calendar

Manage your schedule and coordinate meetings effortlessly

By Google

Microsoft 365

Access SharePoint, OneDrive, Outlook, and Teams directly in Claude

By Anthropic

Canva

Auto-connect

Search, create, autofill, and export Canva designs

By Canva

Slack

Auto-connect

Send messages, create canvases, and fetch Slack data

By Slack
