Restream

Create and manage live streams on 30+ destinations

Schedule, broadcast, and manage live streams directly from Claude across 30+ platforms, including YouTube, X, LinkedIn, and Twitch. Turn event recordings, stored videos, or public video URLs into shareable clips, then browse and download the generated clips. Read viewer chat messages and download the full chat history from past broadcasts. Make Restream a native part of your AI workflow: an AI-powered streaming agent that gets you live everywhere with fewer clicks.

Tools

  • check_channel_api_access
  • check_event_channels_activation
  • create_event
  • create_user_clip_download
  • create_user_clips_project
  • edit_event
  • edit_event_destination
  • enable_event_external_scheduled_broadcasts
  • get_current_user
  • get_event
  • get_event_analytics_messages
  • get_event_analytics_viewers
  • get_event_chat_history_download_url
  • get_event_transcript
  • get_recording_download_url
  • get_user_clips_project_details
  • list_channels
  • list_event_chat_messages
  • list_event_destinations
  • list_event_transcriptions
  • list_user_clips_projects
  • list_user_events
  • list_user_recordings
  • list_user_storage_files

Only use plugins from developers you trust. Anthropic does not control which tools developers make available and cannot verify that they will work as intended or that they won’t change.
