Resy

Find and book restaurants instantly

Resy makes it easy to discover restaurants and book reservations across the United States. Just share what you're looking for, then browse top restaurants, check real-time availability, and secure a table in seconds. Whether it's a last-minute dinner or a special night out, Resy helps you get a seat at the places you love.

Google Calendar

Manage your schedule and coordinate meetings effortlessly

By Google

Microsoft 365

Access SharePoint, OneDrive, Outlook, and Teams directly in Claude

By Anthropic

Wispr Flow

Auto-connect

Your meetings, notes, and tasks from Wispr Flow, now available as native context for Claude

By Wispr Flow

Calendly

Manage scheduling and access meeting recaps

By Calendly

Superhuman Mail

Auto-connect

The best email & calendar assistant for Gmail & Outlook

By Superhuman Mail

Instacart

Groceries and more, delivered in as little as 30 minutes

By Instacart
