Retool

Build production apps and manage Retool with AI agents

Connect Claude to your Retool workspace to manage users, configure resources, and run admin operations directly from Claude Chat or Claude Code.

Tools

  • retool_list_resources
  • retool_get_resource
  • retool_get_resource_typescript_definitions
  • retool_execute_resource_typescript
  • retool_generate_react_app
  • retool_list_workflows
  • retool_get_organization
  • retool_get_workflow
  • retool_list_folders
  • retool_get_environment
  • retool_list_environments
  • retool_delete_workflow
  • retool_get_folder
  • retool_create_user_invite
  • retool_list_user_invites
  • retool_get_app
  • retool_delete_user_invite
  • retool_list_apps
  • retool_get_user
  • retool_delete_user_invite_attribute
  • retool_get_user_invite
  • retool_list_users
  • retool_set_user_invite_attribute

Only use plugins from developers you trust. Anthropic does not control which tools developers make available and cannot verify that they will work as intended or that they won’t change.

Supabase

Auto-connect

Manage databases, authentication, and storage

By Supabase

Cloudflare

Build websites and applications, and manage your Cloudflare account

By Cloudflare

Atlassian

Auto-connect

Search, read, and update Jira, Confluence, Bitbucket, Loom, and other Atlassian apps using your existing Atlassian permissions

By Atlassian

Figma

Auto-connect

Generate diagrams and better code from Figma context

By Figma

Vercel

Auto-connect

Analyze, debug, and manage projects and deployments

By Vercel

Linear

Auto-connect

Manage issues, projects, and team workflows in Linear

By Linear (Linear Orbit, Inc.)
