Revax

MCP server for Revax's tax research platform, with cited answers across 30+ jurisdictions.

Revax is an AI tax research assistant for accountants and professional tax advisers. Ask any tax, accounting-compliance, or HMRC-related question (VAT, income tax, corporation tax, CGT, IHT, payroll and NIC, stamp duty, R&D relief, self-assessment, or tax procedure) and get a fully researched answer grounded in authoritative sources and your firm's own knowledge base. Each answer cites the underlying legislation, case law, and guidance.

Core coverage is UK tax, with support for additional jurisdictions including Ireland, the US, Australia, Canada, and New Zealand. Alongside full research, Revax offers fast document search across the connected knowledge base, retrieval of cited passages so you can verify every claim, and access to your own past research conversations.

Tools

  • get_conversation
  • get_excerpt
  • get_research_progress
  • list_my_projects
  • research
  • search_documents
  • search_my_conversations

Only use plugins from developers you trust. Anthropic does not control which tools developers make available and cannot verify that they will work as intended or that they won’t change.

DocSend

Manage data rooms, track engagement, and move deals forward with Dropbox DocSend in Claude

By Dropbox DocSend

Airwallex

Manage global finances

By Airwallex

Zoho Sign

Zoho Sign MCP Server lets AI assistants manage document signing workflows using natural language.

By Zoho Corporation

Papermark

Manage your data rooms and tracked documents from Claude

By Papermark

Intralinks DealCentre AI

AI-powered access to DealCentre AI data rooms for M&A due diligence

By SS&C Intralinks

PaperOffice

Built for companies. Ready for AI agents. The headless DMS for Claude: search, read, extract, approve, send for signing and archive documents in your own account, with your permissions.

By PaperOffice
