Revealed

Always-on sales intelligence for healthcare

Revealed is an always-on account intelligence layer for commercial teams selling into healthcare and life sciences. Connect it to Claude to pull your buying-group map, the latest change signals on your target accounts and the people in them, and ranked next-best-action recommendations, all without leaving your workspace. Sales, Marketing, and RevOps teams use it to run daily triage, prepare for meetings, prioritize accounts, and ground outreach in a real, recent signal.

The connector is read-only: it surfaces account and signal data from Revealed in Claude, never writes back to Revealed, and never touches your CRM, email, or calendar. Access is scoped to your own Revealed workspace and account book. Requires a Revealed account.

Tools

  • get_account
  • get_account_brief
  • get_company_signal
  • get_company_signals_by_tag
  • get_person
  • list_accounts
  • list_people
  • list_personas
  • list_tracked_signals
  • mcp_status
  • plan_usage
  • recent_changes
  • recommended_actions
  • top_actions
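
To show how a client might address these tools, here is a minimal sketch, assuming the connector speaks the Model Context Protocol (MCP), as the mcp_status tool name suggests. It only builds the JSON-RPC 2.0 messages for MCP's tools/list and tools/call methods and sends nothing. The helper names (REVEALED_TOOLS, list_tools_request, call_tool_request) are hypothetical, and this listing does not give argument schemas.

```python
import itertools
import json

# Tool names copied from the listing; the constant name is hypothetical.
REVEALED_TOOLS = frozenset({
    "get_account", "get_account_brief", "get_company_signal",
    "get_company_signals_by_tag", "get_person", "list_accounts",
    "list_people", "list_personas", "list_tracked_signals", "mcp_status",
    "plan_usage", "recent_changes", "recommended_actions", "top_actions",
})

# JSON-RPC request ids let a client match each response to its request.
_ids = itertools.count(1)


def list_tools_request():
    """Hypothetical helper: build a request asking for tools and their schemas."""
    return {"jsonrpc": "2.0", "id": next(_ids), "method": "tools/list"}


def call_tool_request(name, arguments=None):
    """Hypothetical helper: build a tools/call request for a listed tool."""
    if name not in REVEALED_TOOLS:
        raise ValueError(f"not a listed Revealed tool: {name}")
    return {
        "jsonrpc": "2.0",
        "id": next(_ids),
        "method": "tools/call",
        "params": {"name": name, "arguments": arguments or {}},
    }


print(json.dumps(list_tools_request()))
```

Asking for tools/list first avoids guessing at parameters: in MCP, each tool in that response carries an inputSchema describing the arguments it accepts.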

Only use plugins from developers you trust. Anthropic does not control which tools developers make available and cannot verify that they will work as intended or that they won’t change.

HubSpot

Auto-connect

CRM context for every answer, insight, and action

By HubSpot

Apollo.io

Auto-connect

Find leads by hiring and funding signals, enrich contacts, and manage outreach sequences

By Apollo.io

Shopify

Build, manage, and analyze your Shopify store

By Shopify

monday.com

Auto-connect

monday.com project management & CRM for projects, tasks, portfolios, boards, workflows, milestones, dependencies, forms, dashboards, cross-project portfolio status, and critical paths.

By monday.com

[Retiring] Intuit QuickBooks

Retiring January 2027. Send QuickBooks invoices, estimates, and payment links; get reports, bills, customers, leads, payroll, benchmarks, and loans. Move to Intuit QuickBooks to keep working in Claude.

By Intuit QuickBooks

Salesforce - Beta

Sell, serve, and operate at scale with Salesforce.

By Salesforce
