RevenueCat

Set up RevenueCat, integrate it, and access data.

  • Installs: 3,381

Manage your RevenueCat in-app purchase backend directly from Claude Code. This plugin connects to the RevenueCat MCP server via OAuth, giving you full control over projects, apps, products, entitlements, offerings, and webhooks without leaving your development workflow. It supports iOS, Android, and Web platforms.

The plugin includes four slash commands:

  • /rc:status gives a quick overview of your project configuration, with counts and health indicators for apps, products, entitlements, and offerings.
  • /rc:create-app walks you through setting up an iOS or Android app with store credentials and SDK code snippets.
  • /rc:create-product guides you through creating subscriptions, consumables, or one-time purchases.
  • /rc:apikey retrieves your public SDK keys with ready-to-use Swift, Kotlin, or JavaScript code.

Three specialized agents handle more involved tasks:

  • The Project Bootstrap agent automates full project setup from scratch. Tell it your platforms and monetization model, and it creates apps, products, entitlements, and offerings in the correct dependency order.
  • The Troubleshooting agent systematically diagnoses subscription and purchase issues by checking product configuration, entitlement wiring, webhook setup, and platform-specific gotchas such as iOS 18.x StoreKit bugs.
  • The Paywall Builder agent creates styled paywalls that match your app's design system.

How to use: run a slash command, or describe what you need in plain language.

  • /rc:status shows your project overview.
  • /rc:create-app ios com.myapp.bundle sets up an iOS app.
  • /rc:create-product subscription monthly creates a monthly subscription.
  • "help me set up RevenueCat from scratch" launches the Project Bootstrap agent.
  • "my users can't restore purchases on Android" engages the Troubleshooting agent.
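
For a report like the Android restore problem, one plausible entitlement-wiring check is to look for products on that platform that no entitlement includes, since a purchase of such a product would unlock nothing. This is a minimal sketch; the Product type, the unwired_products helper, and every identifier are hypothetical, and it covers only one of the checks the Troubleshooting agent may run.

```python
from dataclasses import dataclass


@dataclass(frozen=True)
class Product:
    """Hypothetical product record, reduced to the fields this check needs."""
    id: str
    platform: str


def unwired_products(products: list, entitlements: dict, platform: str) -> list:
    """Return ids of products on `platform` that no entitlement includes."""
    # Collect every product id attached to at least one entitlement.
    attached = set().union(*entitlements.values())
    return [p.id for p in products if p.platform == platform and p.id not in attached]


# Made-up configuration: the Android product was never attached to "pro".
products = [Product("monthly_ios", "ios"), Product("monthly_android", "android")]
entitlements = {"pro": {"monthly_ios"}}

print(unwired_products(products, entitlements, "android"))  # ['monthly_android']
```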

Other plugins

Frontend Design

Frontend design skill for UI/UX implementation

Superpowers

Core skills library for Claude Code: TDD, debugging, collaboration patterns, and proven techniques

Code Review

Automated code review for pull requests using multiple specialized agents with confidence-based scoring

Context7

Upstash Context7 MCP server for up-to-date documentation lookup. Connects to Context7's hosted remote MCP server (https://mcp.context7.com/mcp) to pull version-specific documentation and code examples directly from source repositories into your LLM context. No local Node.js or npx is required. Authenticate with Context7 when prompted.

Code Simplifier

Agent that simplifies and refines code for clarity, consistency, and maintainability while preserving functionality

Playwright

Browser automation and end-to-end testing MCP server by Microsoft. Enables Claude to interact with web pages, take screenshots, fill forms, click elements, and perform automated browser testing workflows.