Review Replies for Etsy

Write replies to Etsy reviews in your own voice. Claude reads your recent reviews, drafts a polite answer for each one, helps you respond to bad reviews, and shows what buyers praise or complain about most.

What’s included

  • Makebox: Connects to mcp.makebox.ai

  • buyer-follow-ups: Show which Etsy buyers are due a message, such as a thank-you, shipping note or review request, with the text ready to send. Use when a seller wants to follow up on orders, thank buyers, ask for revie…
  • handle-bad-review: Answer a negative or unfair Etsy review calmly, with a public reply and a private message to the buyer. Use when a seller got a 1-, 2- or 3-star review, is upset about a review, or asks how to respond t…
  • reply-to-reviews: Draft public replies to Etsy reviews in the seller's voice and the buyer's language. Use when a seller wants to answer reviews or thank buyers for them, or asks for a reply to a pasted review.
  • review-patterns: Summarize Etsy reviews, covering what buyers praise, what they complain about, and what to fix in the listing or packing. Use when a seller asks what customers say, wants review insights, common complaints, or…
  • use-reviews-in-listing: Use what buyers say in Etsy reviews to improve a listing by answering common questions, fixing unclear facts and using buyers' own words. Use when a seller wants to turn reviews into better descriptions, FAQs o…

HubSpot

Auto-connect

CRM context for every answer, insight, and action

Shopify

Build, manage, and analyze your Shopify store

monday.com

Auto-connect

monday.com project management & CRM for projects, tasks, portfolios, boards, workflows, milestones, dependencies, forms, dashboards, cross-project portfolio status, and critical paths.

Small Business

Pre-built workflows to help you run and grow your small business. Supports most of the tools you already use. You approve every step that touches money or customers. Install it, then ask Claude to help you get onboarded.

Atlassian

Auto-connect

Search, read and update Jira, Confluence, Bitbucket, Loom and other Atlassian apps with your existing Atlassian permissions.

Linear

Auto-connect

Manage issues, projects & team workflows in Linear
