Revnu

Your AI growth agent for GTM: marketing, sales, SEO, AI search, content, ads and launches

The Revnu connector lets Claude hand go-to-market (GTM) work to Revnu, an AI growth agent that acts like a growth hire or a marketing team for your business. Ask in plain words, like "get us more customers" or "why aren't signups growing?", and Revnu picks up the job, drawing on its own memory of your company, your ideal customer profile (ICP) and what has worked before.

Claude can delegate GTM, marketing and sales work:

  • Growth and marketing strategy
  • Positioning, messaging and pricing
  • Market and competitor research
  • Research on potential customers
  • SEO and content marketing
  • Answer engine optimization (AEO) and generative engine optimization (GEO), so you get cited in ChatGPT, Claude and Google AI answers
  • Blog and social media posts
  • Google and Meta ad campaigns
  • Product launches
  • Follow-ups, retention and upsell with your existing customers

Revnu does the work and reports back in the conversation.

Claude can also read and manage your account: it can browse leads, pipeline and results, see what's waiting for your review, and list, pause or delete existing workflows.

Anything that would be published, posted, launched or sent goes to your review queue first, and you approve each item yourself in the Revnu app inside Claude.
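
This approval step can be pictured as a gate between drafting and sending. The following is a minimal sketch of that pattern, not Revnu's implementation or API: `ReviewQueue`, its methods, the `send` callback and the sample drafts are all hypothetical names introduced for illustration.

```python
import itertools
from collections.abc import Callable


class ReviewQueue:
    """Hypothetical approval gate (not Revnu's API): drafts wait until a person acts."""

    def __init__(self, send: Callable[[str], None]) -> None:
        self._send = send  # Assumed callback that publishes, posts, launches or sends.
        self._pending: dict[int, str] = {}
        self._ids = itertools.count(1)

    def submit(self, draft: str) -> int:
        """Agent side: queue a draft and return its id. Nothing is sent here."""
        item_id = next(self._ids)
        self._pending[item_id] = draft
        return item_id

    def pending(self) -> dict[int, str]:
        """Return a copy of the items still waiting for review."""
        return dict(self._pending)

    def approve(self, item_id: int) -> None:
        """Reviewer side: send one item. Raises KeyError if it is not pending."""
        self._send(self._pending[item_id])
        del self._pending[item_id]  # Removed only after a successful send.

    def dismiss(self, item_id: int) -> None:
        """Reviewer side: drop one item without sending it."""
        del self._pending[item_id]


outbox: list[str] = []  # Stand-in for a real publishing channel.
queue = ReviewQueue(send=outbox.append)

post_id = queue.submit("Launch announcement post")  # Hypothetical draft.
email_id = queue.submit("Follow-up email")  # Hypothetical draft.

queue.approve(post_id)
queue.dismiss(email_id)
print(outbox)  # ['Launch announcement post']
```

In this sketch, `approve` is the only method that calls `send`, and it takes one item at a time, so queuing a draft can never publish it.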

Tools

  • agent_message_status
  • agent_status
  • agent_thread
  • ask_revnu
  • blocklist_add
  • blocklist_list
  • blocklist_remove
  • customer_sync
  • lead_get
  • lead_note_add
  • lead_update
  • leads_list
  • results_get
  • review_answer
  • review_dismiss
  • review_get
  • review_list
  • review_request_changes
  • review_search
  • review_send
  • review_snooze
  • whoami
  • workflow_delete
  • workflow_pause

Only use plugins from developers you trust. Anthropic does not control which tools developers make available and cannot verify that they will work as intended or that they won’t change.
