Revolut X

Check balances, view orders, analyze markets, and backtest trading strategies on Revolut X, all through natural language in Claude.

  • Developer tier: Verified (verified plugins come from developers whose identity Anthropic has verified)
  • Made by Revolut LTD.

Tools

  • get_instructions
  • get_trading_setup
  • generate_keypair
  • configure_api_key
  • get_cli_install_command
  • check_auth_status
  • get_balances
  • get_currencies
  • get_currency_pairs
  • get_order_book
  • get_tickers
  • get_candles
  • get_public_trades
  • get_active_orders
  • get_historical_orders
  • get_order_fills
  • grid_backtest
  • grid_optimize
  • get_order_by_id
  • list_kb_articles
  • search_kb

Only use plugins from developers you trust. Anthropic does not control which tools developers make available and cannot verify that they will work as intended or that they won’t change.

Other plugins

Google Drive

Search, read, and upload files instantly

By Google

Gmail

Draft replies, summarize threads, and search your inbox

By Google

Google Calendar

Manage your schedule and coordinate meetings effortlessly

By Google

Microsoft 365

Access SharePoint, OneDrive, Outlook, and Teams directly in Claude

By Anthropic

Canva

Auto-connect

Search, create, autofill, and export Canva designs

By Canva

Slack

Auto-connect

Send messages, create canvases, and fetch Slack data

By Slack
