Revolut X

Manage your crypto portfolio

Revolut X lets Claude look up the signed-in user's exchange balances, active and historical orders, transactions, sub-accounts, and trading volume; inspect a single order and its fills; and read live market data, including the currency and pair catalog, tickers, candles, order-book depth, and public trades. It does not place, replace, or cancel orders.

Tools

  • revx_get_balances
  • revx_get_active_orders
  • revx_get_historical_orders
  • revx_get_order
  • revx_get_order_fills
  • revx_get_transactions
  • revx_get_transaction
  • revx_get_currencies
  • revx_get_pairs
  • revx_get_tickers
  • revx_get_candles
  • revx_get_order_book
  • revx_get_all_trades
  • revx_get_sub_accounts
  • revx_get_trading_volume
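
Every tool in the list above is a lookup, so a client can enforce the no-trading boundary with an allowlist. The following is a minimal sketch. The tool names come from the list; the check_tool helper and the example_write_tool name are the example's own.

```python
# Tool names copied from the Revolut X listing.
READ_ONLY_TOOLS = frozenset({
    "revx_get_balances",
    "revx_get_active_orders",
    "revx_get_historical_orders",
    "revx_get_order",
    "revx_get_order_fills",
    "revx_get_transactions",
    "revx_get_transaction",
    "revx_get_currencies",
    "revx_get_pairs",
    "revx_get_tickers",
    "revx_get_candles",
    "revx_get_order_book",
    "revx_get_all_trades",
    "revx_get_sub_accounts",
    "revx_get_trading_volume",
})


def check_tool(name):
    """Example helper: return the name of an allowlisted tool, or raise."""
    if name not in READ_ONLY_TOOLS:
        raise ValueError(f"tool not on the read-only allowlist: {name}")
    return name


# The tools for inspecting one order, then its fills, pass the check.
print(check_tool("revx_get_order"))
print(check_tool("revx_get_order_fills"))

# A tool that is not on the list is rejected.
try:
    check_tool("example_write_tool")
except ValueError as err:
    print(err)
```

An explicit allowlist is stricter than matching on the revx_get_ prefix: a tool added later stays blocked until someone reviews it.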

Only use plugins from developers you trust. Anthropic does not control which tools developers make available and cannot verify that they will work as intended or that they won’t change.

Intuit QuickBooks

Categorize bank transactions, reconcile accounts, send invoices, and run reports with QuickBooks in Claude.

Intuit Accountant Suite

Beta

Categorize, reconcile, close, and report on QuickBooks client books. Built for accounting and bookkeeping firms.

Pennylane

Ask Claude about your Pennylane data: invoices, bank transactions, ledger, financial statements, and VAT. Access is read-only.

AnythingMCP

Connect Claude to SAP, weclapp, DATEV, Odoo, Etsy, Shopware, Billbee, Sendcloud, Deutsche Bahn, Telegram, Bundesbank, and 180+ business APIs, or turn any REST, SOAP, GraphQL, or SQL API into MCP tools.

Gemini

Connect AI assistants to live crypto markets, prediction markets, and your trading accounts, all through our secure, read-only plugin.

etoro

etoro. Where Our Collective Intelligence Meets Your Claude
