Revvity Signals AI

Natural-language access to the Signals electronic notebook

Connect Claude.AI assistants to the Revvity Signals scientific intelligence platform. The Signals AI MCP Server combines foundation-model reasoning with trusted scientific intelligence from Signals, ChemDraw, BioDesign and related systems, so you can work with experiments, compounds, sequences, materials and results in natural language. Go beyond search to generate insights, summaries, reports, comparisons and recommendations grounded in scientific data, provenance and workflow context, turning information into understanding, decisions and action.

Tools

  • Revvity Signals AI Connector

Only use plugins from developers you trust. Anthropic does not control which tools developers make available and cannot verify that they will work as intended or that they won’t change.

PubMed

Search biomedical literature from PubMed

athletedata

Connect Garmin, WHOOP, Oura, Apple Health and 40+ apps so Claude can analyse your training, sleep and heart rate variability (HRV), and send workouts straight to your watch.

OpenAlex

Search 250M+ research papers, citations and authors

Hevy

Hevy is a mobile app for tracking gym workouts. Analyse your workouts, build programs and save them to Hevy.

Arca FDA, Trials & PubMed

Free biomedical research and regulatory intelligence: FDA guidance, warning letters, drug labels, device approvals & scientific literature, with original-source citations. No account needed.

IHME GBD

Explore IHME Global Burden of Disease data: causes of death, disease burden, and risk factors worldwide.
