Revyl

Browse Revyl Atlas, your team's shared record of how your app behaves, and run live iOS and Android cloud devices from Claude.

Revyl Atlas is your team's shared record of how your software actually behaves, built from what agents and people run on real devices. Connect Revyl to list your organization's apps and their latest builds, and to open the Atlas map of an app's screens and flows. You can also check which device sessions are running, start and stop live iOS and Android cloud devices, and capture screenshots of a running device to verify a change.

Sign in with your Revyl account and choose the organization to connect; no API key or local install is needed. Starting a device uses your organization's device time, so Claude starts one only when you ask. You still build apps and run tests with the Revyl CLI, not through this plugin.

Tools

  • list_apps
  • list_device_sessions
  • open_revyl_workspace
  • screenshot
  • start_device_session
  • stop_device_session

Only use plugins from developers you trust. Anthropic does not control which tools developers make available and cannot verify that they will work as intended or that they won’t change.
