Rhizome AI

Answer any FDA, EMA, or other health authority (HA) question with exhaustive research and exact, page-level citations

Rhizome is an AI Regulatory Coworker that researches each question comprehensively and answers with facts it can tie directly to more than 130 indexed health authority databases.

Customers use it to:

- Build regulatory strategies

- Understand clinical expectations

- Monitor competitive intelligence

- Write and review HA-facing documents

Our datasets cover:

- FDA: drug, biologic and device approvals (Drugs@FDA, Purple Book, Orange Book, 510(k)/De Novo, PMA), DailyMed labels, guidance (incl. product-specific), advisory committees, CRLs, warning and untitled letters, 483s and inspections, recalls, orphan designations, clinical trials, CFR and Federal Register

- EMA and EU: EPARs, guidelines, committee documents, orphan and PIP decisions, CTIS and EU CTR trials, EudraLex, MDCG guidance, EUDAMED

- UK MHRA, Health Canada, Swissmedic, TGA and BfArM/PEI (Germany): approvals, assessment reports, guidance, regulations, clinical trials

- International standards: ICH, IMDRF, PIC/S, ISO and GHWP

- US market access: CMS coverage decisions, HCPCS codes and Part B drug pricing

- Competitive context: SEC filings, patents and PTAB decisions, PubMed, and RAPS/DIA news

Enterprise accounts can also search 50+ additional databases, all translated into English:

- Japan PMDA: reviews, guidance, the Japanese Pharmacopoeia, jRCT/UMIN trials

- China NMPA/CDE: product reviews, CDE acceptances, guidance, regulations, announcements, consultations, clinical trials (incl. ChiCTR), human genetic resources rules

- South Korea MFDS: reviews, drug/biologic/device regulations, guidance, notifications, clinical trials

- Brazil ANVISA: guidance, legislation, clinical research guidance and CONEP resolutions

- Taiwan TFDA/CDE: guidance, announcements, drug safety communications, regulatory notices and drug/device laws

- More: Argentina ANMAT, India CDSCO, South Africa SAHPRA, Saudi SFDA, Türkiye TİTCK, Israel MoH and UAE EDE

- FDA adverse events: FAERS and MAUDE

- Health Canada: clinical study reports (PRCI)

Tools

- rhizome_conversation_message
- rhizome_conversation_wait
- rhizome_conversation_read
- rhizome_conversation_list
- get_rhizome_conversation
- rhizome_document_read
- rhizome_search
- rhizome_dataset_list
- rhizome_conversation_display
- rhizome_conversation_stop

Only use plugins from developers you trust. Anthropic does not control which tools developers make available and cannot verify that they will work as intended or that they won’t change.
