RIA Sign

Electronic document signing via WhatsApp

RIA Sign lets you send documents for electronic signature and track them from Claude. Signers receive the request on WhatsApp and sign inside a native WhatsApp Flow or on a mobile web page, with no app install or account required.

What you can do:

- Send a PDF for signature to one or more signers, with a set signing order and optional identity checks (selfie and ID photo)

- Draft a contract from a plain-language description, or send contract text you already have

- Save reusable contract templates with placeholders that each signer fills in when signing

- Track envelope status, send reminders, cancel envelopes, and download the signed PDF

- List your contacts and templates, and check your usage
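
Signing order and signer-filled placeholders can be pictured with a small local model. This is a minimal sketch, not RIA Sign's data model: the `Signer` class and its fields are the sketch's own, and the `$name` placeholder syntax comes from Python's `string.Template`.

```python
from dataclasses import dataclass, field
from string import Template


@dataclass
class Signer:
    """Hypothetical signer record for this sketch."""
    name: str
    order: int  # lower numbers sign first
    answers: dict = field(default_factory=dict)  # placeholder values from this signer
    signed: bool = False


def next_signer(signers):
    """Return the pending signer whose turn it is, or None if all have signed."""
    pending = [s for s in signers if not s.signed]
    if not pending:
        return None
    return min(pending, key=lambda s: s.order)


def render(template, signers):
    """Fill in placeholders using only answers from signers who have signed."""
    values = {}
    for s in signers:
        if s.signed:
            values.update(s.answers)
    # safe_substitute leaves unanswered placeholders in place instead of raising.
    return Template(template).safe_substitute(values)


# Hypothetical template and signers.
contract = "Landlord: $landlord. Tenant: $tenant."
signers = [
    Signer("Ana", order=1, answers={"landlord": "Ana"}, signed=True),
    Signer("Bruno", order=2, answers={"tenant": "Bruno"}),
]
print(next_signer(signers).name)  # Bruno
print(render(contract, signers))  # Landlord: Ana. Tenant: $tenant.
```

Leaving unanswered placeholders visible makes it easy to see which fields are still waiting on a signer.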

Signatures follow Brazilian law (Lei 14.063/2020 and MP 2.200-2/2001) at the simple or advanced level. Each completed document gets a certificate page with an audit trail, an RFC 3161 timestamp, a server signature, and a public verification link.
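
An RFC 3161 timestamp binds a hash of the data to a time asserted by a timestamp authority, so the authority never sees the document itself. A minimal sketch of such a request follows. It is not RIA Sign's code: the helper names are the sketch's own, and the optional nonce and policy fields are left out.

```python
import hashlib

# DER AlgorithmIdentifier for SHA-256 (OID 2.16.840.1.101.3.4.2.1, NULL parameters).
SHA256_ALG_ID = bytes.fromhex("300d06096086480165030402010500")


def der(tag, body):
    """Hypothetical helper: encode one DER element with a short-form length."""
    if len(body) > 127:
        raise ValueError("long-form lengths are not supported in this sketch")
    return bytes([tag, len(body)]) + body


def timestamp_request(document):
    """Hypothetical helper: build a DER-encoded RFC 3161 TimeStampReq."""
    digest = hashlib.sha256(document).digest()
    # MessageImprint ::= SEQUENCE { hashAlgorithm, hashedMessage OCTET STRING }
    imprint = der(0x30, SHA256_ALG_ID + der(0x04, digest))
    version = der(0x02, b"\x01")   # INTEGER 1 (v1)
    cert_req = der(0x01, b"\xff")  # BOOLEAN TRUE: ask for the authority's certificate
    return der(0x30, version + imprint + cert_req)


request = timestamp_request(b"example signed document bytes")
print(request.hex())
```

The authority answers with a signed token that carries the same hash. Changing even one byte of the hashed data later yields a different hash, which no longer matches the token.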

Authentication uses OAuth with your RIA Sign account. Sending a document dispatches real WhatsApp messages to the signers.

Tools

  • analyze_contract
  • cancel_envelope
  • download_signed_pdf
  • edit_template
  • generate_contract
  • get_envelope
  • get_template
  • get_usage
  • list_contacts
  • list_envelopes
  • list_templates
  • request_upload_url
  • save_template
  • send_contract_text
  • send_document
  • send_reminder
  • send_structured_contract
  • send_template
  • upgrade_plan
  • upload_file
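
Because sending reaches real people on WhatsApp, a client could ask for confirmation before sending a document. A minimal sketch; `guarded_call`, `call_tool`, and `confirm` are hypothetical.

```python
# Sending a document dispatches real WhatsApp messages to the signers.
SENDS_MESSAGES = {
    "send_document",
}


def guarded_call(tool, args, call_tool, confirm):
    """Hypothetical wrapper: run a tool, asking first if it messages signers.

    call_tool(tool, args) performs the call; confirm(prompt) returns a bool.
    Returns None when the user declines.
    """
    if tool in SENDS_MESSAGES:
        if not confirm(f"{tool} will message signers on WhatsApp. Continue?"):
            return None
    return call_tool(tool, args)


def fake_call(tool, args):
    """Stand-in for a real tool call; it only echoes the tool name."""
    return f"called {tool}"


print(guarded_call("list_envelopes", {}, fake_call, lambda prompt: False))  # called list_envelopes
print(guarded_call("send_document", {}, fake_call, lambda prompt: False))  # None
```

The same gate could cover other tools, such as `cancel_envelope` or `upgrade_plan`.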

Only use plugins from developers you trust. Anthropic does not control which tools developers make available and cannot verify that they will work as intended or that they won’t change.
