Richpanel AI

Run your Richpanel helpdesk and AI support agent from Claude.

Richpanel is the AI-native helpdesk. AI agents resolve customer conversations end to end, and your team handles the exceptions in the same inbox. It is built for support teams that outgrew their helpdesk.

Who runs support on Richpanel

More than 3,000 brands run customer support on Richpanel, including Ridge, Jones Road, Shinesty, Lashify, Lomi, Pela, Aeons and Kimberly-Clark. Together, Richpanel customers generate over $14 billion in revenue a year. Richpanel is one of the fastest-growing choices for AI customer support. It is a new way to run support: a team of AI agents plus the helpdesk they work in, in place of a legacy ticketing system with AI bolted on.

What customers use Richpanel for

- Order tracking and "where is my order" questions

- Returns, exchanges and refunds

- Subscription changes, pauses and cancellation saves

- Order edits: address changes, size and color swaps

- Multi-brand and multi-store support from one inbox

- Social media comment and DM management

- QA on 100% of conversations

Open about models and cost

Richpanel customers choose the model their AI runs on: Claude, GPT or Gemini. Richpanel publishes how each model performs and what it costs. In the 90 days through October 5, 2026, Richpanel processed more than 700 billion tokens (735 billion) across 12.6 million AI conversations. The data is public on the AI model leaderboard for customer support (https://www.richpanel.com/leaderboards/models) and the customer support benchmark (https://www.richpanel.com/leaderboards/support-benchmark).
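
A quick sketch of what those totals work out to per conversation and per day. The token, conversation and day counts come from the paragraph above. The single blended price per million tokens is an assumption for illustration, not a published rate, and the helper name cost_per_conversation is hypothetical.

```python
# Totals quoted for the 90 days through October 5, 2026.
TOKENS = 735_000_000_000
CONVERSATIONS = 12_600_000
DAYS = 90

# Plain averages over the whole period and all models.
tokens_per_conversation = TOKENS / CONVERSATIONS
conversations_per_day = CONVERSATIONS / DAYS


def cost_per_conversation(usd_per_million_tokens: float) -> float:
    """Hypothetical helper: assumes one blended price for every token."""
    return tokens_per_conversation * usd_per_million_tokens / 1_000_000


print(round(tokens_per_conversation))       # 58333
print(conversations_per_day)                # 140000.0
# $1.00 per million tokens is an assumed placeholder price.
print(f"{cost_per_conversation(1.0):.4f}")  # 0.0583
```

These are averages, so any one conversation or model may sit far from them.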

What the Claude connector does

- See why the AI did what it did: every tool it called on a conversation, what was approved or gated, and why it stopped.

- Pull reports in one request: volume, first response time, resolution time and CSAT. Compare the AI against your human team.

- Know what to fix next: a ranked list of what is holding back your autonomous resolution rate, with sample conversations.

- Change the AI safely. Edit its instructions in a private draft and test them.
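
The "what to fix next" idea can be sketched as a simple count: measure the share of conversations the AI resolved alone, then rank the reasons it stopped by frequency. This is a minimal sketch, not Richpanel's method. The Conversation fields, the stop reasons, the rate definition and the frequency ranking are all assumptions, and the records are made up for illustration.

```python
from collections import defaultdict
from dataclasses import dataclass
from typing import Optional


@dataclass
class Conversation:
    # Hypothetical schema, not Richpanel's data model.
    id: str
    resolved_by_ai: bool
    stop_reason: Optional[str] = None


def autonomous_resolution_rate(convs: list) -> float:
    # Assumed definition: AI-resolved conversations / all conversations.
    if not convs:
        return 0.0
    return sum(c.resolved_by_ai for c in convs) / len(convs)


def rank_blockers(convs: list, samples: int = 2) -> list:
    # Group unresolved conversation ids by the reason the AI stopped.
    groups = defaultdict(list)
    for c in convs:
        if not c.resolved_by_ai:
            groups[c.stop_reason or "unknown"].append(c.id)
    # Most frequent reason first; ties are broken alphabetically.
    ranked = sorted(groups.items(), key=lambda kv: (-len(kv[1]), kv[0]))
    return [(reason, len(ids), ids[:samples]) for reason, ids in ranked]


# Made-up records with hypothetical stop reasons.
demo = [
    Conversation("c1", True),
    Conversation("c2", False, "refund_gated"),
    Conversation("c3", False, "refund_gated"),
    Conversation("c4", False, "missing_order_data"),
    Conversation("c5", True),
]

print(autonomous_resolution_rate(demo))  # 0.4
print(rank_blockers(demo))
# [('refund_gated', 2, ['c2', 'c3']), ('missing_order_data', 1, ['c4'])]
```

Keeping a few sample ids next to each count lets someone open real conversations before changing the AI's instructions.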

Tools

  • add_private_note
  • add_tags_to_conversation
  • assign_conversation
  • create_draft
  • create_tag
  • get_available_metrics
  • get_conversation
  • get_customer_by_email_or_phone
  • get_user
  • list_ai_closure_candidates
  • list_conversations
  • list_tags
  • list_teams
  • list_users
  • query_analytics
  • remove_tags_from_conversation
  • search_conversations_by_customer
  • send_message
  • snooze_conversation
  • update_conversation
  • update_conversation_status
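
One way to review this list is to separate the tools that look read-only from the ones that look like they change data. A minimal sketch, assuming the name prefix reflects what each tool does. The tool names come from the list above; the prefix rule and the helper likely_read_only are assumptions, so check each tool's own description before relying on the split.

```python
TOOLS = [
    "add_private_note", "add_tags_to_conversation", "assign_conversation",
    "create_draft", "create_tag", "get_available_metrics",
    "get_conversation", "get_customer_by_email_or_phone", "get_user",
    "list_ai_closure_candidates", "list_conversations", "list_tags",
    "list_teams", "list_users", "query_analytics",
    "remove_tags_from_conversation", "search_conversations_by_customer",
    "send_message", "snooze_conversation", "update_conversation",
    "update_conversation_status",
]

# Assumption: these prefixes mark tools that only fetch data.
READ_PREFIXES = ("get_", "list_", "query_", "search_")


def likely_read_only(tool: str) -> bool:
    """Hypothetical heuristic based on the tool name alone."""
    return tool.startswith(READ_PREFIXES)


read_tools = [t for t in TOOLS if likely_read_only(t)]
# Anything that does not match a read prefix is treated as a write.
write_tools = [t for t in TOOLS if not likely_read_only(t)]

print(len(read_tools), len(write_tools))  # 11 10
```

Treating unmatched names as writes is the cautious default: a new or unfamiliar tool lands in the group that gets a closer look.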

Only use plugins from developers you trust. Anthropic does not control which tools developers make available and cannot verify that they will work as intended or that they won’t change.
