Rill

Skills for developing and querying projects in the Rill business intelligence platform

  • Installs: 210

Rill is a code-first BI tool in which projects are built from YAML and SQL resources organized as a declarative DAG (directed acyclic graph). This plugin gives your agent detailed knowledge of Rill's resource types (models, metrics views, canvas dashboards, explore dashboards, connectors, and themes) so it can build and iterate on new Rill projects or modify existing ones.
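
A minimal sketch of how such a DAG might look: three resources in which each one references the previous by name (model, then metrics view, then explore dashboard). The file paths, the CSV source, and the column names are hypothetical. The sketch assumes DuckDB as the SQL engine, and the YAML keys should be checked against the Rill reference for your version. Each `---` section stands for a separate file.

```yaml
# models/orders.yaml (hypothetical path): root node, reads raw data.
# Assumes DuckDB and a hypothetical CSV with these four columns.
type: model
sql: |
  SELECT order_date, region, customer_id, amount
  FROM read_csv('data/orders.csv')
---
# metrics/orders_metrics.yaml (hypothetical path): depends on the model.
type: metrics_view
model: orders              # edge: orders -> orders_metrics
timeseries: order_date
dimensions:
  - column: region
measures:
  - name: revenue
    expression: SUM(amount)
  - name: customer_count
    expression: COUNT(DISTINCT customer_id)
---
# dashboards/orders_explore.yaml (hypothetical path): depends on the metrics view.
type: explore
metrics_view: orders_metrics   # edge: orders_metrics -> orders_explore
dimensions: '*'                # expose every dimension
measures: '*'                  # expose every measure
```

No file states an execution order; the edges of the graph are implied by the `model` and `metrics_view` references, which is what makes the project declarative.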

The plugin includes eight specialized skills covering the full Rill development workflow:

  • rill-development: project structure and development patterns
  • rill-model: data models with incremental and partitioned loading
  • rill-metrics-view: semantic-layer metrics views with dimensions, measures, and security policies
  • rill-explore: interactive explore dashboards
  • rill-canvas: free-form canvas dashboards with charts, KPIs, and custom Vega-Lite visualizations
  • rill-connector: connector configuration
  • rill-rillyaml: project-level settings
  • rill-theme: theming

It also connects to a local Rill Developer server via MCP for live project status, SQL queries, and data profiling.
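
As a rough illustration of what rill-metrics-view deals with, the sketch below combines dimensions, a measure, and a security policy in one metrics view. The `events` model and its columns are hypothetical, and the `security` keys and `.user.domain` template variable are assumptions to verify against the Rill reference for your version.

```yaml
# metrics/events_metrics.yaml (hypothetical path)
type: metrics_view
model: events              # hypothetical upstream model
timeseries: event_time     # hypothetical timestamp column
dimensions:
  - column: event_type     # hypothetical column to group and filter by
  - column: domain         # hypothetical column holding the customer's email domain
measures:
  - name: event_count
    expression: COUNT(*)
# Assumed security syntax: grant access, but restrict each user
# to rows whose domain column matches that user's email domain.
security:
  access: true
  row_filter: "domain = '{{ .user.domain }}'"
```

Placing the filter in the metrics view rather than in a dashboard means the rule is written once, in the semantic layer that dashboards query.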

How to use: Skills load automatically when you work on Rill project files. You can also invoke them directly with prompts such as:

  • "Create a metrics view for my orders table with revenue and customer count measures"
  • "Build a canvas dashboard summarizing sales by region"
  • "Add an incremental model that ingests data from S3"
  • "Profile the columns in my events model and suggest dimensions"

The MCP integration requires a Rill Developer server running on localhost:9009.
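
For a sense of what the S3 prompt asks for, here is a minimal sketch of an incremental, partitioned model; the agent's actual output may differ. The bucket path, file layout, refresh schedule, and a configured connector named `s3` are all assumptions, as are DuckDB as the SQL engine and the exact YAML keys for your Rill version.

```yaml
# models/events.yaml (hypothetical path)
type: model
incremental: true          # load new data instead of rebuilding the whole table
refresh:
  cron: "0 8 * * *"        # hypothetical schedule: daily at 08:00
partitions:
  glob:
    connector: s3          # assumes an S3 connector with this name is configured
    path: s3://example-bucket/events/*/*.parquet   # hypothetical bucket and layout
# Assumed template variable: the query runs per partition, and
# .partition.uri is the location of the matched file.
sql: SELECT * FROM read_parquet('{{ .partition.uri }}')
```

Partitioning by file lets a refresh process newly arrived files without re-reading the entire bucket.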
