Rillet

Search, analyze, and act on your Rillet ERP data

Connect Claude to your Rillet general ledger to query financials, analyze revenue and SaaS metrics, manage accounts receivable and payable (AR/AP), and create journal entries in plain English. Read and write access lets Claude act directly in your books, and any entry it creates can route through Rillet for your approval before it posts, with a full audit trail. Rillet runs on live data rather than synced snapshots, so what you see reflects your books in real time.
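
The approve-before-post flow can be pictured with a minimal sketch. It is an illustration only, not Rillet's API or implementation: the Entry and Ledger classes, their methods, the status names, the account names, and the signed-amount convention are all hypothetical. It shows an entry staying out of the balances until a person approves it, with each step recorded in an audit trail.

```python
from collections import defaultdict
from dataclasses import dataclass, field
from decimal import Decimal


# Hypothetical model for illustration; not Rillet's API or data schema.
@dataclass
class Entry:
    memo: str
    lines: list  # (account, amount); assumed: debits positive, credits negative
    status: str = "draft"


@dataclass
class Ledger:
    balances: dict = field(default_factory=lambda: defaultdict(Decimal))
    audit: list = field(default_factory=list)  # (actor, action, memo) records

    def submit(self, entry, actor):
        """Queue a balanced entry for approval without touching balances."""
        if sum(amount for _, amount in entry.lines) != 0:
            raise ValueError("debits and credits must balance")
        entry.status = "pending"
        self.audit.append((actor, "submitted", entry.memo))

    def review(self, entry, actor, approve):
        """Post a pending entry if approved; otherwise mark it rejected."""
        if entry.status != "pending":
            raise ValueError("only pending entries can be reviewed")
        if approve:
            for account, amount in entry.lines:
                self.balances[account] += amount
        entry.status = "posted" if approve else "rejected"
        self.audit.append((actor, entry.status, entry.memo))


# Hypothetical accounts, amounts, and actors.
ledger = Ledger()
rent = Entry("Accrue rent", [("Rent Expense", Decimal("1200.00")),
                             ("Accrued Liabilities", Decimal("-1200.00"))])

ledger.submit(rent, actor="claude")
print(rent.status, dict(ledger.balances))  # pending {}

ledger.review(rent, actor="controller", approve=True)
print(rent.status, ledger.balances["Rent Expense"])  # posted 1200.00
```

In this sketch only the review step changes balances, so a submitted entry has no effect on the books until it is approved, and the audit list records who submitted it and who reviewed it.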

Tools

  • amend_a_contract
  • apply_vendor_credit
  • create_a_bill
  • create_a_bill_payment
  • create_a_contract
  • create_a_credit_memo
  • create_a_customer
  • create_a_product
  • create_a_vendor
  • create_a_vendor_credit
  • create_an_invoice
  • create_an_invoice_payment
  • create_field
  • create_field_value
  • delete_a_bill
  • delete_a_bill_payment
  • delete_a_charge
  • delete_a_contract
  • delete_a_credit_memo
  • delete_a_customer
  • delete_a_product
  • delete_a_reimbursement
  • delete_a_usage_record
  • delete_a_vendor

Only use plugins from developers you trust. Anthropic does not control which tools developers make available and cannot verify that they will work as intended or that they won’t change.

Stripe

Payment processing and financial infrastructure tools

By Stripe

[Retiring] Intuit QuickBooks

Retiring January 2027. Send QuickBooks invoices, estimates, and payment links; get reports, bills, customers, leads, payroll, benchmarks, and loans. Move to Intuit QuickBooks to keep working in Claude.

By Intuit QuickBooks

Xero

Access your Xero financials from any conversation

By Xero Limited

NetSuite

Connect Claude to NetSuite data for analysis & insights

By Oracle NetSuite

freee

Draft data, register it automatically, and analyze registered data across freee products

By freee K.K.

Ramp

Auto-connect

Analyze spend and handle expenses, bills and approvals in Ramp

By Ramp
