RingCentral

Work with RingCentral phone and Team Chat: review calls, voicemail, SMS, and faxes; find colleagues; and manage messages, tasks, notes, events, teams, webhooks, and Adaptive Cards.

What’s included

  • call-followup-email: Turns a recent RingEX phone call into a drafted (and optionally sent) follow-up email. Pulls the call from the user's RingEX call history, resolves who was on the other end and their email address, dr…
  • call-recap: Finds a specific recent call in the authenticated RingEX Phone user's own call history and recaps it with AI notes, transcript excerpts, and whether it was recorded. Use when the user asks to recap a…
  • colleague-lookup: Looks up a colleague by name, department, job title, or phone number across the company directory and the authenticated RingEX Phone user's personal contacts, disambiguating when more than one match i…
  • communications-brief: Produces a RingEX Phone communications brief from recent calls, SMS, voicemail, contacts, presence, and message-store data, over a time window the user chooses (last 24 hours, last 3 days, last week,…
  • fax-inbox: Presents the authenticated RingEX Phone user's fax inbox as a clickable list of recent faxes, then reads back the selected fax's sender, time, and cover-page text when available. Excludes SMS and voic…
  • manage-adaptive-cards: Composes, posts, updates, and deletes RingCentral Team Chat Adaptive Cards for the authenticated user within the supported contract (version 1.3, Action.OpenUrl and Action.Submit only), refusing anyth…
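
The contract listed for manage-adaptive-cards (version 1.3, Action.OpenUrl and Action.Submit only) can be pictured as a check run on a card before it is posted. This is a minimal sketch, not the plugin's actual validation: the helper names (iter_action_types, contract_violations), the sample card, and the example.com URL are placeholders made for illustration.

```python
from typing import Any, Dict, Iterator, List

# Both limits come from the skill description above.
SUPPORTED_VERSION = "1.3"
ALLOWED_ACTIONS = {"Action.OpenUrl", "Action.Submit"}


def iter_action_types(node: Any) -> Iterator[str]:
    """Hypothetical helper: yield every Action.* type found anywhere in a card."""
    if isinstance(node, dict):
        kind = node.get("type")
        if isinstance(kind, str) and kind.startswith("Action."):
            yield kind
        for key, value in node.items():
            # Action.Submit's "data" is a free-form payload, so it is not scanned.
            if kind == "Action.Submit" and key == "data":
                continue
            yield from iter_action_types(value)
    elif isinstance(node, list):
        for item in node:
            yield from iter_action_types(item)


def contract_violations(card: Dict[str, Any]) -> List[str]:
    """Hypothetical helper: list the reasons a card falls outside the contract."""
    problems = []
    if card.get("type") != "AdaptiveCard":
        problems.append("not an AdaptiveCard")
    if card.get("version") != SUPPORTED_VERSION:
        problems.append(f"unsupported version: {card.get('version')}")
    for action in sorted(set(iter_action_types(card)) - ALLOWED_ACTIONS):
        problems.append(f"unsupported action: {action}")
    return problems


# Hypothetical card that uses only the two allowed actions.
card = {
    "type": "AdaptiveCard",
    "version": "1.3",
    "body": [{"type": "TextBlock", "text": "Review the call notes", "wrap": True}],
    "actions": [
        {"type": "Action.OpenUrl", "title": "Open", "url": "https://example.com/notes"},
        {"type": "Action.Submit", "title": "Acknowledge", "data": {"ack": True}},
    ],
}

# Same card with an action outside the contract.
rejected = {**card, "actions": [{"type": "Action.ToggleVisibility", "title": "More"}]}

print(contract_violations(card))      # []
print(contract_violations(rejected))  # ['unsupported action: Action.ToggleVisibility']
```

The walk is recursive because Adaptive Card actions can appear outside the top-level actions array, for example inside an ActionSet or as an element's selectAction.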

Small Business

Pre-built workflows to help you run and grow your small business. Supports most of the tools you already use. You approve every step that touches money or customers. Install it, then ask Claude to help you get onboarded.

Wispr Flow

Auto-connect

Your meetings, notes, and tasks from Wispr Flow, now available as native context for Claude.

Microsoft 365

Access SharePoint, OneDrive, Outlook, and Teams directly in Claude.

HubSpot

Auto-connect

CRM context for every answer, insight, and action.

ClickUp

Auto-connect

Project management and collaboration for teams and agents.

monday.com

Auto-connect

monday.com project management and CRM, covering projects, tasks, portfolios, boards, workflows, milestones, dependencies, forms, dashboards, cross-project portfolio status, and critical paths.
