RingCentral Chat

Stay on top of team communications and collaborate in RingCentral Team Chat directly within Claude.

Connect Claude to RingCentral Team Chat to handle daily messaging, manage teams, and organize your workspace without switching tabs. This integration is in Beta while we refine features and gather user feedback.

Key Features:

Messaging & Conversations: Draft, send, and reply to messages in teams or direct conversations without leaving Claude.

Smart Team Discovery & Management: Search for relevant teams, join or leave teams, and manage team members (subject to user permissions).

Rich Content & Adaptive Cards: Send Adaptive Cards to present rich, interactive, structured messages in team chats.

Event & Task Management: Create, retrieve, and update shared artifacts, including team tasks, notes, calendar events, and code snippets to keep team workflows organized.
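
To give a sense of what an Adaptive Card contains, here is a minimal sketch that builds a card summarizing one task. It assumes the public Adaptive Cards schema (TextBlock, FactSet, Action.OpenUrl) at version 1.3. This page does not say which version or elements the connector accepts. The build_task_card helper, the task details, and the example.com link are hypothetical.

```python
import json


def build_task_card(title, assignee, due_date, link):
    """Hypothetical helper: return an Adaptive Card describing one task."""
    return {
        "$schema": "http://adaptivecards.io/schemas/adaptive-card.json",
        "type": "AdaptiveCard",
        # Assumption: the receiving chat client renders schema version 1.3.
        "version": "1.3",
        "body": [
            # Bold heading that wraps instead of truncating long titles.
            {"type": "TextBlock", "text": title, "weight": "Bolder", "wrap": True},
            # Label/value pairs give the message its structure.
            {
                "type": "FactSet",
                "facts": [
                    {"title": "Assignee", "value": assignee},
                    {"title": "Due", "value": due_date},
                ],
            },
        ],
        # A button that opens the link is the interactive part.
        "actions": [{"type": "Action.OpenUrl", "title": "Open task", "url": link}],
    }


# Hypothetical task details, for illustration only.
card = build_task_card(
    "Review release notes", "Alex", "Friday", "https://example.com/tasks/1"
)
payload = json.dumps(card, indent=2)
print(payload)
```

A card is plain JSON, so the same helper can be reused for every task and only the values change.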

This connector is designed for individuals and teams who want to use AI to automate administrative chat tasks, catch up on fast-moving discussions, and collaborate efficiently inside RingCentral Team Chat.

Note: Because this connector is in Beta, its functionality and server features may change based on community and user feedback.

Tools

  • about_ringcentral_mcp_tools
  • find_person
  • manage_adaptive_card
  • manage_chat_item
  • manage_incoming_webhook
  • manage_post
  • manage_team
  • read_team_chat
  • send_post
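
The tool name about_ringcentral_mcp_tools suggests these tools are exposed over the Model Context Protocol (MCP). Assuming so, this minimal sketch shows the JSON-RPC request an MCP client would build to call one of them. Only the tool names come from this page. The build_tool_call helper is hypothetical, and the arguments are left empty, since this page does not list each tool's parameters.

```python
import itertools
import json

# Tool names as listed on this page.
LISTED_TOOLS = frozenset({
    "about_ringcentral_mcp_tools", "find_person", "manage_adaptive_card",
    "manage_chat_item", "manage_incoming_webhook", "manage_post",
    "manage_team", "read_team_chat", "send_post",
})

# Each JSON-RPC request gets its own id so responses can be matched to it.
_request_ids = itertools.count(1)


def build_tool_call(name, arguments):
    """Hypothetical helper: build (but do not send) an MCP tools/call request."""
    if name not in LISTED_TOOLS:
        raise ValueError(f"unknown tool: {name}")
    return {
        "jsonrpc": "2.0",
        "id": next(_request_ids),
        # Assumption: the connector follows the standard MCP tools/call shape.
        "method": "tools/call",
        "params": {"name": name, "arguments": arguments},
    }


# Fill in the arguments from the tool's input schema in the tools/list response.
request = build_tool_call("send_post", {})
print(json.dumps(request, indent=2))
```

An MCP client normally reads each tool's actual input schema from the server's tools/list response rather than hard-coding argument names. That matters for a Beta connector whose tools may change.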

Only use plugins from developers you trust. Anthropic does not control which tools developers make available and cannot verify that they will work as intended or that they won’t change.
