RingCentral Phone

Calls, SMS, and voicemail

RingCentral Phone helps you manage your personal RingCentral communications directly from Claude. Catch up on missed calls, search SMS conversations, review voicemail and message details, check call recordings or AI notes, look up contacts, and see user presence without jumping between tools. It is designed for individual users who want a faster way to stay on top of day-to-day communications.

Ask questions in natural language, such as “Who called me yesterday?”, “Find my texts with Alex,” or “Do I have any unread voicemails?”, and RingCentral Phone can retrieve the relevant information from your RingCentral account. When you are ready to follow up, it can also help you send SMS messages through RingCentral.

RingCentral Phone focuses on personal communication workflows, not account administration, provisioning, or team-wide system management. This beta is an early step toward bringing RingCentral communications into the AI tools people use every day, and the experience will continue to improve with feedback.

Tools

  • about_ringcentral_mcp_tools
  • get_my_call_activity
  • get_my_call_insight
  • get_my_call_recording_metadata
  • get_my_communication_inbox
  • get_my_message_detail
  • get_my_phone
  • get_my_sms_thread
  • list_message_store_records
  • list_user_call_log
  • message_store_create_smsmessage
  • platform_get_account_info_v2
  • platform_list_administered_sites
  • platform_list_answering_rules
  • platform_list_contacts
  • platform_list_directory_entries
  • platform_list_extension_phone_numbers
  • platform_list_favorite_contacts
  • platform_read_account_info
  • platform_read_call_recording
  • platform_read_call_recording_content
  • platform_read_contact
  • platform_read_directory_entry
  • platform_read_user_call_record
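
The name about_ringcentral_mcp_tools suggests these tools are exposed over the Model Context Protocol (MCP), where a client invokes a tool with a JSON-RPC "tools/call" request. Here is a minimal sketch of how a client might build such a request and hold back an SMS send until the user confirms it. The build_tool_call helper and the confirmation check are hypothetical and not part of the plugin. The listing does not give argument schemas, so the arguments are left empty.

```python
import json

# Tools this sketch holds back until the user confirms.
WRITE_TOOLS = {"message_store_create_smsmessage"}


def build_tool_call(request_id, name, arguments=None, confirmed=False):
    """Hypothetical helper: build an MCP-style JSON-RPC tools/call request."""
    # Refuse to build a request for a write tool without explicit confirmation.
    if name in WRITE_TOOLS and not confirmed:
        raise PermissionError(f"{name} requires user confirmation")
    return {
        "jsonrpc": "2.0",
        "id": request_id,
        "method": "tools/call",
        "params": {"name": name, "arguments": arguments or {}},
    }


# Arguments are empty because the real schema is not given in the listing.
request = build_tool_call(1, "get_my_call_activity")
print(json.dumps(request, indent=2))
```

A real client would read each tool's input schema from the server's "tools/list" response rather than rely on names, and would fill in the arguments from that schema.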

Only use plugins from developers you trust. Anthropic does not control which tools developers make available and cannot verify that they will work as intended or that they won’t change.
