Rippit

Load, store and run bulk AI analysis on large datasets, with every row read.

Rippit gives Claude a data platform to work on. Connect business tools, upload files or send data through the bulk ingest API. Claude can then query millions of records in seconds and run AI analysis on every row of a dataset, not just the handful that fit in a conversation.

Bulk analysis runs in Rippit rather than in Claude's context window. Claude describes the task once and Rippit applies it to every record, which keeps large jobs fast and affordable. Results are saved as tables that persist across sessions, so analysis builds over time instead of starting over in each chat.

Every finding links back to the rows behind it, so Claude can quote the exact ticket, call or document.
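
The pattern of describing a task once, applying it to every row and keeping a link back to the source can be sketched in a few lines. This is a minimal illustration, not Rippit's implementation or API: SQLite stands in for the data platform, keyword matching stands in for the AI step, and the table names, function names and sample tickets are all hypothetical.

```python
import sqlite3


def tag_ticket(text):
    """Hypothetical stand-in for the per-row AI step: plain keyword matching."""
    lowered = text.lower()
    if "refund" in lowered or "invoice" in lowered:
        return "billing"
    if "crash" in lowered or "error" in lowered:
        return "bug"
    return "other"


def enrich(conn, task):
    """Apply one task to every ticket and save each result with its row id."""
    rows = conn.execute("SELECT id, body FROM tickets").fetchall()
    conn.executemany(
        "INSERT OR REPLACE INTO findings (ticket_id, tag) VALUES (?, ?)",
        [(row_id, task(body)) for row_id, body in rows],
    )
    conn.commit()
    return len(rows)  # only a small summary goes back to the caller


def quotes_for(conn, tag):
    """Follow the saved row ids back to the original ticket text."""
    return conn.execute(
        "SELECT t.id, t.body FROM findings f "
        "JOIN tickets t ON t.id = f.ticket_id "
        "WHERE f.tag = ? ORDER BY t.id",
        (tag,),
    ).fetchall()


# Assumption: an in-memory database; a file path would persist across runs.
conn = sqlite3.connect(":memory:")
conn.execute("CREATE TABLE tickets (id INTEGER PRIMARY KEY, body TEXT)")
conn.execute("CREATE TABLE findings (ticket_id INTEGER PRIMARY KEY, tag TEXT)")
conn.executemany(
    "INSERT INTO tickets VALUES (?, ?)",
    [  # made-up sample tickets
        (1, "The app crashes on login"),
        (2, "Please resend my invoice"),
        (3, "Export shows an error"),
    ],
)

processed = enrich(conn, tag_ticket)
print(processed)  # 3
print(quotes_for(conn, "bug"))
# [(1, 'The app crashes on login'), (3, 'Export shows an error')]
```

Storing the row id next to each result is what makes quoting possible later: the caller sees only a count at first and fetches source text just for the findings it needs.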

Use Rippit when a question needs more data than Claude can read on its own: every account, every conversation, every record across your tools. Sales, marketing, product and CX teams use Rippit with Claude to find an edge and keep it: catch risk early, identify product bugs affecting key customers, inform roadmap decisions, track competitor moves and understand what customers are saying in their own words.

What Claude can do with Rippit

• Bring in data from pre-built integrations such as Gong, Salesforce, Zendesk, Intercom and Snowflake, from CSVs and other files, through the bulk ingest API, or from targeted web content through Exa

• Create AI tables that read every record and turn unstructured text like tickets, calls and documents into structured columns

• Aggregate, pivot and filter results across millions of rows

• Read full conversations to pull the verbatim quotes behind a finding

• Enrich worksheets and export them for use in other tools

• Return to saved tables in later sessions
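
Once unstructured text has become structured columns, aggregating, pivoting and filtering largely come down to counting rows by column value. A small sketch of those three operations follows, assuming hypothetical `issue` and `segment` columns and made-up rows; the helpers `rank_by` and `pivot_counts` are illustrative and are not Rippit tools.

```python
from collections import Counter, defaultdict


def rank_by(rows, column):
    """Aggregate: count rows per value of a column, most frequent first."""
    return Counter(row[column] for row in rows).most_common()


def pivot_counts(rows, index, columns):
    """Pivot: count rows for each (index value, column value) pair."""
    table = defaultdict(Counter)
    for row in rows:
        table[row[index]][row[columns]] += 1
    return {key: dict(counts) for key, counts in table.items()}


# Assumption: made-up rows whose columns were already extracted from tickets.
rows = [
    {"issue": "login", "segment": "enterprise"},
    {"issue": "login", "segment": "smb"},
    {"issue": "billing", "segment": "smb"},
    {"issue": "login", "segment": "enterprise"},
]

ranking = rank_by(rows, "issue")
pivot = pivot_counts(rows, "issue", "segment")
# Filter: keep one segment before aggregating.
enterprise = rank_by([r for r in rows if r["segment"] == "enterprise"], "issue")

print(ranking)     # [('login', 3), ('billing', 1)]
print(pivot)       # {'login': {'enterprise': 2, 'smb': 1}, 'billing': {'smb': 1}}
print(enterprise)  # [('login', 2)]
```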

Example prompts

• Read every support ticket from last quarter and rank the product issues driving the most volume.

• Upload this CSV of lost deals and tag each one by the reason the customer gave.

• Compare competitor pricing pages with what customers say about price.

Tools

  • add_formula_column
  • aggregate_table
  • create_worksheet
  • create_worksheet_template
  • describe_column
  • describe_table
  • describe_worksheet_template
  • enrich_worksheet
  • export_worksheet
  • find_quotes
  • get_enrich_status
  • get_quotes_status
  • get_report_guide
  • list_data_sources
  • list_worksheets
  • ping
  • pivot_table
  • read_conversations
  • read_formula_syntax
  • read_table
  • show_conversations_preview
  • update_enrichment
  • upload_csv

Only use plugins from developers you trust. Anthropic does not control which tools developers make available and cannot verify that they will work as intended or that they won’t change.
