Riskified Beacon Integration

Riskified developer tools for Claude Code that automate integration of the fraud-detection beacon into merchant storefronts.

What’s included

/beacon-integrate (command)

Other plugins

Playwright

Browser automation and end-to-end testing MCP server by Microsoft. Enables Claude to interact with web pages, take screenshots, fill forms, click elements, and perform automated browser testing workflows.

Superpowers

Core skills library for Claude Code: test-driven development (TDD), debugging, collaboration patterns, and proven techniques.

Supabase

Manage databases, authentication, and storage.

Shopify

Build, manage, and analyze your Shopify store.

Cloudflare

Build websites and applications, and manage your Cloudflare account.

Netlify

Create, deploy, manage, and secure websites on Netlify.
