Risotto

Run Risotto tools, and search your tickets and knowledge base

Browse tickets, search your knowledge base, look up users, and run runbooks and automation tools directly from your AI workflow. Resolve, escalate, and comment on requests without leaving your client. Risotto becomes a native part of how your agents triage and act on requests, with scoped permissions and full audit logging built in.
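
To illustrate what scoped permissions and audit logging mean in practice, here is a minimal sketch of the general pattern: each tool call is checked against an allow-list, and each attempt is recorded. It is not Risotto's implementation. Only the tool names (get_ticket, add_comment, delete_runbook) come from this listing; the ScopedClient class and the log fields are the sketch's own.

```python
from datetime import datetime, timezone
from typing import Any, Callable


class ScopedClient:
    """Hypothetical wrapper: allow-list check plus an audit trail."""

    def __init__(self, actor: str, allowed: set,
                 backend: Callable[[str, dict], Any]) -> None:
        self.actor = actor
        self.allowed = allowed      # tool names this actor may call
        self.backend = backend      # stand-in for the real service
        self.audit_log: list = []

    def call(self, tool: str, **args: Any) -> Any:
        permitted = tool in self.allowed
        # Log before enforcing, so denied attempts are recorded too.
        self.audit_log.append({
            "time": datetime.now(timezone.utc).isoformat(),
            "actor": self.actor,
            "tool": tool,
            "permitted": permitted,
        })
        if not permitted:
            raise PermissionError(f"{self.actor} may not call {tool}")
        return self.backend(tool, args)


# The fake backend echoes its input.
client = ScopedClient("agent-1", {"get_ticket", "add_comment"},
                      lambda tool, args: {"tool": tool, "args": args})
client.call("get_ticket")
try:
    client.call("delete_runbook")
except PermissionError as err:
    print(err)  # prints "agent-1 may not call delete_runbook"
```

Writing the log entry before the permission check means the trail shows what an agent tried to do, not only what succeeded.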

Tools

  • list_tickets
  • get_ticket
  • create_ticket
  • update_ticket
  • resolve_ticket
  • escalate_ticket
  • list_ticket_comments
  • add_comment
  • search_knowledge
  • list_departments
  • find_users
  • get_user_profile
  • list_tools
  • execute_tool
  • list_runbooks
  • get_runbook
  • list_runbook_revisions
  • create_runbook
  • update_runbook
  • delete_runbook
  • duplicate_runbook
  • list_ticket_runbook_history

Only use plugins from developers you trust. Anthropic does not control which tools developers make available and cannot verify that they will work as intended or that they won’t change.

Wispr Flow

Auto-connect

Your meetings, notes, and tasks from Wispr Flow, now available as native context for Claude.

By Wispr Flow

Notion

Auto-connect

Connect your Notion workspace to search and update content and power workflows across tools.

By Notion

Atlassian

Auto-connect

Search, read, and update Jira, Confluence, Bitbucket, Loom, and other Atlassian apps with your existing Atlassian permissions.

By Atlassian

HubSpot

Auto-connect

CRM context for every answer, insight, and action

By HubSpot

Linear

Auto-connect

Manage issues, projects, and team workflows in Linear.

By Linear (Linear Orbit, Inc.)

Granola

Auto-connect

The AI notepad for meetings, now in Claude. Ask about your notes, transcripts, and meeting context.

By Granola
