Riverside
Anthropic verified
Riverside podcast and recording platform. Browse recordings, search transcripts, manage content, and publish clips to YouTube, TikTok, and Instagram.
Other plugins
Frontend Design
Anthropic verified
Frontend design skill for UI/UX implementation
Superpowers
Anthropic verified
Core skills library for Claude Code: TDD, debugging, collaboration patterns, and proven techniques
Code Review
Anthropic verified
Automated code review for pull requests using multiple specialized agents with confidence-based scoring
Context7
Anthropic verified
Upstash Context7 MCP server for up-to-date documentation lookup. Connects to Context7's hosted remote MCP server (https://mcp.context7.com/mcp) to pull version-specific documentation and code examples directly from source repositories into your LLM context. No local Node.js or npx is required. Authenticate with Context7 when prompted.
Code Simplifier
Anthropic verified
Agent that simplifies and refines code for clarity, consistency, and maintainability while preserving functionality
Playwright
Anthropic verified
Browser automation and end-to-end testing MCP server by Microsoft. Enables Claude to interact with web pages, take screenshots, fill forms, click elements, and perform automated browser testing workflows.
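
Context7 needs no local Node.js or npx because the client only has to know a URL. A minimal sketch of that difference builds one remote and one locally launched MCP server entry side by side. Only the Context7 URL comes from the listing. The config layout (mcpServers, type, url, command, args), the idea that Playwright runs locally via npx, and the package name @playwright/mcp@latest are assumptions, and the helpers remote_server and local_server are hypothetical. The plugins' actual configuration may differ.

```python
import json


def remote_server(url: str) -> dict:
    """Hypothetical helper: entry for a hosted server reached over HTTP."""
    # Assumed keys. No local process is started, so no runtime is needed.
    return {"type": "http", "url": url}


def local_server(command: str, args: list) -> dict:
    """Hypothetical helper: entry for a server launched as a local process."""
    # Assumed keys. The command must be installed on the user's machine.
    return {"type": "stdio", "command": command, "args": list(args)}


# Assumed top-level layout: a mapping of server names to entries.
config = {
    "mcpServers": {
        # URL taken from the Context7 listing.
        "context7": remote_server("https://mcp.context7.com/mcp"),
        # Assumption: launched locally via npx under this package name.
        "playwright": local_server("npx", ["@playwright/mcp@latest"]),
    }
}

if __name__ == "__main__":
    # Print the config as indented JSON.
    print(json.dumps(config, indent=2))
```

Under these assumptions, the remote entry carries no command to run, while the local entry depends on npx (and therefore Node.js) being installed.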