Riverside

Prep, edit, clip, and publish your videos and podcasts

Riverside is an end-to-end platform for creating videos and podcasts. Once you connect it, Claude can read your transcripts to understand what's in your recordings, then work on that content for you: find any moment across your episodes, cut clips, make edits, clean up the audio, add captions and branding, draft show notes and social posts, and publish to your channels.
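
To make "find a moment, cut a clip" concrete, here is a minimal sketch that turns transcript matches into clip time ranges. It assumes a timestamped transcript and uses plain keyword matching as a simple stand-in for however Claude actually locates moments. Segment, find_clips, the pad parameter, and the sample transcript are all hypothetical and do not come from Riverside.

```python
from dataclasses import dataclass


@dataclass
class Segment:
    """Hypothetical transcript segment; not Riverside's actual schema."""
    start: float  # seconds
    end: float    # seconds
    text: str


def find_clips(segments, keyword, pad=2.0):
    """Hypothetical helper: merged (start, end) ranges around keyword hits."""
    # Pad each matching segment, clamping the start at zero.
    hits = sorted(
        (max(0.0, s.start - pad), s.end + pad)
        for s in segments
        if keyword.lower() in s.text.lower()
    )
    merged = []
    for start, end in hits:
        if merged and start <= merged[-1][1]:
            # Overlaps or touches the previous range, so extend that range.
            merged[-1] = (merged[-1][0], max(merged[-1][1], end))
        else:
            merged.append((start, end))
    return merged


# Made-up transcript, for illustration only.
transcript = [
    Segment(0.0, 5.0, "Welcome to the show."),
    Segment(5.0, 12.0, "Today we talk about pricing."),
    Segment(12.0, 20.0, "Pricing is hard to get right."),
    Segment(60.0, 66.0, "One last word on pricing."),
]
print(find_clips(transcript, "pricing"))  # [(3.0, 22.0), (58.0, 68.0)]
```

Merging overlapping ranges keeps back-to-back mentions together as one clip instead of several overlapping ones.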

Tools

  • editing_add_lower_third
  • editing_add_text_overlay
  • editing_apply_brand
  • editing_apply_smart_layout
  • editing_apply_smart_mutes
  • editing_apply_verified_edit_plan
  • editing_batch
  • editing_clone_edit
  • editing_compare_revisions
  • editing_create_edit_from_recording
  • editing_cut_time_ranges
  • editing_get_asset_metadata
  • editing_get_brand
  • editing_get_captions_presets
  • editing_get_editing_guide
  • editing_get_export_publish_data
  • editing_get_layout
  • editing_get_revision
  • editing_get_stock_media
  • editing_get_stock_music
  • editing_insert_audio
  • editing_insert_media_as_scene
  • editing_insert_overlay
  • editing_insert_stock_media

Only use plugins from developers you trust. Anthropic does not control which tools developers make available and cannot verify that they will work as intended or that they won’t change.

Other plugins

Canva

Auto-connect

Search, create, autofill, and export Canva designs

By Canva

Figma

Auto-connect

Generate diagrams and better code from Figma context

By Figma

Frontend Design

Frontend design skill for UI/UX implementation

Skills · anthropics/claude-plugins-official

vidIQ

Research and create for YouTube, Instagram & TikTok

By vidIQ

Adobe

Design, combine, and edit with Adobe pro tools

By Adobe Inc.

Spotify

Music and podcast recommendations, just for you.

By Spotify
