Roam Research

Let Claude read, search, and write in your Roam graphs

Roam Research is an outliner-based, networked note-taking tool. This connector lets Claude work directly with your selected Roam graphs.

Claude can:

- Read and search your pages, blocks, daily notes, comments, and backlinks

- Run structured and Datalog queries across your graph

- Create and edit pages, blocks, and daily-note entries, add comments, and reorganize blocks

- Append or capture information in your encrypted graphs
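
To give a sense of what a Datalog query over a graph can look like, here is a minimal sketch that builds a query for every block referencing a given page. The attribute names (`:node/title`, `:block/refs`, `:block/uid`, `:block/string`) are assumed from Roam's commonly used data model rather than taken from this page. The helpers `edn_string` and `backlinks_query` and the page title are hypothetical. How the connector accepts a query is not specified here, so the sketch only prints the query text.

```python
def edn_string(value: str) -> str:
    """Hypothetical helper: quote a value as an EDN string literal."""
    # Escape backslashes first so the quote escapes are not doubled.
    escaped = value.replace("\\", "\\\\").replace('"', '\\"')
    return f'"{escaped}"'


def backlinks_query(title: str) -> str:
    """Hypothetical helper: build a query for blocks that reference a page."""
    # Assumption: these attribute names match the graph's data model.
    return (
        "[:find ?uid ?text\n"
        " :where\n"
        f" [?page :node/title {edn_string(title)}]\n"  # find the page by title
        " [?block :block/refs ?page]\n"                # blocks that link to it
        " [?block :block/uid ?uid]\n"                  # each block's identifier
        " [?block :block/string ?text]]"               # each block's text
    )


# "Project Alpha" is a made-up page title.
print(backlinks_query("Project Alpha"))
```

Clauses that share a variable such as `?page` or `?block` act as joins, so narrowing the result usually means adding one more clause. For a plain backlink lookup, the `get_backlinks` tool is likely the simpler choice.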

When it starts work in a graph, Claude loads that graph's guidelines, including your naming conventions, page structure, and recorded preferences. Its reads and writes then match how you use Roam instead of imposing a generic format.
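
One way to picture this ordering is a small wrapper that fetches a graph's guidelines before the first call against that graph. This is a sketch, not the connector's implementation. The tool names (`get_graph_guidelines`, `search`, `get_page`) come from the connector's tool list, but `GraphSession` and `fake_call_tool` are hypothetical.

```python
from typing import Any, Callable


class GraphSession:
    """Hypothetical wrapper: load a graph's guidelines before its first call."""

    def __init__(self, call_tool: Callable[..., Any]) -> None:
        self._call_tool = call_tool
        self.guidelines: dict = {}  # graph name -> loaded guidelines

    def call(self, graph: str, tool: str) -> Any:
        # Load the guidelines at the start of work in a graph.
        if graph not in self.guidelines:
            self.guidelines[graph] = self._call_tool(
                "get_graph_guidelines", graph
            )
        return self._call_tool(tool, graph)


calls = []


def fake_call_tool(name: str, graph: str) -> str:
    """Hypothetical stand-in that records each tool name instead of calling Roam."""
    calls.append(name)
    return f"stub result for {name}"


session = GraphSession(fake_call_tool)
# The graph name is made up for illustration.
session.call("work", "search")
session.call("work", "get_page")
print(calls)  # ['get_graph_guidelines', 'search', 'get_page']
```

Keying the cache by graph name keeps one graph's conventions from being applied to another.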

You stay in control:

- Choose which graphs to connect and what access level each graph gets

- Find and review AI edits easily: every change Claude makes is attributed to a distinct "(AI)" author in your graph

- Adjust a graph's access or disconnect it at any time
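
Because AI edits carry their own author, reviewing them can come down to a simple filter. The minimal sketch here assumes you already have edits as records with a page, an author name, and text, and that the AI author's name contains the "(AI)" label. The `Edit` record, the `ai_edits_by_page` helper, and the sample data are all hypothetical.

```python
from collections import defaultdict
from dataclasses import dataclass


@dataclass(frozen=True)
class Edit:
    """Hypothetical record of one change in a graph."""
    page: str
    author: str
    text: str


def ai_edits_by_page(edits):
    """Hypothetical helper: group the text of AI-attributed edits by page."""
    grouped = defaultdict(list)
    for edit in edits:
        # Assumption: the AI author's display name contains "(AI)".
        if "(AI)" in edit.author:
            grouped[edit.page].append(edit.text)
    return dict(grouped)


# Made-up sample data.
edits = [
    Edit("Roadmap", "Sam", "Draft goals"),
    Edit("Roadmap", "Sam (AI)", "Summarize open questions"),
    Edit("Reading list", "Sam (AI)", "Add two titles"),
]

for page, texts in ai_edits_by_page(edits).items():
    print(page, texts)
```

Grouping by page lets you check each AI change in the context where it was made.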

To get started, add the connector, sign in to Roam, and pick the graphs Claude should use.

Tools

  • add_comment
  • append_to_daily_note
  • create_block
  • create_page
  • datalog_query
  • delete_block
  • delete_page
  • get_backlinks
  • get_block
  • get_comments
  • get_graph_guidelines
  • get_page
  • list_graphs
  • move_block
  • roam_query
  • search
  • search_templates
  • setup_new_graph
  • update_block
  • update_page

Only use plugins from developers you trust. Anthropic does not control which tools developers make available and cannot verify that they will work as intended or that they won’t change.
