Robin (Workplace)

Robin is the workplace platform teams use to manage desks, rooms, and hybrid office schedules, and to optimize how their workplace is planned and used.

Robin connects Claude to your workplace, so you can book desks and plan how your office is used, in plain language.

Desk booking:

- Find a free desk on any floor for a given day or time window, optionally filtered by amenities.

- Check whether specific desks can be booked, and see the policy reason when one can't be.

- Book a desk for yourself, or for a colleague if you have delegate permission. Then extend, shorten, move or cancel the booking.

- See your upcoming bookings, plus patterns like your usual desk and the days you're normally in.

- Look up office locations, floors, building hours and closed days, and find people, desks or spaces by name.
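
The search and availability checks above can be pictured with a minimal sketch. This is not Robin's implementation: the Desk class, the building hours, the closed day, the reason strings and both function names are hypothetical, and the sketch assumes each booking starts and ends on the same day.

```python
from dataclasses import dataclass, field
from datetime import date, datetime, time

# Assumed building hours and closed days (illustrative values only).
OPENS, CLOSES = time(8), time(18)
CLOSED_DAYS = {date(2025, 12, 25)}


@dataclass
class Desk:
    """Hypothetical desk record, not Robin's schema."""
    name: str
    floor: int
    amenities: set
    bookings: list = field(default_factory=list)  # (start, end) pairs


def unavailable_reason(desk, start, end):
    """Hypothetical helper: return why the desk can't be booked, or None."""
    if start.date() in CLOSED_DAYS:
        return "building closed"
    if start.time() < OPENS or end.time() > CLOSES:
        return "outside building hours"
    # Two windows overlap when each one starts before the other ends,
    # so back-to-back bookings are allowed.
    if any(start < b_end and b_start < end for b_start, b_end in desk.bookings):
        return "already booked"
    return None


def find_free_desks(desks, start, end, amenities=frozenset(), floor=None):
    """Hypothetical helper: names of bookable desks with every requested amenity."""
    return [
        d.name
        for d in desks
        if (floor is None or d.floor == floor)
        and set(amenities) <= d.amenities
        and unavailable_reason(d, start, end) is None
    ]


desks = [
    Desk("2A", 2, {"monitor"},
         [(datetime(2025, 3, 3, 9), datetime(2025, 3, 3, 12))]),
    Desk("2B", 2, {"monitor", "standing"}),
    Desk("3A", 3, set()),
]
start, end = datetime(2025, 3, 3, 10), datetime(2025, 3, 3, 14)
print(find_free_desks(desks, start, end, {"monitor"}))  # ['2B']
print(unavailable_reason(desks[0], start, end))         # already booked
```

Returning a reason instead of a plain yes or no lets one check serve both the search and the explanation of why a desk is unavailable.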

Workplace planning, for workplace teams with Robin's planning permissions:

- Stack planning: see how a building's desks divide across floors and departments. Save stack plans with alternative options, and compare proposed allocations against floor capacity. Includes a visual stack-plan panel.

- Scenario planning: draft seat assignments on a building's floor plan without touching the live plan. Review exactly what would change, including any bookings it would cancel. Invite collaborators to review, then publish when you're ready.
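
Both planning features come down to a comparison: a proposed allocation against floor capacity, and a draft against the live plan. Here is a rough sketch of each. The data shapes, function names and sample values are hypothetical.

```python
def over_capacity(allocation, capacity):
    """Hypothetical helper: map each overfull floor to its excess desk count.

    allocation: {floor: {department: desks}}, capacity: {floor: desks}
    """
    totals = {floor: sum(depts.values()) for floor, depts in allocation.items()}
    return {
        floor: total - capacity[floor]
        for floor, total in totals.items()
        if total > capacity[floor]
    }


def preview_draft(live, draft):
    """Hypothetical helper: report which seat assignments publishing would change.

    live, draft: {desk: person}.
    Neither plan is modified.
    """
    changes = {
        desk: (live.get(desk), draft.get(desk))  # (before, after)
        for desk in sorted(live.keys() | draft.keys())
        if live.get(desk) != draft.get(desk)
    }
    return changes


allocation = {1: {"Sales": 30, "Support": 15}, 2: {"Engineering": 55}}
capacity = {1: 50, 2: 48}
print(over_capacity(allocation, capacity))  # {2: 7}

live = {"2A": "ana", "2B": "ben"}
draft = {"2A": "ana", "2C": "ben"}
changes = preview_draft(live, draft)
print(changes)    # {'2B': ('ben', None), '2C': (None, 'ben')}
```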

Claude acts as the signed-in user, within that user's Robin permissions and your organization's booking policies. It asks for confirmation before booking, changing or cancelling anything, and always shows a draft's changes before publishing to the live floor plan.
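
One way to picture these safeguards is as a series of gates that an action must pass before anything changes. In this sketch the action names, the order of the checks, the callbacks and the result strings are all hypothetical; it illustrates the described behavior, not how Claude or Robin enforce it.

```python
# Assumed set of actions that change data and so need confirmation.
CHANGING_ACTIONS = {"book", "change", "cancel", "publish"}


def perform(action, summary, permissions, policy_check, confirm, execute):
    """Hypothetical gate: permission, then policy, then confirmation."""
    if action not in permissions:
        return "denied: missing permission"
    reason = policy_check(action)  # a reason string, or None if allowed
    if reason:
        return f"denied: {reason}"
    # The summary is what the user reviews, e.g. a draft's list of changes.
    if action in CHANGING_ACTIONS and not confirm(summary):
        return "not confirmed"
    execute()
    return "done"


log = []
result = perform(
    "book",
    "Book desk 2B, 10:00 to 14:00",
    permissions={"book", "cancel"},
    policy_check=lambda action: None,  # stand-in: no policy blocks this
    confirm=lambda summary: True,      # stand-in: the user says yes
    execute=lambda: log.append("booked 2B"),
)
print(result, log)  # done ['booked 2B']
```

Running the permission and policy checks first means the user is never asked to confirm an action that would be refused anyway.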

Tools

  • graphql-mcp-server-add-stack-plan-variation
  • graphql-mcp-server-add-users-to-draft-queue
  • graphql-mcp-server-assign-people
  • graphql-mcp-server-book-desk
  • graphql-mcp-server-check-desk-availability
  • graphql-mcp-server-create-allocation
  • graphql-mcp-server-create-building-draft
  • graphql-mcp-server-create-stack-plan
  • graphql-mcp-server-discard-stack-plan
  • graphql-mcp-server-end-or-cancel-desk-reservation
  • graphql-mcp-server-find-available-desks
  • graphql-mcp-server-find-desks
  • graphql-mcp-server-find-people
  • graphql-mcp-server-find-people-for-draft
  • graphql-mcp-server-find-reports
  • graphql-mcp-server-get-building-hours
  • graphql-mcp-server-get-building-live-state
  • graphql-mcp-server-get-building-overview
  • graphql-mcp-server-get-current-user-info
  • graphql-mcp-server-get-department-overview
  • graphql-mcp-server-get-departments
  • graphql-mcp-server-get-draft-assignments
  • graphql-mcp-server-get-draft-collaborators
  • graphql-mcp-server-get-draft-data

Only use plugins from developers you trust. Anthropic does not control which tools developers make available and cannot verify that they will work as intended or that they won’t change.
