Roboflow

Build, search, and run computer vision with Roboflow

Connect your AI agent to Roboflow and turn it into a computer vision expert. Once connected, your agent gains Roboflow tools and skills: it can manage datasets, train models, run inference, and build workflows, helping you assemble your computer vision pipeline with less friction.

Tools

  • agent_chat
  • agent_conversation_get
  • agent_conversations_list
  • agent_workflow_publish
  • annotation_batches_get
  • annotation_batches_list
  • annotation_jobs_create
  • annotations_save
  • async_tasks_get
  • autolabel_job_get
  • autolabel_start
  • devices_create
  • devices_get
  • devices_get_config
  • devices_get_config_history
  • devices_get_default_config
  • devices_get_events
  • devices_get_logs
  • devices_get_telemetry
  • devices_list
  • devices_streams_get
  • devices_streams_list
  • devices_update_config
  • image_upload

Only use plugins from developers you trust. Anthropic does not control which tools developers make available and cannot verify that they will work as intended or that they won’t change.

Other plugins

Supabase

Auto-connect

Manage databases, authentication, and storage

Vercel

Auto-connect

Analyze, debug, and manage projects and deployments

Superpowers

Core skills library for Claude Code: TDD, debugging, collaboration patterns, and proven techniques

Datadog

Auto-connect

Debug and resolve issues using Datadog telemetry

Netlify

Create, deploy, manage, and secure websites on Netlify

Sentry

Search, query, and debug errors intelligently
