Rocket Lawyer

Attorney access for contract reviews & legal protection

Rocket Lawyer brings legal protection into your Claude workflow. Link your Rocket Lawyer membership (or create one here) and get help with your legal matter inside Claude. Whether you have a quick question, a complex situation, or a document that needs a closer look, Claude can now connect you directly with Rocket Lawyer’s network of attorneys to talk it through. There's no need to switch apps or start over somewhere else.

Have a legal question or a situation that calls for an attorney's judgment? Just describe it to Claude, and you'll be matched with a Rocket Lawyer attorney in your jurisdiction.

You can also upload a contract and ask Claude to flag anything that looks risky. If you want an attorney's second opinion, Claude can escalate the review straight to the attorney you were matched with.

Whichever route you take, you can book time directly with an attorney in Rocket Lawyer's network without leaving the chat.

Legal protection on your terms: one membership, with legal AI and qualified attorneys at the ready, now available where you already work.

Requires a Rocket Lawyer account (free to start).

Tools

  • ask_an_attorney
  • check_entitlement
  • create_consult
  • get_all_questions
  • get_attorney_availability
  • get_practice_areas
  • get_question_status
  • get_rocketlawyer_legal_options
  • prepare_document_upload
  • submit_consult

Only use plugins from developers you trust. Anthropic does not control which tools developers make available and cannot verify that they will work as intended or that they won’t change.

Wispr Flow

Auto-connect

Your meetings, notes, and tasks from Wispr Flow, now available as native context for Claude.

Notion

Auto-connect

Connect your Notion workspace to search, update, and power workflows across tools

Atlassian

Auto-connect

Search, read and update Jira, Confluence, Bitbucket, Loom and other Atlassian apps with your existing Atlassian permissions.

HubSpot

Auto-connect

CRM context for every answer, insight, and action

Linear

Auto-connect

Manage issues, projects & team workflows in Linear

Granola

Auto-connect

The AI notepad for meetings, now in Claude. Ask about your notes, transcripts and meeting context.
