RocketReach

Find the right people and companies with rich search and buyer signals; access verified emails, phone numbers, and social profiles; and enrich accounts, all through the one-click RocketReach MCP server integration for Claude Code and Cowork.

What’s included

  • build-list: Build a list of people or companies by filtering on title, seniority, department, industry, company size, location, and more. Returns a structured table you can export.
  • enrich-company: Look up a company profile by name, domain, LinkedIn URL, or ticker symbol. Returns a complete company profile that includes domain, employee count, location, revenue, industry, and other firmographic d…
  • enrich-person: Look up a person's profile by name, email, phone, LinkedIn URL, NPI number, or name + employer. Returns their profile and verified contact info (emails, phones).
  • prospect: Describe your ideal customer in plain English and get a ranked table of decision-makers with verified contact data.
  • verify-email: Check whether an email address you already have is deliverable. Confirms the format, checks that the domain accepts mail, and probes the mailbox on the receiving mail server. Returns valid, invalid, catchall,…
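
The three verify-email checks (format, domain, mailbox) can be sketched roughly as follows. This is a minimal illustration of a common SMTP-probing approach, not RocketReach's implementation. All function names, the format regex, the sender address, the reply-code groupings, the random-address test for catch-all domains, and the use of None for an inconclusive result are assumptions. The mail-host lookup is passed in because Python's standard library has no MX resolver.

```python
import re
import smtplib
import uuid
from typing import Callable, List, Optional

# Assumption: a deliberately loose format check, not full RFC 5322 parsing.
EMAIL_RE = re.compile(r"[^@\s]+@([^@\s]+\.[^@\s]+)")
ACCEPTED = {250, 251}       # Assumption: RCPT TO replies treated as accepted
REJECTED = {550, 551, 553}  # Assumption: RCPT TO replies treated as rejected


def smtp_rcpt_code(host: str, address: str) -> int:
    """Hypothetical probe: return the RCPT TO reply code without sending mail."""
    with smtplib.SMTP(host, 25, timeout=10) as smtp:
        smtp.ehlo_or_helo_if_needed()
        smtp.mail("probe@example.com")  # placeholder sender address
        code, _ = smtp.rcpt(address)
    return code


def classify_email(
    address: str,
    mail_hosts: Callable[[str], List[str]],
    probe: Callable[[str, str], int] = smtp_rcpt_code,
) -> Optional[str]:
    """Hypothetical classifier; None means the probe was inconclusive."""
    # 1. Format check.
    match = EMAIL_RE.fullmatch(address)
    if not match:
        return "invalid"

    # 2. Domain check: the domain needs at least one host that takes mail.
    domain = match.group(1)
    hosts = mail_hosts(domain)
    if not hosts:
        return "invalid"

    # 3. Mailbox probe against the first host.
    try:
        code = probe(hosts[0], address)
        if code in REJECTED:
            return "invalid"
        if code not in ACCEPTED:
            return None  # e.g. a temporary 4xx reply
        # A server that also accepts a random mailbox accepts everything.
        decoy_code = probe(hosts[0], f"{uuid.uuid4().hex}@{domain}")
    except OSError:  # covers socket errors and smtplib.SMTPException
        return None
    if decoy_code in ACCEPTED:
        return "catchall"
    return "valid" if decoy_code in REJECTED else None


# Offline usage with stand-ins for DNS and the mail server.
def fake_hosts(domain: str) -> List[str]:
    return ["mx.example.com"] if domain == "example.com" else []


def fake_probe(host: str, address: str) -> int:
    return 250 if address == "ada@example.com" else 550


print(classify_email("ada@example.com", fake_hosts, fake_probe))  # valid
print(classify_email("bob@example.com", fake_hosts, fake_probe))  # invalid
```

The second probe is what separates valid from catchall: if a server accepts a made-up mailbox, its acceptance of the real address says nothing about whether that mailbox exists.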

HubSpot

Auto-connect

CRM context for every answer, insight, and action.

Shopify

Build, manage, and analyze your Shopify store.

monday.com

Auto-connect

Project management and CRM with monday.com, covering projects, tasks, portfolios, boards, workflows, milestones, dependencies, forms, dashboards, cross-project portfolio status, and critical paths.

Small Business

Pre-built workflows to help you run and grow your small business. Supports most of the tools you already use. You approve every step that touches money or customers. Install it, then ask Claude to help you get onboarded.

Apollo.io

Auto-connect

Find leads by hiring and funding signals, enrich contacts, and manage outreach sequences.

Salesforce - Beta

Sell, serve, and operate at scale with Salesforce.
