RocketReach

Verified work emails and phone numbers from 700M+ contacts

Find verified work emails, phone numbers and company data without leaving the conversation. RocketReach searches 700M+ professional profiles and 60M companies to support sales prospecting, lead generation, recruiting, enrichment and research.

Use it to:

- Find the right person at a company and get their email address and phone number

- Build prospect and lead lists by title, seniority, department, location, skills and years of experience, as well as by company size, revenue and industry

- Find companies that match your ideal customer profile by industry, headcount, revenue, funding, growth, location and tech stack

- Prospect on signals: companies hiring for specific roles, company news such as funding, recent job changes or promotions, and buyer intent (the depth of intent data depends on your plan)

- Enrich an existing list from LinkedIn URLs, names and employers, email addresses or NPI numbers

- Source candidates for recruiting by title, skills, experience, education and location

- Get company profiles with description, industry, employee count, revenue, founded year, tech stack and social links

- Check whether an email address is verified and can receive mail
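Enriching an existing list works from any of four identifier types: a LinkedIn URL, a name plus employer, an email address or an NPI number. Here is a minimal sketch of how you might pre-sort your own list before handing it over. The column names (`linkedin_url`, `email`, `npi`, `name`, `employer`), the helper `pick_identifier` and the priority order are all hypothetical choices for illustration, not RocketReach's input format.

```python
import re

# Loose shape checks only; they do not prove a value is real or deliverable.
LINKEDIN_RE = re.compile(r"https?://([a-z]{2,3}\.)?linkedin\.com/in/[^/\s]+/?", re.I)
EMAIL_RE = re.compile(r"[^@\s]+@[^@\s]+\.[^@\s]+")
NPI_RE = re.compile(r"[0-9]{10}")  # an NPI is a 10-digit number


def pick_identifier(row):
    """Hypothetical helper: return (kind, value) for the first usable
    identifier in a row, or None if the row has nothing to enrich from."""
    # Column names and priority order below are assumptions.
    def field(key):
        return (row.get(key) or "").strip()

    if LINKEDIN_RE.fullmatch(field("linkedin_url")):
        return ("linkedin_url", field("linkedin_url"))
    if EMAIL_RE.fullmatch(field("email")):
        return ("email", field("email").lower())
    if NPI_RE.fullmatch(field("npi")):
        return ("npi", field("npi"))
    # A name is only treated as usable when paired with an employer.
    if field("name") and field("employer"):
        return ("name_employer", (field("name"), field("employer")))
    return None


rows = [
    {"email": "Jane@Example.com"},
    {"name": "Jane Doe", "employer": "Example Inc"},
    {"name": "Jane Doe"},
]
for row in rows:
    print(pick_identifier(row))
```

Rows that come back as `None` have no usable identifier and are worth fixing before you attempt enrichment.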

Try for free at rocketreach.co

Tools

  • account
  • check_person_status
  • company_lookup
  • company_search
  • person_lookup
  • person_search
  • ping
  • profile_company_lookup
  • email_verify
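To give a sense of how one of these tools gets invoked, here is a minimal sketch, assuming the plugin exposes them over the Model Context Protocol (MCP), where a client sends a JSON-RPC 2.0 `tools/call` request. The tool names come from the list above; the helper `build_tool_call` is hypothetical, and `<argument_name>` is a placeholder, since the listing does not show input schemas.

```python
import json

# Tool names copied from the listing.
TOOLS = {
    "account", "check_person_status", "company_lookup", "company_search",
    "person_lookup", "person_search", "ping", "profile_company_lookup",
    "email_verify",
}


def build_tool_call(request_id, name, arguments):
    """Hypothetical helper: build an MCP-style tools/call request.
    Assumes the plugin speaks MCP; this only builds the message, it sends nothing."""
    if name not in TOOLS:
        raise ValueError(f"unknown tool: {name}")
    return {
        "jsonrpc": "2.0",
        "id": request_id,
        "method": "tools/call",
        "params": {"name": name, "arguments": arguments},
    }


# Replace "<argument_name>" with the name from the tool's input schema.
request = build_tool_call(1, "email_verify", {"<argument_name>": "jane@example.com"})
print(json.dumps(request, indent=2))
```

In normal use Claude chooses and calls the tools for you. Under MCP, the real argument names are published in each tool's input schema, which a client can read with a `tools/list` request.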

Only use plugins from developers you trust. Anthropic does not control which tools developers make available and cannot verify that they will work as intended or that they won’t change.

HubSpot

Auto-connect

CRM context for every answer, insight, and action

By HubSpot

Shopify

Build, manage, and analyze your Shopify store

By Shopify

monday.com

Auto-connect

Project management and CRM covering projects, tasks, portfolios, boards, workflows, milestones, dependencies, forms, dashboards, cross-project portfolio status, and critical paths.

By monday.com

Small Business

Pre-built workflows to help you run and grow your small business. Supports most of the tools you already use. You approve every step that touches money or customers. Install it, then ask Claude to help you get onboarded.

Skills · anthropics/knowledge-work-plugins

[Retiring] Intuit QuickBooks

Retiring January 2027. Send QuickBooks invoices, estimates and payment links; get reports, bills, customers, leads, payroll, benchmarks and loans. Move to Intuit QuickBooks to keep working in Claude.

By Intuit QuickBooks

Apollo.io

Auto-connect

Find leads by hiring and funding signals, enrich contacts, and manage outreach sequences

By Apollo.io
