Rockhopper

The audit trail and governance layer for every file your team and your AI touch.

How it works

Rockhopper MCP (Model Context Protocol) connects your governed spreadsheets, presentations, and documents to your AI assistant, so the assistant can pull the latest version, change history, and approval status of your critical files while you work.

Use Rockhopper MCP when your files are part of a bigger task:

- Preparing reports or board decks: Pull the latest approved version of a model or metric directly into your draft, so you’re never working from a stale copy.

- Reviewing changes before sign-off: See exactly what changed between versions, down to the cell, and whether each edit was made by a person or an AI agent.

- Managing approvals: Request, approve, or cancel a review on a specific version without leaving your workflow.

- Catching up on discussion: Read, reply to, and resolve comment threads on a file in one place, instead of hunting through email and chat.
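
To make the cell-level review use case concrete, here is a minimal sketch of comparing two versions and labeling who made each edit. It assumes a version can be modeled as a mapping from cell address to value; the CellChange type, the diff_versions helper, the editor labels, and the sample data are all hypothetical and are not Rockhopper’s actual data model.

```python
from dataclasses import dataclass


@dataclass(frozen=True)
class CellChange:
    """Hypothetical record of one changed cell."""
    cell: str
    old: object
    new: object
    editor: str  # assumed labels: "person", "agent", or "unattributed"


def diff_versions(old, new, editors):
    """Return one CellChange per cell whose value differs between versions."""
    changes = []
    # The union of keys also catches cells that were added or removed.
    for cell in sorted(old.keys() | new.keys()):
        before, after = old.get(cell), new.get(cell)
        if before != after:
            # Cells with no recorded editor are flagged rather than guessed.
            editor = editors.get(cell, "unattributed")
            changes.append(CellChange(cell, before, after, editor))
    return changes


# Made-up sample data for illustration only.
v1 = {"Revenue!B2": 1200, "Revenue!B3": "=B2*0.1", "Revenue!A1": "FY"}
v2 = {"Revenue!B2": 1350, "Revenue!B3": "=B2*0.12", "Revenue!A1": "FY",
      "Revenue!B4": "=B2-B3"}
editors = {"Revenue!B2": "person", "Revenue!B3": "agent"}

changes = diff_versions(v1, v2, editors)
for change in changes:
    print(f"{change.cell}: {change.old!r} -> {change.new!r} ({change.editor})")
```

Comparing formulas as text, as this sketch does, surfaces a changed assumption even when the reviewer would otherwise see only the computed result.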

Search and citations:

Your AI assistant can search your enrolled files by name, comment text, or version notes, then cite the specific version, change, or comment it’s drawing from. No more switching tabs to find “which version is final” or “who changed this number.”
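
For a rough idea of what such a search looks like on the wire, this sketch builds the JSON-RPC 2.0 tools/call message that MCP clients use to invoke a tool. The tool name search_files is one Rockhopper publishes; the make_tool_call helper and the search text are the sketch's own, and the argument name is left as a placeholder, since the real argument names come from the input schema the server returns for tools/list.

```python
import json


def make_tool_call(request_id, name, arguments):
    """Hypothetical helper: serialize an MCP tools/call request."""
    return json.dumps({
        "jsonrpc": "2.0",
        "id": request_id,  # lets the client match the response to this request
        "method": "tools/call",
        "params": {"name": name, "arguments": arguments},
    })


# Replace the placeholder with the argument name from the tool's input schema.
message = make_tool_call(1, "search_files", {"<argument name from tools/list>": "board deck"})
print(message)
```

In normal use your assistant composes and sends these calls for you; the sketch only shows the shape of the request.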

The difference:

You no longer have to dig through folders or ask around to confirm what’s current: your AI pulls the right version and its full history automatically. You stay focused on the work, knowing exactly where every number came from.

Rockhopper MCP works on files from Microsoft OneDrive, SharePoint, or Google Drive that are enrolled in your Rockhopper workspace. Rockhopper does not edit cell data or formulas directly.

Tools

  • add_comment
  • approve_review
  • cancel_review
  • create_review_request
  • create_version
  • discard_changes
  • get_cell_history
  • get_file_comments
  • get_file_versions
  • get_reviews
  • get_unattributed_changes
  • list_files
  • search_files
  • search_drive_files
  • list_unenrolled_files
  • connect_microsoft
  • microsoft_link_status
  • disconnect_microsoft
  • connect_google
  • google_link_status
  • disconnect_google
  • reply_to_comment
  • resolve_comment
  • enroll_file

Only use plugins from developers you trust. Anthropic does not control which tools developers make available and cannot verify that they will work as intended or that they won’t change.
