Rome2Rio

Discover how to get anywhere

Rome2Rio helps you figure out how to get anywhere in the world.

Ask about any trip, from a local route to a global journey, and instantly see ways to get there by train, bus, ferry, car, plane, or a combination of these, all in one place. The map makes it easy to view and compare your travel options.

You’ll get clear, door-to-door route options with travel times, connections, and estimated prices. When available, Rome2Rio also shows schedules and ticket details so you can plan with confidence.

Whether you’re comparing transport modes, mapping a complex itinerary, or deciding on the go, Rome2Rio helps you understand your options and choose the best way to get there.

Tools

  • get-routes
  • get-schedules

Only use plugins from developers you trust. Anthropic does not control which tools developers make available and cannot verify that they will work as intended or that they won’t change.

PlaceCall

Make phone calls to US businesses with an AI caller: book an appointment, reserve a restaurant table, or ask a question. You confirm each call and get back what the business said.

By VOYGR

AccuWeather®

Hyper-local forecasts & alerts

By AccuWeather Inc.

SlickTrip

Search flights, hotels and seats, then get alerted the moment a price drops.

By SlickTrip

eDreams

Find flights and hotels

By eDreams ODIGEO

Mapbox

Location infrastructure for AI. Build maps, dashboards, and apps with live location data.

By Mapbox

LetsFG | Book the best flights or hotels

Don't book before checking here: the same hotels often 20% cheaper, every airline in the world, and real trip costs. Then we book it for you.

By LetsFG