Rootly

Full-lifecycle incident management from your IDE. Prevent incidents before deploy, respond in real time, and learn from post-mortems, all powered by Rootly.

Full-lifecycle incident management: deploy safety, incident response, on-call management, and retrospectives.

What’s included

  • action: Manage incident action items from the terminal. Subcommands are list (the default, showing your open action items) and add <incident> "<summary>" (create one on an incident). Use to capture follow-ups during or aft…
  • alert: Triage a Rootly alert by short ID. Pulls the alert record, its event timeline, related alerts in the same group, and any incident the alert is attached to. Use when a page comes in and you want contex…
  • announce: Draft a stakeholder-facing status update for an active incident, then post it after explicit confirmation. Useful for incident commanders pushing public-status-page or internal updates without opening…
  • ask: Ask natural-language questions about incidents, on-call, services, and reliability data. Translates your question into Rootly API calls and returns structured answers.
  • brief: Generate a concise stakeholder brief for an incident. Creates an executive summary with key details, impact, timeline, and current status.
  • cover: Offer to cover someone else's on-call shift. Lists upcoming shifts on a team or schedule and creates an override placing you on the chosen one after explicit confirmation. Write action - never execute…

  • deploy-guardian: Deployment safety specialist for blast-radius analysis, downstream dependency checks, and cross-team coordination planning.
  • incident-investigator: Deep production-incident investigator for root-cause analysis, evidence gathering, and remediation planning beyond the initial response brief.
  • retro-analyst: Reliability pattern analyst for retrospectives, recurring-incident clustering, and systemic improvement recommendations.

  • PreToolUse: Runs before a tool call
  • SessionStart: Runs when a session starts
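
The listing names the two hook events but not what the plugin does in them. As a minimal sketch of how such hooks could support deploy safety, the handler below reports open incidents at session start and blocks deploy-like shell commands while an incident is open. It assumes Claude Code's command-hook convention (a JSON event on stdin, exit code 2 to block a tool call). The name run_hook, the DEPLOY_PREFIXES list, the incidents argument, and the blocking policy itself are hypothetical, not Rootly's actual hook logic.

```python
import json
import sys

# Hypothetical: command prefixes this sketch treats as deploys.
DEPLOY_PREFIXES = ("git push", "kubectl apply")


def run_hook(raw_event, incidents):
    """Hypothetical handler: return the exit code for one hook event.

    raw_event is the JSON text of the event (assumed to arrive on stdin).
    incidents is a list of open incident IDs, fetched elsewhere.
    """
    event = json.loads(raw_event)
    name = event.get("hook_event_name")

    if name == "SessionStart":
        # Print a one-line status summary and let the session continue.
        print(f"Open incidents: {len(incidents)}")
        return 0

    if name == "PreToolUse" and event.get("tool_name") == "Bash":
        command = event.get("tool_input", {}).get("command", "").strip()
        if incidents and command.startswith(DEPLOY_PREFIXES):
            # Assumed convention: exit code 2 blocks the call, stderr says why.
            print(f"Deploy blocked, open incidents: {', '.join(incidents)}",
                  file=sys.stderr)
            return 2

    # Any other event or command passes through unchanged.
    return 0
```

A hook script built this way would look up the open incidents and then end with sys.exit(run_hook(sys.stdin.read(), incidents)). Passing the incident list in as an argument keeps the decision logic testable without network access.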

Supabase

Auto-connect

Manage databases, authentication, and storage

Vercel

Auto-connect

Analyze, debug, and manage projects and deployments

Atlassian

Auto-connect

Search, read and update Jira, Confluence, Bitbucket, Loom and other Atlassian apps with your existing Atlassian permissions.

Superpowers

Core skills library for Claude Code: TDD, debugging, collaboration patterns, and proven techniques

Linear

Auto-connect

Manage issues, projects & team workflows in Linear

Playwright

Browser automation and end-to-end testing MCP server by Microsoft. Enables Claude to interact with web pages, take screenshots, fill forms, click elements, and perform automated browser testing workflows.
