Rootly

Connect AI agents to Rootly for incident management, on-call, and reliability data

The Rootly MCP server gives MCP clients (Claude, Cursor, Windsurf, Gemini, and others) access to the Rootly incident management platform.

Agents can query and manage incidents, alerts, on-call schedules and overrides, teams, services, workflows, retrospectives, and reliability metrics through the Rootly API. The server supports OAuth2 login or API token authentication, full and slim tool profiles, and an optional read-only mode for analytics-focused teams.
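To illustrate the idea behind a read-only mode, here is a minimal client-side sketch that keeps only the tools marked as non-modifying. It relies on the readOnlyHint tool annotation from the MCP specification. It is not Rootly's implementation: the read_only_tools helper and the sample data are hypothetical.

```python
def read_only_tools(tools):
    """Hypothetical helper: keep tools annotated with readOnlyHint=True."""
    # A missing annotation is treated as "may modify data", so the tool is dropped.
    return [
        tool
        for tool in tools
        if (tool.get("annotations") or {}).get("readOnlyHint", False)
    ]


# Trimmed sample tool entries,
# not real output from the Rootly server.
sample_tools = [
    {"name": "example_read_tool", "annotations": {"readOnlyHint": True}},
    {"name": "example_write_tool", "annotations": {"readOnlyHint": False}},
    {"name": "example_unannotated_tool"},
]

allowed = [tool["name"] for tool in read_only_tools(sample_tools)]
print(allowed)  # ['example_read_tool']
```

Annotations are only hints supplied by the server, so a filter like this narrows what an agent sees but does not enforce access control.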

Tools

  • attach_alert
  • check_responder_availability
  • collect_incidents
  • create_alert
  • create_alert_event
  • create_alert_group
  • create_alert_route
  • create_alert_routing_rule
  • create_alert_urgency
  • create_alerts_source
  • create_catalog
  • create_catalog_entity
  • create_cause
  • create_custom_field
  • create_custom_form
  • create_dashboard
  • create_environment
  • create_escalation_level
  • create_escalation_level_paths
  • create_escalation_path
  • create_escalation_policy
  • create_form_field
  • create_form_field_option
  • create_form_set
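An MCP client invokes any of these tools by name with a JSON-RPC 2.0 tools/call request. A minimal sketch of building that message, assuming the transport and authentication are handled elsewhere: the build_tool_call helper is hypothetical, and the argument name and value are placeholders.

```python
import itertools
import json

# Each JSON-RPC request gets its own id so responses can be matched to it.
_request_ids = itertools.count(1)


def build_tool_call(name, arguments):
    """Hypothetical helper: build an MCP tools/call request as a dict."""
    return {
        "jsonrpc": "2.0",
        "id": next(_request_ids),
        "method": "tools/call",
        "params": {"name": name, "arguments": arguments},
    }


# Replace the placeholders with arguments from the tool's inputSchema.
request = build_tool_call("create_alert", {"<argument_name>": "<value>"})
print(json.dumps(request, indent=2))
```

The actual argument names come from each tool's inputSchema, which the server returns in its tools/list response.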

Only use plugins from developers you trust. Anthropic does not control which tools developers make available and cannot verify that they will work as intended or that they won’t change.
