Rootly

Incident response, alert triage, deploy checks, service health, on-call, communications, and retrospectives.

What’s included

  • alert-triage: Assess a Rootly alert or alert group and recommend opening an incident, attaching it to one, waiting with a clear recheck condition, or dismissing verified noise. Use for pages and alerts before the i…
  • deploy-check: Assess a proposed deploy using its diff, review and test evidence, rollout safeguards, and Rootly incident context. Recommend GO, CAUTION, or NO-GO with reasons; use before deploying a branch, PR, rel…
  • incident-communications: Draft responder, executive, customer, or incident commander handoff updates from Rootly incident evidence. Use for stakeholder briefs and status-update drafts; distinguish confirmed impact from intern…
  • incident-response: Investigate outages and active incidents with Rootly context. Use when asked to investigate a failure, assess impact, compare simultaneous incidents, choose mitigation or responders, or decide whether…
  • on-call: Look up Rootly on-call coverage and personal shifts, prepare shift handoffs, and recommend coverage changes using schedule, workload, expertise, and explicit availability. Use for shifts, handoffs, sw…
  • retrospective: Prepare a Rootly post-incident review with sourced metadata, timeline, impact evidence, facilitation questions, and action proposals. Use for retrospectives and incident action-item reviews; preserve…
  • service-health: Assess whether a service is down, healthy, or deteriorating from errors, latency, traffic, and their baselines. Use for zero-traffic questions, recurring spikes, health checks and trends, service or o…
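
The service-health entry describes comparing errors, latency, and traffic against their baselines. The sketch below shows one way such a comparison could look; it is not the plugin's actual logic. The Signals type, the assess_health function, every threshold, and the extra "unknown" outcome are hypothetical choices made for illustration.

```python
from dataclasses import dataclass


@dataclass(frozen=True)
class Signals:
    """Hypothetical snapshot of one service over a time window."""
    error_rate: float        # fraction of failed requests, 0.0 to 1.0
    latency_ms: float        # a representative latency, such as p95
    requests_per_min: float  # traffic volume


# Assumed thresholds, not values taken from Rootly.
DOWN_ERROR_RATE = 0.5  # at or above this, treat the service as down
DRIFT_FACTOR = 2.0     # how far from baseline counts as deterioration
ERROR_FLOOR = 0.01     # error rates at or below this never count as drift


def assess_health(current: Signals, baseline: Signals) -> str:
    """Hypothetical classifier: down, deteriorating, healthy, or unknown."""
    if current.requests_per_min == 0:
        # Zero traffic suggests an outage only if traffic is normally expected.
        return "down" if baseline.requests_per_min > 0 else "unknown"
    if current.error_rate >= DOWN_ERROR_RATE:
        return "down"

    errors_up = current.error_rate > max(
        DRIFT_FACTOR * baseline.error_rate, ERROR_FLOOR
    )
    latency_up = current.latency_ms > DRIFT_FACTOR * baseline.latency_ms
    traffic_down = (
        current.requests_per_min < baseline.requests_per_min / DRIFT_FACTOR
    )
    if errors_up or latency_up or traffic_down:
        return "deteriorating"
    return "healthy"
```

The baseline matters most in the zero-traffic case: a service that is normally idle in that window gives no evidence either way, so the sketch reports "unknown" rather than "down".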

  • /action: Rootly action; alias for retrospective
  • /alert: Rootly alert; alias for alert-triage
  • /announce: Rootly announce; alias for incident-communications
  • /brief: Rootly brief; alias for incident-communications
  • /cover: Rootly cover; alias for on-call
  • /handoff: Prepare a Rootly shift or incident commander handoff
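
The aliases above form a many-to-one mapping from slash commands to skills, which a minimal sketch can express as a lookup table. The entries come from the list; the ALIASES table and the resolve_alias function are hypothetical and do not reflect how the plugin dispatches commands.

```python
from typing import Optional

# Hypothetical table holding the alias pairs from the list above.
# /handoff is left out because it is not described as an alias.
ALIASES = {
    "/action": "retrospective",
    "/alert": "alert-triage",
    "/announce": "incident-communications",
    "/brief": "incident-communications",
    "/cover": "on-call",
}


def resolve_alias(text: str) -> Optional[str]:
    """Hypothetical helper: return the skill aliased by the first word, if any."""
    words = text.split()
    if not words:
        return None
    return ALIASES.get(words[0])
```

Under these assumptions, /announce and /brief both resolve to incident-communications, while /handoff resolves to nothing.
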

Supabase

Auto-connect

Manage databases, authentication, and storage.

Vercel

Auto-connect

Analyze, debug, and manage projects and deployments.

Atlassian

Auto-connect

Search, read, and update Jira, Confluence, Bitbucket, Loom, and other Atlassian apps with your existing Atlassian permissions.

Linear

Auto-connect

Manage issues, projects, and team workflows in Linear.

Netlify

Create, deploy, manage, and secure websites on Netlify.

Datadog

Auto-connect

Debug and resolve issues using Datadog telemetry.
