RPG Maker Helper by oasis-b

Claude explains your RPG Maker MV or MZ project and finds its bugs across events, switches, items, maps and plugins, using the editor's own terms. Read-only.

What’s included

  • rpg-maker-helper: Use when the user works on an RPG Maker MV or MZ game, asks how something in their project works, why an event, door, quest or switch does not do what they expect, wants bugs found, or wants a map, ev…

  • /bug-hunt: Find bugs in the RPG Maker project and explain how to fix each one in the editor
  • /explain-map: Walk through one RPG Maker map, covering its exits, its events and what happens where
  • /plugin-audit: Check RPG Maker plugin order and conflicts, and sum up what each plugin does
  • /trace: Trace a switch, variable, item or quest through the whole RPG Maker game and find out why something does not happen
  • /world-map: Draw a diagram of every RPG Maker map and how the maps connect
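
To give a feel for the kind of read-only lookup behind /trace and /world-map, here is a minimal sketch that scans one map's event data. It is not the plugin's own code. It assumes the MV/MZ map JSON layout (an events array of pages, each with conditions and a command list) and the command codes 111, 121 and 201. The functions trace_switch and map_exits and the sample map are hypothetical.

```python
# Assumed MV/MZ event command codes and parameter layouts.
CONDITIONAL_BRANCH = 111  # [0, switch_id, value] when the branch tests a switch
CONTROL_SWITCHES = 121    # [first_id, last_id, value], value 0 = ON, 1 = OFF
TRANSFER_PLAYER = 201     # [0, map_id, x, y, ...] for a direct destination


def iter_pages(map_data):
    """Hypothetical helper: yield (event name, page number, page) for one map."""
    for event in map_data["events"]:
        if event is None:  # unused event slots are stored as null
            continue
        for page_no, page in enumerate(event["pages"], start=1):
            yield event["name"], page_no, page


def trace_switch(map_data, switch_id):
    """Hypothetical helper: list where one map reads or sets a switch."""
    hits = []
    for name, page_no, page in iter_pages(map_data):
        cond = page["conditions"]
        # A page can require up to two switches before it becomes active.
        for slot in ("switch1", "switch2"):
            if cond[slot + "Valid"] and cond[slot + "Id"] == switch_id:
                hits.append((name, page_no, "page condition"))
        for cmd in page["list"]:
            p = cmd["parameters"]
            if cmd["code"] == CONTROL_SWITCHES and p[0] <= switch_id <= p[1]:
                hits.append((name, page_no, "set ON" if p[2] == 0 else "set OFF"))
            elif cmd["code"] == CONDITIONAL_BRANCH and p[0] == 0 and p[1] == switch_id:
                hits.append((name, page_no, "branch check"))
    return hits


def map_exits(map_data):
    """Hypothetical helper: map IDs reached by direct Transfer Player commands."""
    return {
        cmd["parameters"][1]
        for _, _, page in iter_pages(map_data)
        for cmd in page["list"]
        if cmd["code"] == TRANSFER_PLAYER and cmd["parameters"][0] == 0
    }


# Hypothetical map with a bug: the lever sets switch 5, the door waits for 6.
sample_map = {"events": [
    None,
    {"name": "Lever", "pages": [{
        "conditions": {"switch1Valid": False, "switch1Id": 1,
                       "switch2Valid": False, "switch2Id": 1},
        "list": [{"code": 121, "parameters": [5, 5, 0]}],
    }]},
    {"name": "Door", "pages": [{
        "conditions": {"switch1Valid": True, "switch1Id": 6,
                       "switch2Valid": False, "switch2Id": 1},
        "list": [{"code": 201, "parameters": [0, 2, 8, 4, 0, 0]}],
    }]},
]}

print(trace_switch(sample_map, 5))  # [('Lever', 1, 'set ON')]
print(trace_switch(sample_map, 6))  # [('Door', 1, 'page condition')]
print(map_exits(sample_map))        # {2}
```

On this map switch 6 is read but never set, which would explain a door that never opens. The sketch covers a single map only; a whole-game trace would also need to look at common events, troop events, script calls and plugin commands.
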