RSVPify

Run your event operations in RSVPify, end-to-end

Run your event operations end-to-end with RSVPify and Claude. This connector lets you build event websites, create registration forms, manage and seat guests, send campaigns, and generate reports without leaving the conversation.

You can use the RSVPify connector to:

• Build a branded event page: "Create a new event website for our Q1 leadership summit on March 12 in Chicago, brand-fetched from acme.com, with a two-question RSVP form."

• Manage the guest list: "Import the attached CSV of 972 guests into the Leadership Summit event. Tag anyone from Acme's exec team as VIP and seat them at the head table."

• Run a campaign to new registrants: "Draft a welcome email to everyone who registered in the last 48 hours and is traveling from New York."

• Generate a custom report or wrap-up: "Give me a wrap-up for the Leadership Summit – attendance, top registration questions, dietary requirements, and revenue"

• Automate manual actions: "For every new registrant, tag them by company from their email domain, tag anyone whose title contains CEO, CFO, or Founder as C-Suite, tag dietary restrictions from the intake question, and flag anyone from our top 20 accounts as VIP."
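
The four tagging rules in the automation prompt above can be sketched as plain logic, which helps when checking what a prompt like that should produce. This is a minimal illustration, not RSVPify's implementation or API: the Registrant fields, the tags_for helper, the tag label formats, the free-mail list, and matching top accounts by email domain are all assumptions.

```python
import re
from dataclasses import dataclass

# Assumption: personal mailbox providers do not identify a company.
FREE_MAIL_DOMAINS = {"gmail.com", "outlook.com", "yahoo.com"}

# Whole-word, case-insensitive match on the titles named in the prompt.
C_SUITE_PATTERN = re.compile(r"\b(ceo|cfo|founder)\b", re.IGNORECASE)


@dataclass
class Registrant:
    """Hypothetical registrant record, not RSVPify's data model."""
    email: str
    title: str = ""
    dietary: str = ""  # assumed comma-separated intake answer


def tags_for(registrant, top_account_domains):
    """Hypothetical helper: return the set of tags for one registrant."""
    tags = set()

    # Rule 1: company tag from the email domain (skipped if there is no "@").
    _, at_sign, domain = registrant.email.rpartition("@")
    domain = domain.strip().lower() if at_sign else ""
    if domain and domain not in FREE_MAIL_DOMAINS:
        tags.add(f"Company: {domain}")

    # Rule 2: C-Suite tag from the job title.
    if C_SUITE_PATTERN.search(registrant.title):
        tags.add("C-Suite")

    # Rule 3: one tag per dietary restriction, ignoring blanks and "none".
    for item in registrant.dietary.split(","):
        item = item.strip().lower()
        if item and item != "none":
            tags.add(f"Diet: {item}")

    # Rule 4: VIP flag, assuming top accounts are listed by lowercase domain.
    if domain in top_account_domains:
        tags.add("VIP")

    return tags


# Hypothetical sample guest and account list.
guest = Registrant("dana@acme.com", "Co-Founder", "Vegan, nut allergy")
print(sorted(tags_for(guest, {"acme.com"})))
# ['C-Suite', 'Company: acme.com', 'Diet: nut allergy', 'Diet: vegan', 'VIP']
```

A keyword rule like this also tags a title such as "Assistant to the CEO" as C-Suite, so it can be worth spelling out exclusions in the prompt.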

Every action RSVPify's in-app Cue assistant can take is available here, so Claude can drive your event program end-to-end.

RSVPify is the event operations platform built for organizers who need simplicity, speed, and powerful automation across the entire event lifecycle. From online invitations and registration to ticketing and check-in, RSVPify handles everything from intimate gatherings to large-scale enterprise programs. With enterprise-grade security, robust branding controls, and bidirectional integrations, it is built to work the way modern event teams do. RSVPify is headquartered in Chicago, Illinois, and is trusted by over half of the Fortune 500. Learn more at rsvpify.com.

Tools

  • add_guests_from_contacts
  • add_party_member
  • assign_guest_to_seat
  • assign_guests_to_table
  • build_agent
  • bulk_group_guests
  • bulk_tag_guests
  • bulk_ungroup_guests
  • bulk_untag_guests
  • bulk_update_import_contacts
  • bulk_update_plus_one_allowance
  • check_in_guest
  • clone_block
  • clone_campaign
  • clone_event
  • clone_form
  • clone_seating_chart
  • clone_section
  • complete_import
  • counts_by
  • create_agenda_item
  • create_block
  • create_campaign
  • create_contact

Only use plugins from developers you trust. Anthropic does not control which tools developers make available and cannot verify that they will work as intended or that they won’t change.
