RT (Request Tracker)

MCP server for RT (Request Tracker): search tickets, manage queues, add comments and replies, and update ticket fields.

Connects Claude to a live RT (Request Tracker) instance via the REST2 API. Supports searching tickets with TicketSQL, reading ticket details and history, creating and updating tickets (including custom fields, custom roles, links, and date fields), adding comments and replies, and looking up queues and users.
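
As a rough picture of a TicketSQL search over REST2, here is a minimal sketch that builds (but does not send) such a request. It is not the plugin's own code. The /REST/2.0/tickets path, the query parameter, the token-style Authorization header, and backslash escaping inside quoted values are assumptions about a typical RT setup. The host, token, queue name, and helper functions are hypothetical.

```python
from urllib.parse import urlencode
from urllib.request import Request


def quote_value(value: str) -> str:
    """Hypothetical helper: wrap a value in single quotes for TicketSQL."""
    # Assumption: backslashes and single quotes are escaped with a backslash.
    escaped = value.replace("\\", "\\\\").replace("'", "\\'")
    return f"'{escaped}'"


def build_search_request(base_url: str, token: str, queue: str, status: str) -> Request:
    """Hypothetical helper: build a GET request for tickets in one queue and status."""
    ticketsql = f"Queue = {quote_value(queue)} AND Status = {quote_value(status)}"
    # urlencode escapes spaces, quotes, and equals signs in the query.
    params = urlencode({"query": ticketsql})
    # Assumption: REST2 serves ticket search at /REST/2.0/tickets.
    url = base_url.rstrip("/") + "/REST/2.0/tickets?" + params
    # Assumption: the instance accepts "Authorization: token <value>".
    return Request(url, headers={"Authorization": f"token {token}"})


# Hypothetical host, token, and queue; nothing is sent over the network.
request = build_search_request("https://rt.example.com/", "EXAMPLE_TOKEN", "General", "open")
print(request.get_method(), request.full_url)
```

Quoting each value before it is placed in the query keeps a queue name that contains an apostrophe from ending the string literal early.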

Tools

  • search_tickets
  • get_ticket
  • get_ticket_history
  • get_transaction
  • get_queue
  • list_queues
  • get_queue_fields
  • lookup_user
  • get_current_user
  • get_ticketsql_grammar
  • create_ticket
  • update_ticket
  • add_comment
  • add_reply
  • get_ticket_attachments
  • get_attachment
  • save_attachment

Only use plugins from developers you trust. Anthropic does not control which tools developers make available and cannot verify that they will work as intended or that they won’t change.
