Rtl Chat Fixer

Fixes jumbled RTL text in Cowork/Claude Desktop chat by teaching Claude how to structure mixed-direction responses for Hebrew, Arabic, Persian, Urdu and other RTL languages.
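
Mixed-direction text tends to jumble when spaces and punctuation between an RTL sentence and an embedded English term pick up the wrong direction. The plugin addresses this by teaching Claude how to structure its replies. As a separate illustration of the underlying problem, here is a minimal sketch that post-processes text with Unicode directional isolates (LRI U+2066 and PDI U+2069). The function names and the regex definition of an "LTR run" are assumptions, not the plugin's method.

```python
import re
import unicodedata

LRI = "\u2066"  # LEFT-TO-RIGHT ISOLATE
PDI = "\u2069"  # POP DIRECTIONAL ISOLATE

# Assumption: an LTR run starts with an ASCII letter and may continue
# across spaces, dots, underscores, slashes, and hyphens.
LTR_RUN = re.compile(r"[A-Za-z][A-Za-z0-9]*(?:[ ._/-]+[A-Za-z0-9]+)*")


def has_rtl(text: str) -> bool:
    """Hypothetical helper: True if any character is strongly RTL."""
    # "R" covers scripts such as Hebrew; "AL" covers Arabic-script letters.
    return any(unicodedata.bidirectional(ch) in ("R", "AL") for ch in text)


def isolate_ltr_runs(text: str) -> str:
    """Hypothetical helper: wrap each LTR run in an isolate pair."""
    if not has_rtl(text):
        return text  # No RTL characters, so leave the text unchanged.
    return LTR_RUN.sub(lambda m: LRI + m.group(0) + PDI, text)


# Hebrew "shalom", an English command, then Hebrew "shalom" again.
sample = "\u05e9\u05dc\u05d5\u05dd npm install \u05e9\u05dc\u05d5\u05dd"
print(ascii(isolate_ltr_runs(sample)))  # ascii() exposes the invisible marks
```

An isolate makes the wrapped run act as a single neutral unit for the surrounding RTL text, although the visible result still depends on the renderer supporting these characters.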

What’s included

rtl-chat (Skill): Ensures Claude's chat responses are properly formatted for RTL (right-to-left) text in Hebrew, Arabic, Persian (Farsi), Urdu, and other RTL languages, especially when mixing with English or other LTR…

Productivity

Manage tasks, plan your day, and build up a memory of important context about your work. Syncs with your calendar, email, and chat to keep everything organized and on track.

Enterprise Search

Search across all of your company's tools in one place. Find anything across email, chat, documents, and wikis without switching between apps.

Lovable

Build, run, and grow real apps from Claude with Lovable. Bundles the official Lovable MCP server (remote, OAuth 2.1) with 13 skills: launch pages, a CRM filled with lookalike customers, research and hiring trackers, plain-language answers from an app's live database, a workspace security review, root-cause fixes shipped live, and turning an idea, spreadsheet, or Claude Design into a working app. Every skill asks before spending credits and before publishing.

Ralph Loop

Continuous, self-referential AI loops for interactive, iterative development, implementing the Ralph Wiggum technique. Run Claude in a while-true loop with the same prompt until the task is complete.
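
The loop can be sketched roughly as follows: the prompt never changes, and progress comes from state that each pass leaves behind. The completion marker, the iteration cap, and the stub standing in for Claude are all assumptions for illustration, not the plugin's actual interface.

```python
from typing import Callable

DONE_MARKER = "TASK_COMPLETE"  # Assumption: hypothetical completion signal.


def ralph_loop(prompt: str, run_agent: Callable[[str], str],
               max_iterations: int = 20) -> int:
    """Hypothetical driver: rerun the same prompt, return passes used."""
    iteration = 0
    while True:
        iteration += 1
        output = run_agent(prompt)  # Identical prompt on every pass.
        if DONE_MARKER in output:
            return iteration
        # Assumption: a cap that guards against looping forever.
        if iteration >= max_iterations:
            raise RuntimeError("task not completed within the iteration cap")


# Stand-in for state that persists between passes, such as project files.
todo = ["write tests", "fix bug", "update docs"]


def fake_agent(prompt: str) -> str:
    """Hypothetical stub for Claude: finishes one item per call."""
    todo.pop(0)
    return f"{len(todo)} items left" if todo else DONE_MARKER


passes = ralph_loop("Work through the todo list.", fake_agent)
print(passes)  # prints 3
```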

Session Report

Generate an explorable HTML report of Claude Code session usage (tokens, cache efficiency, subagents, skills, and the most expensive prompts) from local ~/.claude/projects transcripts.

Cowork Memory

Persistent memory across Cowork sessions. Automatically recalls past decisions, file changes, insights, and errors so you never lose context between sessions. Inspired by claude-mem, rebuilt natively for Cowork.
