Ruby LSP

Ruby language server for code intelligence and analysis

  • Installs: 8,903

Integrates the Ruby language server into Claude Code, providing code intelligence and analysis for Ruby projects. Supports .rb, .rake, .gemspec, .ru, and .erb files with go-to-definition, hover documentation, code completion, signature help, and diagnostics. Built on Shopify's open-source Ruby LSP, it brings editor-style Ruby tooling directly into your workflow.
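
Features like go-to-definition travel between client and server as Language Server Protocol (LSP) messages. Here is a minimal sketch of how such a request is framed: a JSON-RPC body preceded by a Content-Length header. The helper lsp_frame, the file URI, and the cursor position are hypothetical, and this illustrates the protocol rather than the plugin's own code.

```ruby
require "json"

# Hypothetical helper: wraps a JSON-RPC request in the LSP header framing.
def lsp_frame(id, method_name, params)
  body = JSON.generate({ jsonrpc: "2.0", id: id, method: method_name, params: params })
  # Content-Length counts bytes, not characters, so use bytesize.
  "Content-Length: #{body.bytesize}\r\n\r\n#{body}"
end

# Assumed file and position; LSP lines and characters are zero-based.
request = lsp_frame(1, "textDocument/definition", {
  textDocument: { uri: "file:///project/app/invoice.rb" },
  position: { line: 9, character: 4 }
})

puts request
```

A real client performs the initialize handshake before sending a request like this one.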

For navigation and refactoring, the plugin offers find references, workspace-wide symbol search, symbol renaming, extract-to-variable and extract-to-method refactorings, and code actions for quick fixes. Semantic highlighting, inlay hints, and folding ranges make Ruby code easier to read.
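
The two extract refactorings restructure code without changing what it computes. This hand-written sketch shows the general before-and-after shape. All method names, the item data, and the flat shipping fee are hypothetical, and the server's actual output (for example, the placeholder names it picks) may differ.

```ruby
# Assumed example: prices and a flat shipping fee of 500, all in cents.

# Before: the subtotal is computed inline.
def total_original(items)
  items.sum { |item| item[:price] * item[:quantity] } + 500
end

# Extract to variable: the expression gets a local name.
def total_with_variable(items)
  subtotal = items.sum { |item| item[:price] * item[:quantity] }
  subtotal + 500
end

# Extract to method: the expression moves into a reusable method.
def subtotal_of(items)
  items.sum { |item| item[:price] * item[:quantity] }
end

def total_with_method(items)
  subtotal_of(items) + 500
end

items = [{ price: 250, quantity: 2 }, { price: 1000, quantity: 1 }]
puts total_original(items)      # => 2000
puts total_with_variable(items) # => 2000
puts total_with_method(items)   # => 2000
```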

Analysis features surface syntax errors and linting violations inline. Formatting keeps your code consistent on save or on demand, and includes range formatting and automatic insertion of closing "end" keywords as you type. The add-on system supports Ruby LSP Rails, RSpec, and other community extensions.
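
A syntax diagnostic starts with parsing the source and noticing that it does not parse. The rough sketch below uses Ripper from Ruby's standard library as a stand-in parser, not the server's own implementation, to catch a missing "end". The helper valid_syntax? and both snippets are hypothetical.

```ruby
require "ripper"

# Hypothetical helper: Ripper.sexp returns nil when the source has a syntax error.
def valid_syntax?(source)
  !Ripper.sexp(source).nil?
end

complete = "def greet\n  puts 'hi'\nend\n"
missing_end = "def greet\n  puts 'hi'\n"

puts valid_syntax?(complete)    # => true
puts valid_syntax?(missing_end) # => false
```

This check only answers yes or no, whereas an inline diagnostic also carries a message and a source range.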

How to use: Install the plugin, make sure Ruby 3.0+ is available in your environment, and install the language server itself (run gem install ruby-lsp, or add gem 'ruby-lsp' to your Gemfile). Once the plugin is enabled, Claude Code gains Ruby code intelligence automatically. Ask things like "go to the definition of this method," "what does this class do," "find all references to UserController," or "rename the Invoice module across the project."
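
One way to confirm both prerequisites is a short RubyGems script. This is a minimal sketch, assuming it runs under the same Ruby that Claude Code will use. The helper names are hypothetical and not part of the plugin.

```ruby
require "rubygems"

# Hypothetical helper: compares versions numerically rather than as strings.
def ruby_supported?(version = RUBY_VERSION)
  Gem::Version.new(version) >= Gem::Version.new("3.0")
end

# Hypothetical helper: true if any installed version of the gem is visible.
def gem_installed?(name)
  Gem::Specification.find_all_by_name(name).any?
end

puts "Ruby #{RUBY_VERSION}: #{ruby_supported? ? 'ok' : 'needs 3.0 or newer'}"
puts "ruby-lsp: #{gem_installed?('ruby-lsp') ? 'ok' : 'run gem install ruby-lsp'}"
```

If the gem comes from your Gemfile, run the script with bundle exec so it checks the project's bundle.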

Other plugins

Frontend Design

Frontend design skill for UI/UX implementation

Superpowers

Core skills library for Claude Code: TDD, debugging, collaboration patterns, and proven techniques

Code Review

Automated code review for pull requests using multiple specialized agents with confidence-based scoring

Context7

Upstash Context7 MCP server for up-to-date documentation lookup. Connects to Context7's hosted MCP server (https://mcp.context7.com/mcp) to pull version-specific documentation and code examples directly from source repositories into your LLM context. No local Node.js or npx is required. Authenticate with Context7 when prompted.

Code Simplifier

Agent that simplifies and refines code for clarity, consistency, and maintainability while preserving functionality

Playwright

Browser automation and end-to-end testing MCP server by Microsoft. Enables Claude to interact with web pages, take screenshots, fill forms, click elements, and perform automated browser testing workflows.