Rula

Find a mental health provider who gets you and takes your insurance.

Find someone to talk to when you need it most. Search by specialty and insurance carrier, then browse licensed mental healthcare providers who fit your needs and can see you as soon as tomorrow. Whether you are looking for therapy or mental health medication management, you can choose from 22,000+ providers with diverse backgrounds and specialties. 95% of patients report making progress on the issues that brought them to Rula. When you're ready, we make it easy to get started.

Availability varies by location and insurance. Results may vary based on the patient, the provider, and individual patient conditions.

The Rula Connector is not for use in emergencies. If you are experiencing emotional distress or a suicidal crisis, call or text 988. For a medical emergency, call 911.

Tools

  • get_provider
  • get_provider_slots
  • list_accepted_insurances
  • search_providers
  • start_booking

Only use plugins from developers you trust. Anthropic does not control which tools developers make available and cannot verify that they will work as intended or that they won’t change.

Other plugins

Strava

Analyze, summarize, and explore your Strava data

By Strava, Inc.

athletedata

Connect Garmin, WHOOP, Oura, Apple Health and 40+ apps so Claude can analyse your training, sleep and HRV and send workouts straight to your watch.

By HealthspanOS AG

Hevy

Hevy is a mobile app for tracking gym workouts. Analyse your workouts, build programs and save them to Hevy.

By Hevy Studios S.L.

Flexpa

All your health records, from your doctor's office to your health insurance, in one place

By Flexpa

Demographic and Health Surveys

Data from The Demographic and Health Surveys Program

By ICF

Zocdoc

Find in-network doctors, see ratings from real patients, and book instantly

By Zocdoc
