Runpod
Anthropic verified
Official Runpod agent skills and MCP server. Run Runpod tasks (pods, serverless, templates, volumes) with runpodctl and flash, backed by conceptual guidance and worked golden paths.
Other plugins
Frontend Design
Anthropic verified
Frontend design skill for UI/UX implementation.
Superpowers
Anthropic verified
Core skills library for Claude Code: TDD, debugging, collaboration patterns, and proven techniques.
Code Review
Anthropic verified
Automated code review for pull requests using multiple specialized agents with confidence-based scoring.
Context7
Anthropic verified
Upstash Context7 MCP server for up-to-date documentation lookup. Connects to Context7's hosted remote MCP server (https://mcp.context7.com/mcp) to pull version-specific documentation and code examples directly from source repositories into your LLM context. No local Node.js or npx is required. Authenticate with Context7 when prompted.
Code Simplifier
Anthropic verified
Agent that simplifies and refines code for clarity, consistency, and maintainability while preserving functionality.
Playwright
Anthropic verified
Browser automation and end-to-end testing MCP server by Microsoft. Lets Claude interact with web pages, take screenshots, fill forms, click elements, and run automated browser testing workflows.
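
The Context7 entry above describes a remote MCP server, which is why no local Node.js or npx is needed. A minimal sketch of what a client-side entry for such a server might look like follows. Only the URL comes from the listing; the "mcpServers", "type", and "url" keys, the server name "context7", and the helper remote_server_config are assumptions for illustration, and the plugin's own configuration may differ.

```python
import json

# Endpoint taken from the Context7 listing.
CONTEXT7_URL = "https://mcp.context7.com/mcp"


def remote_server_config(name: str, url: str) -> dict:
    """Hypothetical helper: describe one MCP server reached over HTTP."""
    # Assumption: the client reads a "mcpServers" map keyed by server name,
    # where remote servers are declared with a transport type and a URL.
    return {"mcpServers": {name: {"type": "http", "url": url}}}


# "context7" is an assumed label for the server, not a confirmed identifier.
config = remote_server_config("context7", CONTEXT7_URL)
print(json.dumps(config, indent=2))
```

The entry names a URL rather than a command to launch, so the client starts no local process. It also holds no credentials, on the assumption that authentication happens when Context7 prompts for it.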