Runway Dev

Get guidance on integrating video, image, and audio generation through the Runway API and official SDKs. Connect your Runway Dev account to inspect available models and task errors, manage Model Routers and existing real-time avatars, and review recorded routing decisions.

Other plugins

frontend-design

Frontend design skill for UI/UX implementation.

Superpowers

Core skills library for Claude Code: TDD, debugging, collaboration patterns, and proven techniques.

code-review

Automated code review for pull requests, using multiple specialized agents and confidence-based scoring.
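
One way confidence-based scoring could work is sketched here: each agent reports findings, each finding is scored on a 0 to 100 scale, and findings below the default threshold of 80 are dropped. The Finding type and the sample findings are placeholders for illustration.

```python
from typing import NamedTuple


class Finding(NamedTuple):
    """Hypothetical record for one issue reported by one agent."""
    agent: str
    path: str
    line: int
    message: str
    confidence: int  # Score on a 0 to 100 scale.


def filter_findings(findings, threshold=80):  # Default threshold of 80.
    """Keep the findings at or above threshold."""
    kept = []
    for f in findings:
        if f.confidence < threshold:
            continue  # Discard low-confidence findings.
        kept.append(f)
    return sorted(kept, key=lambda f: f.confidence, reverse=True)


# Hypothetical output from three specialized agents.
findings = [
    Finding("bugs", "app.py", 10, "possible None dereference", 92),
    Finding("claude-md", "app.py", 10, "unclear variable name", 85),
    Finding("claude-md", "util.py", 3, "long line", 40),
    Finding("history", "db.py", 7, "reintroduces unparameterized query", 95),
]

kept = filter_findings(findings)
print([(f.path, f.line) for f in kept])  # [('db.py', 7), ('app.py', 10), ('app.py', 10)]
```

Raising the threshold trades missed issues for fewer false positives in the review.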

context7

Upstash Context7 MCP server for up-to-date documentation lookup. Connects to Context7's hosted remote MCP server (https://mcp.context7.com/mcp) to pull version-specific documentation and code examples directly from source repositories into your LLM context. No local Node.js or npx is required. Authenticate with Context7 when prompted.
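
To show why no local runtime is needed, this minimal sketch builds a client config entry that holds only a URL and no command to launch. The URL comes from the description; the "mcpServers", "type", and "url" keys are assumed from common MCP client config files and may differ for your client, and remote_server_config is a hypothetical helper.

```python
import json


def remote_server_config(name, url):
    """Hypothetical helper: build a config entry for a hosted MCP server."""
    # Assumption: key names follow a common MCP client config layout.
    # There is no "command" key, so nothing is launched locally.
    return {"mcpServers": {name: {"type": "http", "url": url}}}


config = remote_server_config("context7", "https://mcp.context7.com/mcp")
print(json.dumps(config, indent=2))
```

No credentials appear in the entry because authentication happens when you are prompted.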

code-simplifier

Agent that simplifies and refines code for clarity, consistency, and maintainability while preserving functionality.

playwright

Browser automation and end-to-end testing MCP server by Microsoft. Lets Claude interact with web pages, take screenshots, fill forms, click elements, and run automated browser tests.
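
A minimal sketch of how such a server might be registered, assuming it runs as a local process started by the client. The "mcpServers", "command", and "args" keys, the use of npx, and the package name @playwright/mcp are assumptions not stated in this listing, and local_server_config is a hypothetical helper.

```python
import json


def local_server_config(name, command, *args):
    """Hypothetical helper: build a config entry for a locally launched MCP server."""
    # Assumption: key names follow a common MCP client config layout.
    return {"mcpServers": {name: {"command": command, "args": list(args)}}}


# Assumption: the server is started with npx from the @playwright/mcp package.
config = local_server_config("playwright", "npx", "@playwright/mcp@latest")
print(json.dumps(config, indent=2))
```

Under these assumptions the client launches the command itself, so Node.js and npx must be installed on the machine.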