Runway Dev

Runway Dev helps you integrate video, image and audio generation into your apps through Runway’s API, with models from Runway and other providers.

The Runway Dev MCP server connects to your Runway Dev account so your coding agent can:

  • inspect the models your project can use, including their input limits and prices
  • manage Model Router configurations and live-avatar resources
  • inspect recorded task-routing decisions
  • read task error details, where available
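
An agent reaches these capabilities by sending MCP "tools/call" requests, which are JSON-RPC 2.0 messages. The sketch below builds one such request using a tool name from the Tools list. The build_tool_call helper is written for illustration; each tool's real input schema is reported by the server's "tools/list" response.

```python
import itertools
import json

# Each JSON-RPC request carries an id so its response can be matched to it.
_request_ids = itertools.count(1)


def build_tool_call(name, arguments=None):
    """Serialize an MCP tools/call request (hypothetical helper)."""
    return json.dumps({
        "jsonrpc": "2.0",
        "id": next(_request_ids),
        "method": "tools/call",
        "params": {"name": name, "arguments": arguments or {}},
    })


# Placeholder: fill this in from the input schema that tools/list reports for the tool.
list_models_arguments = {}
models_request = build_tool_call("list_models", list_models_arguments)

print(models_request)
```

In practice the MCP client inside your coding agent assembles and sends these messages for you.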

Skills provide guidance for using the official SDKs and integrating models, Model Routers, Recipes, Workflows and live avatars.

Who it’s for: developers integrating generative media into apps, products, tools and pipelines.

Limitations: the plugin provides integration guidance and account-management tools; it does not generate media itself. Media generation runs in your application through the Runway API. You need a Runway Dev account to access project resources.

Tools

  • create_avatar_knowledge_document
  • create_model_router
  • delete_avatar
  • delete_avatar_knowledge_document
  • delete_model_router
  • get_avatar
  • get_avatar_knowledge_document
  • get_credit_balance
  • get_model_router
  • get_task
  • get_task_routing
  • get_workflows_setup_guide
  • list_avatar_knowledge_documents
  • list_avatars
  • list_model_routers
  • list_models
  • list_projects
  • update_avatar
  • update_avatar_knowledge_document
  • update_model_router
  • whoami
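
Most tool names start with a verb, which suggests a simple way to decide which calls should need confirmation before an agent runs them. The sketch below assumes that get_, list_ and whoami tools only read data while everything else may change the account; that is inferred from the names alone, so check each tool's description. The needs_confirmation helper is hypothetical.

```python
TOOLS = [
    "create_avatar_knowledge_document",
    "create_model_router",
    "delete_avatar",
    "delete_avatar_knowledge_document",
    "delete_model_router",
    "get_avatar",
    "get_avatar_knowledge_document",
    "get_credit_balance",
    "get_model_router",
    "get_task",
    "get_task_routing",
    "get_workflows_setup_guide",
    "list_avatar_knowledge_documents",
    "list_avatars",
    "list_model_routers",
    "list_models",
    "list_projects",
    "update_avatar",
    "update_avatar_knowledge_document",
    "update_model_router",
    "whoami",
]

# Assumption: tools matching these names do not modify account state.
READ_ONLY_PREFIXES = ("get_", "list_")
READ_ONLY_NAMES = {"whoami"}


def needs_confirmation(tool):
    """Return True unless the name looks read-only (hypothetical helper)."""
    return not (tool.startswith(READ_ONLY_PREFIXES) or tool in READ_ONLY_NAMES)


read_only = [tool for tool in TOOLS if not needs_confirmation(tool)]
mutating = [tool for tool in TOOLS if needs_confirmation(tool)]

print(len(read_only), "read-only,", len(mutating), "mutating")  # 13 read-only, 8 mutating
```

Because the check allowlists read-only names, a tool added later under an unfamiliar verb requires confirmation by default.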

Only use plugins from developers you trust. Anthropic does not control which tools developers make available and cannot verify that they will work as intended or that they won’t change.
