Runway (runway.team)

Automate, coordinate, and monitor your team's mobile app releases.

The Runway connector for Claude gives AI agents access to your Runway instance. With this integration, you can ask agents for information about your org, apps, and releases; have them take actions that move releases forward; interact with builds and buckets in Build Distro; and manage your team and organization in Runway.

Tools

  • approve_fix_request
  • create_approval
  • create_build_bucket
  • create_checklist_item
  • create_fix_request
  • create_regression_items
  • create_regression_step_checklist_item
  • create_release
  • create_triage_issue
  • create_user_group
  • delete_build
  • delete_group
  • delete_release
  • developer_reject_submission
  • get_app
  • get_bucket_build
  • get_build_bucket
  • get_checklist_item
  • get_custom_ci_build_additional_file_download
  • get_custom_ci_build_artifact_download
  • get_fix_request
  • get_fix_request_form_fields_settings
  • get_org
  • get_org_metrics
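
The tool names above suggest a split between lookups (get_*) and actions that change state (approve_*, create_*, delete_*, developer_reject_submission). Here is a minimal sketch of how a client might require confirmation before an action runs. It builds Model Context Protocol (MCP) tools/call requests. The helper names are hypothetical.

```python
import json


def is_lookup(tool_name):
    # This client lets only tools prefixed with "get_" run without confirmation.
    return tool_name.startswith("get_")


def build_tool_call(tool_name, arguments=None, request_id=1, confirmed=False):
    # Hypothetical helper: refuse state-changing tools without confirmation.
    if not is_lookup(tool_name) and not confirmed:
        raise PermissionError(f"{tool_name} requires user confirmation")
    # An MCP tools/call request in JSON-RPC 2.0.
    return {
        "jsonrpc": "2.0",
        "id": request_id,
        "method": "tools/call",
        "params": {"name": tool_name, "arguments": arguments or {}},
    }


# A lookup is built without confirmation.
lookup = build_tool_call("get_org")
print(json.dumps(lookup))

# An action is refused without confirmation.
try:
    build_tool_call("delete_release", request_id=2)
except PermissionError as error:
    print(error)
```

Gating everything outside get_* errs on the cautious side, so a newly added tool with an unfamiliar prefix still needs confirmation.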

Only use plugins from developers you trust. Anthropic does not control which tools developers make available and cannot verify that they will work as intended or that they won’t change.
