Rust Analyzer LSP

Rust language server for code intelligence and analysis

  • Installs: 35,933

Rust Analyzer LSP connects rust-analyzer, the official Rust language server, to Claude Code, adding code intelligence and analysis for Rust projects. It provides IDE features such as go-to-definition, find-all-references, code completion, and real-time diagnostics from rustc and clippy.
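The two diagnostic sources catch different things. Here is a minimal sketch, assuming a library crate with default lint settings; all function names are hypothetical. The first function should draw a warning from rustc itself, the second compiles cleanly but should be flagged by clippy, and the third is the form clippy would likely suggest.

```rust
// Hypothetical src/lib.rs; all names are made up for illustration.

/// rustc warns here (unused_variables): `unused` is never read.
pub fn double(x: i32) -> i32 {
    let unused = 0;
    x * 2
}

/// rustc accepts this silently, but clippy's needless_return and
/// len_zero lints should both fire on the line below.
pub fn is_empty_name(name: &str) -> bool {
    return name.len() == 0;
}

/// Same behavior, written so that neither lint applies.
pub fn is_empty_name_fixed(name: &str) -> bool {
    name.is_empty()
}
```

By default, rust-analyzer runs cargo check and only runs clippy when its check command is set to "clippy", so which of these warnings appear may depend on how the server is configured.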

The plugin also supports refactoring, formatting through rustfmt, and code navigation across .rs files. It runs the same rust-analyzer engine used by VS Code, Vim, Emacs, and other major editors.
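Different editors can share one engine because they all talk to it over the Language Server Protocol (LSP). As a rough sketch of what a client sends for a go-to-definition lookup, the code here builds a framed textDocument/definition request. It illustrates the generic protocol, not this plugin's internals; the function names are hypothetical, and the URI is assumed to need no JSON escaping.

```rust
/// Hypothetical helper: prefixes a JSON-RPC body with the LSP header.
/// Content-Length counts bytes, which is what `str::len` returns.
pub fn frame(body: &str) -> String {
    format!("Content-Length: {}\r\n\r\n{}", body.len(), body)
}

/// Hypothetical helper: builds a framed go-to-definition request.
/// `line` and `character` are zero-based, as LSP positions require.
/// Assumption: `uri` contains no characters that need JSON escaping.
pub fn definition_request(id: u32, uri: &str, line: u32, character: u32) -> String {
    let position = format!(r#"{{"line":{line},"character":{character}}}"#);
    let params = format!(r#"{{"textDocument":{{"uri":"{uri}"}},"position":{position}}}"#);
    let body = format!(
        r#"{{"jsonrpc":"2.0","id":{id},"method":"textDocument/definition","params":{params}}}"#
    );
    frame(&body)
}
```

A real client would complete the initialize handshake first and would build messages with a JSON library rather than string formatting.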

How to use: Once the rust-analyzer binary is installed (via rustup, Homebrew, or your package manager), the plugin activates automatically when you work with Rust files. Ask Claude to "analyze this Rust code", "find all references to this function", "go to the definition of this struct", or "check for clippy warnings in my project".
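A small file is enough to try these prompts. This is a minimal sketch, assuming it is saved as src/lib.rs in a Cargo project; Rect, area, is_larger, and total_area are hypothetical names chosen so that each prompt has something to find.

```rust
// Hypothetical src/lib.rs for trying out the prompts.

/// Target for "go to the definition of this struct".
pub struct Rect {
    pub width: u32,
    pub height: u32,
}

/// Target for "find all references to this function".
pub fn area(rect: &Rect) -> u32 {
    rect.width * rect.height
}

/// Calls `area` twice.
pub fn is_larger(a: &Rect, b: &Rect) -> bool {
    area(a) > area(b)
}

/// Calls `area` once per element. The index loop is deliberately
/// unidiomatic so that clippy's needless_range_loop lint should fire.
pub fn total_area(rects: &[Rect]) -> u32 {
    let mut total = 0;
    for i in 0..rects.len() {
        total += area(&rects[i]);
    }
    total
}
```

Asking for references to area should turn up its three call sites: two in is_larger and one in total_area.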

Other plugins

Frontend Design

Frontend design skill for UI/UX implementation

Superpowers

Core skills library for Claude Code: TDD, debugging, collaboration patterns, and proven techniques

Code Review

Automated code review for pull requests using multiple specialized agents with confidence-based scoring

Context7

Upstash Context7 MCP server for up-to-date documentation lookup. Connects to Context7's hosted remote MCP server (https://mcp.context7.com/mcp) to pull version-specific documentation and code examples directly from source repositories into your LLM context. No local Node.js or npx is required. Authenticate with Context7 when prompted.

Code Simplifier

Agent that simplifies and refines code for clarity, consistency, and maintainability while preserving functionality

Playwright

Browser automation and end-to-end testing MCP server by Microsoft. Enables Claude to interact with web pages, take screenshots, fill forms, click elements, and perform automated browser testing workflows.