Rystad Energy - Ask Data

Connect to Rystad Energy databases and query their data across all energy markets.

Ask Data connects Claude to Rystad Energy's data cubes. You can ask analytical questions in plain language and get figures from Rystad's proprietary datasets, including UCube, PowerCube and other product cubes, directly in a Claude conversation.

What it does

  • Finds which Rystad cubes in your subscription can answer a question
  • Queries a cube to answer a specific question and returns the figures, along with the dimensions, units and filters used
  • Lets Claude explain, compare and chart the results in the conversation

The connector is read-only. It runs queries against your subscribed data and never changes anything in your Rystad account.

Tools

  • cube_search
  • get_cube_data
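
The connector finds which cubes in your subscription can answer a question, and it queries a cube and returns figures with the dimensions, units and filters used. The minimal sketch here mimics that flow locally and does not call the connector. The mock_ functions, their parameters, the CubeResult fields, the cube names, the keyword matching and all values are placeholders, not the connector's real schema or Rystad data.

```python
from dataclasses import dataclass

# In-memory catalog with placeholder values,
# standing in for the cubes in a subscription. Not Rystad data.
SUBSCRIBED_CUBES = {
    "ExampleCubeA": {
        "topics": {"production"},
        "unit": "placeholder units",
        "rows": (
            {"region": "X", "year": 2020, "value": 1.0},
            {"region": "X", "year": 2021, "value": 2.0},
            {"region": "Y", "year": 2020, "value": 3.0},
        ),
    },
    "ExampleCubeB": {"topics": {"capacity"}, "unit": "placeholder units", "rows": ()},
}


@dataclass(frozen=True)
class CubeResult:
    """Placeholder result shape: figures plus the context used to get them."""
    cube: str
    figures: dict
    dimensions: list
    unit: str
    filters: dict


def mock_find_cubes(question: str) -> list:
    """Local helper that picks placeholder cubes, using simple keyword overlap."""
    words = set(question.lower().replace("?", "").split())
    return [name for name, cube in SUBSCRIBED_CUBES.items() if cube["topics"] & words]


def mock_query_cube(cube: str, group_by: str, filters: dict) -> CubeResult:
    """Local helper that queries a placeholder cube. Reads rows and never modifies them."""
    spec = SUBSCRIBED_CUBES[cube]
    figures = {}
    for row in spec["rows"]:
        # Keep only rows that match every filter, then sum by the chosen dimension.
        if all(row[key] == value for key, value in filters.items()):
            group = row[group_by]
            figures[group] = figures.get(group, 0.0) + row["value"]
    return CubeResult(cube, figures, [group_by], spec["unit"], dict(filters))


# Step 1: find a cube that can answer the question. Step 2: query it.
cubes = mock_find_cubes("How did production in region X change by year?")
result = mock_query_cube(cubes[0], group_by="year", filters={"region": "X"})
print(result.figures)  # {2020: 1.0, 2021: 2.0}
```

Returning the dimensions, unit and filters alongside the figures makes it possible to check what each number refers to before comparing or charting it.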

Only use plugins from developers you trust. Anthropic does not control which tools developers make available and cannot verify that they will work as intended or that they won’t change.
