S&P - Deterministic Retrieval

Deterministic access to S&P Global data

Deterministic Retrieval provides structured, API-driven access to S&P Global data for LLMs and agent-based systems that know exactly which data they need. Using defined parameters and structured queries, it returns fast, predictable, cited results, and the customer keeps full control over orchestration, tool selection, and execution. Built by Kensho, S&P Global's AI innovation engine, it is suited to company-specific research, financial analysis, transcript intelligence, and multi-entity comparisons. Teams that need both structured and flexible data access can use it alongside S&P Global - Adaptive Retrieval.

Tools

  • get_latest
  • get_n_quarters_ago
  • get_business_relationship_from_identifiers
  • get_capitalization_from_identifiers
  • get_info_from_identifiers
  • get_company_other_names_from_identifiers
  • get_company_summary_from_identifiers
  • get_company_description_from_identifiers
  • get_competitors_from_identifiers
  • get_next_earnings_from_identifiers
  • get_cusip_from_identifiers
  • get_isin_from_identifiers
  • get_earnings_from_identifiers
  • get_latest_earnings_from_identifiers
  • get_transcript_from_key_dev_id
  • get_financial_line_item_from_identifiers
  • get_prices_from_identifiers
  • get_segments_from_identifiers
  • get_financial_statement_from_identifiers
  • get_advisors_for_company_in_transactions
  • get_merger_info_from_transaction_id
  • get_mergers_from_identifiers
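
To illustrate what customer-controlled orchestration could look like with these tools, here is a minimal sketch in which the caller fixes the tool sequence and parameters up front. The tool names come from the list above, and the argument names (identifier, line_item, period_type) follow the calls shown in the earnings-preview skill in Anthropic's financial-services repository. The company identifiers are placeholders, and build_call, run_plan, and echo_transport are the example's own helpers.

```python
from typing import Any, Callable

# A subset of the tool names listed above, used as a caller-side allowlist.
ALLOWED_TOOLS = frozenset({
    "get_info_from_identifiers",
    "get_financial_line_item_from_identifiers",
    "get_latest_earnings_from_identifiers",
})


def build_call(tool: str, arguments: dict[str, Any]) -> tuple[str, dict[str, Any]]:
    """Check one tool call against the allowlist and return it."""
    if tool not in ALLOWED_TOOLS:
        raise ValueError(f"tool not allowed: {tool}")
    return tool, arguments


def run_plan(
    plan: list[tuple[str, dict[str, Any]]],
    send: Callable[[str, dict[str, Any]], Any],
) -> list[Any]:
    """Send each step in the order the caller chose and collect the replies."""
    return [send(*build_call(tool, arguments)) for tool, arguments in plan]


def echo_transport(tool: str, arguments: dict[str, Any]) -> str:
    """Stand-in for a real client; it returns the call as text."""
    return f"{tool} {arguments}"


# These identifiers are placeholders.
companies = ["COMPANY_A", "COMPANY_B"]
plan = [
    ("get_financial_line_item_from_identifiers",
     {"identifier": company, "line_item": "revenue", "period_type": "quarterly"})
    for company in companies
]

for reply in run_plan(plan, echo_transport):
    print(reply)
```

Because the plan is plain data, the same multi-entity comparison can be logged, reviewed, and replayed, and a tool outside the allowlist is rejected before its request is sent.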

Only use plugins from developers you trust. Anthropic does not control which tools developers make available and cannot verify that they will work as intended or that they won’t change.

Other plugins

Small Business

Pre-built workflows to help you run and grow your small business, with support for most of the tools you already use. You approve every step that touches money or customers. Install it, then ask Claude to help you get onboarded.

Stripe

Payment processing and financial infrastructure tools

[Retiring] Intuit QuickBooks

Retiring January 2027. Send QuickBooks invoices, estimates, and payment links; get reports, bills, customers, leads, payroll, benchmarks, and loans. Move to Intuit QuickBooks to keep working in Claude.

Bigdata.com

Financial news, SEC filings, earnings call transcripts, fundamentals, sentiment, market data and stock research for AI, with every answer cited. The sources that move markets.

Intuit QuickBooks

Do your QuickBooks Online bookkeeping in Claude. New to QuickBooks? Create your company right in Claude and connect your bank to get started. Categorize and match transactions, reconcile accounts, and run reports such as P&L, balance sheet, cash flow, A/R aging, and A/P aging. Create and send invoices, estimates, and payment links, and record bills, expenses, and payments, always with a preview and your confirmation first. Switch between companies in one conversation.

PitchBook Premium

PitchBook data, embedded in the way you work.
