S&P Global - Adaptive Retrieval

Flexible data access for complex workflows

Adaptive Retrieval is designed for open-ended, complex workflows where the data path isn't predefined. Submit a natural language query, and the system dynamically routes it across S&P Global data sources, from Market Intelligence to Energy data, then generates the underlying queries and assembles cited results automatically. Built by Kensho, S&P Global's AI innovation engine, it is ideal for deep research, multi-step analysis, and autonomous agent workflows. Teams that need both structured and flexible data access can use it alongside S&P Global - Deterministic Retrieval.
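
The route, generate, and cite flow described above can be pictured with a minimal sketch. It is not S&P Global's or Kensho's implementation or API. Simple keyword matching is swapped in for whatever routing and query generation the product actually uses, and every name (`Source`, `CitedResult`, `route`, `retrieve`, the source labels, and the keywords) is hypothetical. The fetched records are placeholders, not real data.

```python
import re
from dataclasses import dataclass
from typing import Callable


@dataclass(frozen=True)
class Source:
    """Hypothetical data source: a label, routing keywords, and a fetcher."""
    name: str
    keywords: frozenset[str]
    fetch: Callable[[str], list[tuple[str, str]]]  # query -> [(doc_id, text)]


@dataclass(frozen=True)
class CitedResult:
    """Hypothetical result that keeps a pointer to where it came from."""
    text: str
    citation: str


def tokenize(question: str) -> list[str]:
    """Lowercase the question and keep only runs of letters."""
    return re.findall(r"[a-z]+", question.lower())


def route(question: str, sources: list[Source]) -> list[Source]:
    """Assumption: keyword overlap stands in for the real routing logic."""
    terms = set(tokenize(question))
    return [source for source in sources if terms & source.keywords]


def retrieve(question: str, sources: list[Source]) -> list[CitedResult]:
    """Route the question, build one query per source, and cite each hit."""
    results = []
    for source in route(question, sources):
        # Assumption: the generated query is just the matching keywords.
        query = " ".join(t for t in tokenize(question) if t in source.keywords)
        for doc_id, text in source.fetch(query):
            results.append(CitedResult(text, f"{source.name}:{doc_id}"))
    return results


def stub_fetch(query: str) -> list[tuple[str, str]]:
    """Placeholder fetcher that echoes the query instead of calling a service."""
    return [("doc-1", f"placeholder record for '{query}'")]


# Hypothetical source labels and keywords, for illustration only.
SOURCES = [
    Source("market", frozenset({"revenue", "earnings"}), stub_fetch),
    Source("energy", frozenset({"oil", "gas"}), stub_fetch),
]

for result in retrieve("How do oil prices affect airline revenue?", SOURCES):
    print(f"{result.text} [{result.citation}]")
```

In this sketch the caller never names a source. The question alone determines which sources are queried, and each result carries its citation so it can be traced back.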

Other plugins

Small Business

Pre-built small business workflows to help you run and grow your business. Supports most of the tools you already use. You approve every step that touches money or customers. Install it, then ask Claude to help you get onboarded.

Stripe

Payment processing and financial infrastructure tools.

[Retiring] Intuit QuickBooks

Retiring January 2027. Send QuickBooks invoices, estimates and payment links; get reports, bills, customers, leads, payroll, benchmarks and loans. Move to Intuit QuickBooks to keep working in Claude.

Bigdata.com

Financial news, SEC filings, earnings call transcripts, fundamentals, sentiment, market data and stock research for AI, with every answer cited. The sources that move markets.

Intuit QuickBooks

Do your QuickBooks Online bookkeeping in Claude. New to QuickBooks? Create your company right in Claude and connect your bank to get started. Categorize and match transactions, reconcile accounts, and run reports like P&L, balance sheet, cash flow, and A/R and A/P aging. Create and send invoices, estimates and payment links, and record bills, expenses and payments, always with a preview and your confirmation first. Switch between companies in one conversation.

PitchBook Premium

PitchBook data, embedded in the way you work.
