Saga — Project Tracker for AI Agents

A Jira-like project tracker for AI agents, delivered as an MCP server. It is SQLite-backed and scoped per project, with a full work hierarchy and activity logging, so LLMs never lose track.

Saga gives your AI assistant a structured SQLite database to track projects, epics, tasks, subtasks, notes, and decisions across sessions. No more scattered markdown files: one `tracker_dashboard` call returns the full project context needed to resume work.

**Key features:**

- Full hierarchy: Projects > Epics > Tasks > Subtasks

- Task dependencies: Express task ordering, with automatic blocking and unblocking

- Comments: Threaded discussions on tasks for decision trails

- Templates: Reusable task sets with variable substitution

- Dashboard: One tool call gives a full overview with a natural-language summary

- SQLite: One self-contained `.tracker.db` file per project, with zero setup

- Activity log: Every mutation is automatically tracked

- Notes system: Decisions, context, meeting notes, blockers

- Batch operations: Create multiple subtasks or update multiple tasks in one call

- 31 focused tools with safety annotations

- Import/export: Full project backup and migration as JSON

Tools (24 of the 31 are listed here)

- `tracker_init`
- `tracker_dashboard`
- `project_create`
- `project_list`
- `project_update`
- `epic_create`
- `epic_list`
- `epic_update`
- `task_create`
- `task_list`
- `task_get`
- `task_update`
- `task_batch_update`
- `subtask_create`
- `subtask_update`
- `subtask_delete`
- `comment_add`
- `comment_list`
- `template_create`
- `template_list`
- `template_apply`
- `template_delete`
- `note_save`
- `note_list`

Only use plugins from developers you trust. Anthropic does not control which tools developers make available and cannot verify that they will work as intended or that they won’t change.
