SageMaker AI

Build, train, and deploy AI models with deep AWS AI/ML expertise brought directly into your coding assistants. The plugin covers the breadth of Amazon SageMaker AI.

  • Installs: 1,469

Other plugins

Frontend Design

Frontend design skill for UI/UX implementation

Superpowers

Core skills library for Claude Code: TDD, debugging, collaboration patterns, and proven techniques

Code Review

Automated code review for pull requests using multiple specialized agents with confidence-based scoring
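
As a rough illustration of confidence-based scoring, here is a minimal sketch that merges findings from several agents and keeps only the high-confidence ones. It is not the plugin's implementation: the Finding type, the filter_findings helper, and the agent names are all made up for this sketch. The 0-100 scale and the default threshold of 80 are the ones the plugin uses.

```python
from dataclasses import dataclass


# Hypothetical record for one issue reported by one review agent.
@dataclass(frozen=True)
class Finding:
    agent: str
    location: str
    message: str
    confidence: int  # scale: 0-100


def filter_findings(findings, threshold=80):  # the plugin's default threshold is 80
    """Hypothetical helper: deduplicate, drop low scores, sort by confidence."""
    best = {}
    for finding in findings:
        key = (finding.location, finding.message)
        # When agents report the same issue, keep the highest-scoring report.
        if key not in best or finding.confidence > best[key].confidence:
            best[key] = finding
    kept = [f for f in best.values() if f.confidence >= threshold]
    return sorted(kept, key=lambda f: f.confidence, reverse=True)


# Made-up findings from hypothetical agents.
findings = [
    Finding("bugs", "app.py:10", "possible None dereference", 85),
    Finding("history", "app.py:10", "possible None dereference", 92),
    Finding("style", "app.py:42", "unclear variable name", 40),
]
reported = filter_findings(findings)
for f in reported:
    print(f.location, f.message, f.confidence)
# prints: app.py:10 possible None dereference 92
```

Raising the threshold trades missed issues for fewer false positives.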

Context7

Upstash Context7 MCP server for up-to-date documentation lookup. Connects to Context7's hosted remote MCP server (https://mcp.context7.com/mcp) to pull version-specific documentation and code examples directly from source repositories into your LLM context. No local Node.js or npx installation is required. Authenticate with Context7 when prompted.
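
To show what a remote connection might look like, here is a minimal sketch that builds a client configuration entry for the hosted server. Only the URL comes from the listing. The JSON layout (mcpServers, type, url), the server name context7, and the remote_server_config helper are assumptions, and the exact schema depends on your MCP client.

```python
import json


def remote_server_config(name, url):
    """Hypothetical helper: describe one remote MCP server as a config dict."""
    # Assumed schema; check your MCP client's documentation for the real keys.
    return {"mcpServers": {name: {"type": "http", "url": url}}}


# "context7" is an arbitrary label chosen for this example.
config = remote_server_config("context7", "https://mcp.context7.com/mcp")
config_json = json.dumps(config, indent=2)
print(config_json)
```

The entry holds a URL rather than a command to launch, which is why no local Node.js process is involved.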

Code Simplifier

Agent that simplifies and refines code for clarity, consistency, and maintainability while preserving functionality

Playwright

Browser automation and end-to-end testing MCP server by Microsoft. Enables Claude to interact with web pages, take screenshots, fill forms, click elements, and perform automated browser testing workflows.