Saily

Browse and buy eSIM data plans for 190+ countries

Saily is an eSIM store that sells mobile data plans for travel in 190+ countries. The Saily MCP (Model Context Protocol) server lets AI agents browse plans by country, compare prices and data allowances, and help users buy eSIMs.

There are two ways to check out. Agents can search plans, create checkout sessions, and complete purchases with Shared Payment Tokens (SPT) through Stripe's agentic commerce infrastructure. Alternatively, users can be redirected to the Saily website to finish checkout themselves.

The server supports OAuth 2.1 with PKCE (Proof Key for Code Exchange) for authentication, and the Machine Payment Protocol (MPP) for direct REST-based purchases.
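
To show what the PKCE step involves on the client side, here is a minimal sketch of generating a code verifier, deriving its S256 challenge as defined in RFC 7636, and building an authorization URL. The endpoint, client ID, redirect URI, and helper names are hypothetical placeholders rather than Saily values, and the use of S256 is an assumption since the listing does not name a challenge method.

```python
import base64
import hashlib
import secrets
from urllib.parse import urlencode


def b64url(data: bytes) -> str:
    """Base64url-encode without '=' padding, as RFC 7636 requires."""
    return base64.urlsafe_b64encode(data).rstrip(b"=").decode("ascii")


def make_verifier() -> str:
    """32 random bytes encode to 43 characters, the minimum verifier length."""
    return b64url(secrets.token_bytes(32))


def make_challenge(verifier: str) -> str:
    """S256 method (assumed): base64url(SHA-256(ASCII(verifier)))."""
    return b64url(hashlib.sha256(verifier.encode("ascii")).digest())


verifier = make_verifier()  # kept by the client until the token exchange
params = {
    "response_type": "code",
    "client_id": "example-client",  # hypothetical
    "redirect_uri": "http://127.0.0.1:8080/callback",  # hypothetical
    "state": secrets.token_urlsafe(16),  # checked when the redirect returns
    "code_challenge": make_challenge(verifier),
    "code_challenge_method": "S256",
}
# Hypothetical endpoint; the listing does not give the real one.
auth_url = "https://auth.example.com/authorize?" + urlencode(params)
print(auth_url)
```

Only the challenge travels in the authorization URL. The verifier is sent later with the token request, so an intercepted authorization code cannot be redeemed without it.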

Tools

  • browse_plans
  • complete_order
  • create_checkout
  • get_payment_providers
  • get_payment_status
  • purchase

Only use plugins from developers you trust. Anthropic does not control which tools developers make available and cannot verify that they will work as intended or that they won’t change.
