Sale & Profit Check for Etsy

Check your profit before you run an Etsy sale. Enter a discount to see what each listing earns after Etsy fees and your costs, which listings would lose money, and how large a discount you can afford.
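
To show the kind of arithmetic behind a check like this, here is a minimal sketch, not the plugin's actual code. It assumes fees can be modelled as one percentage of the sale price plus one fixed amount per sale. The 10% and 0.50 values are placeholders rather than Etsy's real fees, and the names and sample listings are hypothetical.

```python
from dataclasses import dataclass

# Assumption: placeholder fees, NOT Etsy's real rates. Use your own numbers.
FEE_RATE = 0.10   # share of the sale price taken as fees
FIXED_FEE = 0.50  # flat amount charged per sale


@dataclass
class Listing:
    """Hypothetical listing record: full price and the seller's own cost."""
    name: str
    price: float
    cost: float


def profit_at_discount(listing: Listing, discount: float) -> float:
    """Profit per sale after a discount (0.25 means 25% off), fees and cost."""
    sale_price = listing.price * (1 - discount)
    # The percentage fee applies to the discounted price; the fixed fee does not shrink.
    fees = sale_price * FEE_RATE + FIXED_FEE
    return round(sale_price - fees - listing.cost, 2)


# Made-up sample listings for illustration.
listings = [Listing("mug", 20.0, 8.0), Listing("sticker", 4.0, 2.5)]

for item in listings:
    profit = profit_at_discount(item, 0.25)
    status = "loses money" if profit < 0 else "ok"
    print(f"{item.name}: {profit:.2f} ({status})")
# mug: 5.00 (ok)
# sticker: -0.30 (loses money)
```

In this model your cost and the fixed fee stay the same when the price drops, so a discount that is safe for one listing can push another below zero.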

What’s included

  • Makebox: Connects to mcp.makebox.ai

  • check-sale-profit: Check what an Etsy sale or discount does to profit for one or many listings, after Etsy fees and costs. Use before a seller runs a sale, Black Friday promotion or coupon, or when a seller asks if a percentage off still makes…
  • choose-sale-dates: Show the next good moments for an Etsy sale, such as Black Friday or Mother's Day, and check the profit for a planned percentage. Use when a seller asks when to run a sale, wants a sale plan for the y…
  • find-discount-limit: Find the biggest discount an Etsy listing can take while keeping a chosen profit or margin. Use when a seller asks how much they can discount, the lowest price they can accept, or break-even for a sal…
  • price-change-check: Check what raising or lowering an Etsy price does to profit per sale, and how many fewer sales would still earn the same. Use when a seller asks whether to raise prices, what a price increase brings,…
  • profit-by-listing: Show profit and margin for each Etsy listing at the current price, after Etsy fees and cost, lowest first. Use when a seller asks which listings make money, wants a margin report, or wants to save pro…
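
The questions behind find-discount-limit and price-change-check can be sketched by solving a profit formula for the unknown. This is one possible approach, not how the plugin is known to work. It assumes profit = price × (1 − fee rate) − fixed fee − cost, and that margin means profit divided by the sale price. The fee values are placeholders rather than Etsy's real fees, and the function names are hypothetical.

```python
# Assumption: placeholder fees, NOT Etsy's real rates. Use your own numbers.
FEE_RATE = 0.10   # share of the sale price taken as fees
FIXED_FEE = 0.50  # flat amount charged per sale


def unit_profit(price: float, cost: float) -> float:
    """Hypothetical helper: profit per sale after fees and cost."""
    return price * (1 - FEE_RATE) - FIXED_FEE - cost


def max_discount_for_profit(price: float, cost: float, target: float = 0.0) -> float:
    """Largest discount that keeps `target` profit; target 0 is break-even."""
    lowest_price = (cost + FIXED_FEE + target) / (1 - FEE_RATE)
    # Return 0 when the full price is already at or below the lowest price.
    return max(0.0, 1 - lowest_price / price)


def max_discount_for_margin(price: float, cost: float, margin: float) -> float:
    """Largest discount that keeps profit / sale price at `margin`."""
    if margin >= 1 - FEE_RATE:
        raise ValueError("margin cannot be reached after fees")
    lowest_price = (cost + FIXED_FEE) / (1 - FEE_RATE - margin)
    return max(0.0, 1 - lowest_price / price)


def sales_you_can_lose(old_price: float, new_price: float, cost: float) -> float:
    """Share of sales you can lose and still earn the same total profit.

    A negative result means you need that share of extra sales instead.
    """
    old, new = unit_profit(old_price, cost), unit_profit(new_price, cost)
    if old <= 0 or new <= 0:
        raise ValueError("both prices must be profitable")
    return 1 - old / new


# Made-up listing: price 20, cost 8.
print(f"{max_discount_for_profit(20, 8):.1%}")        # 52.8%
print(f"{max_discount_for_profit(20, 8, 5):.1%}")     # 25.0%
print(f"{max_discount_for_margin(20, 8, 0.20):.1%}")  # 39.3%
print(f"{sales_you_can_lose(20, 22, 8):.1%}")         # 15.9%
```

Under these assumptions, raising the price from 20 to 22 lifts profit per sale from 9.50 to 11.30, so about 16% fewer sales would still earn the same total.
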

Other plugins

Shopify

Build, manage, and analyze your Shopify store

HubSpot

CRM context for every answer, insight, and action

Small Business

Pre-built workflows to help you run and grow your small business. Supports most of the tools you already use. You approve every step that touches money or customers. Install it, then ask Claude to help you get onboarded.

Stripe

Payment processing and financial infrastructure tools

Amazon Selling Partner

Connect your Amazon Seller Central account to Claude. Ask about sales, inventory, and listing performance and get recommendations grounded in your own data, not generic advice. Review and approve every action, without switching back to Seller Central. Currently in beta.

MakeBox for Etsy

Etsy SEO, listing creation, keyword research and shop management for Etsy sellers. After installing, sign in to MakeBox once (in Codex: Settings, Plugins, MCPs, makebox, Authenticate); your Etsy shop is connected in MakeBox, never through this plugin.
