Sales

Prepare for calls, summarize them and follow up, research accounts, review deals and pipeline, and write the forecast, using uploaded files or the CRM, email, calendar, and chat tools your team already uses. When you ask, the plugin also updates records, drafts or sends email, posts to chat, and books meetings.

Sales helps with prospecting, outreach, pipeline management, call preparation, and deal strategy. Every command works standalone with web search and your input, and draws on richer context when you connect your CRM, email, and other tools.

Use /call-summary to process call notes or transcripts into structured summaries with action items and draft follow-ups. Use /forecast to generate weighted sales forecasts with best/likely/worst scenarios from a CSV or pipeline description, and /pipeline-review to analyze pipeline health, flag risks like stale deals, and get a weekly action plan.
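To make "weighted forecast" and "stale deal" concrete, here is a minimal sketch of the arithmetic, not the plugin's actual logic. It weights each deal's amount by its win probability, derives the best and worst cases by shifting every probability up or down, and flags deals with no recent activity. The CSV columns, the sample deals, the 20-point swing, the 30-day staleness cutoff, and all function names are hypothetical.

```python
import csv
import io
from datetime import date

# Hypothetical pipeline export: columns and values are illustrative only.
PIPELINE_CSV = """deal,amount,win_pct,last_activity
Deal A,100000,80,2024-05-28
Deal B,50000,50,2024-04-10
Deal C,20000,10,2024-05-30
"""

SWING_PCT = 20   # Assumption: points added/removed for best/worst cases.
STALE_DAYS = 30  # Assumption: days without activity before a deal is stale.


def load_deals(text):
    """Parse CSV text into deal records with typed fields."""
    return [
        {
            "deal": row["deal"],
            "amount": int(row["amount"]),
            "win_pct": int(row["win_pct"]),
            "last_activity": date.fromisoformat(row["last_activity"]),
        }
        for row in csv.DictReader(io.StringIO(text))
    ]


def weighted_total(deals, shift=0):
    """Sum amount * probability, with the shifted probability clamped to 0-100."""
    return sum(
        d["amount"] * min(100, max(0, d["win_pct"] + shift)) for d in deals
    ) / 100


def forecast(deals):
    """Return best, likely, and worst weighted totals."""
    return {
        "best": weighted_total(deals, SWING_PCT),
        "likely": weighted_total(deals),
        "worst": weighted_total(deals, -SWING_PCT),
    }


def stale_deals(deals, today):
    """List deals whose last activity is more than STALE_DAYS old."""
    return [
        d["deal"] for d in deals if (today - d["last_activity"]).days > STALE_DAYS
    ]


deals = load_deals(PIPELINE_CSV)
print(forecast(deals))  # {'best': 141000.0, 'likely': 107000.0, 'worst': 75000.0}
print(stale_deals(deals, date(2024, 6, 1)))  # ['Deal B']
```

Shifting every probability by the same amount keeps the worst case at or below the likely case and the best case at or above it. Other scenario definitions, such as counting only late-stage deals in the worst case, are equally plausible.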

The plugin's skills activate automatically when relevant. They cover account research for company intel and key contacts, call prep with suggested agendas and discovery questions, daily briefings with pipeline alerts, research-first outreach drafting, and competitive intelligence with differentiation matrices and sales talk tracks.

Connect your CRM, call transcription platform, enrichment tools, and chat via MCP (Model Context Protocol) for richer context, or work standalone by pasting notes, uploading CSVs, and describing your situation.

Other plugins

Slack

Slack AI tools for users and developers: interact with your workspace via the Slack MCP server and use skills to develop Slack apps.

Data

Write SQL, explore datasets, and generate insights faster. Build visualizations and dashboards, and turn raw data into clear stories for stakeholders.

Adobe

Brings together Adobe Creative Cloud tools for images, vectors, design, and video. Edit multiple assets at once, adapt for different platforms, and complete multi-step creative workflows for polished results.

ZoomInfo

Search companies and contacts, enrich leads, find lookalikes, and get AI-ranked contact recommendations. Pre-built skills chain multiple ZoomInfo tools into complete B2B sales workflows.

Apollo

Prospect, enrich leads, load outreach sequences, and query sales analytics with Apollo.io through a one-click MCP server integration for Claude Code and Cowork.

BigQuery

Connect to BigQuery datasets, query them, and generate insights from the data.