Sales Analytics Agent

Prepare for a Salesforce pipeline review. See what's open, what changed, and which deal to discuss first. Connect with the included Salesforce server or the CLI, try a sample, or use a redacted CSV. The skill only reads, but the Salesforce server can also create, update, and delete any records your account can edit. Block the server's write tools to enforce read-only access.
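
To make the three review questions concrete, here is a minimal sketch that answers them from two redacted CSV snapshots. It is not the plugin's own logic. The column names (id, stage, amount, close_date), the rule that a stage starting with "Closed" is no longer open, the ranking (slipped deals first, then the larger amount), the helper names, and the sample rows are all hypothetical.

```python
import csv
import io
from datetime import date

# Assumption: these column names are hypothetical, not a Salesforce export schema.
TRACKED = ("stage", "amount", "close_date")


def load(text):
    """Parse CSV text into a dict of rows keyed by deal id."""
    return {row["id"]: row for row in csv.DictReader(io.StringIO(text))}


def review(previous_csv, current_csv):
    """Return the open deals, the changed deals, and the deal to discuss first."""
    previous, current = load(previous_csv), load(current_csv)

    # Assumption: any stage starting with "Closed" is no longer open.
    open_deals = [d for d in current.values() if not d["stage"].startswith("Closed")]

    # Record which tracked fields differ from the previous snapshot.
    changed = {}
    for deal_id, deal in current.items():
        old = previous.get(deal_id)
        if old is None:
            changed[deal_id] = ["new"]
            continue
        fields = [f for f in TRACKED if deal[f] != old[f]]
        if fields:
            changed[deal_id] = fields

    def slipped(deal):
        """True if the close date moved later since the previous snapshot."""
        old = previous.get(deal["id"])
        if old is None:
            return False
        return date.fromisoformat(deal["close_date"]) > date.fromisoformat(old["close_date"])

    # Assumption: slipped deals outrank the rest, and amount decides within each group.
    first = max(open_deals, key=lambda d: (slipped(d), float(d["amount"])), default=None)
    return {
        "open": [d["id"] for d in open_deals],
        "changed": changed,
        "first": first["id"] if first else None,
    }


# Made-up sample rows, with account names already redacted to ids.
LAST_WEEK = """id,stage,amount,close_date
D1,Proposal,90000,2025-03-31
D2,Negotiation,40000,2025-03-15
D3,Negotiation,25000,2025-03-10
"""
THIS_WEEK = """id,stage,amount,close_date
D1,Proposal,90000,2025-03-31
D2,Negotiation,40000,2025-04-30
D3,Closed Won,25000,2025-03-10
D4,Prospecting,15000,2025-05-20
"""

result = review(LAST_WEEK, THIS_WEEK)
print(result["first"])  # prints D2
```

In this sample, D2 comes first even though D1 is larger, because only D2's close date moved out.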

What’s included

  • salesforce-ask: Guide Salesforce pipeline reviews. Use for Salesforce MCP or CLI setup, exports, deals, demos, slippage, bookings, renewals, win rates and activity. Load for record change requests to check limits. No…

  • PostToolUse: Runs after a tool call
  • SessionEnd: Runs when a session ends
  • UserPromptExpansion

HubSpot

Auto-connect

CRM context for every answer, insight, and action

monday.com

Auto-connect

monday.com project management & CRM for projects, tasks, portfolios, boards, workflows, milestones, dependencies, forms, dashboards, cross-project portfolio status, and critical paths.

Small Business

Pre-built workflows to help you run and grow your small business. Supports most of the tools you already use. You approve every step that touches money or customers. Install it, then ask Claude to help you get onboarded.

Atlassian

Auto-connect

Search, read and update Jira, Confluence, Bitbucket, Loom and other Atlassian apps with your existing Atlassian permissions.

Shopify

Build, manage, and analyze your Shopify store

Linear

Auto-connect

Manage issues, projects & team workflows in Linear
