Sales Pipeline for GoHighLevel

See your GoHighLevel deals on a board, find the ones that are stuck, get the next step for each deal, and move, update or close deals after you approve the exact change. You get all MakeBox tools for GoHighLevel, not only the ones for deals: more than 700 actions for contacts, conversations, calendars, workflows, invoices, emails, social posts, AI agents and more. One MakeBox plan covers all of these tools and every MakeBox plugin for GoHighLevel.

What’s included

  • Makebox Ghl: Connects to mcp.makebox.ai

  • find-stuck-deals: Find GoHighLevel deals that have been in one stage too long and explain what is holding each one up. Use when someone asks what is stuck, stalled, old or forgotten in the pipeline, which deals need attent…
  • forecast-sales: Estimate which GoHighLevel deals may close in a period and for how much, based on the values, dates and chances in the CRM, and compare that with what was won. Use when someone asks for a sales forecast, expec…
  • more-gohighlevel-tools: Read or change any part of GoHighLevel other than deals, and show everything MakeBox can do there. Use when no other installed skill fits, always before the first tool call, also for a short complete…
  • plan-next-step: Read everything about one GoHighLevel deal and name the next step to take, with a message or task ready. Use when someone asks what to do with a deal, asks how to move it forward, or wants a deal summary.
  • show-pipeline-board: Show the GoHighLevel sales pipeline as a board with stages, deals, values and days in stage. Use when someone asks to see their pipeline, deals, opportunities, stages or what is open, or wants a summa…
  • update-deals: Move GoHighLevel deals to another stage, change the value, owner or close date, mark them won or lost, or add a new deal, each after approval. Use when someone says move, update, close, reopen, win, lose…
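
The listing does not say how find-stuck-deals and forecast-sales do their arithmetic. As a rough illustration, here is a minimal sketch of one common approach: a days-in-stage threshold for stuck deals and a chance-weighted sum for the forecast. The Deal fields, the function names, the 14-day threshold and the sample deals are all hypothetical and are not the MakeBox or GoHighLevel schema.

```python
from dataclasses import dataclass
from datetime import date


@dataclass
class Deal:
    # Hypothetical fields, not the MakeBox or GoHighLevel schema.
    name: str
    value: float
    chance: float        # assumed chance of winning, from 0.0 to 1.0
    close_date: date     # expected close date
    stage_entered: date  # day the deal entered its current stage


def find_stuck(deals, today, max_days=14):
    """Hypothetical helper: deals in one stage longer than max_days (assumed threshold)."""
    return [d for d in deals if (today - d.stage_entered).days > max_days]


def weighted_forecast(deals, start, end):
    """Hypothetical helper: sum of value * chance for deals closing from start to end, inclusive."""
    return sum(d.value * d.chance for d in deals if start <= d.close_date <= end)


# Made-up sample deals, for illustration only.
deals = [
    Deal("A", 10000.0, 0.50, date(2025, 6, 20), date(2025, 5, 1)),
    Deal("B", 4000.0, 0.25, date(2025, 6, 30), date(2025, 5, 28)),
    Deal("C", 8000.0, 0.75, date(2025, 7, 15), date(2025, 5, 10)),
]

stuck = [d.name for d in find_stuck(deals, today=date(2025, 6, 1))]
june = weighted_forecast(deals, date(2025, 6, 1), date(2025, 6, 30))

print(stuck)  # ['A', 'C']: 31 and 22 days in stage
print(june)   # 6000.0: 10000 * 0.50 + 4000 * 0.25, since C closes in July
```

A single threshold keeps the sketch short. In practice, stages that normally take longer would likely need their own limit.
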