Salesflare

Manage and explore your CRM in Claude

Salesflare connects Claude to your Salesflare CRM, so you can find, summarize, and update sales data without switching tools.

Use it to:

  • look up accounts, contacts, opportunities, tasks, notes, meetings, and customer interactions
  • summarize relationship history
  • identify deals that need follow-up
  • create or update CRM records
  • prepare better outreach based on real CRM context

Salesflare is a simple yet powerful CRM for small and medium-sized B2B businesses. It helps teams track leads automatically, follow up consistently, manage visual sales pipelines, collaborate on customer relationships, and reduce manual CRM administration. The connector brings that context into Claude, so sales teams can work faster while staying grounded in their actual Salesflare data.

This connector can read and write CRM data according to the permissions of the connected Salesflare user.

Tools

  • create_account
  • create_contact
  • create_opportunity
  • create_task
  • get_account_feed
  • list_accounts
  • list_contacts
  • list_opportunities
  • list_pipelines
  • list_tags
  • list_tasks
  • list_users
  • update_account
  • update_contact
  • update_opportunity
  • update_task
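
Because the connector can both read and write CRM data, it can help to see which tools are likely to change records. The minimal sketch below sorts the listed tool names by their leading verb. It assumes that get and list tools only read while create and update tools write, which is inferred from the names alone; the access_type helper is hypothetical and not part of the connector.

```python
# Tool names exactly as listed for the connector.
TOOLS = [
    "create_account", "create_contact", "create_opportunity", "create_task",
    "get_account_feed", "list_accounts", "list_contacts", "list_opportunities",
    "list_pipelines", "list_tags", "list_tasks", "list_users",
    "update_account", "update_contact", "update_opportunity", "update_task",
]

# Assumption: the leading verb indicates whether a tool reads or writes data.
READ_VERBS = {"get", "list"}
WRITE_VERBS = {"create", "update"}


def access_type(tool: str) -> str:
    """Hypothetical helper: classify a tool name by its leading verb."""
    verb = tool.split("_", 1)[0]
    if verb in READ_VERBS:
        return "read"
    if verb in WRITE_VERBS:
        return "write"
    # Unrecognized verbs are flagged rather than guessed at.
    return "unknown"


read_tools = [t for t in TOOLS if access_type(t) == "read"]
write_tools = [t for t in TOOLS if access_type(t) == "write"]
print(len(read_tools), len(write_tools))  # prints "8 8"
```

Under that assumption, the write tools cover accounts, contacts, opportunities, and tasks, while pipelines, tags, and users appear only in list tools.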

Only use plugins from developers you trust. Anthropic does not control which tools developers make available and cannot verify that they will work as intended or that they won’t change.

HubSpot

Auto-connect

CRM context for every answer, insight, and action

By HubSpot

monday.com

Auto-connect

monday.com project management & CRM for projects, tasks, portfolios, boards, workflows, milestones, dependencies, forms, dashboards, cross-project portfolio status, and critical paths.

By monday.com

Apollo.io

Auto-connect

Find leads by hiring and funding signals, enrich contacts, and manage outreach sequences

By Apollo.io

Atlassian

Auto-connect

Search, read, and update Jira, Confluence, Bitbucket, Loom, and other Atlassian apps with your existing Atlassian permissions.

By Atlassian

Shopify

Build, manage, and analyze your Shopify store

By Shopify

Linear

Auto-connect

Manage issues, projects & team workflows in Linear

By Linear (Linear Orbit, Inc.)
