Salesforce in Claude

Sell, market, quote, and serve B2B buyers, all from Claude.

Salesforce in Claude is now generally available on Claude Team and Enterprise plans. The plugin pairs the Salesforce MCP (Model Context Protocol) Server with prebuilt skills for sales, marketing, revenue, and B2B commerce teams.

Prep for meetings, check your pipeline, plan campaigns, manage quotes and orders, and update Salesforce without leaving the conversation. Builders can also configure and customize Salesforce from Claude.

Everything works within your existing Salesforce permissions, and the skills available to you depend on your Salesforce licenses.

To get started, an owner of your Claude organization adds the Salesforce connector and then the plugin. Each user then signs in with their own Salesforce account.
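Setup, sign-in, licenses, and permissions each limit what a user can do, and the sketch below is one way to picture how they combine. It is a conceptual model, not Salesforce's or Claude's implementation. Every class, function, skill, license, and permission name in it is hypothetical.

```python
from dataclasses import dataclass, field
from typing import List, Set

# Hypothetical skill and license names, for illustration only.
SKILL_LICENSE = {
    "pipeline_review": "sales",
    "campaign_planning": "marketing",
    "quote_management": "revenue",
}


@dataclass
class Org:
    """Hypothetical record of what the Claude organization owner has added."""
    connector_added: bool = False
    plugin_added: bool = False

    def add_plugin(self) -> None:
        self.plugin_added = True


@dataclass
class User:
    """Hypothetical view of one user's own Salesforce account."""
    signed_in: bool = False
    licenses: Set[str] = field(default_factory=set)
    permissions: Set[str] = field(default_factory=set)


def available_skills(org: Org, user: User) -> List[str]:
    # No skills until org setup is done and the user has signed in.
    if not (org.connector_added and org.plugin_added and user.signed_in):
        return []
    # Licenses decide which skills are offered.
    return sorted(s for s, lic in SKILL_LICENSE.items() if lic in user.licenses)


def can_run(org: Org, user: User, skill: str, action: str) -> bool:
    # Permissions decide what an offered skill may actually do.
    return skill in available_skills(org, user) and action in user.permissions


org = Org(connector_added=True)
org.add_plugin()
rep = User(signed_in=True, licenses={"sales"}, permissions={"read_opportunity"})
print(available_skills(org, rep))
print(can_run(org, rep, "pipeline_review", "edit_opportunity"))
```

In this model a license makes a skill available, but a user with read-only permissions still cannot use that skill to edit a record.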

Other plugins

Frontend Design

Frontend design skill for UI/UX implementation

Superpowers

Core skills library for Claude Code: test-driven development (TDD), debugging, collaboration patterns, and proven techniques

Code Review

Automated code review for pull requests, using multiple specialized agents and confidence-based scoring

Context7

Upstash Context7 MCP server for up-to-date documentation lookup. Connects to Context7's hosted remote MCP server (https://mcp.context7.com/mcp) to pull version-specific documentation and code examples directly from source repositories into your LLM context. No local Node.js or npx is required. Authenticate with Context7 when prompted.

Code Simplifier

Agent that simplifies and refines code for clarity, consistency, and maintainability while preserving functionality

Playwright

Browser automation and end-to-end testing MCP server by Microsoft. Lets Claude interact with web pages, take screenshots, fill forms, click elements, and run automated browser tests.
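The Context7 entry notes that a hosted remote MCP server needs no local Node.js or npx. As a minimal sketch of that difference, the code below builds a client configuration with one remote server and one locally launched server. Only the Context7 URL comes from this page. The `mcpServers` layout, the `type`, `url`, `command`, and `args` keys, and the `@playwright/mcp` package name are assumptions to check against your client's documentation, and `needs_local_runtime` is a hypothetical helper.

```python
import json

# Assumption: the client reads an "mcpServers" map with these key names.
config = {
    "mcpServers": {
        # Remote server: the client only needs a URL to connect to.
        "context7": {"type": "http", "url": "https://mcp.context7.com/mcp"},
        # Local server (assumed package name): the client spawns a process.
        "playwright": {"command": "npx", "args": ["@playwright/mcp@latest"]},
    }
}


def needs_local_runtime(server: dict) -> bool:
    """Hypothetical helper: True when the entry launches a local command."""
    return "command" in server


print(json.dumps(config, indent=2))
for name, server in config["mcpServers"].items():
    print(name, "local" if needs_local_runtime(server) else "remote")
```

The remote entry holds no credentials, since authentication with Context7 happens when you are prompted.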