Salesforce

Sell, serve, and operate at scale with Salesforce.

The Salesforce MCP Server lets your teams securely access Customer 360 data and Salesforce capabilities without leaving the chat, while honoring Salesforce security, permissions, and governance. Knowledge workers can ask about pipeline, summarize cases, create campaigns, draft updates, and reason across accounts, opportunities, and more, with answers grounded in real Salesforce data. Builders can use the Salesforce MCP Server to configure and customize Salesforce so their teams move faster.

Tools

  • describe
  • discover
  • dispatch
  • dispatch_readonly
  • display_widget
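
As a rough illustration of how an MCP client addresses tools like these, here is a minimal sketch that builds the standard MCP JSON-RPC messages (tools/list and tools/call). Only the five tool names come from this page. The helper build_tool_call and its allow_writes flag are hypothetical. The guard covers dispatch, the tool used for writes (dispatch_readonly runs reads), and the empty arguments object is a placeholder because the tools' parameters are not listed here.

```python
import json

# Tool names as listed on this page.
LISTED_TOOLS = {
    "describe",
    "discover",
    "dispatch",
    "dispatch_readonly",
    "display_widget",
}

# dispatch is used for writes; dispatch_readonly runs reads.
WRITE_CAPABLE = {"dispatch"}


def build_tool_call(request_id, name, arguments, allow_writes=False):
    """Hypothetical helper: serialize an MCP tools/call request."""
    if name not in LISTED_TOOLS:
        raise ValueError(f"unknown tool: {name}")
    # Client-side guard: refuse write-capable tools unless opted in.
    if name in WRITE_CAPABLE and not allow_writes:
        raise PermissionError(f"{name} requires allow_writes=True")
    return json.dumps({
        "jsonrpc": "2.0",
        "id": request_id,
        "method": "tools/call",
        "params": {"name": name, "arguments": arguments},
    })


# Asks the server for its tools and the input schema of each one.
list_request = json.dumps({"jsonrpc": "2.0", "id": 1, "method": "tools/list"})

# Placeholder arguments: the real shape comes from the tools/list response.
call_request = build_tool_call(2, "dispatch_readonly", {})
```

The sketch only builds messages; a real client would first complete the MCP initialization handshake and authenticate. A guard like this is a local convenience and does not replace the Salesforce permissions the server honors.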

Only use plugins from developers you trust. Anthropic does not control which tools developers make available and cannot verify that they will work as intended or that they won’t change.

Other plugins

Notion

Auto-connect

Connect your Notion workspace to search, update, and power workflows across tools

Supabase

Auto-connect

Manage databases, authentication, and storage

Shopify

Build, manage, and analyze your Shopify store

HubSpot

Auto-connect

CRM context for every answer, insight, and action

Metricool Social Media Management

Schedule posts, analyze, and manage social media with AI

Windsor.ai

Report on 350+ sources, such as Instagram, Meta Ads, Google Ads, Google Analytics, Google Search Console, Google Business Profile, YouTube, TikTok, and LinkedIn, and manage ads and posts
