Salesforce Development

Build Salesforce apps and agents with these core building blocks: metadata, Apex, deploy/retrieve, security, reporting, and generated discovery of which capabilities are installed versus available.

  • Developer tier: Verified (verified plugins come from developers whose identity Anthropic has verified)
  • Installs: 664

The foundation plugin for building apps and agents on the Salesforce Platform. Open Claude Code in a Salesforce DX project and the plugin auto-detects your environment, injects org context, and assists through validated skills, the Salesforce CLI, and Salesforce-hosted MCP servers. Capabilities resolve in three tiers: skills first, then the Salesforce CLI, then Salesforce MCP.

Describe what you want to build in natural language; there are no slash commands to memorize. The plugin covers metadata authoring, Apex, deploy/retrieve with safety gates, security review, reporting, and discovery of what's installed versus what's available in your org.
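
One way to picture installed-versus-available discovery is as a set difference. A minimal sketch, assuming both lists have already been gathered; the function and the capability names are hypothetical placeholders.

```python
from typing import Dict, Iterable, List


def discover(installed: Iterable[str], available: Iterable[str]) -> Dict[str, List[str]]:
    """Hypothetical helper: split capabilities into installed and not yet installed."""
    installed_set = set(installed)
    return {
        "installed": sorted(installed_set),
        # Available capabilities that are absent from the installed set.
        "not_installed": sorted(set(available) - installed_set),
    }


# Placeholder names for illustration only.
report = discover(installed=["feature-a"], available=["feature-a", "feature-b"])
print(report["not_installed"])  # ['feature-b']
```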

How to use: Install the Salesforce CLI, Node.js LTS, and Python 3.8+, then authorize your org by running "sf org login web". After installing the plugin, open a Salesforce DX project and try prompts like these:

  • "Create an Apex service class to handle Account territory assignments"
  • "Generate a custom object Project__c with fields for Name, Status, Due Date, and Owner"
  • "Deploy my changes to the sandbox and run the tests"

What’s included

  • Salesforce API Context: Runs on your computer
  • Salesforce LSP: Runs on your computer
  • Salesforce Metadata Experts: Runs on your computer

  • automation-flow-generate: Generate Salesforce Flows using the MCP tool execute_metadata_action. Use when the user asks to create, build, or generate a flow, including Screen, Autolaunched, Record-Triggered (before/after-save)…
  • dx-org-manage: INVOKE this skill to execute Salesforce org operations: create scratch orgs, list/display/resume/delete scratch orgs, create org snapshots, open orgs in browser. This skill EXECUTES operations immedia…
  • dx-project-create: Scaffold a new Salesforce DX project of any template (standard, empty, analytics, agent, or a React/Angular UI-bundle app) and set it up end-to-end: relocate the session, connect an org, set the def…
  • platform-apex-anonymous-run: Runs anonymous Apex against the connected org (.apex file or pasted snippet), capturing the debug log, surfacing errors. Triggers on "run this anonymous apex", "execute this script against my org", "w…
  • platform-apex-generate: Primary Apex authoring skill for class generation, refactoring, and review. ALWAYS ACTIVATE when the user mentions Apex, .cls, triggers, or asks to create/refactor a class (service, selector, domain,…
  • platform-apex-logs-debug: Salesforce debug log analysis and troubleshooting with 100-point scoring. TRIGGER when: user analyzes debug logs, hits governor limits, reads stack traces, or touches .log files from Salesforce orgs.
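
Several of these trigger descriptions overlap, which a simple keyword matcher makes visible. A minimal sketch, assuming plain substring matching as a stand-in for however skills are actually selected; the skill names come from the list above, while the keyword table, its order, and pick_skill are hypothetical.

```python
from typing import Optional

# Hypothetical keyword table, ordered from most specific to most general.
TRIGGERS = [
    ("platform-apex-anonymous-run", ("anonymous apex", "execute this script")),
    ("platform-apex-logs-debug", ("debug log", "governor limit", "stack trace", ".log")),
    ("automation-flow-generate", ("flow",)),
    ("dx-org-manage", ("scratch org", "org snapshot")),
    ("dx-project-create", ("scaffold", "dx project")),
    ("platform-apex-generate", ("apex", ".cls", "trigger")),
]


def pick_skill(prompt: str) -> Optional[str]:
    """Return the first skill whose keywords appear in the prompt, else None."""
    text = prompt.lower()
    for skill, keywords in TRIGGERS:
        if any(keyword in text for keyword in keywords):
            return skill
    return None


print(pick_skill("Build a record-triggered flow"))  # automation-flow-generate
```

The general Apex skill comes last in this sketch because "anonymous apex" also contains "apex", and "record-triggered" also contains "trigger".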

  • /discover: Show ranked what's-next nudges across the six-stage journey, run on-demand org feature detection, or find an uninstalled plugin that matches a specific task.
  • /feedback: Record a quick 1-5 satisfaction rating as local usage telemetry. Manual-only; never dispatched by the model.
  • /login: Authenticate to a new Salesforce org via the browser (sf org login web). Optionally set the org as the project's default target.
  • /logout: Sign out of one or all Salesforce orgs (sf org logout). Confirms before destructive action.
  • /org: Show just the connected Salesforce org details (alias, edition, API version, instance URL, username).
  • /plugin-install: Confirm and install exactly one uninstalled plugin-catalog entry, or record an explicit decline.
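
The /login and /logout commands correspond to Salesforce CLI invocations. A minimal sketch that only builds the argument lists and runs nothing; the helper names are hypothetical.

```python
from typing import Callable, List, Optional


def login_args(set_default: bool = False) -> List[str]:
    """Hypothetical helper: arguments for a browser login."""
    args = ["sf", "org", "login", "web"]
    if set_default:
        args.append("--set-default")
    return args


def logout_args(
    confirm: Callable[[str], bool], target: Optional[str] = None
) -> Optional[List[str]]:
    """Hypothetical helper: arguments for a logout, or None if the user declines."""
    scope = target if target else "all orgs"
    if not confirm(f"Sign out of {scope}?"):
        return None
    selector = ["--target-org", target] if target else ["--all"]
    # This helper has already asked the user, so it skips the CLI's own prompt.
    return ["sf", "org", "logout", *selector, "--no-prompt"]


print(" ".join(login_args(set_default=True)))  # sf org login web --set-default
```

Returning None on a declined confirmation means no logout command is ever built without consent.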

  • salesforce-dev: Primary Salesforce development agent. Activates automatically in Salesforce projects (sfdx-project.json present). Routes requests through skills, then SF CLI, then direct API as a last resort.
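
The activation condition is the presence of sfdx-project.json. A minimal sketch of that check; find_project_root and the demo directory are hypothetical.

```python
import tempfile
from pathlib import Path
from typing import Optional


def find_project_root(start: Path) -> Optional[Path]:
    """Hypothetical helper: the given directory if it contains sfdx-project.json."""
    start = start.resolve()
    if (start / "sfdx-project.json").is_file():
        return start
    return None


# Demo on a throwaway project.
with tempfile.TemporaryDirectory() as tmp:
    root = Path(tmp).resolve()
    (root / "sfdx-project.json").write_text("{}")
    found = find_project_root(root) == root

print(found)  # True
```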

  • PostToolUse: Runs after a tool call
  • PostToolUseFailure: Runs after a tool call fails
  • PreToolUse: Runs before a tool call
  • SessionEnd: Runs when a session ends
  • SessionStart: Runs when a session starts
  • Stop: Runs when Claude finishes responding
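
The hooks above are listed alphabetically, not in firing order. A minimal sketch of the order their descriptions imply, assuming a session with a single response and assuming PostToolUse fires only when a call succeeds; simulate_session is a hypothetical simulation, not the real hook runtime.

```python
from typing import Callable, List


def simulate_session(tool_calls: List[Callable[[], object]]) -> List[str]:
    """Hypothetical simulation: record hook names in the order they would fire."""
    events = ["SessionStart"]
    for call in tool_calls:
        events.append("PreToolUse")
        try:
            call()
        except Exception:
            events.append("PostToolUseFailure")
        else:
            events.append("PostToolUse")  # assumption: success path only
    events.append("Stop")  # assumption: one response in this session
    events.append("SessionEnd")
    return events


# One call that succeeds and one that raises ZeroDivisionError.
trace = simulate_session([lambda: 1, lambda: 1 / 0])
print(" -> ".join(trace))
```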