Salesforce - Beta

Sell, serve, and operate at scale with Salesforce.

The Salesforce MCP Server lets your teams securely access Customer 360 data and Salesforce capabilities without leaving the chat, while honoring Salesforce security, permissions, and governance. Knowledge workers can ask about pipeline, summarize cases, create campaigns, draft updates, and reason across accounts, opportunities, and more, with answers grounded in real Salesforce data. Builders can use the Salesforce MCP Server to configure and customize Salesforce so their teams move faster than ever.

The Salesforce Headless 360 MCP Server is a Beta Service. Read our Developer Documentation to learn more: https://developer.salesforce.com/docs/platform/hosted-mcp-servers/guide/headless-360-mcp.html

Tools

  • describe
  • discover
  • dispatch
  • dispatch_readonly
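
For builders, here is a minimal sketch of how a client might address these tools using the standard MCP JSON-RPC methods `tools/list` and `tools/call`. It only builds the request messages; transport, authentication, and session initialization are left out. The helper names and the `allow_writes` flag are hypothetical. Treating `dispatch` as the only tool that can change data is an assumption based on the tool names alone, so confirm it against the Developer Documentation.

```python
import itertools
import json

# Tool names as listed for this server.
TOOLS = {"describe", "discover", "dispatch", "dispatch_readonly"}

# ASSUMPTION: inferred from the names only; `dispatch` may change data,
# while the other three tools are treated as read-only.
WRITE_TOOLS = {"dispatch"}

# Each JSON-RPC request carries an id so its response can be matched to it.
_ids = itertools.count(1)


def list_tools_request():
    """Hypothetical helper: ask the server for its tools and input schemas."""
    return json.dumps(
        {"jsonrpc": "2.0", "id": next(_ids), "method": "tools/list"}
    )


def call_tool_request(name, arguments, allow_writes=False):
    """Hypothetical helper: build a tools/call request for one listed tool."""
    if name not in TOOLS:
        raise ValueError(f"unknown tool: {name}")
    # Require an explicit opt-in before using a tool assumed to write data.
    if name in WRITE_TOOLS and not allow_writes:
        raise PermissionError(f"{name} may modify data; pass allow_writes=True")
    return json.dumps(
        {
            "jsonrpc": "2.0",
            "id": next(_ids),
            "method": "tools/call",
            "params": {"name": name, "arguments": arguments},
        }
    )


if __name__ == "__main__":
    print(list_tools_request())
    # The empty arguments object is a placeholder; the real fields come from
    # the inputSchema the server returns for each tool in tools/list.
    print(call_tool_request("dispatch_readonly", {}))
```

Calling `tools/list` first lets the client read each tool's current input schema instead of hard-coding arguments, which is useful while the service is in beta. The client-side check is only a convenience; Salesforce permissions still determine what a request can access.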

Only use plugins from developers you trust. Anthropic does not control which tools developers make available and cannot verify that they will work as intended or that they won’t change.

Other plugins

HubSpot

Auto-connect

CRM context for every answer, insight, and action.

By HubSpot

monday.com

Auto-connect

monday.com project management and CRM, covering projects, tasks, portfolios, boards, workflows, milestones, dependencies, forms, dashboards, cross-project portfolio status, and critical paths.

By monday.com

Apollo.io

Auto-connect

Find leads by hiring and funding signals, enrich contacts, and manage outreach sequences.

By Apollo.io

Atlassian

Auto-connect

Search, read, and update Jira, Confluence, Bitbucket, Loom, and other Atlassian apps with your existing Atlassian permissions.

By Atlassian

Shopify

Build, manage, and analyze your Shopify store.

By Shopify

Linear

Auto-connect

Manage issues, projects, and team workflows in Linear.

By Linear (Linear Orbit, Inc.)
