Salesloft

Query live data about deals, engagement, and pipeline

Access your live Salesloft data directly inside Claude. Ask about deals, accounts, contacts, conversations, and pipeline status, and get answers grounded in real engagement data, call transcripts, and deal activity. Access is secured with OAuth 2.0 and role-scoped permissions, so you see only your own data.

Tools

  • account_by_id
  • conversation_by_id
  • conversation_recording_by_id
  • conversation_transcript_by_id
  • current_team
  • current_user
  • opportunity_by_id
  • person_by_id
  • search_accounts
  • search_conversations
  • search_opportunities
  • search_people
  • search_users
  • user_by_id

Only use plugins from developers you trust. Anthropic does not control which tools developers make available and cannot verify that they will work as intended or that they won’t change.

HubSpot

Auto-connect

CRM context for every answer, insight, and action

By HubSpot

Apollo.io

Auto-connect

Find leads by hiring and funding signals, enrich contacts, and manage outreach sequences

By Apollo.io

Shopify

Build, manage, and analyze your Shopify store

By Shopify

monday.com

Auto-connect

monday.com project management and CRM, covering projects, tasks, portfolios, boards, workflows, milestones, dependencies, forms, dashboards, cross-project portfolio status, and critical paths.

By monday.com

[Retiring] Intuit QuickBooks

Retiring January 2027. Send QuickBooks invoices, estimates, and payment links; get reports, bills, customers, leads, payroll, benchmarks, and loans. Move to Intuit QuickBooks to keep working in Claude.

By Intuit QuickBooks

Salesforce - Beta

Sell, serve, and operate at scale with Salesforce.

By Salesforce
