Samsara

Ask Claude about your fleet and get answers from live Samsara data

Samsara MCP (Model Context Protocol) connects Claude to your Samsara account so you can run day-to-day fleet operations from one place, using live data instead of exports and spreadsheets.

What you can do

- Get weekly reports on safety, compliance, dispatch, maintenance and fuel, then ask follow-up questions on any number

- Schedule recurring work, such as a Monday safety review or a pre-dispatch check

- Set up alerts for issues you need to catch early, such as hours-of-service violations, safety events and vehicle faults

- Look up vehicles, trailers, drivers and equipment, along with their trips, utilization, engine data and fault codes

- Track dispatch, routes, nearby assets, travel time, shipments, detention and dwell time

- Review safety events, scores and trends; hours-of-service status and logs; and driver vehicle inspection reports (DVIRs)

- Ask the Samsara Assistant a question in plain language and get a written answer

How it works

Claude uses Samsara's tools to find the queries available for your account, run them against your live data, and work through multi-step tasks like building a weekly report.
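
The find, run, and summarize sequence can be pictured with a minimal sketch. Everything in it is an assumption for illustration: the helpers `fake_list_queries` and `fake_run_query`, the query names, and the rows are made-up stand-ins, not Samsara's actual tools, schemas, or data.

```python
from collections import Counter

# Hypothetical stand-in for live account data; query names and rows are made up.
FAKE_QUERIES = {
    "safety_events": [
        {"driver": "driver_a", "type": "harsh_brake"},
        {"driver": "driver_b", "type": "speeding"},
        {"driver": "driver_a", "type": "speeding"},
    ],
    "vehicle_faults": [{"vehicle": "truck_1", "type": "engine"}],
}


def fake_list_queries():
    """Hypothetical step 1: find the queries available for this account."""
    return sorted(FAKE_QUERIES)


def fake_run_query(name):
    """Hypothetical step 2: run one query and return its rows."""
    return FAKE_QUERIES[name]


def build_weekly_report(wanted):
    """Step 3: run each wanted query and count its rows by type."""
    available = set(fake_list_queries())
    report = {}
    for name in wanted:
        if name not in available:
            report[name] = None  # mark queries this account cannot run
            continue
        rows = fake_run_query(name)
        report[name] = dict(Counter(row["type"] for row in rows))
    return report


report = build_weekly_report(["safety_events", "vehicle_faults", "fuel_usage"])
print(report)
```

Checking availability first lets the report flag a missing section (here, `fuel_usage`) instead of failing partway through.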

Access and privacy

You sign in with your Samsara account using OAuth. Access follows your Samsara role-based permissions, so Claude sees only what you can already see in the Samsara dashboard. An administrator in your organization must enable MCP access. Usage may count toward your organization's Samsara plan and AI credits.

Tools

- describe_query
- read_reference_card
- report_agent_experience
- run_query
- samsara_assistant
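
MCP clients invoke a tool by name with a JSON-RPC 2.0 `tools/call` request. The sketch below builds such a message for one of the tools listed above. The real argument names come from each tool's input schema, which this page does not show.

```python
import json

# Tool names as listed on this page.
TOOLS = {
    "describe_query",
    "read_reference_card",
    "report_agent_experience",
    "run_query",
    "samsara_assistant",
}


def make_tool_call(request_id, name, arguments):
    """Hypothetical helper: serialize an MCP tools/call request as JSON."""
    if name not in TOOLS:
        raise ValueError(f"unknown tool: {name}")
    return json.dumps({
        "jsonrpc": "2.0",
        "id": request_id,
        "method": "tools/call",
        "params": {"name": name, "arguments": arguments},
    })


# Replace <argument_name> with the name from the tool's input schema.
message = make_tool_call(
    1, "samsara_assistant", {"<argument_name>": "Which vehicles have fault codes?"}
)
print(message)
```

In normal use Claude builds and sends these requests itself, so you only ask questions in plain language.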

Only use plugins from developers you trust. Anthropic does not control which tools developers make available and cannot verify that they will work as intended or that they won’t change.
