Sana from Workday

Use Sana in Claude to get answers and take action in Workday without switching tools. Sana uses only the Workday information each person is allowed to see. The same permissions, approval chains, and business rules apply to every answer and action. Use is subject to your Workday Universal Main Subscription Agreement (UMSA) and the End-User License Agreement (https://www.workday.com/en-us/legal/end-user-agreement.html). Capabilities depend on your organization’s entitlements and configuration.

What’s included

  • using-workday-design: The shared look-and-feel for rendering Workday data as a page. Load this whenever a Sana skill produces a visual artifact (a snapshot page, card, or chart) so the result reads as Workday's own produ…
  • workday: Workday HR assistant for any question about the user's employer, workforce, or HR. Before the first Workday call, read the live workday-agent-routing skill and the skill for that call when the host ca…
  • workday-agent-dialogue: Use after Workday routing has already selected an agent, before you send the agent message. Batch related parts into one message and confirm an agent write with the user. Do not use for a catalog tool…
  • workday-onboard: Build the personal Workday onboard card. Invoke only when the user runs workday-onboard or asks for their Workday onboard card. One agent query for the signed-in worker's name, job title, and work loc…
  • workday-tools-only: Use when a Workday session has tools but cannot read MCP resources (no ListMcpResourcesTool or ReadMcpResourceTool). Prefer list_workday_plugin_skills and get_workday_plugin_skill as the substitute fo…
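
The fallback rule in workday-tools-only can be sketched as a small selection function. This is a minimal sketch, not Workday's implementation: only the four tool names and the fallback condition come from the listing. The function choose_skill_readers is hypothetical and takes the session's tool names as its input.

```python
from typing import Iterable, Optional, Tuple

# (list tool, read tool) pairs, using the names given in the listing.
RESOURCE_TOOLS = ("ListMcpResourcesTool", "ReadMcpResourceTool")
FALLBACK_TOOLS = ("list_workday_plugin_skills", "get_workday_plugin_skill")


def choose_skill_readers(available_tools: Iterable[str]) -> Optional[Tuple[str, str]]:
    """Hypothetical helper: pick the (list, read) tool pair for loading skills."""
    tools = set(available_tools)
    # Both resource tools are present, so the fallback is not needed.
    if tools.issuperset(RESOURCE_TOOLS):
        return RESOURCE_TOOLS
    # Tools-only session (no ListMcpResourcesTool or ReadMcpResourceTool):
    # substitute the plugin skill tools.
    if tools.isdisjoint(RESOURCE_TOOLS) and tools.issuperset(FALLBACK_TOOLS):
        return FALLBACK_TOOLS
    # Any other combination of tools: this sketch makes no choice.
    return None
```

Returning a whole pair rather than individual tools avoids listing skills through one mechanism and fetching them through the other.
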

monday.com

Auto-connect

monday.com project management & CRM for projects, tasks, portfolios, boards, workflows, milestones, dependencies, forms, dashboards, cross-project portfolio status, and critical paths.

Small Business

Pre-built small business workflows to help you run and grow your business. Supports most of the tools you already use. You approve every step that touches money or customers. Install the plugin, then ask Claude to help you get onboarded.

Atlassian

Auto-connect

Search, read and update Jira, Confluence, Bitbucket, Loom and other Atlassian apps with your existing Atlassian permissions.

HubSpot

Auto-connect

CRM context for every answer, insight, and action

Linear

Auto-connect

Manage issues, projects & team workflows in Linear

ClickUp

Auto-connect

Project management & collaboration for teams & agents
