SandboxAQ

Large Quantitative Models for scientific discovery

SandboxAQ's Large Quantitative Models (LQMs) combine physics-based simulation with machine learning to accelerate drug discovery and materials innovation. LQMs are now accessible through large language models, so researchers can work with frontier scientific AI in natural language and move faster from hypothesis to breakthrough.

Tools

  • AQCat
  • AqpotencyPotency
  • AqpotencyScreen
  • AqpotencyScan
  • AqpotencySelectivity
  • Check Job Status
  • Check Job Results

Only use plugins from developers you trust. Anthropic does not control which tools developers make available and cannot verify that they will work as intended or that they won’t change.

PubMed

Search biomedical literature from PubMed

By Anthropic

athletedata

Connect Garmin, WHOOP, Oura, Apple Health and 40+ apps so Claude can analyse your training, sleep and heart rate variability (HRV), and send workouts straight to your watch.

By HealthspanOS AG

Clinical Trials

Access ClinicalTrials.gov data

By Anthropic

OpenAlex

Search 250M+ research papers, citations and authors

By OurResearch

Hevy

Hevy is a mobile app for tracking gym workouts. Analyse your workouts, build programs and save them to Hevy.

By Hevy Studios S.L.

bioRxiv

Access bioRxiv and medRxiv preprint data

By Anthropic
