Sandstone

Find and manage legal requests

Sandstone is the home for AI-native legal departments, built by legal experts and general counsels (GCs). It brings every request, document, company, and person tied to legal work into one system. When a request comes in from Slack, Teams, email, or anywhere else the business works, your team starts with full context instead of from scratch.

The Sandstone connector brings that context to Claude. You can search past matters and agreements, pull up the history behind a request, and create or update work without leaving the conversation. Every piece of past work becomes precedent, not an archive.

What Claude can see and do: Claude only sees what you can already see in Sandstone. It can look up requests, tasks, documents, companies, people, and teams. If you allow it when you connect, it can also create and update requests, tasks, and comments for you. It can't change who has access to your workspace, touch billing, or delete records in bulk.
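
These rules can be read as a small allow-list. Here is a minimal sketch of that reading, not Sandstone's actual code. The Session type, the is_allowed function, the action names, and the record IDs are all hypothetical.

```python
from dataclasses import dataclass
from typing import FrozenSet, Optional

# Record types the listing says Claude can look up.
READABLE = {"request", "task", "document", "company", "person", "team"}
# Record types the listing says Claude can create and update.
WRITABLE = {"request", "task", "comment"}
# Actions the listing says Claude can't take.
BLOCKED = {"change_access", "billing", "bulk_delete"}


@dataclass(frozen=True)
class Session:
    """Hypothetical view of one signed-in user's connection."""
    visible_ids: FrozenSet[str]  # records the user can already see
    write_allowed: bool          # whether the user allowed writes when connecting


def is_allowed(session: Session, action: str, kind: str,
               record_id: Optional[str] = None) -> bool:
    """Hypothetical check that mirrors the permissions in the listing."""
    if action == "read":
        return kind in READABLE and record_id in session.visible_ids
    if action == "create":
        return session.write_allowed and kind in WRITABLE
    if action == "update":
        # The listing limits the connector to the signed-in user's
        # workspace and permissions.
        return (session.write_allowed and kind in WRITABLE
                and record_id in session.visible_ids)
    # The listing rules out access changes, billing, and bulk deletes.
    if action in BLOCKED:
        return False
    raise ValueError(f"action not covered by the listing: {action}")


# Hypothetical sessions and record IDs.
read_only = Session(frozenset({"req-1"}), write_allowed=False)
read_write = Session(frozenset({"req-1"}), write_allowed=True)

print(is_allowed(read_only, "read", "request", "req-1"))     # True
print(is_allowed(read_only, "update", "request", "req-1"))   # False
print(is_allowed(read_write, "update", "request", "req-1"))  # True
print(is_allowed(read_write, "bulk_delete", "request"))      # False
```

In this reading, allowing writes adds create and update on three record types, but it never widens what Claude can see.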

For IT teams: the connector works through the Sandstone API (GraphQL), limited to the signed-in user's workspace and permissions. Technical docs: https://docs.sandstone.com/mcp

Tools

  • execute
  • introspect
  • search
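
Assuming these tools are exposed over the Model Context Protocol (MCP), as the docs URL suggests, a client would discover them with a tools/list request and invoke one with a tools/call request. This minimal sketch builds both JSON-RPC messages without sending them. The helper names are the sketch's own, and the sample tool is a placeholder rather than one of Sandstone's tools, since the listing does not give the tools' input schemas.

```python
import itertools
import json

_ids = itertools.count(1)  # each JSON-RPC request gets its own id


def rpc(method: str, params: dict) -> dict:
    """Hypothetical helper: build a JSON-RPC 2.0 request."""
    return {"jsonrpc": "2.0", "id": next(_ids), "method": method, "params": params}


def call_tool(tool: dict, arguments: dict) -> dict:
    """Hypothetical helper: check required arguments, then build tools/call."""
    required = tool["inputSchema"].get("required", [])
    missing = [name for name in required if name not in arguments]
    if missing:
        raise ValueError(f"missing arguments: {missing}")
    return rpc("tools/call", {"name": tool["name"], "arguments": arguments})


# Step 1: ask the server which tools it offers and what inputs they take.
list_message = rpc("tools/list", {})

# Placeholder tool: replace it with an entry from the tools/list response.
example_tool = {
    "name": "example_tool",
    "inputSchema": {
        "type": "object",
        "properties": {"example_arg": {"type": "string"}},
        "required": ["example_arg"],
    },
}

# Step 2: call the tool with arguments that satisfy its required list.
call_message = call_tool(example_tool, {"example_arg": "example value"})
print(json.dumps(call_message, indent=2))
```

Reading the schema from tools/list at runtime, rather than hard-coding argument names, helps a client notice when a tool's required inputs change.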

Only use plugins from developers you trust. Anthropic does not control which tools developers make available and cannot verify that they will work as intended or that they won’t change.

Other plugins

Wispr Flow

Auto-connect

Your meetings, notes, and tasks from Wispr Flow, now native context for Claude.

Notion

Auto-connect

Connect your Notion workspace to search, update, and power workflows across tools.

Atlassian

Auto-connect

Search, read, and update Jira, Confluence, Bitbucket, Loom, and other Atlassian apps with your existing Atlassian permissions.

HubSpot

Auto-connect

CRM context for every answer, insight, and action.

Linear

Auto-connect

Manage issues, projects, and team workflows in Linear.

Granola

Auto-connect

The AI notepad for meetings, now in Claude. Ask about your notes, transcripts, and meeting context.
