Sanity

Sanity content platform integration with MCP server, agent skills, and slash commands. Query and author content, build and optimize GROQ queries, design schemas, and set up Visual Editing.

  • Installs: 2,165
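
To give a sense of the GROQ queries the plugin works with, here is a minimal sketch that builds a parameterized query and turns it into a request URL. The URL layout, the API version date, the project ID, the dataset name, the "post" document type with a title field, and the build_query_url helper are all assumptions for illustration, not part of the plugin.

```python
import json
from urllib.parse import urlencode


def build_query_url(project_id, dataset, query, params=None, api_version="2021-06-07"):
    """Hypothetical helper: build a GET URL for a GROQ query."""
    # Assumption: this URL layout and version date; check Sanity's docs.
    base = f"https://{project_id}.api.sanity.io/v{api_version}/data/query/{dataset}"
    args = {"query": query}
    for name, value in (params or {}).items():
        # Each parameter gets a "$" prefix and a JSON-encoded value.
        args[f"${name}"] = json.dumps(value)
    return f"{base}?{urlencode(args)}"


# Filter by type, sort newest first, keep ten documents, return two fields.
# Assumption: the schema has a "post" type with a "title" field.
QUERY = "*[_type == $type] | order(_createdAt desc)[0...10]{_id, title}"

# Hypothetical project ID and dataset name.
url = build_query_url("abc123", "production", QUERY, {"type": "post"})
print(url)
```

Passing the type as a parameter keeps input values out of the query string itself, and the projection {_id, title} limits the response to the fields that are needed.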

Other plugins

Frontend Design

Frontend design skill for UI/UX implementation

Superpowers

Core skills library for Claude Code: TDD, debugging, collaboration patterns, and proven techniques

Code Review

Automated code review for pull requests using multiple specialized agents with confidence-based scoring
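
Confidence-based scoring is sketched here: findings from several agents are each scored on a 0 to 100 scale, and only those that reach a threshold (80 by default) are reported. All names and sample findings are placeholders.

```python
from dataclasses import dataclass


@dataclass(frozen=True)
class Finding:
    """Hypothetical record of one issue reported by one agent."""
    agent: str
    location: str
    issue: str
    confidence: int  # Scored from 0 to 100


def select_findings(findings, threshold=80):
    """Drop findings below the threshold."""
    kept = [f for f in findings if f.confidence >= threshold]
    # List the most confident findings first.
    return sorted(kept, key=lambda f: f.confidence, reverse=True)


# Hypothetical sample input.
reports = [
    Finding("bugs", "app.py:10", "unchecked None", 90),
    Finding("style", "app.py:42", "long line", 40),
]
selected = select_findings(reports)
print([(f.location, f.confidence) for f in selected])  # [('app.py:10', 90)]
```

A higher threshold trades coverage for fewer false alarms in the review.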

Context7

Upstash Context7 MCP server for up-to-date documentation lookup. Connects to Context7's hosted remote MCP server (https://mcp.context7.com/mcp) to pull version-specific documentation and code examples directly from source repositories into your LLM context. No local Node.js or npx is required. Authenticate with Context7 when prompted.
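
The difference between a hosted server and a local one shows up in the client configuration: a remote entry points at a URL, with no command to launch. This minimal sketch generates such an entry. Only the URL comes from the listing; the "mcpServers", "type", and "url" keys, the server name, and the helper function are assumptions that may differ by client.

```python
import json


def remote_mcp_config(name, url):
    """Hypothetical helper: describe one remote MCP server."""
    # Assumption: the client reads an "mcpServers" map with "type" and "url" keys.
    # There is no "command" key because nothing is launched locally.
    return {"mcpServers": {name: {"type": "http", "url": url}}}


# Assumption: "context7" as the server name. The URL is from the listing.
config = remote_mcp_config("context7", "https://mcp.context7.com/mcp")
print(json.dumps(config, indent=2))
```

The sketch stores no credentials, since authentication happens when Context7 prompts for it.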

Code Simplifier

Agent that simplifies and refines code for clarity, consistency, and maintainability while preserving functionality

Playwright

Browser automation and end-to-end testing MCP server by Microsoft. Enables Claude to interact with web pages, take screenshots, fill forms, click elements, and run automated browser tests.