Sanity

Create, query, and manage structured content in Sanity

Create, query, and manage your structured content in Sanity directly from Claude. Run content audits, update documents, coordinate releases, and search across your projects. You can also set up entirely new projects, including schemas, content, and configuration, just by chatting with Claude.

Tools

  • add_cors_origin
  • create_dataset
  • create_documents_from_json
  • create_documents_from_markdown
  • create_project
  • create_version
  • deploy_schema
  • discard_drafts
  • get_document
  • get_project_studios
  • get_sanity_rules
  • get_schema
  • list_datasets
  • list_embeddings_indices
  • list_organizations
  • list_projects
  • list_sanity_rules
  • list_workspace_schemas
  • migration_guide
  • patch_document_from_json
  • patch_document_from_markdown
  • publish_documents
  • query_documents
  • read_docs

Only use plugins from developers you trust. Anthropic does not control which tools developers make available and cannot verify that they will work as intended or that they won’t change.

Other plugins

Google Drive

Search, read, and upload files instantly

By Google

Microsoft 365

Access SharePoint, OneDrive, Outlook, and Teams directly in Claude

By Anthropic

Slack

Auto-connect

Send messages, create canvases, and fetch Slack data

By Slack

Notion

Auto-connect

Connect your Notion workspace to search, update, and power workflows across tools

By Notion

Atlassian

Auto-connect

Search, read, and update Jira, Confluence, Bitbucket, Loom, and other Atlassian apps with your existing Atlassian permissions

By Atlassian

Linear

Auto-connect

Manage issues, projects, and team workflows in Linear

By Linear (Linear Orbit, Inc.)
