Sankey Diagram Maker

Show where something comes from and where it goes, with each band as wide as the amount it carries. Give Claude the numbers from a budget, a job search, or your energy use, and get a Sankey diagram to print or put in a presentation.
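
To make "bands as wide as their amounts" concrete, here is a minimal sketch, assuming the input is a list of source, target, and amount entries. The budget figures, the node names, the band_widths helper, and the 400-pixel height are all hypothetical. It illustrates the general idea of proportional band widths and is not the plugin's own code or input format.

```python
from collections import defaultdict

# Hypothetical monthly budget as (source, target, amount); figures are made up.
flows = [
    ("Salary", "Budget", 3000),
    ("Freelance", "Budget", 1000),
    ("Budget", "Rent", 1600),
    ("Budget", "Food", 800),
    ("Budget", "Savings", 1600),
]


def band_widths(flows, max_height):
    """Hypothetical helper: map each (source, target) pair to a band width."""
    inflow = defaultdict(float)
    outflow = defaultdict(float)
    for source, target, amount in flows:
        outflow[source] += amount
        inflow[target] += amount

    # A node's size is the larger of its total inflow and total outflow.
    nodes = set(inflow) | set(outflow)
    largest = max(max(inflow[n], outflow[n]) for n in nodes)

    # Scale every band equally so the largest node spans max_height.
    return {
        (source, target): amount * max_height / largest
        for source, target, amount in flows
    }


# Assumed height of 400 pixels for the largest node.
widths = band_widths(flows, max_height=400)
print(widths[("Budget", "Rent")])  # 160.0
```

Because every band shares one scale, widths can be compared anywhere in the diagram: here the rent band is twice as wide as the food band because the amount is twice as large.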

  • Developer tier: Verified. Verified plugins come from developers whose identity Anthropic has verified.
  • Made by Pagespool

What’s included

  • Pagespool for D3: Connects to api.pagespool.com

  • sankey-diagram-maker: Use when someone wants to see where something comes from and where it goes, as a Sankey diagram or a flow chart of amounts, such as a household budget from income to spending, the income and expenses…

Other plugins

Canva

Auto-connect

Search, create, autofill, and export Canva designs

Figma

Auto-connect

Generate diagrams and better code from Figma context

Frontend Design

Frontend design skill for UI/UX implementation

vidIQ

Research and create for YouTube, Instagram & TikTok

Adobe

Design, combine, and edit with Adobe pro tools

Design

Accelerate design workflows from exploration to pixel-perfect specs: critique, design system management, UX writing, accessibility audits, research synthesis, and dev handoff.
