SAP CAP MCP Server

Supports AI-assisted development of SAP Cloud Application Programming Model (CAP) projects by providing search over Core Data Services (CDS) models and the CAP documentation.

Tools

  • search_model
  • search_docs
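
An MCP client invokes tools like these by sending a JSON-RPC 2.0 "tools/call" request. The minimal sketch here only builds such a message; it does not connect to the server. The tool names come from this listing, while the helper build_tool_call is the example's own and the arguments are placeholders.

```python
import json

# Tool names as advertised in this listing.
TOOLS = {"search_model", "search_docs"}


def build_tool_call(request_id: int, tool: str, arguments: dict) -> str:
    """Hypothetical helper: serialize an MCP tools/call request as JSON."""
    if tool not in TOOLS:
        raise ValueError(f"unknown tool: {tool}")
    return json.dumps({
        "jsonrpc": "2.0",
        "id": request_id,  # lets the client match the response to this request
        "method": "tools/call",
        "params": {"name": tool, "arguments": arguments},
    })


# Replace the placeholders with the arguments from each tool's input schema.
docs_request = build_tool_call(1, "search_docs", {"<argument>": "<value>"})
model_request = build_tool_call(2, "search_model", {"<argument>": "<value>"})

print(docs_request)
print(model_request)
```

In practice, a client would first send a "tools/list" request and read each tool's input schema to learn the real argument names.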

Only use plugins from developers you trust. Anthropic does not control which tools developers make available and cannot verify that they will work as intended or that they won’t change.

Other plugins

Google Drive

Search, read, and upload files instantly

By Google

Gmail

Draft replies, summarize threads, and search your inbox

By Google

Google Calendar

Manage your schedule and coordinate meetings effortlessly

By Google

Microsoft 365

Access SharePoint, OneDrive, Outlook, and Teams directly in Claude

By Anthropic

Canva

Auto-connect

Search, create, autofill, and export Canva designs

By Canva

Slack

Auto-connect

Send messages, create canvases, and fetch Slack data

By Slack
