SAP Fiori MCP Server

Model Context Protocol (MCP) server that brings SAP Fiori development tools to Claude Code. Build and modify SAP Fiori applications with AI assistance.

  • Installs: 652

Other plugins

Frontend Design

Frontend design skill for UI/UX implementation

Superpowers

Core skills library for Claude Code: TDD, debugging, collaboration patterns, and proven techniques

Code Review

Automated code review for pull requests using multiple specialized agents with confidence-based scoring

Context7

Upstash Context7 MCP server for up-to-date documentation lookup. Connects to Context7's hosted remote MCP server (https://mcp.context7.com/mcp) to pull version-specific documentation and code examples directly from source repositories into your LLM context. No local Node.js or npx is required. Authenticate with Context7 when prompted.

Code Simplifier

Agent that simplifies and refines code for clarity, consistency, and maintainability while preserving functionality

Playwright

Browser automation and end-to-end testing MCP server by Microsoft. Enables Claude to interact with web pages, take screenshots, fill forms, click elements, and perform automated browser testing workflows.
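
The Context7 entry above needs no local Node.js or npx because the server is hosted remotely. A minimal sketch of that difference: a remote server entry needs only a URL, while a local one needs a command to launch. Only the Context7 URL comes from this listing. The "mcpServers" layout, the "type", "url", "command" and "args" keys, the helper functions, and the example-mcp-server package are assumptions for illustration, so check them against your client's MCP documentation.

```python
import json

# Endpoint taken from the Context7 listing.
CONTEXT7_URL = "https://mcp.context7.com/mcp"


def remote_server(url):
    """Hypothetical helper: describe a hosted server reached over HTTP."""
    # Assumed keys. Nothing runs locally, so no command is needed.
    return {"type": "http", "url": url}


def local_server(command, args):
    """Hypothetical helper: describe a server launched as a local process."""
    # Assumed keys. The command (here npx) must be installed on the machine.
    return {"type": "stdio", "command": command, "args": list(args)}


def build_config(servers):
    """Hypothetical helper: serialize server entries as JSON text."""
    # "mcpServers" is an assumed top-level key.
    return json.dumps({"mcpServers": servers}, indent=2)


config = build_config({
    "context7": remote_server(CONTEXT7_URL),
    # "example-mcp-server" is a hypothetical package name.
    "example-local": local_server("npx", ["-y", "example-mcp-server"]),
})
print(config)
```

The remote entry carries no credentials in this sketch, since the listing says to authenticate with Context7 when prompted.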