SAP Fiori MCP Server

Generate and adapt SAP Fiori elements applications with AI coding assistants. Supports List Report, Object Page, and Flexible Column layouts.

Tools

  • search_docs
  • list_fiori_apps
  • list_sap_systems
  • download_odata_service_metadata
  • generate_fiori_app_odata
  • generate_fiori_app_cap
  • list_functionality
  • get_functionality_details
  • execute_functionality
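
An AI coding assistant reaches the tools listed above through the Model Context Protocol (MCP), which uses JSON-RPC 2.0 messages: `tools/list` discovers the tools and `tools/call` invokes one by name. The minimal sketch below only builds those messages and does not connect to the server. The helper names are hypothetical, and the arguments for `search_docs` are left empty, since this listing does not document tool parameters.

```python
import itertools
import json

# Tool names copied from the listing.
FIORI_TOOLS = frozenset({
    "search_docs",
    "list_fiori_apps",
    "list_sap_systems",
    "download_odata_service_metadata",
    "generate_fiori_app_odata",
    "generate_fiori_app_cap",
    "list_functionality",
    "get_functionality_details",
    "execute_functionality",
})

# Each request gets a fresh id so a response can be matched back to it.
_ids = itertools.count(1)


def build_request(method, params=None):
    """Hypothetical helper: serialize one JSON-RPC 2.0 request as a single line."""
    message = {"jsonrpc": "2.0", "id": next(_ids), "method": method}
    if params is not None:
        message["params"] = params
    return json.dumps(message)


def build_tool_call(name, arguments):
    """Hypothetical helper: build a tools/call request for a listed tool."""
    if name not in FIORI_TOOLS:
        raise ValueError(f"unknown tool: {name}")
    return build_request("tools/call", {"name": name, "arguments": arguments})


# Ask the server which tools it offers and what input each one accepts.
list_request = build_request("tools/list")

# Fill in the arguments from the tool's inputSchema.
search_request = build_tool_call("search_docs", {})

print(list_request)
print(search_request)
```

A real client would add the `_meta` field, which carries the protocol version and client capabilities that every MCP request must include, before sending either message. It would also take argument names from the `inputSchema` that `tools/list` returns for each tool instead of hard-coding them, because the tool set can change between server versions.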

Only use plugins from developers you trust. Anthropic does not control which tools developers make available and cannot verify that they will work as intended or that they won’t change.
