SAP HANA CLI

150+ SAP HANA database tools for AI assistants: query, import/export, profile, compare, back up, and monitor. Works with cloud and on-premise systems.

Integrates 150+ SAP HANA database tools directly into Claude Code via the Model Context Protocol (MCP). Covers schema exploration, data import/export, performance monitoring, security auditing, backup management, and developer tooling for both SAP HANA Cloud and on-premise databases. The plugin wraps the open-source hana-cli project, so your AI assistant can run database administration and development commands without you leaving the conversation.

Key capabilities span eight categories:

· Schema exploration: list tables, views, procedures, functions, schemas
· Object inspection: examine columns, view definitions, procedure parameters
· Data tools: CSV/Excel/JSON import and export, data quality profiling, validation
· Performance monitoring: expensive statements, memory usage, blocking sessions, deadlocks
· Security: user and role management, privilege analysis, audit logs
· Backup & recovery
· System administration: health checks, diagnostics, INI configuration
· Developer tools: CDS generation, code templates, test data, HDI container management
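
For a rough idea of what data quality profiling involves, here is a minimal sketch that counts rows, missing values, and distinct values per column of a CSV export. It illustrates the general idea and is not hana-cli's profiler: the function profile_csv, the chosen metrics, the sample columns, and the rule that an empty field counts as missing are all assumptions made for this example.

```python
import csv
import io


def profile_csv(text):
    """Hypothetical helper: per-column row, missing, and distinct counts."""
    reader = csv.DictReader(io.StringIO(text))
    rows = list(reader)
    profile = {}
    for column in reader.fieldnames or []:
        values = [row[column] for row in rows]
        # Assumption: an empty field stands for a missing (NULL) value.
        present = [value for value in values if value]
        profile[column] = {
            "rows": len(values),
            "missing": len(values) - len(present),
            "distinct": len(set(present)),  # missing values are not counted
        }
    return profile


# Made-up sample data standing in for an exported table.
SAMPLE = "ORDER_ID,CUSTOMER,AMOUNT\n1,ACME,10.50\n2,,20.00\n3,ACME,\n"

if __name__ == "__main__":
    for name, stats in profile_csv(SAMPLE).items():
        print(name, stats)
```

A column with no missing values and a distinct count equal to its row count is a candidate key, while a high missing count flags a column worth validating.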

How to use: After installing, configure your SAP HANA connection credentials. The plugin looks for them in default-env.json, .env, and other standard sources; alternatively, run npx hana-cli connect to set them up interactively. Then ask Claude in plain language:

· What tables exist in my HANA database?
· Show me the most expensive SQL statements
· Export the PRODUCTS table to CSV
· Profile data quality for the ORDERS table
· Compare schemas between DEV and PROD
· List all user privileges and run a security audit
· Check system health and memory usage
· Generate a CDS entity definition for my table

Other plugins

Frontend Design

Frontend design skill for UI/UX implementation

Superpowers

Core skills library for Claude Code: TDD, debugging, collaboration patterns, and proven techniques

Code Review

Automated code review for pull requests using multiple specialized agents with confidence-based scoring

Context7

Upstash Context7 MCP server for up-to-date documentation lookup. Connects to Context7's hosted remote MCP server (https://mcp.context7.com/mcp) to pull version-specific documentation and code examples directly from source repositories into your LLM context. No local Node.js or npx is required. Authenticate with Context7 when prompted.

Code Simplifier

Agent that simplifies and refines code for clarity, consistency, and maintainability while preserving functionality

Playwright

Browser automation and end-to-end testing MCP server by Microsoft. Enables Claude to interact with web pages, take screenshots, fill forms, click elements, and perform automated browser testing workflows.