SAP MDK MCP Server

AI-assisted development of SAP Mobile Development Kit (MDK) applications. Create, validate, migrate, and deploy cross-platform mobile apps.

Tools

  • mdk-create
  • mdk-gen
  • mdk-manage
  • mdk-docs
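
An MCP client can discover a server's tools with the JSON-RPC method `tools/list`. As a minimal sketch, the code below builds that request and compares the names in a response against the four tools listed here. The helper names, the sample response, and `example-extra-tool` are hypothetical and are not output from this server. The sketch also assumes a single-page response and leaves out the transport and session initialization.

```python
import json

# The four tool names from this listing.
EXPECTED_TOOLS = {"mdk-create", "mdk-gen", "mdk-manage", "mdk-docs"}


def build_list_request(request_id):
    """Hypothetical helper: serialize a JSON-RPC 2.0 tools/list request."""
    return json.dumps({"jsonrpc": "2.0", "id": request_id, "method": "tools/list"})


def diff_tools(response_text):
    """Hypothetical helper: return (missing, unexpected) tool names, sorted."""
    # Assumption: the whole list arrives in one response (no pagination).
    tools = json.loads(response_text)["result"]["tools"]
    advertised = {tool["name"] for tool in tools}
    return sorted(EXPECTED_TOOLS - advertised), sorted(advertised - EXPECTED_TOOLS)


# Hypothetical response trimmed to names only; not real server output.
sample_names = ["mdk-create", "mdk-gen", "mdk-docs", "example-extra-tool"]
sample_response = json.dumps({
    "jsonrpc": "2.0",
    "id": 1,
    "result": {"tools": [{"name": name} for name in sample_names]},
})

request = build_list_request(1)
missing, unexpected = diff_tools(sample_response)
print(missing)     # ['mdk-manage']
print(unexpected)  # ['example-extra-tool']
```

Comparing names catches tools that were added or removed, but not a change in how an existing tool behaves.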

Only use plugins from developers you trust. Anthropic does not control which tools developers make available and cannot verify that they will work as intended or that they won’t change.
