SAP MDK Server

Model Context Protocol (MCP) server for AI-assisted development of SAP Mobile Development Kit (MDK) applications.

  • Installs: 765

MCP server for SAP Mobile Development Kit (MDK). Build and modify MDK applications with AI assistance, including schema lookups, action validation, rule editing, and project scaffolding.
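
An MCP client reaches features like these through JSON-RPC 2.0 messages: tools/list discovers what the server offers, and tools/call invokes one tool. This is a minimal sketch of those two requests. The tool name your_tool, its empty arguments, and the rpc_request helper are placeholders, not the server's documented interface.

```python
import itertools
import json

# Each JSON-RPC request in a session needs a unique id.
_ids = itertools.count(1)


def rpc_request(method, params=None):
    """Hypothetical helper: serialize one JSON-RPC 2.0 request."""
    message = {"jsonrpc": "2.0", "id": next(_ids), "method": method}
    if params is not None:
        message["params"] = params
    return json.dumps(message)


# Ask the server which tools it exposes.
list_tools = rpc_request("tools/list")

# Invoke one tool. The tool name and arguments are
# placeholders; the real names come from the tools/list response.
call_tool = rpc_request(
    "tools/call",
    {
        "name": "your_tool",
        "arguments": {},
    },
)

print(list_tools)
print(call_tool)
```

The sketch only builds the messages.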

Other plugins

Frontend Design

Frontend design skill for UI/UX implementation.

Superpowers

Core skills library for Claude Code: test-driven development (TDD), debugging, collaboration patterns, and proven techniques.

Code Review

Automated code review for pull requests, using multiple specialized agents and confidence-based scoring.
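
With confidence-based scoring, each finding is scored on a 0 to 100 scale, and only high-confidence issues (default threshold: 80) are posted as comments. The sketch below illustrates that idea; the Finding record and the sample findings are placeholders.

```python
from dataclasses import dataclass


@dataclass(frozen=True)
class Finding:
    """Hypothetical record produced by one review agent."""
    agent: str
    path: str
    line: int
    issue: str
    confidence: int  # scale: 0 to 100


def select_findings(findings, threshold=80):  # default threshold: 80
    """Drop low scores."""
    kept = [f for f in findings if f.confidence >= threshold]
    # Highest confidence first.
    return sorted(kept, key=lambda f: f.confidence, reverse=True)


# Illustrative input.
reported = select_findings([
    Finding("bugs", "app.py", 10, "possible None access", 90),
    Finding("security", "db.py", 42, "unescaped query input", 85),
    Finding("style", "db.py", 7, "unclear name", 40),
])

for f in reported:
    print(f"{f.path}:{f.line} {f.issue} ({f.confidence})")
```

Raising the threshold yields fewer comments at the risk of hiding real issues; lowering it does the reverse.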

Context7

Upstash Context7 MCP server for up-to-date documentation lookup. Connects to Context7's hosted remote MCP server (https://mcp.context7.com/mcp) to pull version-specific documentation and code examples directly from source repositories into your LLM context. No local Node.js or npx is required. Authenticate with Context7 when prompted.
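
Because the server is hosted, a client entry needs only a URL instead of a local command to launch. This minimal sketch generates such an entry. The URL comes from the listing; the mcpServers/type/url layout, the server name context7, and the remote_server_config helper are assumptions, so check your client's configuration format.

```python
import json


def remote_server_config(name, url):
    """Hypothetical helper: describe one remote MCP server reached over HTTP."""
    # Assumption: the client reads an "mcpServers" map keyed by server name.
    # There is no "command" or "args" key because nothing runs locally.
    return {"mcpServers": {name: {"type": "http", "url": url}}}


config = remote_server_config("context7", "https://mcp.context7.com/mcp")
print(json.dumps(config, indent=2))
```

No credentials appear in the entry, since authentication happens when Context7 prompts for it.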

Code Simplifier

Agent that simplifies and refines code for clarity, consistency, and maintainability while preserving functionality.

Playwright

Browser automation and end-to-end testing MCP server by Microsoft. Enables Claude to interact with web pages, take screenshots, fill forms, click elements, and perform automated browser testing workflows.