SAPUI5 MCP Server

A Model Context Protocol (MCP) server for SAPUI5/OpenUI5 development. Use it to create and validate apps, access API documentation, and get development guidelines.

Tools

  • get_guidelines
  • run_ui5_linter
  • get_api_reference
  • get_project_info
  • create_ui5_app
  • get_version_info
  • get_integration_cards_guidelines
  • create_integration_card
  • run_manifest_validation
  • get_typescript_conversion_guidelines
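
An MCP client invokes tools like these by name, using a JSON-RPC 2.0 `tools/call` request. The sketch below builds such a request and checks the name against the list above. The names `UI5_TOOLS` and `build_tool_call` are hypothetical, and the caller supplies the arguments, since this listing does not give the tools' parameters. Connection setup and the MCP initialization handshake are left out.

```python
import json

# Tool names copied from the list above (UI5_TOOLS is a hypothetical name).
UI5_TOOLS = frozenset({
    "get_guidelines",
    "run_ui5_linter",
    "get_api_reference",
    "get_project_info",
    "create_ui5_app",
    "get_version_info",
    "get_integration_cards_guidelines",
    "create_integration_card",
    "run_manifest_validation",
    "get_typescript_conversion_guidelines",
})


def build_tool_call(request_id, name, arguments):
    """Hypothetical helper: serialize an MCP tools/call request as one line of JSON."""
    # Reject names that are not in the listing before anything is sent.
    if name not in UI5_TOOLS:
        raise ValueError(f"unknown tool: {name}")
    message = {
        "jsonrpc": "2.0",
        "id": request_id,  # the response carries the same id
        "method": "tools/call",
        "params": {"name": name, "arguments": arguments},
    }
    return json.dumps(message)
```

A fixed list can go stale if the developer changes the tools, so a real client would typically send a `tools/list` request first and read each tool's name and input schema from the response.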

Only use plugins from developers you trust. Anthropic does not control which tools developers make available and cannot verify that they will work as intended or that they won’t change.

Other plugins

Google Drive

Search, read, and upload files instantly

By Google

Gmail

Draft replies, summarize threads, and search your inbox

By Google

Google Calendar

Manage your schedule and coordinate meetings effortlessly

By Google

Microsoft 365

Access SharePoint, OneDrive, Outlook, and Teams directly in Claude

By Anthropic

Canva

Auto-connect

Search, create, autofill, and export Canva designs

By Canva

Slack

Auto-connect

Send messages, create canvases, and fetch Slack data

By Slack
