Save to Spotify

Create polished audio episodes with TTS narration, rich timelines, and cover images, then save them to Spotify via the save-to-spotify CLI.

  • Installs: 602

Other plugins

Frontend Design

Frontend design skill for UI/UX implementation

Superpowers

Core skills library for Claude Code: TDD, debugging, collaboration patterns, and proven techniques

Code Review

Automated code review for pull requests using multiple specialized agents with confidence-based scoring

Context7

Upstash Context7 MCP server for up-to-date documentation lookup. Connects to Context7's hosted remote MCP server (https://mcp.context7.com/mcp) to pull version-specific documentation and code examples directly from source repositories into your LLM context. No local Node.js or npx is required. Authenticate with Context7 when prompted.

Code Simplifier

Agent that simplifies and refines code for clarity, consistency, and maintainability while preserving functionality

Playwright

Browser automation and end-to-end testing MCP server by Microsoft. Enables Claude to interact with web pages, take screenshots, fill forms, click elements, and perform automated browser testing workflows.
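
Context7 and Playwright are both MCP servers, but Context7 is hosted remotely, which is why it needs no local Node.js or npx. The minimal sketch below contrasts a remote entry with a locally launched one. Only the Context7 URL comes from this listing. The mcpServers layout, the type/url/command/args keys, launching Playwright locally with npx and the @playwright/mcp package, and the helper names are all assumptions, and may differ from what these plugins actually ship.

```python
import json


def remote_server(url: str) -> dict:
    """Hypothetical helper: an entry for a hosted server reached over HTTP."""
    # Assumed keys: the client only needs a transport type and a URL.
    return {"type": "http", "url": url}


def local_server(command: str, *args: str) -> dict:
    """Hypothetical helper: an entry for a server the client starts itself."""
    # Assumed keys: the executable to run and its argument list.
    return {"command": command, "args": list(args)}


# Assumed top-level layout: server name -> connection settings.
config = {
    "mcpServers": {
        # URL taken from the Context7 listing; no local process is started.
        "context7": remote_server("https://mcp.context7.com/mcp"),
        # Assumption: run locally via npx, which requires Node.js.
        "playwright": local_server("npx", "@playwright/mcp@latest"),
    }
}

# Print the config as JSON, ready to compare against a client's config file.
print(json.dumps(config, indent=2))
```

The remote entry carries no credentials here, since the listing says to authenticate with Context7 when prompted.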