Savri

Privacy-friendly web analytics you can query in plain English.

Savri is a privacy-first web analytics platform. It is GDPR-compliant by default: it sets no cookies, stores no IP addresses, and collects no personally identifiable information (PII).

The Claude Connector exposes 15 tools that read your traffic data (visitors, pageviews, top pages, referrers, countries, goals, funnels) and create or delete properties, conversion goals, and funnels directly from chat.

Authentication uses OAuth 2.0 with PKCE, so there are no API keys to copy. Claude can access only the sites you already have access to in Savri, and you grant read and write scopes separately at consent time.
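
To show why PKCE needs no copied key, here is a minimal sketch of the generic S256 method from RFC 7636, not Savri's own implementation. The client creates a one-time secret (the verifier), sends only its hash (the challenge) with the authorization request, and reveals the verifier later when it exchanges the code for a token. The endpoint URL, client ID, redirect URI, and scope names ("read", "write") are hypothetical placeholders.

```python
import base64
import hashlib
import secrets
from urllib.parse import urlencode

# Hypothetical placeholders: these are not Savri's real values.
AUTHORIZE_URL = "https://auth.example.com/authorize"
CLIENT_ID = "example-client"
REDIRECT_URI = "https://client.example.com/callback"


def b64url(data: bytes) -> str:
    """Base64url-encode without padding, as RFC 7636 requires."""
    return base64.urlsafe_b64encode(data).rstrip(b"=").decode("ascii")


def make_verifier() -> str:
    """Return a random one-time verifier (32 bytes encode to 43 characters)."""
    return b64url(secrets.token_bytes(32))


def s256_challenge(verifier: str) -> str:
    """Derive the challenge as BASE64URL(SHA256(verifier))."""
    return b64url(hashlib.sha256(verifier.encode("ascii")).digest())


def authorization_url(challenge: str, state: str, scopes: list) -> str:
    """Build the consent URL. It carries the challenge, never the verifier."""
    query = urlencode({
        "response_type": "code",
        "client_id": CLIENT_ID,
        "redirect_uri": REDIRECT_URI,
        "scope": " ".join(scopes),  # OAuth scopes are space-delimited
        "state": state,
        "code_challenge": challenge,
        "code_challenge_method": "S256",
    })
    return f"{AUTHORIZE_URL}?{query}"


def server_accepts(stored_challenge: str, presented_verifier: str) -> bool:
    """Token-exchange check: rehash the verifier and compare to the challenge."""
    return secrets.compare_digest(
        stored_challenge, s256_challenge(presented_verifier)
    )


verifier = make_verifier()
challenge = s256_challenge(verifier)
# Request only the hypothetical "read" scope and leave "write" ungranted.
url = authorization_url(challenge, secrets.token_urlsafe(16), ["read"])
print(url)
```

An attacker who intercepts the authorization code cannot redeem it without the verifier, which never appears in the consent URL.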

Tools

  • savri_list_sites
  • savri_get_stats
  • savri_get_pages
  • savri_get_referrers
  • savri_get_countries
  • savri_list_properties
  • savri_create_property
  • savri_delete_property
  • savri_list_goals
  • savri_create_goal
  • savri_delete_goal
  • savri_list_funnels
  • savri_create_funnel
  • savri_delete_funnel
  • savri_get_funnel_stats

Only use plugins from developers you trust. Anthropic does not control which tools developers make available and cannot verify that they will work as intended or that they won’t change.
