Saypage

Build and host web pages (link in bio, menus, guides, recipe pages) on your own saypage.page address, and send them by Instagram DM to followers who comment a keyword. Manage your Instagram comments, posts and insights from the conversation, and write Reels, captions, carousels and weekly content calendars. Turn a Reel's views into customers with a page, a keyword DM and a review of each step, and get paid by brands with a media kit page built from your real numbers.
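
To make the comment-to-DM idea concrete, here is a minimal sketch of picking out which commenters should get a page link. It is not Saypage's code or API: the function name, the (username, text) comment format, the message wording, the example URL, and the matching rules (whole word, any case, one DM per person) are all assumptions. It sends nothing and does not check whether the commenter is a follower.

```python
import re


def dms_to_send(comments, keyword, page_url):
    """Hypothetical helper: return (username, message) pairs for keyword comments."""
    # Assumption: match the keyword as a whole word, ignoring case.
    pattern = re.compile(rf"\b{re.escape(keyword)}\b", re.IGNORECASE)
    seen = set()
    queue = []
    for username, text in comments:
        # Assumption: each person is queued at most once.
        if username not in seen and pattern.search(text):
            seen.add(username)
            queue.append((username, f"Here is the link: {page_url}"))
    return queue


# Made-up comments and a made-up page address, for illustration only.
comments = [
    ("ana", "MENU please!"),
    ("ben", "Looks great"),
    ("ana", "menu"),
    ("cy", "menus?"),
]
queue = dms_to_send(comments, "menu", "https://example.saypage.page")
print(queue)
# prints [('ana', 'Here is the link: https://example.saypage.page')]
```

Under these rules "menus?" does not trigger the keyword "menu", and the second comment from the same person is ignored.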

What’s included

  • Saypage: Connects to api.saypage.ai

  • carousel-post: Plan and build an Instagram carousel (a cover that makes people swipe, one point per slide, a summary worth saving, one ask), check each slide's crop with Saypage's post preview, and publish it with S…
  • comment-replies: Answer the comments on the user's own Instagram posts with Saypage: fetch them, skip the ones already answered, sort the rest (keyword requests, buyers, questions, conversation, criticism, praise, spa…
  • content-calendar: Plan the user's Instagram week: how many posts they can really make, the format and subject of each, the call to action and the Saypage page or automation behind it, daily stories and time for comment…
  • dm-writing: Write the messages and button labels of a Saypage comment-to-DM automation (opening message, link message, follow request, email request, public reply), and help answer someone who wrote first. Saypag…
  • funnel-review: Review and optimize keyword funnels already running: follow each one from a Reel's views to comments, DM taps, links sent, page visits and the sales the user reports, compare funnels with each other,…
  • instagram-caption: Write an Instagram caption that works before the "… more" cut (first line, body, one call to action, search words, up to five hashtags), often with a "Comment KEYWORD" ask that a Saypage DM automation…
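
The funnel-review entry names six stages, from a Reel's views to reported sales. One plausible way to compare two funnels is to compute the share of people who move from each stage to the next. The sketch below assumes that approach; the stage keys, the helper name and every number are hypothetical, and it does not describe how Saypage itself measures funnels.

```python
# Stage order follows the funnel-review description; the key names are assumed.
STAGES = ["views", "comments", "dm_taps", "links_sent", "page_visits", "sales"]


def step_rates(counts):
    """Hypothetical helper: conversion rate from each stage to the next."""
    rates = {}
    for prev, cur in zip(STAGES, STAGES[1:]):
        # None marks a step whose previous stage had no traffic.
        rates[(prev, cur)] = counts[cur] / counts[prev] if counts[prev] else None
    return rates


# Made-up counts for two funnels, for illustration only.
funnel_a = dict(zip(STAGES, [10000, 200, 150, 120, 90, 9]))
funnel_b = dict(zip(STAGES, [5000, 250, 100, 90, 45, 9]))

rates_a = step_rates(funnel_a)
rates_b = step_rates(funnel_b)
for prev, cur in rates_a:
    a, b = rates_a[(prev, cur)], rates_b[(prev, cur)]
    print(f"{prev} -> {cur}: A {a:.0%}, B {b:.0%}")
```

Both example funnels end in nine sales, but step by step they differ: A turns 2% of views into comments against 5% for B, while B turns only 40% of comments into DM taps against 75% for A.
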