Sazabi

AI-native observability and security: search production logs, investigate reliability and security issues, and get root causes without leaving Claude.

Sazabi is an AI-native observability and security platform. It ingests logs and traces from across your stack, automatically detects bugs, outages and unusual activity with no monitors to set up, and investigates them to find the root cause.

With the Sazabi connector, Claude can work directly with your production data:

- Ask questions about your logs in plain English ("why did checkout errors spike last night?")

- Look up open issues and incidents, with their root-cause analysis

- Pull production context into a coding session, so Claude can fix bugs with the real errors and stack traces in hand

- Explore your projects, dashboards and connected data sources

Sazabi connects to 80+ log sources, including Vercel, AWS, GCP, Cloudflare, Supabase and OpenTelemetry.

Tools

- execute
- search

Only use plugins from developers you trust. Anthropic does not control which tools developers make available and cannot verify that they will work as intended or that they won’t change.

Other plugins

Supabase

Auto-connect

Manage databases, authentication, and storage

Cloudflare

Build websites and applications, and manage your Cloudflare account

Notion

Auto-connect

Connect your Notion workspace to search, update, and power workflows across tools

Atlassian

Auto-connect

Search, read and update Jira, Confluence, Bitbucket, Loom and other Atlassian apps with your existing Atlassian permissions

Superpowers

Core skills library for Claude Code: TDD, debugging, collaboration patterns, and proven techniques

Vercel

Auto-connect

Analyze, debug, and manage projects and deployments
