Scalable Capital

Explore your Scalable Capital portfolio, research securities and manage your investments.

Connect to Scalable Capital to review your Scalable portfolios, holdings, performance, cash, transactions, Overnight Savings, fixed-term accounts and market information. Manage watchlists, price alerts, portfolio groups and savings plans. Prepare supported buy and sell orders with a complete preview and the required acknowledgements. Confirm each order in chat and approve it in the Scalable App on your phone.
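
The order flow described above (preview, acknowledgements, confirmation in chat, approval in the app) can be read as a small state machine. The following is a minimal sketch that runs the steps in the order the description lists them. The class, stage, method and acknowledgement names are all hypothetical and are not part of the plugin's interface.

```python
from dataclasses import dataclass, field
from enum import Enum


class Stage(Enum):
    """Hypothetical stages; the plugin's real status values may differ."""
    PREVIEWED = "previewed"
    CONFIRMED = "confirmed in chat"
    APPROVED = "approved in app"


@dataclass
class OrderRequest:
    """Hypothetical local model of one order, created once a preview exists."""
    side: str
    required_acks: frozenset
    given_acks: set = field(default_factory=set)
    stage: Stage = Stage.PREVIEWED

    def acknowledge(self, item: str) -> None:
        # Accept only acknowledgements that this order requires.
        if item not in self.required_acks:
            raise ValueError(f"unknown acknowledgement: {item}")
        self.given_acks.add(item)

    def confirm_in_chat(self) -> None:
        # This sketch checks the required acknowledgements before confirmation.
        if self.stage is not Stage.PREVIEWED:
            raise RuntimeError("order is not awaiting confirmation")
        missing = self.required_acks - self.given_acks
        if missing:
            raise RuntimeError(f"missing acknowledgements: {sorted(missing)}")
        self.stage = Stage.CONFIRMED

    def approve_in_app(self) -> None:
        # This sketch puts app approval after chat confirmation, as listed above.
        if self.stage is not Stage.CONFIRMED:
            raise RuntimeError("confirm the order in chat first")
        self.stage = Stage.APPROVED


# "costs" and "risks" are made-up acknowledgement names for illustration.
order = OrderRequest(side="buy", required_acks=frozenset({"costs", "risks"}))
order.acknowledge("costs")
order.acknowledge("risks")
order.confirm_in_chat()
order.approve_in_app()
print(order.stage.value)
```

In this sketch a chat confirmation alone never completes an order, because the final stage is reachable only through the separate approval step.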

Agentic Investing connects your Scalable account to Claude once you have authorised it. Claude can then view account information and place orders. AI makes mistakes. Scalable Capital does not review or monitor Claude and does not provide investment advice. Claude’s responses and actions are subject exclusively to the terms of Anthropic. You bear the risks of investing.

Tools

  • add_portfolio_group_holdings
  • add_watchlist_item
  • cancel_order
  • create_portfolio_group
  • create_price_alert
  • get_account_profile
  • get_fixed_term_account
  • get_overnight_summary
  • get_portfolio_cash_breakdown
  • get_portfolio_group
  • get_portfolio_holdings
  • get_portfolio_overview
  • get_savings_plan_config
  • get_security_chart
  • get_security_news
  • get_security_quote
  • get_trade_request_status
  • get_transaction_details
  • get_wealth_overview
  • list_accessible_portfolios
  • list_fixed_term_accounts
  • list_order_venues
  • list_overnight_transactions
  • list_portfolio_groups

Only use plugins from developers you trust. Anthropic does not control which tools developers make available and cannot verify that they will work as intended or that they won’t change.

Other plugins

Intuit QuickBooks

Categorize bank transactions, reconcile accounts, send invoices, and run reports with QuickBooks in Claude.

By Intuit QuickBooks

Intuit Accountant Suite (Beta)

Categorize, reconcile, close and report on QuickBooks client books. Built for accounting and bookkeeping firms.

By Intuit QuickBooks

Pennylane

Ask Claude about your Pennylane data with read-only access: invoices, bank transactions, ledger, financial statements and VAT.

By Pennylane

AnythingMCP

Connect Claude to SAP, weclapp, DATEV, Odoo, Etsy, Shopware, Billbee, Sendcloud, Deutsche Bahn, Telegram, Bundesbank and 180+ business APIs, or turn any REST, SOAP, GraphQL or SQL API into MCP tools.

By helpcode.ai

Gemini

Connect AI assistants to live crypto markets, prediction markets and your trading accounts, all through our secure read-only plugin.

By Gemini Space Station, LLC

etoro

etoro. Where Our Collective Intelligence Meets Your Claude

By etoro
