Scandit SDK

AI agent skills for integrating the Scandit Data Capture SDK, covering product selection, documentation, and implementation guides for barcode scanning, ID capture, and smart label capture.

Other plugins

Frontend Design

Frontend design skill for UI/UX implementation.

Superpowers

Core skills library for Claude Code: test-driven development (TDD), debugging, collaboration patterns, and proven techniques.

Code Review

Automated code review for pull requests, using multiple specialized agents with confidence-based scoring.
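
One way confidence-based scoring could work is sketched here: findings from several agents are merged, and anything under a cutoff is dropped. This is a minimal sketch rather than the plugin's actual logic. The 0 to 100 scale and the default cutoff of 80 match the plugin's description. The Finding type, the filter_findings helper, and the sample data are hypothetical.

```python
from dataclasses import dataclass


# Hypothetical record; the plugin's real data model may differ.
@dataclass(frozen=True)
class Finding:
    agent: str
    location: str
    message: str
    confidence: int  # 0 (not confident) to 100 (absolutely certain)


def filter_findings(findings, threshold=80):
    """Hypothetical helper: keep the confident findings."""
    # Drop findings below the cutoff, then sort highest score first.
    kept = [f for f in findings if f.confidence >= threshold]
    return sorted(kept, key=lambda f: f.confidence, reverse=True)


# Made-up sample data for illustration only.
sample = [
    Finding("bugs", "app.py:10", "possible None dereference", 90),
    Finding("history", "app.py:10", "possible None dereference", 70),
    Finding("style", "app.py:22", "unclear variable name", 40),
    Finding("bugs", "db.py:5", "connection never closed", 85),
]
report = filter_findings(sample)
for item in report:
    print(item.confidence, item.location, item.message)
```

A higher cutoff shows fewer false positives, at the cost of occasionally hiding a real issue.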

Context7

Upstash Context7 MCP server for up-to-date documentation lookup. Connects to Context7's hosted remote MCP server (https://mcp.context7.com/mcp) to pull version-specific documentation and code examples directly from source repositories into your LLM context. No local Node.js or npx is required. Authenticate with Context7 when prompted.
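
Because the server is hosted, a client only needs its URL rather than a command to launch. A minimal sketch of such a client entry follows. Only the URL comes from the description; the mcpServers layout, the "http" type value, the entry name, and the remote_server helper are assumptions, so check them against your MCP client's documentation.

```python
import json


def remote_server(url):
    """Hypothetical helper: describe a remote MCP server by URL alone."""
    # Assumed keys; no local command or arguments are needed for a hosted server.
    return {"type": "http", "url": url}


# Assumed layout: an "mcpServers" object keyed by a name of your choosing.
config = {"mcpServers": {"context7": remote_server("https://mcp.context7.com/mcp")}}
config_json = json.dumps(config, indent=2)
print(config_json)
```

The entry holds no credentials, which matches a flow where you authenticate when prompted.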

Code Simplifier

Agent that simplifies and refines code for clarity, consistency, and maintainability while preserving its functionality.

Playwright

Browser automation and end-to-end testing MCP server by Microsoft. Enables Claude to interact with web pages, take screenshots, fill forms, click elements, and run automated browser testing workflows.
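
MCP clients invoke server tools with JSON-RPC 2.0 "tools/call" requests, so each browser action becomes one message. This sketch only builds the messages for opening a page and taking a screenshot; it does not send them. The tool names, their arguments, the example URL, and the tool_call helper are assumptions, and the server's own tool list is the authority.

```python
import itertools
import json

# Each JSON-RPC request gets its own id so responses can be matched to it.
_ids = itertools.count(1)


def tool_call(name, arguments):
    """Hypothetical helper: build one MCP tools/call request."""
    return {
        "jsonrpc": "2.0",
        "id": next(_ids),
        "method": "tools/call",
        "params": {"name": name, "arguments": arguments},
    }


# Assumed tool names and arguments; the URL is a placeholder.
steps = [
    tool_call("browser_navigate", {"url": "https://example.com"}),
    tool_call("browser_take_screenshot", {}),
]
for step in steps:
    print(json.dumps(step))
```

Clicking elements and filling forms would follow the same pattern with different tool names and arguments.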