Scapegoat

Consistent code for Claude, so the same nitpick is never said twice. Scapegoat adds:

  • Eight gates that every task must pass
  • Hard lines, such as "test first" and "nothing silent"
  • A guard that blocks commits, pushes, terraform apply and remote writes until you type yes
  • A guard that refuses edits that cross a hard line
  • A check that no change ends without a commit message and a tag
  • An audit that tells you which tests are noise
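
To show what "blocked until you type yes" can mean in practice, here is a minimal sketch of a command guard. It is not Scapegoat's code: the regular expressions and the names GUARDED, needs_approval and may_run are all hypothetical. Remote writes are left out because the listing does not say which commands count as one.

```python
import re
from typing import Optional

# Assumption: these patterns are illustrative, not the plugin's real rules.
GUARDED = [
    re.compile(r"\bgit\s+commit\b"),
    re.compile(r"\bgit\s+push\b"),
    re.compile(r"\bterraform\s+apply\b"),
]


def needs_approval(command: str) -> bool:
    """Hypothetical helper: True if any guarded pattern appears in the command."""
    return any(pattern.search(command) for pattern in GUARDED)


def may_run(command: str, reply: Optional[str] = None) -> bool:
    """Hypothetical helper: allow unguarded commands, and guarded ones only after 'yes'."""
    if not needs_approval(command):
        return True
    # No reply, or any reply other than "yes", keeps the command blocked.
    return reply is not None and reply.strip().lower() == "yes"


print(may_run("git status"))                   # True
print(may_run("git push origin main"))         # False
print(may_run("git push origin main", "yes"))  # True
```

Searching the whole string catches chained commands such as "make && git push", but it misses forms such as "git -C repo push", so a real guard would likely need to parse the command properly.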

What’s included

  • scapegoat: Holds every change to the owner's standard, so the same nitpick is never said twice. Runs each task through eight gates in order (mandate, evidence, precedent, proof, substance, ripples, diff, handove…
  • test-audit: Audits existing tests in a diff, a file or a whole suite, and gives each one a verdict (keep, merge, rewrite or delete) with the reason, so a suite loses its noise without losing what it pr…
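
The four audit verdicts are easier to picture with an example. This is a rough sketch that uses simple syntax-tree heuristics, not test-audit's actual criteria, which the listing does not give. The audit function, its rules and the sample suite are hypothetical.

```python
import ast


def audit(source: str) -> dict:
    """Hypothetical audit: map each top-level test name to (verdict, reason)."""
    bodies, setups, verdicts = {}, {}, {}
    for node in ast.parse(source).body:
        if not (isinstance(node, ast.FunctionDef) and node.name.startswith("test_")):
            continue
        # ast.dump omits line numbers by default, so identical code compares equal.
        body = tuple(ast.dump(stmt) for stmt in node.body)
        setup = tuple(
            ast.dump(stmt) for stmt in node.body if not isinstance(stmt, ast.Assert)
        )
        # Assumption: the rules below are illustrative, not the plugin's criteria.
        if not any(isinstance(n, ast.Assert) for n in ast.walk(node)):
            verdicts[node.name] = ("rewrite", "no assert statement")
            continue
        if body in bodies:
            verdicts[node.name] = ("delete", f"duplicate of {bodies[body]}")
        elif setup and setup in setups:
            verdicts[node.name] = ("merge", f"same setup as {setups[setup]}")
        else:
            verdicts[node.name] = ("keep", "distinct setup and checks")
        # Remember only the first test seen with this body or setup.
        bodies.setdefault(body, node.name)
        setups.setdefault(setup, node.name)
    return verdicts


# Hypothetical suite; it is only parsed, never executed.
SUITE = """
def test_add():
    total = add(2, 3)
    assert total == 5

def test_add_again():
    total = add(2, 3)
    assert total == 5

def test_add_type():
    total = add(2, 3)
    assert isinstance(total, int)

def test_runs():
    add(0, 0)
"""

for name, (verdict, reason) in audit(SUITE).items():
    print(f"{name}: {verdict} ({reason})")
```

Each verdict comes with a reason so that a reviewer can overrule it. For example, these rules would wrongly flag a test that checks for an exception without using an assert statement.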

  • PreToolUse: Runs before a tool call
  • SessionStart: Runs when a session starts
  • Stop: Runs when Claude finishes responding
  • SubagentStart: Runs when a subagent starts

Superpowers

Core skills library for Claude Code: TDD, debugging, collaboration patterns, and proven techniques

Supabase

Auto-connect

Manage databases, authentication, and storage

Cloudflare

Build websites and applications, and manage your Cloudflare account

Playwright

Browser automation and end-to-end testing MCP server by Microsoft. Enables Claude to interact with web pages, take screenshots, fill forms, click elements, and perform automated browser testing workflows.

Atlassian

Auto-connect

Search, read and update Jira, Confluence, Bitbucket, Loom and other Atlassian apps with your existing Atlassian permissions.

Figma

Auto-connect

Generate diagrams and better code from Figma context
