Wiley Scholar Gateway

Enhance responses with scholarly research and citations

Wiley Scholar Gateway enables Claude to ground its responses in peer-reviewed sources, with verifiable citations and DOI links. The Wiley Scholar Gateway Connector searches current literature from Wiley journals and delivers evidence-backed answers with complete source metadata. You can use that metadata to verify that claims are supported by published sources, which helps your Claude-assisted work meet professional research standards.

Tools

  • search_wiley_fulltext
  • getUsageLimit

Only use plugins from developers you trust. Anthropic does not control which tools developers make available and cannot verify that they will work as intended or that they won’t change.

Other plugins

Consensus

Explore scientific research

By Consensus

PubMed

Search biomedical literature from PubMed

By Anthropic

Firecrawl

Search and extract web data

By Firecrawl

SciSpace

Search 280M+ research papers for literature reviews, then build evidence tables with AI columns for methods, results, limitations and datasets

By SciSpace

alphaXiv

Fast search and full-text access for arXiv preprints

By alphaXiv

Scite

Evidence-based answers grounded in research

By Scite
