Scholar Sidekick

Resolve any scholarly identifier (DOI, PMID, PMCID, ISBN, arXiv, ISSN, ADS, WHO IRIS) into a citation in any of 10,000+ CSL styles or a record in any of nine export formats, singly or in batches. Also includes retraction, open-access, and citation-verification checks (detecting the fabrication pattern described by Topaz et al., Lancet 2026).

Scholar Sidekick MCP resolves any scholarly identifier (DOI, PMID, PMCID, ISBN, arXiv, ISSN, NASA ADS bibcodes, WHO IRIS URLs) into structured bibliographic metadata. It formats citations in 10,000+ CSL styles (Vancouver, APA, AMA, IEEE, Chicago, Harvard, MLA, Nature, BMJ, Lancet, and many more) and exports references to BibTeX, RIS, CSL JSON, EndNote (XML/Refer), RefWorks, MEDLINE, Zotero RDF, and CSV.

The resolve, format, and export tools accept either a single identifier or a comma- or newline-separated batch, so an assistant can chain resolveIdentifier → formatCitation → exportCitation in one prompt for an end-to-end "raw IDs → exportable bibliography" workflow.

Three further checks each operate on a single citation:

  • checkRetraction surfaces retractions, corrections, and expressions of concern from Crossref / Retraction Watch.
  • checkOpenAccess returns open-access status and the best legal landing-page or PDF URL from Unpaywall.
  • verifyCitation cross-checks the cited title against the record that the cited identifier resolves to, in order to detect the AI-driven fabrication pattern documented by Topaz et al. (Lancet 2026). That study found that 1 in 277 biomedical papers in early 2026 contained at least one fabricated reference. The dominant pattern is a real DOI paired with an invented title, which simple identifier resolution cannot catch.

Each formatted response carries a provenance metadata block (formatter, styleUsed, requestId, warnings) so users can see exactly which engine produced each citation.
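To see why a real DOI with an invented title gets past plain resolution, here is a minimal sketch of a title cross-check. It is not the plugin's verifyCitation logic: the lookup table, the placeholder DOI and titles, the function names, the string-similarity measure (difflib's ratio), and the 0.85 threshold are all assumptions made for illustration.

```python
import re
from difflib import SequenceMatcher

# Hypothetical stand-in for a metadata lookup; the DOI and title are placeholders.
RESOLVED_TITLES = {
    "10.1234/example.001": "A placeholder study of sleep and memory",
}


def normalize(title: str) -> str:
    """Case-fold and keep only word tokens, so punctuation and case are ignored."""
    return " ".join(re.findall(r"\w+", title.casefold()))


def check_citation(identifier: str, cited_title: str, threshold: float = 0.85) -> str:
    """Hypothetical check; the similarity measure and threshold are assumptions."""
    resolved = RESOLVED_TITLES.get(identifier)
    if resolved is None:
        # Plain identifier resolution already catches this case.
        return "unresolved"
    score = SequenceMatcher(None, normalize(cited_title), normalize(resolved)).ratio()
    # The identifier exists, so only the title comparison can expose a mismatch.
    return "match" if score >= threshold else "title-mismatch"


print(check_citation("10.1234/example.001", "A Placeholder Study of Sleep and Memory."))
print(check_citation("10.1234/example.001", "Deep learning for cardiac imaging"))
```

Both calls use an identifier that resolves, yet only the first title agrees with the record. A fuzzy comparison, rather than exact equality, leaves room for harmless differences such as a small typo in the cited title.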

Tools

  • resolveIdentifier
  • formatCitation
  • exportCitation
  • checkRetraction
  • checkOpenAccess
  • verifyCitation

Only use plugins from developers you trust. Anthropic does not control which tools developers make available and cannot verify that they will work as intended or that they won’t change.
