Schwab Advisor Services

Less time searching. More time focused on your clients. For professional use only.

Whatever your practice needs, find it faster and with less complexity.

Advisors who custody with Schwab Advisor Services can connect Schwab Advisor Center® information to Claude, making it easier to find answers, prepare for client conversations, and stay on top of business activity.

Ask questions in plain language instead of navigating multiple screens or reviewing accounts one at a time. Spend less time searching and more time focused on advice, client relationships, and growing your practice.

This connector provides read-only access to information available through Schwab Advisor Center, such as position details, transaction information, and alerts, while respecting the user data access permissions established by your firm.

Contact Schwab at 1-800-647-5465 (option 4) to begin the activation process for your firm. Please note: A firm principal must approve the activation.

AI-generated outputs may be inaccurate or incomplete. You are solely responsible for reviewing and verifying all responses and information.

The Advisor Services connector is not an AI model and does not itself generate advice, recommendations, or responses.

The Advisor Services connector is a connection layer that enables authorized users to retrieve authorized Schwab data for transmission to approved third-party tools and AI services.

Third-party providers and AI tools are independent of Schwab and are not operated, supervised, endorsed, or recommended by Schwab.

Please visit SchwabAdvisorCenter.com for additional disclosures, terms, and information.

Schwab Advisor Services™ provides custody, trading, and the support services of Charles Schwab & Co., Inc. ("Schwab"), member SIPC, to independent investment advisors and Charles Schwab Investment Management, Inc. ("CSIM").

(1026-H96V)

Tools

  • schwab-as-diagnostic-ping
  • schwab-as-get-account-holders
  • schwab-as-get-balances-detail
  • schwab-as-get-move-money-activities
  • schwab-as-get-object-status-events
  • schwab-as-get-positions-detail
  • schwab-as-get-standing-authorization-detail
  • schwab-as-get-statuses
  • schwab-as-get-tax-withholding-elections
  • schwab-as-get-transaction-detail
  • schwab-as-list-account-owners
  • schwab-as-list-accounts
  • schwab-as-list-alert-details
  • schwab-as-list-alerts
  • schwab-as-list-balances
  • schwab-as-list-client-inquiries
  • schwab-as-list-costbasis-preferences
  • schwab-as-list-document-preferences
  • schwab-as-list-master-accounts
  • schwab-as-list-positions
  • schwab-as-list-preferences-and-authorizations
  • schwab-as-list-profiles
  • schwab-as-list-rgl-transactions
  • schwab-as-list-standing-authorizations
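
Every tool name above starts with "schwab-as-" followed by "get", "list", or "diagnostic", which is consistent with read-only access. The following is a minimal sketch of how a client might check that naming pattern before building a request. It assumes the connector is called through the Model Context Protocol (MCP) "tools/call" method, which this page does not confirm. The helper build_tool_call and the verb allowlist are hypothetical, and no arguments are passed because the tools' input schemas are not listed here.

```python
import json

PREFIX = "schwab-as-"

# Assumption: these verbs, inferred from the tool names, denote read-only operations.
READ_VERBS = {"get", "list", "diagnostic"}


def build_tool_call(name, arguments=None, request_id=1):
    """Hypothetical helper: return a JSON-RPC 2.0 request string for one tool."""
    if not name.startswith(PREFIX):
        raise ValueError(f"not a Schwab Advisor Services tool: {name}")

    # The verb is the first hyphen-separated word after the prefix.
    verb = name[len(PREFIX):].split("-", 1)[0]
    if verb not in READ_VERBS:
        raise ValueError(f"unexpected verb {verb!r} in tool name: {name}")

    # Assumption: the request follows the MCP "tools/call" message shape.
    return json.dumps({
        "jsonrpc": "2.0",
        "id": request_id,
        "method": "tools/call",
        "params": {"name": name, "arguments": arguments or {}},
    })


# Build (but do not send) a request for one of the listed tools.
request = build_tool_call("schwab-as-list-alerts")
```

A name check like this is only a client-side convenience. The data a user can actually retrieve still depends on the access permissions established by the firm.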

Only use plugins from developers you trust. Anthropic does not control which tools developers make available and cannot verify that they will work as intended or that they won’t change.

Intuit QuickBooks

Categorize bank transactions, reconcile accounts, send invoices, and run reports with QuickBooks in Claude.

By Intuit QuickBooks

Intuit Accountant Suite (Beta)

Categorize, reconcile, close, and report on QuickBooks client books. Built for accounting and bookkeeping firms.

By Intuit QuickBooks

Polywhaler

Whale trades, trade scores and Smart Money rankings for Polymarket and Kalshi, so Claude can research prediction market flow for you.

By Polywhaler

Pennylane

Ask Claude about your Pennylane data (read-only): invoices, bank transactions, ledger, financial statements, and VAT.

By Pennylane

AnythingMCP

Connect Claude to SAP, weclapp, DATEV, Odoo, Etsy, Shopware, Billbee, Sendcloud, Deutsche Bahn, Telegram, Bundesbank, and 180+ business APIs, or turn any REST, SOAP, GraphQL, or SQL API into MCP tools.

By helpcode.ai

Gemini

Connect AI assistants to live crypto markets, prediction markets, and your trading accounts, all through our secure, read-only plugin.

By Gemini Space Station, LLC
