SciSpace

Search 280M+ research papers for literature reviews, then build evidence tables with AI-generated columns for methods, results, limitations and datasets

SciSpace gives Claude access to more than 280 million scholarly papers: peer-reviewed journal articles, conference papers and preprints across medicine, biology, chemistry, engineering, computer science, physics, social sciences and the humanities. Use it when you need academic sources and citations rather than web pages.

Search research papers by topic or research question. Question-aware semantic search returns relevant studies with title, authors, year, citation count, abstract and a link to the original paper, shown in an interactive table in Claude.
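
This listing does not say how SciSpace ranks papers. As a rough illustration, semantic search is commonly built by turning the question and each paper into vectors and ranking by cosine similarity. The minimal sketch below assumes that approach. The names `Result`, `cosine` and `rank`, the two-number vectors and the papers are all hypothetical placeholders, not SciSpace's API or data; only the result fields come from the description above.

```python
from dataclasses import dataclass
from math import sqrt


@dataclass(frozen=True)
class Result:
    """Hypothetical record holding the fields each result shows."""
    title: str
    authors: tuple[str, ...]
    year: int
    citation_count: int
    abstract: str
    link: str


def cosine(a: list[float], b: list[float]) -> float:
    """Cosine similarity of two vectors; 0.0 if either has zero length."""
    dot = sum(x * y for x, y in zip(a, b))
    norm = sqrt(sum(x * x for x in a)) * sqrt(sum(y * y for y in b))
    return dot / norm if norm else 0.0


def rank(query: list[float],
         index: list[tuple[list[float], Result]],
         top_k: int = 5) -> list[Result]:
    """Return the top_k results whose vectors are closest to the query."""
    ordered = sorted(index, key=lambda pair: cosine(query, pair[0]), reverse=True)
    return [result for _, result in ordered[:top_k]]


def placeholder(title: str) -> Result:
    """Build a dummy record; none of these values describe a real paper."""
    return Result(title, ("Placeholder Author",), 0, 0, "", "")


# Assumption: an embedding model would normally produce these vectors.
index = [
    ([0.9, 0.1], placeholder("Paper A")),
    ([0.2, 0.8], placeholder("Paper B")),
    ([0.7, 0.7], placeholder("Paper C")),
]

print([r.title for r in rank([1.0, 0.0], index, top_k=2)])
# ['Paper A', 'Paper C']
```

Because the ranking compares vectors rather than exact words, a paper can match a question even when it uses different terms.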

Build an evidence table. Add AI-generated columns to your results, such as methods used, population and sample, results, findings, limitations, datasets, research gaps and future research, and compare studies side by side.
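
One way to picture an evidence table is one row per paper, with each added column filled in paper by paper. The minimal sketch below models that shape. The helpers `with_column` and `labeled_section` and the sample rows are hypothetical, not the plugin's interface, and a simple regular expression stands in for the AI step that generates the column values.

```python
import re
from typing import Callable

Row = dict[str, str]


def with_column(rows: list[Row], name: str,
                extract: Callable[[Row], str]) -> list[Row]:
    """Hypothetical helper: copy each row and add one extra column."""
    return [{**row, name: extract(row)} for row in rows]


def labeled_section(label: str) -> Callable[[Row], str]:
    """Stand-in for AI extraction: read the text after 'Label:' up to a period."""
    pattern = re.compile(rf"{re.escape(label)}:\s*([^.]+)")

    def extract(row: Row) -> str:
        match = pattern.search(row["abstract"])
        return match.group(1) if match else "not found"

    return extract


# Placeholder rows; these are not real papers.
papers = [
    {"title": "Paper A", "abstract": "Methods: method X. Limitations: small sample."},
    {"title": "Paper B", "abstract": "Methods: method Y."},
]

table = with_column(papers, "methods", labeled_section("Methods"))
table = with_column(table, "limitations", labeled_section("Limitations"))

# Print the studies side by side, one line per paper.
for row in table:
    print(row["title"], row["methods"], row["limitations"], sep=" | ")
# Paper A | method X | small sample
# Paper B | method Y | not found
```

Marking a missing value explicitly, rather than leaving the cell blank, shows which papers to open and check by hand.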

Built for literature reviews, systematic reviews and meta-analyses; background research for a thesis, dissertation or grant proposal; and checking what the evidence says on a clinical or scientific question. Useful for students, academics, clinicians and R&D teams.

Every result links back to the original paper so you can verify it. Read-only: SciSpace searches its public index of papers and does not access your files or accounts. No sign-in needed.

Try:

"Find recent studies on intermittent fasting and cardiovascular health."

"Add columns for methods, population sample and findings."

"Search papers on retrieval-augmented generation and summarize the top 5."

Tools

  • search-papers
  • add-column

Only use plugins from developers you trust. Anthropic does not control which tools developers make available and cannot verify that they will work as intended or that they won’t change.

Other plugins

  • Consensus (by Consensus): Explore scientific research
  • PubMed (by Anthropic): Search biomedical literature from PubMed
  • Firecrawl (by Firecrawl): Search and extract web data
  • Scite (by Scite): Evidence-based answers grounded in research
  • bioRxiv (by Anthropic): Access bioRxiv and medRxiv preprint data
  • Elicit (by Elicit, inc.): Search and analyze scientific papers