Scite

Evidence-based answers grounded in research

Scite delivers answers grounded in peer-reviewed research that you can verify. Each response is backed by real scientific sources, with citations that show how other researchers have supported, disputed, or contextualized each study. Behind the scenes, Scite’s proprietary citation-based ranking model prioritizes trustworthy, validated research, helping you move beyond claims to evidence.
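
Scite’s ranking model is proprietary, so the sketch below is not its method. It only illustrates the general idea of citation-based ranking, assuming each paper comes with counts of supporting, disputing, and contextual citations. The `Paper` fields, the `evidence_score` formula (a Laplace-smoothed support rate multiplied by log citation volume), and the sample counts are all hypothetical.

```python
import math
from dataclasses import dataclass


@dataclass
class Paper:
    # Hypothetical record: field names are assumptions, not Scite's schema.
    title: str
    supporting: int  # citations that support the study
    disputing: int   # citations that dispute the study
    contextual: int  # citations that only contextualize the study


def evidence_score(paper: Paper) -> float:
    """Hypothetical score, not Scite's proprietary model."""
    # Laplace smoothing: a paper with no supporting or disputing
    # citations gets a neutral support rate of 0.5.
    support_rate = (paper.supporting + 1) / (paper.supporting + paper.disputing + 2)
    # log1p dampens volume so heavily cited papers do not dominate outright.
    total = paper.supporting + paper.disputing + paper.contextual
    return support_rate * math.log1p(total)


def rank(papers: list[Paper]) -> list[Paper]:
    # Highest score first.
    return sorted(papers, key=evidence_score, reverse=True)


# Made-up counts, for illustration only.
papers = [
    Paper("A", supporting=18, disputing=0, contextual=30),
    Paper("B", supporting=2, disputing=16, contextual=30),
    Paper("C", supporting=1, disputing=0, contextual=2),
]
ranked = [paper.title for paper in rank(papers)]
print(ranked)  # ['A', 'C', 'B']
```

Papers A and B have the same total citation count, but B is mostly disputed, so in this sketch it falls below even the lightly cited C. A raw citation count would not make that distinction.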

Tools

  • search_literature

Only use plugins from developers you trust. Anthropic does not control which tools developers make available and cannot verify that they will work as intended or that they won’t change.

Consensus

Explore scientific research

By Consensus

PubMed

Search biomedical literature from PubMed

By Anthropic

Firecrawl

Search and extract web data

By Firecrawl

SciSpace

Search 280M+ research papers for literature reviews, then build evidence tables with AI columns for methods, results, limitations and datasets

By SciSpace

bioRxiv

Access bioRxiv and medRxiv preprint data

By Anthropic

Elicit

Search and analyze scientific papers

By Elicit, Inc.
