Screen Browser

Record demo, tutorial, and promo videos of your web app, with AI voiceover. Give your AI the app's address or let it read your code: the AI writes the script, then Screen Browser records the video and hands it back.

What’s included

  • Screenbrowser: Connects to mcp.screenbrowser.com

  • screenbrowser: Record a video of a web app with Screen Browser: a demo, tutorial, walkthrough, promo, onboarding or launch video, or a video for a pitch deck. Use when someone asks to "make a video of my app / websi…

Other plugins

Figma

Auto-connect

Generate diagrams and better code from Figma context

Design

Accelerate design workflows from exploration to pixel-perfect specs: critique, design system management, UX writing, accessibility audits, research synthesis, and dev handoff.

Playwright

Browser automation and end-to-end testing MCP server by Microsoft. Enables Claude to interact with web pages, take screenshots, fill forms, click elements, and perform automated browser testing workflows.

Lovable

Auto-connect

Build, iterate, inspect, and deploy Lovable apps

Canva

Auto-connect

Search, create, autofill, and export Canva designs

Superpowers

Core skills library for Claude Code: TDD, debugging, collaboration patterns, and proven techniques
