Scribe MCP

Connect work optimization insights, mapped workflows, and Scribe guides

Connect Scribe to securely give Claude the information your AI programs are missing: a structured record of how your team’s work actually gets done, built from real work rather than documentation. Claude can search guides and documents, explore mapped workflows, and review ranked automation opportunities, helping you decide what to automate next or give agents grounded context. Authentication uses OAuth and respects your existing Scribe permissions: Claude sees only the teams, documents, and workflows visible to you. Available to Scribe customers on Optimize or Capture (Enterprise Grid / Global).
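
To show how OAuth can tie each request to one user's permissions, here is a minimal sketch that builds (but does not send) an MCP tools/list request carrying that user's access token. It uses MCP's Streamable HTTP transport with a bearer token; the URL, token value, and function name are hypothetical, not Scribe's actual endpoint or client code.

```python
import json
from urllib.request import Request

# Hypothetical placeholder: the listing does not give Scribe's MCP server URL.
MCP_URL = "https://mcp.example.com/mcp"


def build_list_tools_request(access_token: str) -> Request:
    """Build a JSON-RPC 2.0 "tools/list" request (hypothetical helper)."""
    body = {"jsonrpc": "2.0", "id": 1, "method": "tools/list"}
    return Request(
        MCP_URL,
        data=json.dumps(body).encode("utf-8"),
        headers={
            # The user's OAuth access token, sent as a bearer token.
            "Authorization": f"Bearer {access_token}",
            "Content-Type": "application/json",
            "Accept": "application/json, text/event-stream",
        },
        method="POST",
    )


# Hypothetical token; a real one would come from the OAuth flow.
request = build_list_tools_request("example-token")
```

A real MCP client would also include the request metadata headers that the Streamable HTTP transport requires on each POST request.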

Tools

  • search_documents
  • list_all_documents
  • read_document
  • list_team_folders
  • list_teams
  • send_feedback_to_scribe
  • show_document
  • search_my_activity
  • read_activity_steps
  • create_scribe_from_activity
  • update_document_sharing

Only use plugins from developers you trust. Anthropic does not control which tools developers make available and cannot verify that they will work as intended or that they won’t change.

Wispr Flow

Auto-connect

Your meetings, notes, and tasks from Wispr Flow, now native context for Claude.

By Wispr Flow

Notion

Auto-connect

Connect your Notion workspace to search, update, and power workflows across tools

By Notion

Atlassian

Auto-connect

Search, read, and update Jira, Confluence, Bitbucket, Loom, and other Atlassian apps with your existing Atlassian permissions.

By Atlassian

HubSpot

Auto-connect

CRM context for every answer, insight, and action

By HubSpot

Linear

Auto-connect

Manage issues, projects & team workflows in Linear

By Linear (Linear Orbit, Inc.)

Granola

Auto-connect

The AI notepad for meetings, now in Claude. Ask about your notes, transcripts, and meeting context.

By Granola
