Explain by Scrimba

Ask your agent to explain anything as an instant narrated slideshow: a concept, a document, an architecture, a codebase, a git branch, or a PR. Each slideshow is built live with animations, diagrams, maths, and code, and is available at a shareable scrimba.com link.

What’s included

  • Scrimba Explain: Connects to scrimba.com

  • explain: Create a Scrimba video explainer, an instantly generated video with narration, animations, Mermaid diagrams, LaTeX maths, and precisely composed code walkthroughs, rendered live on scrimba.com. Use w…

Other plugins

Google Drive

Search, read, and upload files instantly

Microsoft 365

Access SharePoint, OneDrive, Outlook, and Teams directly in Claude

Slack

Auto-connect

Send messages, create canvases, and fetch Slack data

Notion

Auto-connect

Connect your Notion workspace to search, update, and power workflows across tools

Atlassian

Auto-connect

Search, read, and update Jira, Confluence, Bitbucket, Loom, and other Atlassian apps with your existing Atlassian permissions

Figma

Auto-connect

Generate diagrams and better code from Figma context
