Scriptivox

Transcribe meetings, interviews, podcasts and videos into accurate text with speaker labels, then turn them into minutes, show notes or subtitles.

Scriptivox turns recorded audio and video into accurate text in 119 languages, with speaker labels and timestamps.

There are three ways to get a transcript: ask Claude to transcribe a file from a Google Drive or Dropbox link, drop a file into the upload box in the chat, or send a bot to record a Zoom, Google Meet, Teams or Webex call. Claude can then read the transcript and write minutes with owners and due dates, show notes with chapters, or captions.

In the chat you get the transcript with its audio (click a line to play from that point), progress updates while a file is being transcribed, your library of past transcripts, and a subtitle editor that exports SRT or WebVTT files.
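
To show how the two subtitle formats differ, here is a minimal sketch that renders timestamped, speaker-labeled segments as SRT and as WebVTT. The Segment type, its fields, the helper names and the sample lines are assumptions made up for illustration; they are not Scriptivox's data model, and its exported files may label speakers differently.

```python
from dataclasses import dataclass
from html import escape


@dataclass
class Segment:
    """Hypothetical transcript line (not Scriptivox's schema); times in milliseconds."""
    start_ms: int
    end_ms: int
    speaker: str
    text: str


def format_time(ms: int, separator: str) -> str:
    """Format milliseconds as HH:MM:SS, then the separator, then three digits."""
    hours, rest = divmod(ms, 3_600_000)
    minutes, rest = divmod(rest, 60_000)
    seconds, millis = divmod(rest, 1_000)
    return f"{hours:02d}:{minutes:02d}:{seconds:02d}{separator}{millis:03d}"


def to_srt(segments: list) -> str:
    """SRT: numbered cues, with a comma before the milliseconds."""
    blocks = []
    for index, seg in enumerate(segments, start=1):
        start, end = format_time(seg.start_ms, ","), format_time(seg.end_ms, ",")
        # Assumption: the speaker is written as a plain "Name:" prefix.
        blocks.append(f"{index}\n{start} --> {end}\n{seg.speaker}: {seg.text}\n")
    return "\n".join(blocks)


def to_vtt(segments: list) -> str:
    """WebVTT: a WEBVTT header, a period before the milliseconds, <v> voice tags."""
    blocks = ["WEBVTT\n"]
    for seg in segments:
        start, end = format_time(seg.start_ms, "."), format_time(seg.end_ms, ".")
        # &, < and > are escaped because WebVTT cue text can contain tags.
        speaker = escape(seg.speaker, quote=False)
        text = escape(seg.text, quote=False)
        blocks.append(f"{start} --> {end}\n<v {speaker}>{text}\n")
    return "\n".join(blocks)


# Made-up sample data.
sample = [
    Segment(0, 2_500, "Speaker 1", "Welcome, everyone."),
    Segment(2_500, 5_000, "Speaker 2", "Let's start with Q&A."),
]
print(to_srt(sample))
print(to_vtt(sample))
```

SRT has no standard speaker markup, so the name goes into the cue text, while WebVTT can carry it in a voice tag.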

Scriptivox uses your own account. When you connect, you choose whether to use your Scriptivox plan (with the same minutes and limits as on the website) or your API credits, and you set how much Claude is allowed to do. Claude never pays for anything: if you use API credits, it can give you a checkout link, and you complete the payment on that page yourself. Your Scriptivox Connected apps page lists every connected app; there you can see when an app was last used, switch off its AI access, or disconnect it.

Tools

  • cancel_scheduled_bot
  • create_automation
  • edit_subtitles
  • edit_transcript
  • export_transcript
  • find_in_transcripts
  • get_account
  • get_automation_run
  • get_billing_history
  • get_credits
  • get_meeting_participants
  • get_pricing
  • get_product_info
  • get_supported_languages
  • get_transcript
  • list_automations
  • list_folders
  • list_scheduled_meetings
  • list_tags
  • list_workspaces
  • move_to_folder
  • move_to_workspace
  • open_library
  • open_meeting_bot

Only use plugins from developers you trust. Anthropic does not control which tools developers make available and cannot verify that they will work as intended or that they won’t change.
