Seametric Mobile Analytics

Ask Claude about your mobile apps and games: Firebase/GA4 users and revenue, AdMob ad earnings, RevenueCat subscriptions, Google Play crash rates, and ad spend on Google Ads, Meta, TikTok, and Snapchat. Access is read-only: Seametric never changes campaigns, budgets, apps, or store listings.

Other plugins

Frontend Design

Frontend design skill for UI/UX implementation.

Superpowers

Core skills library for Claude Code: test-driven development (TDD), debugging, collaboration patterns, and proven techniques.

Code Review

Automated code review for pull requests, using multiple specialized agents with confidence-based scoring.

Context7

Upstash Context7 MCP server for up-to-date documentation lookup. Connects to Context7's hosted remote MCP server (https://mcp.context7.com/mcp) to pull version-specific documentation and code examples directly from source repositories into your LLM context. No local Node.js or npx is required. Authenticate with Context7 when prompted.

Code Simplifier

Agent that simplifies and refines code for clarity, consistency, and maintainability while preserving functionality.

Playwright

Microsoft's MCP server for browser automation and end-to-end testing. Enables Claude to interact with web pages, take screenshots, fill forms, click elements, and run automated browser testing workflows.