Seamless

Find leads and automate outreach

Your entire sales pipeline, running inside Claude. Seamless.ai connects prospecting, outreach, and campaign management for B2B companies.

Tools

  • add_contacts_to_campaign
  • clone_campaign
  • create_campaign
  • create_campaign_step
  • create_email_draft
  • create_list
  • create_saved_search
  • create_task
  • create_template
  • delete_campaign
  • delete_campaign_step
  • delete_list
  • delete_saved_search
  • delete_task
  • delete_template
  • execute_campaign_action
  • execute_campaign_step_action
  • execute_task_action
  • get_activity_feed
  • get_campaign_metrics
  • get_credits
  • get_email_draft
  • get_lists
  • get_my_companies

Only use plugins from developers you trust. Anthropic does not control which tools developers make available and cannot verify that they will work as intended or that they won’t change.
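
Because a developer can change the tool set, one cautious approach is to auto-approve only the tools you have reviewed and ask for confirmation on everything else. Here is a minimal sketch, assuming the verb at the start of each listed tool name reflects what the tool does (the listing gives names only, not behavior). The risk categories, the allowlist, and the helpers `classify` and `needs_confirmation` are hypothetical and are not part of Seamless.ai or Claude.

```python
from enum import Enum


class Risk(Enum):
    """Hypothetical risk categories, not defined by Seamless.ai or Claude."""
    READ = "read"
    WRITE = "write"
    DELETE = "delete"
    EXECUTE = "execute"
    UNKNOWN = "unknown"


# Assumption: the leading verb of a tool name describes its effect.
VERB_TO_RISK = {
    "get": Risk.READ,
    "add": Risk.WRITE,
    "clone": Risk.WRITE,
    "create": Risk.WRITE,
    "delete": Risk.DELETE,
    "execute": Risk.EXECUTE,
}

# Hypothetical allowlist: the listed get_* tools, assumed to be read-only.
REVIEWED_READ_ONLY = frozenset({
    "get_activity_feed",
    "get_campaign_metrics",
    "get_credits",
    "get_email_draft",
    "get_lists",
    "get_my_companies",
})


def classify(tool_name: str) -> Risk:
    """Label a tool by the verb before its first underscore."""
    verb = tool_name.split("_", 1)[0]
    return VERB_TO_RISK.get(verb, Risk.UNKNOWN)


def needs_confirmation(tool_name: str) -> bool:
    """Skip confirmation only for tools on the reviewed allowlist."""
    return tool_name not in REVIEWED_READ_ONLY


if __name__ == "__main__":
    # "get_new_report" is a made-up name standing in for a newly added tool.
    for name in ("get_credits", "delete_campaign", "get_new_report"):
        print(name, classify(name).value, needs_confirmation(name))
```

The approval decision uses the explicit allowlist rather than the verb, so a newly added tool still prompts for confirmation even if its name looks read-only. A name check cannot detect a change in what an existing tool does.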

HubSpot

Auto-connect

CRM context for every answer, insight, and action

By HubSpot

Apollo.io

Auto-connect

Find leads by hiring and funding signals, enrich contacts, and manage outreach sequences

By Apollo.io

Gmail

Draft replies, summarize threads, and search your inbox

By Google

Microsoft 365

Access SharePoint, OneDrive, Outlook, and Teams directly in Claude

By Anthropic

Slack

Auto-connect

Send messages, create canvases, and fetch Slack data

By Slack

Shopify

Build, manage, and analyze your Shopify store

By Shopify
