Search Console Skills - Automations.app

12 advanced Search Console SEO operations skills for content decay, search demand, CTR experiments, competing URLs, localization, brand strategy, migrations, structured data and decision logs.

  • Developer tier: Verified (verified plugins come from developers whose identity Anthropic has verified)
  • Made by: Automations.app
  • Categories: Marketing, Websites

What’s included

  • sc-brand-portfolio-strategy: Assess brand, non-brand and ambiguous query cohorts to choose an organic-search growth strategy without claiming hidden queries or incremental lift.
  • sc-click-session-reconciliation: Explain differences between authorized Search Console clicks, analytics sessions and business conversion events before creating an SEO outcome report.
  • sc-competing-url-treatment: Evaluate overlapping URL evidence and design a reversible editorial treatment decision without assuming cannibalization or automatically consolidating pages.
  • sc-content-decay-portfolio: Build a refresh, maintain or investigate queue for previously strong content using longitudinal Search Console evidence and editorial context.
  • sc-content-investment-brief: Build an editorial investment queue using Search Console opportunity evidence, business relevance, effort and measurable acceptance criteria.
  • sc-localization-rollout: Prepare a country, language and page-locale opportunity matrix for multilingual SEO investment using Search Console and approved business context.
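
To make the cohort idea behind sc-brand-portfolio-strategy concrete, here is a minimal sketch, not the plugin's actual logic. It assumes query-level rows exported as (query, clicks) pairs plus a property-level click total for the same period. Simple token matching is a stand-in technique, and the term lists, function names and sample numbers are all hypothetical.

```python
import re

# Hypothetical term lists (assumption): replace with approved business context.
BRAND_TERMS = {"acmecloud"}   # tokens treated as unmistakably brand
AMBIGUOUS_TERMS = {"acme"}    # tokens that may or may not refer to the brand


def classify(query):
    """Assign a query to a cohort by whole-word token matching (hypothetical helper)."""
    tokens = set(re.findall(r"\w+", query.lower()))
    if tokens & BRAND_TERMS:
        return "brand"
    if tokens & AMBIGUOUS_TERMS:
        return "ambiguous"
    return "non-brand"


def cohort_clicks(rows, total_clicks):
    """Sum clicks per cohort and report the remainder separately (hypothetical helper)."""
    cohorts = {"brand": 0, "non-brand": 0, "ambiguous": 0}
    for query, clicks in rows:
        cohorts[classify(query)] += clicks
    # Clicks with no visible query row are left unassigned instead of guessed.
    cohorts["unattributed"] = max(0, total_clicks - sum(cohorts.values()))
    return cohorts


# Made-up sample rows, for illustration only.
sample_rows = [
    ("acmecloud pricing", 120),
    ("acme login", 30),
    ("cloud backup tools", 50),
]
result = cohort_clicks(sample_rows, total_clicks=260)
print(result)
# {'brand': 120, 'non-brand': 50, 'ambiguous': 30, 'unattributed': 60}
```

Search Console omits some queries from its query-level rows for privacy, so those rows can sum to less than the property total. Keeping that remainder in its own bucket is one way to avoid claiming anything about hidden queries.
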

Other plugins

Shopify

Build, manage, and analyze your Shopify store

HubSpot

CRM context for every answer, insight, and action

Firecrawl

Search and extract web data

Metricool Social Media Management

Schedule posts, analyze, and manage social media with AI

Windsor.ai

Instagram, Meta Ads, Google Ads, Google Analytics, Google Search Console, Google Business Profile, YouTube, TikTok, LinkedIn & 350+ sources. Report on them and manage ads and posts.

Playwright

Browser automation and end-to-end testing MCP server by Microsoft. Enables Claude to interact with web pages, take screenshots, fill forms, click elements, and perform automated browser testing workflows.
