Search Quality Rater
Anthropic verified
Evaluate content against Google's Search Quality Rater Guidelines, covering E-E-A-T (Experience, Expertise, Authoritativeness, and Trust), Page Quality, and Needs Met ratings, with structured scoring and cited rationale.
- Made by Devkind
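
To make "structured scoring and cited rationale" concrete, here is a minimal sketch of what one rating record could look like. The five Page Quality and five Needs Met labels follow the guidelines, but the in-between ratings are omitted. The class names (`Rating`, `Finding`), the numeric values, the sample text, and the rule that every E-E-A-T factor needs a citation are hypothetical assumptions, not the plugin's actual output schema.

```python
from dataclasses import dataclass
from enum import IntEnum


class PageQuality(IntEnum):
    # Assumption: the 1-5 values exist only to give the labels an order.
    LOWEST = 1
    LOW = 2
    MEDIUM = 3
    HIGH = 4
    HIGHEST = 5


class NeedsMet(IntEnum):
    # Assumption: same illustrative 1-5 ordering as PageQuality.
    FAILS_TO_MEET = 1
    SLIGHTLY_MEETS = 2
    MODERATELY_MEETS = 3
    HIGHLY_MEETS = 4
    FULLY_MEETS = 5


EEAT_FACTORS = ("experience", "expertise", "authoritativeness", "trust")


@dataclass(frozen=True)
class Finding:
    """Hypothetical: one judgment plus the evidence that supports it."""
    rationale: str
    citation: str


@dataclass(frozen=True)
class Rating:
    """Hypothetical record combining both scores with E-E-A-T findings."""
    page_quality: PageQuality
    needs_met: NeedsMet
    eeat: dict

    def __post_init__(self):
        # Reject the record if any factor is absent or has a blank citation.
        uncited = [
            factor for factor in EEAT_FACTORS
            if factor not in self.eeat or not self.eeat[factor].citation.strip()
        ]
        if uncited:
            raise ValueError(f"missing cited rationale for: {', '.join(uncited)}")


# Placeholder findings, for illustration only.
findings = {
    factor: Finding(rationale=f"sample note on {factor}", citation="sample passage")
    for factor in EEAT_FACTORS
}
rating = Rating(PageQuality.HIGH, NeedsMet.MODERATELY_MEETS, findings)
print(rating.page_quality.name, rating.needs_met.name)  # prints "HIGH MODERATELY_MEETS"
```

The two scores stay separate because they answer different questions: a high-quality page can still be a poor match for a given query.
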
Other plugins
Frontend Design
Anthropic verified
Frontend design skill for UI/UX implementation
Superpowers
Anthropic verified
Core skills library for Claude Code: TDD, debugging, collaboration patterns, and proven techniques
Code Review
Anthropic verified
Automated code review for pull requests using multiple specialized agents with confidence-based scoring
Context7
Anthropic verified
Upstash Context7 MCP server for up-to-date documentation lookup. Connects to Context7's hosted remote MCP server (https://mcp.context7.com/mcp) to pull version-specific documentation and code examples directly from source repositories into your LLM context. No local Node.js or npx is required. Authenticate with Context7 when prompted.
Code Simplifier
Anthropic verified
Agent that simplifies and refines code for clarity, consistency, and maintainability while preserving functionality
Playwright
Anthropic verified
Browser automation and end-to-end testing MCP server by Microsoft. Enables Claude to interact with web pages, take screenshots, fill forms, click elements, and perform automated browser testing workflows.
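
The Context7 entry describes a remote MCP server, which is why no local Node.js or npx is needed. A minimal sketch of a client config entry for such a server follows. Only the URL comes from the listing. The `mcpServers`, `type`, and `url` keys, the `http` transport value, the server name `context7`, and the helper `remote_mcp_config` are assumptions to check against your MCP client's documentation, not the plugin's own configuration.

```python
import json


def remote_mcp_config(name: str, url: str) -> dict:
    """Hypothetical helper: describe a remote MCP server by URL only."""
    # Assumption: the client accepts this key layout and an "http" transport.
    # There is no command to launch, so no local runtime is involved.
    return {"mcpServers": {name: {"type": "http", "url": url}}}


# "context7" is an assumed label; the URL is the one given in the listing.
config = remote_mcp_config("context7", "https://mcp.context7.com/mcp")
print(json.dumps(config, indent=2))
```

The sketch stores no credentials, since the listing says to authenticate with Context7 when prompted.
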