SearchAtlas Toolkit

Official SearchAtlas command-line toolkit for SEO, Google Business Profile (GBP), PPC, content, and AI visibility workflows, powered by the SearchAtlas MCP.

What’s included

  • Searchatlas: Connects to mcp.searchatlas.com

  • using-searchatlas: Foundational routing rules, golden rules, and parameter reference for the SearchAtlas toolkit. Use whenever the user works on SEO, Google Business Profile (GBP), PPC / Google Ads, content generation,…

  • /build-website: Generate a brand-new marketing website from brand vault data via SearchAtlas Website Studio, guided end-to-end from brand intake through market research, design selection, content generation, and liv…
  • /business-report: Single-business deep dive. Pulls OTTO project data, brand vault, Site Explorer, GBP, PPC, and LLM visibility from SearchAtlas, then presents a structured report with actionable recommendations and sa…
  • /help: Command reference. Lists all /searchatlas:* commands and describes which SearchAtlas capabilities each one uses.
  • /launch-website: Plan a complete new-site launch (site architecture, per-page SEO briefs with keywords/metadata/schemas/FAQs, and tracking setup) grounded in live SearchAtlas MCP data. Opinionated toward local servi…
  • /my-account: Account overview. Lists all OTTO projects, brand vaults, GBP locations, PPC campaigns, content artifacts, and AI visibility projects across the user's SearchAtlas account, with a quota summary.
  • /onboard-client: Guided wizard to onboard a new client into SearchAtlas. Supports two paths: pulling full brand data automatically from an existing SearchAtlas brand vault, or building a brand vault from manual input. Sets up…

  • SessionStart: Runs when a session starts