SearchFit SEO

Free AI SEO toolkit for audits, content strategy, optimization, schema markup, keywords, and AI visibility. Works on any website.

A comprehensive, free, AI-powered SEO toolkit that brings professional-grade search optimization directly into Claude Code. Without leaving your editor, you can audit any website for technical and on-page SEO issues, plan content strategy, generate JSON-LD schema markup, cluster keywords by intent, detect broken links, optimize internal linking, and track AI visibility.
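
To give a feel for what broken link detection and internal linking checks involve, here is a minimal sketch, not the plugin's actual implementation. It assumes the site has already been crawled into a dictionary that maps each path to its HTML. The names `LinkCollector` and `check_internal_links` and the sample pages are hypothetical.

```python
from html.parser import HTMLParser
from urllib.parse import urljoin, urlparse


class LinkCollector(HTMLParser):
    """Hypothetical helper: collects the href of every <a> tag."""

    def __init__(self):
        super().__init__()
        self.hrefs = []

    def handle_starttag(self, tag, attrs):
        href = dict(attrs).get("href")
        if tag == "a" and href:
            self.hrefs.append(href)


def check_internal_links(base, pages):
    """Return (broken links, orphan pages) for a {path: html} mapping.

    Assumption: `pages` holds every page that exists on the site, so a
    same-host link to any other path is treated as broken.
    """
    host = urlparse(base).netloc
    broken, linked = [], set()
    for path, html in pages.items():
        parser = LinkCollector()
        parser.feed(html)
        parser.close()
        for href in parser.hrefs:
            # Resolve relative hrefs against the page they appear on.
            target = urlparse(urljoin(urljoin(base, path), href))
            if target.netloc != host:
                continue  # external or mailto: link, not checked here
            target_path = target.path or "/"
            if target_path not in pages:
                broken.append((path, target_path))
            elif target_path != path:
                linked.add(target_path)  # self-links do not count
    # Orphans are pages no other page links to; the home page is exempt.
    orphans = sorted(set(pages) - linked - {"/"})
    return broken, orphans


# Hypothetical three-page site.
site = {
    "/": '<a href="/blog">Blog</a> <a href="https://example.org/">Partner</a>',
    "/blog": '<a href="/">Home</a> <a href="/old-post">Old post</a>',
    "/pricing": '<a href="/">Home</a>',
}
broken, orphans = check_internal_links("https://example.com", site)
print(broken)   # [('/blog', '/old-post')]
print(orphans)  # ['/pricing']
```

Working from a crawled snapshot keeps the sketch offline; a check against a live site would also need HTTP requests to catch external links and redirects.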

The plugin includes 11 auto-activating skills (SEO audit, technical SEO, on-page optimization, broken link detection, internal linking, schema markup, content strategy, content briefs, keyword clustering, AI visibility tracking, and content translation) plus 3 autonomous agents: an SEO Auditor that produces scored audit reports, a Content Strategist that builds full content plans, and a Competitor Analyzer that identifies market opportunities.
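
A scored audit generally amounts to a set of weighted pass/fail checks. The sketch below shows one way that could look for a single HTML page. The four checks, their weights, and the names `PageFacts` and `audit` are assumptions for illustration; they are not the criteria the SEO Auditor agent uses.

```python
from html.parser import HTMLParser


class PageFacts(HTMLParser):
    """Hypothetical helper: gathers a few on-page SEO signals."""

    def __init__(self):
        super().__init__()
        self.title = ""
        self.description = ""
        self.h1_count = 0
        self.images_missing_alt = 0
        self._in_title = False

    def handle_starttag(self, tag, attrs):
        attrs = dict(attrs)
        if tag == "title":
            self._in_title = True
        elif tag == "meta" and attrs.get("name") == "description":
            self.description = attrs.get("content") or ""
        elif tag == "h1":
            self.h1_count += 1
        elif tag == "img" and "alt" not in attrs:
            self.images_missing_alt += 1

    def handle_endtag(self, tag):
        if tag == "title":
            self._in_title = False

    def handle_data(self, data):
        if self._in_title:
            self.title += data


def audit(html):
    """Return (score out of 100, names of failed checks)."""
    facts = PageFacts()
    facts.feed(html)
    facts.close()
    # Assumed checks and weights; the weights sum to 100.
    checks = [
        ("title", 30, bool(facts.title.strip())),
        ("meta description", 25, bool(facts.description.strip())),
        ("single h1", 25, facts.h1_count == 1),
        ("image alt text", 20, facts.images_missing_alt == 0),
    ]
    score = sum(weight for _, weight, passed in checks if passed)
    failed = [name for name, _, passed in checks if not passed]
    return score, failed


# Hypothetical page with no meta description and an image without alt text.
page = (
    "<html><head><title>Blog</title></head>"
    '<body><h1>Posts</h1><img src="cover.png"></body></html>'
)
score, failed = audit(page)
print(score, failed)  # 55 ['meta description', 'image alt text']
```

Returning the failed checks alongside the number is what makes a score actionable, since each name points at a concrete fix.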

How to use: Run /seo-check for a quick, scored SEO evaluation of any HTML page. Use /generate-schema to produce ready-to-paste JSON-LD structured data (it supports Article, Product, FAQ, HowTo, and more). Pass /keyword-cluster a comma-separated list of keywords to group them by intent and map each group to a content type. Use /create-topic to research topics, /create-content to generate SEO-optimized articles, and /translate-content to localize content into other languages.

You can also ask in plain language (for example, "audit example.com for SEO issues" or "create a content strategy for my blog"), and the relevant skills activate automatically.
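
The sketch below approximates the kind of output two of these commands deal in: a JSON-LD block of the sort /generate-schema is described as producing, built from schema.org's FAQPage type, and an intent grouping like the one /keyword-cluster is described as returning. It swaps in simple cue-word matching for whatever method the plugin uses. The function names, intent labels, cue words, content types, and sample data are all hypothetical.

```python
import json


def faq_json_ld(pairs):
    """Hypothetical helper: wrap (question, answer) pairs in FAQPage markup."""
    data = {
        "@context": "https://schema.org",
        "@type": "FAQPage",
        "mainEntity": [
            {
                "@type": "Question",
                "name": question,
                "acceptedAnswer": {"@type": "Answer", "text": answer},
            }
            for question, answer in pairs
        ],
    }
    # Escape "</" so answer text cannot close the script tag early.
    body = json.dumps(data, indent=2).replace("</", "<\\/")
    return f'<script type="application/ld+json">\n{body}\n</script>'


# Assumed rules: (intent, content type, cue words). The first match wins.
INTENT_RULES = [
    ("transactional", "product page", {"buy", "price", "pricing"}),
    ("commercial", "comparison article", {"best", "vs", "review"}),
    ("navigational", "landing page", {"login"}),
]


def cluster_keywords(csv_line):
    """Group a comma-separated keyword list by (intent, content type)."""
    clusters = {}
    for raw in csv_line.split(","):
        keyword = raw.strip().lower()
        if not keyword:
            continue  # skip empty entries such as a trailing comma
        words = set(keyword.split())
        # Keywords with no cue word fall back to informational intent.
        key = next(
            ((intent, kind) for intent, kind, cues in INTENT_RULES if words & cues),
            ("informational", "guide"),
        )
        clusters.setdefault(key, []).append(keyword)
    return clusters


snippet = faq_json_ld([("Is the toolkit free?", "Yes.")])
print(snippet)

clusters = cluster_keywords(
    "what is json-ld, buy seo audit, best seo plugin, how to fix broken links"
)
for (intent, kind), keywords in clusters.items():
    print(f"{intent} -> {kind}: {keywords}")
```

Cue-word matching is easy to inspect but misses keywords whose intent is implied rather than stated, which is where a language model is likely to do better.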

Other plugins

Frontend Design

Frontend design skill for UI/UX implementation

Superpowers

Core skills library for Claude Code: TDD, debugging, collaboration patterns, and proven techniques

Code Review

Automated code review for pull requests using multiple specialized agents with confidence-based scoring

Context7

Upstash Context7 MCP server for up-to-date documentation lookup. Connects to Context7's hosted remote MCP server (https://mcp.context7.com/mcp) to pull version-specific documentation and code examples directly from source repositories into your LLM context. No local Node.js or npx is required. Authenticate with Context7 when prompted.

Code Simplifier

Agent that simplifies and refines code for clarity, consistency, and maintainability while preserving functionality

Playwright

Browser automation and end-to-end testing MCP server by Microsoft. Enables Claude to interact with web pages, take screenshots, fill forms, click elements, and perform automated browser testing workflows.