Seasonal Planner for Etsy

Plan seasonal Etsy listings: see when to prepare for Christmas, Valentine's Day, Mother's Day, Halloween and other US holidays, which of your listings fit, and which tags to change before and after.

What’s included

  • Makebox: Connects to mcp.makebox.ai

  • after-season-cleanup: Find Etsy listings that still have holiday tags after the holiday and swap the tags back. Use when a holiday is over and a seller asks to remove Christmas, Valentine or other seasonal tags, or wants t…
  • schedule-season-change: Schedule seasonal tag changes so they apply to Etsy listings on a chosen day, or show and cancel what is scheduled. Use when a seller wants holiday tags to go live later, on a date, or asks what is plann…
  • season-keywords: Find Etsy keywords for a holiday or season that fit a product, with estimated searches when signed in. Use when a seller asks for Christmas, Valentine's Day, Mother's Day, Halloween or other seasonal…
  • season-tag-plan: Plan and apply seasonal tags on Etsy listings for one holiday, showing the tags before and after. Use when a seller asks which listings fit Christmas, Valentine's Day, Mother's Day, Father's Day, Easter, gr…
  • seasonal-calendar: Show which holidays and seasons an Etsy seller should prepare for now and next, with the date to start, the holiday date and the clean-up week. Use when a seller asks what season to prepare for, when to list…
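
The skills above describe one cycle: work out the season's dates, plan the tags before and after, switch on a chosen day, and swap back once the holiday is over. Here is a minimal sketch of how that cycle could fit together. It is not Makebox's implementation and makes no calls to Etsy or mcp.makebox.ai. All function names, the eight-week lead time, the clean-up week starting the day after the holiday, the "seasonal tags first" rule and the sample tags are assumptions for illustration; the 13-tag cap is Etsy's per-listing limit.

```python
from datetime import date, timedelta

PREP_WEEKS = 8  # assumption: lead time before the holiday
MAX_TAGS = 13   # Etsy allows up to 13 tags per listing


def nth_weekday(year, month, weekday, n):
    """Hypothetical helper: nth given weekday of a month (Monday=0, Sunday=6)."""
    first = date(year, month, 1)
    offset = (weekday - first.weekday()) % 7
    return first + timedelta(days=offset + 7 * (n - 1))


def season_window(holiday):
    """Hypothetical helper: start date, holiday and clean-up week."""
    cleanup_start = holiday + timedelta(days=1)  # assumption
    return {
        "start": holiday - timedelta(weeks=PREP_WEEKS),
        "holiday": holiday,
        "cleanup_start": cleanup_start,
        "cleanup_end": cleanup_start + timedelta(days=6),
    }


def plan_tags(before, seasonal):
    """Hypothetical helper: put seasonal tags first, fill up with existing tags."""
    added = list(dict.fromkeys(seasonal))[:MAX_TAGS]  # dedupe, keep order
    kept = [t for t in before if t not in added][: MAX_TAGS - len(added)]
    # The original tags are saved so they can be restored later.
    return {"before": list(before), "after": added + kept}


def tags_on(day, window, plan):
    """Hypothetical helper: seasonal tags inside the window, originals outside."""
    active = window["start"] <= day < window["cleanup_start"]
    return plan["after"] if active else plan["before"]


# US Mother's Day is the second Sunday in May; the tags are made-up samples.
window = season_window(nth_weekday(2025, 5, 6, 2))
plan = plan_tags(["ceramic mug", "handmade"], ["gift for mom"])
print(window["start"], window["holiday"])  # 2025-03-16 2025-05-11
print(tags_on(date(2025, 5, 1), window, plan))
```

Saving the "before" tags alongside the "after" tags keeps clean-up simple in this sketch: any tag pushed out by the 13-tag cap comes back when the original list is restored.
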

Other plugins

HubSpot

Auto-connect

CRM context for every answer, insight, and action

Small Business

Pre-built small business workflows to help you run and grow your business. Supports most of the tools you already use. You approve every step that touches money or customers. Install it, then ask Claude to help you get onboarded.

Canva

Auto-connect

Search, create, autofill, and export Canva designs

Atlassian

Auto-connect

Search, read and update Jira, Confluence, Bitbucket, Loom and other Atlassian apps with your existing Atlassian permissions.

Figma

Auto-connect

Generate diagrams and better code from Figma context

Frontend Design

Frontend design skill for UI/UX implementation
