Security Guidance

Security review for Claude-generated code. The plugin combines pattern-based warnings on edits, an LLM-powered diff review on Stop (when Claude finishes responding), and an agentic commit reviewer that catches injection, XSS, SSRF, hardcoded secrets, and 25+ other vulnerability classes.

  • Installs: 241,800

The plugin provides a security reminder hook that automatically warns about potential vulnerabilities when Claude edits files. It intercepts Write, Edit, and MultiEdit operations and scans the new code for dangerous patterns before the changes are applied.
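
Each of the three operations carries its new code in a different place, so a hook has to collect that text before it can scan anything. Here is a minimal sketch of that step, not the plugin's actual source. The function name text_to_scan is hypothetical, and the payload field names (content, new_string, edits) are assumptions.

```python
from typing import Any


def text_to_scan(tool_name: str, tool_input: dict[str, Any]) -> str:
    """Hypothetical helper: return the new text an operation would write."""
    # Assumption: the field names below describe the hook payload.
    if tool_name == "Write":
        # A write supplies the whole file body.
        return tool_input.get("content", "")
    if tool_name == "Edit":
        # An edit supplies only the replacement text.
        return tool_input.get("new_string", "")
    if tool_name == "MultiEdit":
        # A multi-edit supplies several replacements; join them for one scan.
        edits = tool_input.get("edits", [])
        return "\n".join(edit.get("new_string", "") for edit in edits)
    # Any other tool is not intercepted, so there is nothing to scan.
    return ""


print(text_to_scan("Edit", {"old_string": "a", "new_string": "eval(x)"}))  # eval(x)
```

In this sketch only the incoming text is collected, so code that already exists in the file would not trigger a warning.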

The plugin detects eight major vulnerability categories, including command injection in GitHub Actions workflows, unsafe child_process.exec() calls, eval() and new Function() usage, XSS vectors such as dangerouslySetInnerHTML and innerHTML, Python pickle deserialization, and os.system() command injection.
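
One way to picture this kind of detection is a table of named rules matched against the new text. The sketch below uses regular expressions as an illustrative technique. The rule names, the expressions, the grouping, and the scan function are all assumptions rather than the plugin's real rule set.

```python
import re

# Hypothetical rule names and patterns, for illustration only.
RULES = {
    "child_process_exec": re.compile(r"\bchild_process\.exec\s*\("),
    "eval": re.compile(r"\beval\s*\("),
    "new_function": re.compile(r"\bnew\s+Function\s*\("),
    "dangerously_set_inner_html": re.compile(r"\bdangerouslySetInnerHTML\b"),
    # Matches assignment (= or +=) but not comparison (== or ===).
    "inner_html": re.compile(r"\.innerHTML\s*\+?=(?!=)"),
    "pickle": re.compile(r"\bpickle\.loads?\s*\("),
    "os_system": re.compile(r"\bos\.system\s*\("),
}


def scan(path: str, text: str) -> list[str]:
    """Hypothetical helper: return the names of all rules that match."""
    hits = [name for name, pattern in RULES.items() if pattern.search(text)]
    # Assumption: workflow files are flagged by path, whatever they contain.
    if ".github/workflows/" in path and path.endswith((".yml", ".yaml")):
        hits.append("github_actions_workflow")
    return hits


print(scan("app.js", "el.innerHTML = userInput;"))  # ['inner_html']
```

Matching on text is fast but approximate. These patterns would flag a harmless model.eval() call and would miss an exec function imported from child_process by destructuring.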

How it works: The plugin runs automatically as a pre-tool hook, so no commands are needed. When Claude attempts to write code containing a potentially unsafe pattern, you'll see a warning with specific remediation advice before the edit proceeds. Warnings are session-scoped, so you see each one only once per session.

Example warnings you might see:

  • Suggestions to use execFileNoThrow() instead of child_process.exec() to prevent shell injection
  • Alerts about XSS risks when using innerHTML or dangerouslySetInnerHTML
  • Warnings about GitHub Actions injection when editing workflow files
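
The first suggestion rests on a general idea: pass arguments as a list so that no shell ever parses untrusted input. execFileNoThrow() is not a Node.js built-in and its definition is not shown here, so the sketch below is a rough Python analogue built on subprocess.run. The name run_no_throw, its return shape, and the 127 fallback code are assumptions for illustration.

```python
import subprocess
import sys


def run_no_throw(program: str, args: list[str]) -> tuple[int, str, str]:
    """Hypothetical helper: run without a shell, return (code, stdout, stderr)."""
    try:
        # A list of arguments with the default shell=False bypasses the shell.
        result = subprocess.run(
            [program, *args], capture_output=True, text=True, check=False
        )
    except OSError as exc:
        # Assumption: report a failure to launch as exit code 127.
        return 127, "", str(exc)
    return result.returncode, result.stdout, result.stderr


# The semicolon would start a second command if a POSIX shell parsed this string.
untrusted = "report.txt; echo injected"
code, out, err = run_no_throw(
    sys.executable, ["-c", "import sys; print(sys.argv[1])", untrusted]
)
print(out.strip())  # report.txt; echo injected
```

The whole string arrives as a single literal argument, and the echo command never runs. Avoiding the shell does not stop option injection, so input that begins with a dash may still need validation.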

Other plugins

Frontend Design

Frontend design skill for UI/UX implementation

Superpowers

Core skills library for Claude Code: TDD, debugging, collaboration patterns, and proven techniques

Code Review

Automated code review for pull requests using multiple specialized agents with confidence-based scoring

Context7

Upstash Context7 MCP server for up-to-date documentation lookup. Connects to Context7's hosted remote MCP server (https://mcp.context7.com/mcp) to pull version-specific documentation and code examples directly from source repositories into your LLM context. No local Node.js or npx is required. Authenticate with Context7 when prompted.

Code Simplifier

Agent that simplifies and refines code for clarity, consistency, and maintainability while preserving functionality

Playwright

Browser automation and end-to-end testing MCP server by Microsoft. Enables Claude to interact with web pages, take screenshots, fill forms, click elements, and perform automated browser testing workflows.