Seismic

Connect Claude to Seismic MCP for generative search

The Seismic MCP Connector for Claude provides secure authentication and scoped access to Seismic, so Claude can generate accurate, context-aware responses grounded in approved content and tools.

Tools

  • generative_search_for_retrieving_contents
  • generative_search_for_answer_or_summary
  • generate_livesend_link
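
A minimal sketch of how an MCP client could address one of these tools, assuming the standard MCP tools/call request over JSON-RPC 2.0. The tool names come from the list above. The build_tool_call helper is hypothetical, and the arguments are left empty, since this page does not publish the tools' input schemas. Authentication and transport are left out.

```python
import json

# Tool names exactly as listed for the Seismic connector.
SEISMIC_TOOLS = frozenset({
    "generative_search_for_retrieving_contents",
    "generative_search_for_answer_or_summary",
    "generate_livesend_link",
})


def build_tool_call(request_id, name, arguments):
    """Hypothetical helper: serialize an MCP tools/call request as JSON."""
    # Reject names that are not in the published tool list.
    if name not in SEISMIC_TOOLS:
        raise ValueError(f"unknown Seismic tool: {name}")
    return json.dumps({
        "jsonrpc": "2.0",
        "id": request_id,
        "method": "tools/call",
        "params": {"name": name, "arguments": arguments},
    })


# The arguments are left empty; fill them in from the tool's input schema.
message = build_tool_call(
    1,
    "generative_search_for_answer_or_summary",
    {},
)
print(message)
```

A real client would first send tools/list to read each tool's input schema, then fill in the arguments to match it.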

Only use plugins from developers you trust. Anthropic does not control which tools developers make available and cannot verify that they will work as intended or that they won’t change.

Other plugins

Google Drive

Search, read, and upload files instantly

By Google

Microsoft 365

Access SharePoint, OneDrive, Outlook, and Teams directly in Claude

By Anthropic

Slack

Auto-connect

Send messages, create canvases, and fetch Slack data

By Slack

Notion

Auto-connect

Connect your Notion workspace to search, update, and power workflows across tools

By Notion

Atlassian

Auto-connect

Search, read, and update Jira, Confluence, Bitbucket, Loom, and other Atlassian apps with your existing Atlassian permissions

By Atlassian

HubSpot

Auto-connect

CRM context for every answer, insight, and action

By HubSpot
