Semgrep

Semgrep catches security vulnerabilities in real time and guides Claude to write secure code from the start.

The plugin integrates Semgrep's static analysis engine directly into your Claude Code workflow, so vulnerabilities are caught in real time as Claude writes code. After every edit, it automatically scans files for issues like injection flaws, hardcoded secrets, and insecure patterns, then guides Claude toward secure code.
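To make those issue types concrete, here is a minimal sketch of an injection flaw next to its usual fix, plus one common alternative to a hardcoded secret. The table, the function names, and the EXAMPLE_API_KEY variable are hypothetical, and whether a given scan flags these exact lines depends on the rules in use.

```python
import os
import sqlite3


def find_user_unsafe(conn, name):
    # Injection flaw: the input is spliced into the SQL text itself.
    return conn.execute(f"SELECT name FROM users WHERE name = '{name}'").fetchall()


def find_user_safe(conn, name):
    # Parameterized query: the input is bound as a value, never parsed as SQL.
    return conn.execute("SELECT name FROM users WHERE name = ?", (name,)).fetchall()


def load_api_key():
    # Read the secret at runtime instead of hardcoding it in source.
    # EXAMPLE_API_KEY is a hypothetical variable name.
    return os.environ["EXAMPLE_API_KEY"]


# Hypothetical in-memory table with two rows.
conn = sqlite3.connect(":memory:")
conn.execute("CREATE TABLE users (name TEXT)")
conn.executemany("INSERT INTO users VALUES (?)", [("alice",), ("bob",)])

payload = "' OR '1'='1"
print(len(find_user_unsafe(conn, payload)))  # 2: the payload matches every row
print(len(find_user_safe(conn, payload)))    # 0: no user has that literal name
```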

At session start and with each prompt, Semgrep injects secure coding defaults so Claude follows security best practices. After every file write or edit, a post-tool hook automatically runs a Semgrep scan on the changed code, catching vulnerabilities before they settle into your codebase. Together, these steps form a continuous security feedback loop that needs no manual intervention.
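The scan-after-edit step can be sketched roughly as follows. This is not the plugin's own hook. It assumes the hook receives a JSON event on stdin with tool_name and tool_input.file_path fields, that exit code 2 sends stderr back to Claude, and that a local Semgrep CLI is available. All function names and the sample finding are hypothetical.

```python
import json
import subprocess
import sys


def run_semgrep(path):
    # Assumption: a local Semgrep CLI is installed and can fetch rules.
    proc = subprocess.run(
        ["semgrep", "scan", "--config", "auto", "--json", "--quiet", path],
        capture_output=True, text=True, check=True,
    )
    return json.loads(proc.stdout)["results"]


def handle_event(event, scan=run_semgrep):
    """Return (exit_code, message) for one post-tool event."""
    # Assumption: these tool names cover file writes and edits.
    if event.get("tool_name") not in {"Write", "Edit"}:
        return 0, ""
    findings = scan(event["tool_input"]["file_path"])
    if not findings:
        return 0, ""
    # One line per finding: location, rule ID, and explanation.
    lines = [
        f"{f['path']}:{f['start']['line']} {f['check_id']}: {f['extra']['message']}"
        for f in findings
    ]
    return 2, "\n".join(lines)


def main():
    # An installed hook would run sys.exit(main()).
    code, message = handle_event(json.load(sys.stdin))
    if message:
        print(message, file=sys.stderr)
    return code


def fake_scan(path):
    # Hypothetical finding, so the sketch runs without Semgrep installed.
    return [{"path": path, "start": {"line": 7}, "check_id": "example-rule",
             "extra": {"message": "possible SQL injection"}}]


event = {"tool_name": "Edit", "tool_input": {"file_path": "app.py"}}
print(handle_event(event, scan=fake_scan))
# (2, 'app.py:7 example-rule: possible SQL injection')
```

Scanning only the file named in the event keeps each run small, and staying silent on a clean scan means Claude hears from the hook only when there is something to fix.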

The plugin connects to Semgrep's MCP server, giving Claude access to Semgrep's full analysis capabilities, including SAST (static application security testing), SCA (software composition analysis), and secrets detection. All three are powered by Semgrep's extensive rule library, with minimal false positives.
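MCP messages use JSON-RPC 2.0, so a client can discover a server's tools with tools/list and invoke one with tools/call. The sketch below only builds those two requests, leaving out the transport and the initialization handshake. The tool name example_scan and its path argument are hypothetical placeholders, not names from Semgrep's server.

```python
import itertools
import json

_ids = itertools.count(1)  # each request needs its own ID


def mcp_request(method, params=None):
    """Serialize one JSON-RPC 2.0 request."""
    message = {"jsonrpc": "2.0", "id": next(_ids), "method": method}
    if params is not None:
        message["params"] = params
    return json.dumps(message)


# Step 1: ask the server which tools it offers.
list_tools = mcp_request("tools/list")

# Step 2: call one of them. The tool name and arguments here are hypothetical.
call_tool = mcp_request(
    "tools/call",
    {"name": "example_scan", "arguments": {"path": "app.py"}},
)

print(list_tools)  # {"jsonrpc": "2.0", "id": 1, "method": "tools/list"}
print(call_tool)
```

The real tool names and argument schemas come back in the tools/list response, so a client has no need to hardcode them.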

How to use: After installing the plugin, run /semgrep-plugin:setup_semgrep_plugin to configure Semgrep and authenticate your account. Once set up, the plugin works automatically: security scans run in the background on every code change, and Claude receives secure coding guidance with each prompt. No additional commands are needed for day-to-day use.

Other plugins

Frontend Design

Frontend design skill for UI/UX implementation

Superpowers

Core skills library for Claude Code: TDD, debugging, collaboration patterns, and proven techniques

Code Review

Automated code review for pull requests using multiple specialized agents with confidence-based scoring

Context7

Upstash Context7 MCP server for up-to-date documentation lookup. Connects to Context7's hosted remote MCP server (https://mcp.context7.com/mcp) to pull version-specific documentation and code examples directly from source repositories into your LLM context. No local Node.js or npx is required. Authenticate with Context7 when prompted.

Code Simplifier

Agent that simplifies and refines code for clarity, consistency, and maintainability while preserving functionality

Playwright

Browser automation and end-to-end testing MCP server by Microsoft. Enables Claude to interact with web pages, take screenshots, fill forms, click elements, and perform automated browser testing workflows.