Semgrep Guardian
Anthropic verified
Scans agent-generated code for security vulnerabilities.
Other plugins
Frontend Design
Anthropic verified
Frontend design skill for UI/UX implementation.
Superpowers
Anthropic verified
Core skills library for Claude Code: TDD, debugging, collaboration patterns, and proven techniques.
Code Review
Anthropic verified
Automated code review for pull requests using multiple specialized agents with confidence-based scoring.
Context7
Anthropic verified
Upstash Context7 MCP server for up-to-date documentation lookup. Connects to Context7's hosted remote MCP server (https://mcp.context7.com/mcp) to pull version-specific documentation and code examples directly from source repositories into your LLM context. No local Node.js or npx is required. Authenticate with Context7 when prompted.
Code Simplifier
Anthropic verified
Agent that simplifies and refines code for clarity, consistency, and maintainability while preserving functionality.
Playwright
Anthropic verified
Browser automation and end-to-end testing MCP server by Microsoft. Enables Claude to interact with web pages, take screenshots, fill forms, click elements, and perform automated browser testing workflows.
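
Context7 and Playwright are both MCP servers, but a client can reach an MCP server in two ways: over HTTP at a hosted URL, or by launching a local process. The minimal sketch that follows builds a client configuration contrasting the two. Only the Context7 URL comes from the listing. The `mcpServers` layout, the `type`, `url`, `command`, and `args` keys, the server names, the `@playwright/mcp@latest` package, and running Playwright locally through npx are all assumptions, and `build_mcp_config` is a hypothetical helper. The plugins may ship a different configuration.

```python
import json

# From the listing: Context7's hosted remote MCP endpoint.
CONTEXT7_URL = "https://mcp.context7.com/mcp"


def build_mcp_config() -> dict:
    """Hypothetical helper: return one remote and one local MCP server entry."""
    return {
        # Assumption: the client reads servers from an "mcpServers" object.
        "mcpServers": {
            # Remote server: only a URL, so no local Node.js or npx is involved.
            # Assumption: the key names "type" and "url".
            "context7": {"type": "http", "url": CONTEXT7_URL},
            # Local server: the client launches a process.
            # Assumption: the key names, the npx launcher, and the package name.
            "playwright": {"command": "npx", "args": ["@playwright/mcp@latest"]},
        }
    }


# Serialize to JSON so the result can be saved as a config file.
config_text = json.dumps(build_mcp_config(), indent=2)
print(config_text)
```

The sketch stores no credentials for Context7 because the listing says authentication happens when prompted.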