Semrush

SEO, keyword research, competitor analysis, traffic and market analytics, backlink analysis, domain analysis, and PPC

Semrush gives you access to 28.6B keywords, 808M domain profiles, 142 geographic databases, and 43T backlinks: the data behind every SEO, competitor, and market decision worth making. Target the right keywords, audit domains, track competitor performance, close backlink gaps, and fix technical issues. Follow paid search moves and catch market shifts early. It all works in natural language: ask a question and get a structured answer grounded in real data. Built for SEO analysts, content strategists, marketers, and growth teams.

Tools

  • execute_report
  • get_report_schema
  • audience_research
  • backlinks_research
  • competitors_research
  • domain_overview
  • keyword_research
  • organic_research
  • paid_search_research
  • position_tracking
  • projects
  • shopping_research
  • site_audit
  • traffic_overview

Only use plugins from developers you trust. Anthropic does not control which tools developers make available and cannot verify that they will work as intended or that they won’t change.

Shopify

Build, manage, and analyze your Shopify store

By Shopify

HubSpot

CRM context for every answer, insight, and action

By HubSpot

Firecrawl

Search and extract web data

By Firecrawl

Metricool Social Media Management

Schedule posts, and analyze and manage social media with AI

By Metricool

Windsor.ai

Report on Instagram, Meta Ads, Google Ads, Google Analytics, Google Search Console, Google Business Profile, YouTube, TikTok, LinkedIn, and 350+ sources, and manage ads and posts.

By Windsor.ai

Netlify

Create, deploy, manage, and secure websites on Netlify.

By Netlify
