Semrush Skills - Automations.app

Plan Semrush SEO workflows for keyword research, competitor analysis, technical audits, rank tracking, backlinks, content optimization, reporting, and API cost review.

What’s included

  • semrush-api-budget-review: Plan a review of Semrush API quota, entitlements, licensing, and read-only queries without executing any requests.
  • semrush-backlink-audit: Review Semrush Backlink Audit findings and distinguish suspicious signals from evidence that requires expert escalation.
  • semrush-backlink-gap: Plan a Semrush Backlink Gap analysis and manually qualify relevant referring domains, separately from automated outreach.
  • semrush-keyword-gap: Plan Semrush Keyword Gap comparisons and prioritize missing or weak terms against relevant organic competitors.
  • semrush-keyword-research: Plan Semrush Keyword Magic Tool research, filter keywords by intent and relevance, and turn seed topics into prioritized page opportunities.
  • semrush-on-page-opportunities: Prioritize Semrush On Page SEO Checker ideas by intent, user utility, competitor evidence, and first-party performance.
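
The kind of comparison semrush-keyword-gap plans can be illustrated with a minimal sketch. It assumes that "missing" means every competitor ranks for a term and your site does not, that "weak" means your site ranks below every competitor, and that search volume sets the priority. The keyword_gap function and all sample data are hypothetical; they are not the skill's implementation, and nothing here calls the Semrush API.

```python
from typing import Dict, List, Tuple

# Keyword -> organic position (1 is the best position).
Rankings = Dict[str, int]


def keyword_gap(
    mine: Rankings, competitors: List[Rankings], volume: Dict[str, int]
) -> Tuple[List[str], List[str]]:
    """Hypothetical helper: return (missing, weak) terms, highest volume first."""
    if not competitors:
        return [], []

    # Only consider keywords that every competitor ranks for.
    shared = set.intersection(*(set(c) for c in competitors))

    # Assumed definition: competitors rank, our site does not.
    missing = [k for k in shared if k not in mine]

    # Assumed definition: our position is worse (larger) than every competitor's.
    weak = [
        k for k in shared
        if k in mine and all(mine[k] > c[k] for c in competitors)
    ]

    # Assumed priority: volume descending, then alphabetical to break ties.
    def priority(keyword: str) -> Tuple[int, str]:
        return (-volume.get(keyword, 0), keyword)

    return sorted(missing, key=priority), sorted(weak, key=priority)


# Made-up sample data for illustration only.
my_site = {"seo audit": 12, "rank tracker": 3}
rivals = [
    {"seo audit": 4, "rank tracker": 7, "backlink checker": 2, "keyword tool": 5},
    {"seo audit": 9, "rank tracker": 1, "backlink checker": 6, "keyword tool": 8},
]
volumes = {
    "seo audit": 900,
    "rank tracker": 400,
    "backlink checker": 1500,
    "keyword tool": 2000,
}

missing, weak = keyword_gap(my_site, rivals, volumes)
print(missing)  # ['keyword tool', 'backlink checker']
print(weak)     # ['seo audit']
```

In this sample, "rank tracker" is not flagged as weak because the site already outranks one of the two competitors. The result depends heavily on which competitors are passed in, which is why choosing relevant organic competitors matters.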

Shopify

Build, manage, and analyze your Shopify store

Vercel

Auto-connect

Analyze, debug, and manage projects and deployments

HubSpot

Auto-connect

CRM context for every answer, insight, and action

Firecrawl

Search and extract web data

Metricool Social Media Management

Schedule posts, analyze, and manage social media with AI

Context7

Up-to-date docs for LLMs and AI code editors
