Send

Create HTML in Claude. Share it with Send.

Create any HTML in Claude, and Send publishes it as a shareable link. Host direct uploads on your own domain, use custom HTML templates, and create from mobile. Get notified in Gmail when your website is opened.

Craft docs, slides, proposals, presentations, visuals, explainers, and diagrams. Bring PowerPoint (PPT) and PDF artifacts to life without managing hosting on Netlify, Vercel, or S3. Build sales pitch decks, prototypes, and widgets (as an alternative to Lovable, Bolt, or v0); develop websites; write supporting code for web applications. Send is an alternative to Artifacts and Gamma, with zero Claude branding.

Sales & sales engineers: deliver technical presentations that explain products or services to customers; prepare request for proposal (RFP) responses; write technical documentation for products; quote prices, credit terms, and bid specifications.

Founders: develop communications materials, advertisements, presentations, and public relations initiatives; prepare offering documents and marketing materials.

Consultants: document findings and prepare recommendations; create client presentations of plan details; draw charts and graphs to illustrate technical reports.

Agencies: develop graphics and layouts for product illustrations and company logos; write slogans for packaging, brochures, and promotional material; develop advertising campaigns; write press releases.

Educators: develop teaching or training materials (handouts, study materials, quizzes); develop instructional materials (lesson plans); develop curricula.

Real estate: prepare representation contracts, purchase agreements, closing statements, deeds, and leases; advise on market conditions, prices, and mortgages.

Creators: write stories, articles, editorials, and newsletters; edit copy for clients; develop story or content ideas; maintain online help documentation; write blog entries.

Capture leads and export them via webhook to Slack, HubSpot, Clay, Apollo, Salesforce, Attio, or another CRM. Password-protect your pages, get analytics, and use Send with Notion, Dropbox, Figma, and Drive.

Tools

  • CreateDocument
  • EditDocument

Only use plugins from developers you trust. Anthropic does not control which tools developers make available and cannot verify that they will work as intended or that they won’t change.
