Sendcloud

Manage your shipping without leaving the chat.

Sendcloud is Europe's leading shipping platform, trusted by 30,000+ merchants. Connect your account to Claude and manage the whole delivery journey (orders, labels, tracking, returns, service points, and checkout) just by asking. Access follows your existing Sendcloud permissions.

Tools

  • analytics_analytics_get_carrier_transit_times
  • analytics_analytics_get_shipping_option_transit_times
  • auth_OAuth2TokenExchange
  • brands_brands_get_all_brands
  • brands_brands_get_brand_by_id
  • carriers-dp_scp_post_dp_carrier_finalize_order
  • compat_scp_post_compat_shipping_options
  • contracts_scp_delete_contract
  • contracts_scp_get_all_contracts
  • contracts_scp_get_all_contracts_schemas
  • contracts_scp_get_specific_contract
  • contracts_scp_patch_contract
  • contracts_scp_post_create_contract
  • duties-and-taxes_Create_a_duties_and_taxes_calculation
  • dynamic-checkout_checkout_api_get_delivery_options
  • dynamic-checkout_checkout_api_post_delivery_options
  • event-subscriptions_scp_delete_connection
  • event-subscriptions_scp_delete_subscription
  • event-subscriptions_scp_get_connection
  • event-subscriptions_scp_get_list_connections
  • event-subscriptions_scp_get_list_subscriptions
  • event-subscriptions_scp_get_subscription
  • event-subscriptions_scp_patch_connection
  • event-subscriptions_scp_patch_subscription
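The tool names above appear to follow a pattern: a product area, an underscore, then an operation. The following is a minimal sketch, assuming that pattern holds, that groups a sample of the names by area and marks which ones look read-only. Both rules (splitting at the first underscore, and treating the word "get" as a sign of a read) are assumptions inferred from the names alone, not documented Sendcloud behavior. The helpers group_by_area and looks_read_only are hypothetical.

```python
from collections import defaultdict

# A sample of names copied from the tool list.
TOOLS = [
    "auth_OAuth2TokenExchange",
    "brands_brands_get_all_brands",
    "contracts_scp_delete_contract",
    "contracts_scp_get_all_contracts",
    "contracts_scp_patch_contract",
    "event-subscriptions_scp_get_connection",
]


def group_by_area(names):
    """Hypothetical helper: map each product area to its full tool names."""
    groups = defaultdict(list)
    for name in names:
        # Assumption: the area is everything before the first underscore.
        area = name.partition("_")[0]
        groups[area].append(name)
    return dict(groups)


def looks_read_only(name):
    """Hypothetical helper: guess from the name whether a tool only reads data."""
    # Assumption: "get" as a whole word marks a read; anything else needs review.
    return "get" in name.lower().split("_")


# Print each area, then each of its tools with a "read" or "review" label.
for area, names in group_by_area(TOOLS).items():
    print(area)
    for name in names:
        label = "read" if looks_read_only(name) else "review"
        print(f"  [{label}] {name}")
```

The check errs on the cautious side: a name without "get", such as auth_OAuth2TokenExchange, is marked for review even if it changes nothing. A name is only a hint, so confirm what a tool does before relying on the label.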

Only use plugins from developers you trust. Anthropic does not control which tools developers make available and cannot verify that they will work as intended or that they won’t change.

Wispr Flow

Auto-connect

Your meetings, notes, and tasks from Wispr Flow, now available as native context for Claude.

By Wispr Flow

Notion

Auto-connect

Connect your Notion workspace to search, update, and power workflows across tools.

By Notion

Atlassian

Auto-connect

Search, read, and update Jira, Confluence, Bitbucket, Loom, and other Atlassian apps with your existing Atlassian permissions.

By Atlassian

Shopify

Build, manage, and analyze your Shopify store.

By Shopify

HubSpot

Auto-connect

CRM context for every answer, insight, and action.

By HubSpot

Linear

Auto-connect

Manage issues, projects, and team workflows in Linear.

By Linear (Linear Orbit, Inc.)
