Senior Digital Skills Class

Plan, fund, run and measure a hands-on digital-skills class for older adults. Topics cover phone basics, QR menus, parking and transit apps, wallet passes, store app deals, video calls, photos and scam safety. The plugin also includes learner-safety boundaries, honest funding leads, a cost sheet and pre/post outcome measures. By Lex from SigmaStudioz.

What’s included

senior-digital-skills (Skill)

Plan, fund, run and measure a hands-on digital-skills class for older adults: phone basics, QR-code menus, parking and transit apps, wallet passes and tickets, store and restaurant apps, video calls…