Sent

Send and manage SMS, WhatsApp, and RCS messages with Sent. Register US A2P 10DLC brands and campaigns, author WhatsApp templates, launch RCS agents, build webhooks, analyze deliverability, and migrate from other messaging providers.

Other plugins

Frontend Design

Frontend design skill for UI/UX implementation.

Superpowers

Core skills library for Claude Code: test-driven development (TDD), debugging, collaboration patterns, and proven techniques.

Code Review

Automated code review for pull requests, using multiple specialized agents and confidence-based scoring.
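One way confidence-based scoring across several agents could work is sketched here: drop low-confidence findings, then merge duplicates. This is a minimal illustration, not the plugin's implementation. The 0 to 100 scale and the default threshold of 80 match the plugin's. The Finding type, the filter_findings helper, and the sample findings are hypothetical.

```python
from dataclasses import dataclass


# Hypothetical record for one issue reported by one review agent.
@dataclass(frozen=True)
class Finding:
    agent: str
    location: str
    message: str
    confidence: int  # scale: 0 to 100


def filter_findings(findings, threshold=80):
    """Hypothetical helper; 80 is the plugin's default threshold."""
    best = {}
    for finding in findings:
        # Discard findings that score below the threshold.
        if finding.confidence < threshold:
            continue
        # When agents report the same issue, keep the highest-scoring copy.
        key = (finding.location, finding.message)
        if key not in best or finding.confidence > best[key].confidence:
            best[key] = finding
    # Report the most confident findings first.
    return sorted(best.values(), key=lambda f: f.confidence, reverse=True)


# Made-up sample findings, for illustration only.
sample = [
    Finding("bugs", "app.py:10", "possible None dereference", 85),
    Finding("security", "app.py:10", "possible None dereference", 92),
    Finding("style", "app.py:42", "variable name is unclear", 40),
]

reported = filter_findings(sample)
for item in reported:
    print(item.location, item.message, item.confidence)
```

Raising the threshold trades missed issues for fewer false positives in the review.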

Context7

Upstash Context7 MCP server for up-to-date documentation lookup. Connects to Context7's hosted remote MCP server (https://mcp.context7.com/mcp) to pull version-specific documentation and code examples directly from source repositories into your LLM context. No local Node.js or npx is required. Authenticate with Context7 when prompted.
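Because the server is hosted, a client entry only needs to point at a URL rather than launch a local command. A minimal sketch of building such an entry, assuming the client reads a JSON config with an mcpServers map whose remote entries have type and url keys. That layout, the server name context7, and the add_remote_server helper are assumptions; only the URL comes from the listing.

```python
import json

CONTEXT7_URL = "https://mcp.context7.com/mcp"


def add_remote_server(config, name, url):
    """Hypothetical helper: return a copy of config with a remote server added."""
    # Assumed layout: {"mcpServers": {name: {"type": ..., "url": ...}}}
    servers = dict(config.get("mcpServers", {}))
    # A remote entry holds a URL instead of a local command such as npx.
    servers[name] = {"type": "http", "url": url}
    return {**config, "mcpServers": servers}


# "context7" is an assumed name for the entry.
config = add_remote_server({}, "context7", CONTEXT7_URL)
print(json.dumps(config, indent=2))
```

The sketch stores no credentials, since authentication with Context7 happens when prompted.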

Code Simplifier

Agent that simplifies and refines code for clarity, consistency, and maintainability while preserving functionality.

Playwright

MCP server by Microsoft for browser automation and end-to-end testing. Enables Claude to interact with web pages, take screenshots, fill forms, click elements, and run automated browser testing workflows.