Sent

Send and manage customer messages across SMS, WhatsApp, and RCS. Build and manage production messaging agents and workflows.

Connect Claude to Sent to send text messages over SMS, WhatsApp, and RCS for messaging agents, notifications, reminders, alerts, and one-time passcodes (OTPs).

- Messages: Send [template messages](https://docs.sent.dm/start/quickstart/first-template) to one or many recipients. Choose a channel, or let smart routing pick one. Schedule sends up to 30 days ahead. View message content, channel, status, and delivery events: queued, sent, delivered, read, or failed. Sends to opted-out recipients are blocked automatically.

- Templates: Search by name, status, or category. Get templates and their variables by ID or name. Delete unused templates.

- Contacts: Create contacts from phone numbers, up to 10 per call. List, view, and delete contacts. Check message counts and success rates by channel.

- Compliance: Check SMS sender requirements by country and number type: 10DLC, toll-free, short code, local, mobile, or alphanumeric sender ID. Get a setup plan with the required fields.

- Sender Profiles: Create, list, view, update, and delete profiles for your organization. Check channel readiness for each profile. Submit required documents in the Sent dashboard.

- Phone number lookup: Check validity, carrier, line type, country, VoIP status, and porting details. Each lookup incurs a charge.

- Analytics: View the deliverability rate, message volume over time, and total contacts.

- Account: Check account details, balance, onboarding, and KYC status.

- Feedback: Send connector feedback to the Sent team.
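
Two limits in this list affect how a workflow plans its calls: 10 contacts per create call and a 30-day scheduling window. Here is a minimal sketch of client-side checks for both. The helper names `batch_numbers` and `is_schedulable` are hypothetical, and treating exactly 30 days as allowed is an assumption.

```python
from datetime import datetime, timedelta, timezone

MAX_CONTACTS_PER_CALL = 10               # limit on contacts per create call
MAX_SCHEDULE_AHEAD = timedelta(days=30)  # limit on how far ahead a send can be scheduled


def batch_numbers(numbers, size=MAX_CONTACTS_PER_CALL):
    """Hypothetical helper: split numbers into chunks of at most `size`."""
    return [numbers[i:i + size] for i in range(0, len(numbers), size)]


def is_schedulable(send_at, now):
    """Hypothetical helper: True if send_at is in the future and within the window."""
    # Assumption: the 30-day boundary itself is allowed.
    return now < send_at <= now + MAX_SCHEDULE_AHEAD


# 25 placeholder numbers, +14155550100 through +14155550124
numbers = [f"+1415555{n:04d}" for n in range(100, 125)]
print([len(batch) for batch in batch_numbers(numbers)])  # [10, 10, 5]

now = datetime(2025, 1, 1, tzinfo=timezone.utc)
print(is_schedulable(now + timedelta(days=31), now))  # False
```

In this sketch, importing 25 numbers takes three create calls.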

Try asking:

- "Send the `order_shipped` template to +14155550123 on WhatsApp, then check if it was delivered."

- "What do I need to set up a 10DLC sender in the US?"

Claude can access only the Sent organization and Sender Profile you authorize. Messages go to real recipients. Creating a Sender Profile can claim a phone number and incur registration fees. Deleting one can disconnect WhatsApp and release its numbers.
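
Because some actions reach real people, cost money, or delete data, one option is to require approval for any tool not known to be read-only. Here is a minimal allowlist sketch. The tool names come from the Tools list on this page, and the allowlist holds tools that list, view, or check data. The `guarded_call`, `call_tool`, and `confirm` names are hypothetical.

```python
# Tools that list, view, or check data.
READ_ONLY = {
    "account.get", "balance.get", "contacts.get", "contacts.list",
    "messages.get", "messages.activities.list", "onboarding.status",
    "templates.get", "templates.get_by_name", "templates.list",
    "sender_profiles.get", "sender_profiles.list",
}


def guarded_call(name, args, call_tool, confirm):
    """Hypothetical wrapper: run allowlisted tools directly, ask before all others."""
    if name not in READ_ONLY and not confirm(name, args):
        return None  # declined: the tool is never called
    return call_tool(name, args)


calls = []


def record_call(name, args):
    """Hypothetical stub that records each call instead of contacting Sent."""
    calls.append(name)
    return "ok"


def decline_all(name, args):
    return False


guarded_call("balance.get", {}, record_call, decline_all)
guarded_call("numbers.lookup", {}, record_call, decline_all)  # paid, so it needs approval
print(calls)  # ['balance.get']
```

An allowlist fails safe: any tool missing from it, such as one that creates or deletes a Sender Profile, needs approval by default.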

Tools

- `account.get`
- `balance.get`
- `contacts.create_many`
- `contacts.delete`
- `contacts.get`
- `contacts.list`
- `contacts.message_summary`
- `dashboard.contacts`
- `dashboard.deliverability`
- `dashboard.messages_sent`
- `messages.activities.list`
- `messages.get`
- `messages.send`
- `numbers.lookup`
- `onboarding.status`
- `templates.delete`
- `templates.get`
- `templates.get_by_name`
- `templates.list`
- `compliance.requirements`
- `compliance.setup_plan`
- `feedback.send`
- `sender_profiles.list`
- `sender_profiles.get`

Only use plugins from developers you trust. Anthropic does not control which tools developers make available and cannot verify that they will work as intended or that they won’t change.
