Sentry

Sentry plugin for Claude Code that helps with debugging and includes MCP and skill capabilities.

  • Installs: 38,810

The Sentry plugin brings error monitoring and debugging directly into Claude Code. Connect it to your Sentry environment to analyze production errors, investigate stack traces, and identify patterns across issues, all through natural language queries. The plugin gives you real-time access to your error data, including severity indicators, user impact metrics, and direct links to Sentry issues.

Key features include the issue-summarizer agent, which analyzes multiple issues in parallel; automatic pattern detection across error types; and root cause investigation with actionable fix suggestions. The plugin also quantifies user impact and prioritizes issues by severity, so you can address the most serious problems first.
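To make that triage flow concrete, here is a minimal sketch of the general idea, not the plugin's actual implementation. It ranks issues by severity, summarizes them in parallel, and treats a repeated error type as a pattern. The Issue fields, the severity ordering, the tie-break on affected users, the function names, and the sample issues are all hypothetical, and the string formatting in summarize stands in for the much richer analysis an agent would perform.

```python
from collections import defaultdict
from concurrent.futures import ThreadPoolExecutor
from dataclasses import dataclass

# Assumption: hypothetical severity ordering (lower rank = more urgent).
SEVERITY_RANK = {"fatal": 0, "error": 1, "warning": 2}


@dataclass(frozen=True)
class Issue:
    """Hypothetical issue record; not Sentry's real schema."""
    issue_id: str
    error_type: str
    severity: str
    users_affected: int


def prioritize(issues):
    # Most severe first; ties go to the issue affecting more users (assumed rule).
    return sorted(issues, key=lambda i: (SEVERITY_RANK[i.severity], -i.users_affected))


def summarize(issue):
    # Hypothetical stand-in for per-issue agent analysis: formats one line.
    return f"[{issue.severity}] {issue.issue_id}: {issue.error_type} ({issue.users_affected} users)"


def find_patterns(issues):
    # Assumption: a "pattern" is an error type shared by two or more issues.
    groups = defaultdict(list)
    for issue in issues:
        groups[issue.error_type].append(issue.issue_id)
    return {error_type: ids for error_type, ids in groups.items() if len(ids) > 1}


def triage(issues):
    ranked = prioritize(issues)
    # Executor.map runs the calls on worker threads but yields results in input order.
    with ThreadPoolExecutor() as pool:
        summaries = list(pool.map(summarize, ranked))
    return summaries, find_patterns(ranked)


# Made-up sample data, for illustration only.
sample_issues = [
    Issue("DEMO-1", "TypeError", "error", 40),
    Issue("DEMO-2", "KeyError", "fatal", 5),
    Issue("DEMO-3", "TypeError", "error", 120),
    Issue("DEMO-4", "TimeoutError", "warning", 300),
]

summaries, patterns = triage(sample_issues)
for line in summaries:
    print(line)
print(patterns)  # {'TypeError': ['DEMO-3', 'DEMO-1']}
```

Under these assumed rules, severity outranks reach: the fatal issue affecting 5 users sorts ahead of the warning affecting 300, and user count only breaks ties within a severity level.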

How to use:

  • Use /seer followed by a natural language query, such as "What are the top errors in the last 24 hours?" or "Show me unresolved issues assigned to me."
  • Run /getIssues [projectName] to retrieve recent issues from a specific project.
  • The sentry-code-review skill automatically analyzes and fixes bugs detected in GitHub pull requests.

Other plugins

Frontend Design

Frontend design skill for UI/UX implementation

Superpowers

Core skills library for Claude Code: TDD, debugging, collaboration patterns, and proven techniques

Code Review

Automated code review for pull requests using multiple specialized agents with confidence-based scoring

Context7

Upstash Context7 MCP server for up-to-date documentation lookup. Connects to Context7's hosted remote MCP server (https://mcp.context7.com/mcp) to pull version-specific documentation and code examples directly from source repositories into your LLM context. No local Node.js or npx is required. Authenticate with Context7 when prompted.

Code Simplifier

Agent that simplifies and refines code for clarity, consistency, and maintainability while preserving functionality

Playwright

Browser automation and end-to-end testing MCP server by Microsoft. Enables Claude to interact with web pages, take screenshots, fill forms, click elements, and perform automated browser testing workflows.