Sentry CLI

Skills for using the Sentry CLI to interact with Sentry from the command line

  • Developer tier: Verified (verified plugins come from developers whose identity Anthropic has verified)
  • Installs: 1,970

What’s included

sentry-cli (Skill): Guide for using the Sentry CLI to interact with Sentry from the command line. Use when the user asks about viewing issues, events, projects, organizations, making API calls, or authenticating with Sen…
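
To give a rough sense of what authenticating and making API calls involve, here is a minimal sketch that builds, but does not send, token-authenticated requests to Sentry's web API. It uses the Python standard library instead of the CLI itself, so it is not how the skill or the CLI is implemented. The base URL, the endpoint paths, Bearer-token auth, and the SENTRY_AUTH_TOKEN variable are assumptions to check against the Sentry API docs; the helper functions and the "my-org" and "my-project" slugs are hypothetical.

```python
import os
from typing import Optional
from urllib.parse import quote, urlencode
from urllib.request import Request

# Assumption: hosted Sentry; a self-hosted instance would use its own base URL.
BASE_URL = "https://sentry.io/api/0"


def build_request(path: str, token: str, params: Optional[dict] = None) -> Request:
    """Hypothetical helper: build an authenticated GET request without sending it."""
    url = f"{BASE_URL}/{path.strip('/')}/"  # normalize to one trailing slash
    if params:
        url += "?" + urlencode(params)
    # Assumption: the API accepts the auth token as a Bearer credential.
    return Request(url, headers={"Authorization": f"Bearer {token}"})


def issues_request(org: str, project: str, token: str,
                   query: str = "is:unresolved") -> Request:
    """Hypothetical helper: request a project's issues, filtered by a search query."""
    # Assumption: issues live under projects/{org}/{project}/issues/.
    path = f"projects/{quote(org, safe='')}/{quote(project, safe='')}/issues"
    return build_request(path, token, {"query": query})


# Assumption: the token is read from SENTRY_AUTH_TOKEN, with a placeholder fallback.
token = os.environ.get("SENTRY_AUTH_TOKEN", "placeholder-token")

# Print only the URLs so the token never reaches the terminal.
print(build_request("organizations", token).full_url)
print(issues_request("my-org", "my-project", token).full_url)  # hypothetical slugs
```

Passing either request to urllib.request.urlopen would send it. Keeping construction separate from sending lets you inspect URLs and headers without a real token or network access.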

Supabase

Auto-connect

Manage databases, authentication, and storage

Vercel

Auto-connect

Analyze, debug, and manage projects and deployments

Datadog

Auto-connect

Debug and resolve issues using Datadog telemetry

Sentry

Search, query, and debug errors intelligently

Atlassian

Auto-connect

Search, read, and update Jira, Confluence, Bitbucket, Loom, and other Atlassian apps with your existing Atlassian permissions

Superpowers

Core skills library for Claude Code: TDD, debugging, collaboration patterns, and proven techniques
