Sentry

Search, query, and debug errors intelligently

Access Sentry issue and error details, create projects and query project information, trigger a Seer Issue Fix run to generate a root cause analysis, and retrieve solutions. Use this Sentry context to debug applications faster.

Tools

  • whoami
  • find_organizations
  • find_teams
  • find_projects
  • find_issues
  • find_releases
  • find_tags
  • get_issue_details
  • get_event_attachment
  • update_issue
  • find_errors
  • find_transactions
  • create_team
  • create_project
  • update_project
  • create_dsn
  • find_dsns
  • analyze_issue_with_seer
  • search_docs
  • get_doc

Only use plugins from developers you trust. Anthropic does not control which tools developers make available and cannot verify that they will work as intended or that they won’t change.

Other plugins

Supabase

Auto-connect

Manage databases, authentication, and storage

By Supabase

Vercel

Auto-connect

Analyze, debug, and manage projects and deployments

By Vercel

Datadog

Auto-connect

Debug and resolve issues using Datadog telemetry

By Datadog

Atlassian

Auto-connect

Search, read, and update Jira, Confluence, Bitbucket, Loom, and other Atlassian apps with your existing Atlassian permissions

By Atlassian

Linear

Auto-connect

Manage issues, projects, and team workflows in Linear

By Linear (Linear Orbit, Inc.)

Context7

Up-to-date docs for LLMs and AI code editors

By Context7
