SEO by Markifact

Track rankings, traffic and indexing in Claude. Markifact's SEO MCP server pulls Google Search Console and Bing Webmaster reports, inspects indexing status, submits sitemaps and URLs, and researches keywords, backlinks and competitors with Semrush, Ahrefs or DataForSEO. Every change waits for your approval.
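
The approval rule can be pictured as a gate between reads and changes. This is a minimal sketch, assuming read-only actions run immediately and anything else needs a yes from you. The action names, the `dispatch` helper and the example URLs are hypothetical and do not come from Markifact's plugin.

```python
from typing import Callable

# Hypothetical action names, not Markifact's actual tool names.
READ_ONLY = {"get_report", "inspect_indexing", "research_keywords"}


def dispatch(
    action: str,
    target: str,
    run: Callable[[str, str], str],
    approve: Callable[[str, str], bool],
) -> str:
    """Run read-only actions directly; ask before any other action."""
    if action not in READ_ONLY and not approve(action, target):
        return f"skipped {action}: not approved"
    return run(action, target)


def fake_run(action: str, target: str) -> str:
    # Hypothetical stand-in for a call to an SEO data provider.
    return f"ran {action} on {target}"


def deny_all(action: str, target: str) -> bool:
    # Stand-in for a user who rejects every change.
    return False


read_result = dispatch("get_report", "example.com", fake_run, deny_all)
write_result = dispatch(
    "submit_sitemap", "https://example.com/sitemap.xml", fake_run, deny_all
)
print(read_result)   # ran get_report on example.com
print(write_result)  # skipped submit_sitemap: not approved
```

Listing the read-only actions, rather than the write actions, means any unrecognized action requires approval by default.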

Other plugins

Frontend Design

Frontend design skill for UI/UX implementation.

Superpowers

Core skills library for Claude Code: test-driven development (TDD), debugging, collaboration patterns, and proven techniques.

Code Review

Automated code review for pull requests, using multiple specialized agents and confidence-based scoring.
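
One way confidence-based scoring could work is to pool the findings from every agent and report only those above a cutoff. This is a rough sketch, not the plugin's own logic: the 0 to 100 scale and the default threshold of 80 come from the plugin, while the `Finding` fields, the one-finding-per-line rule and the sample findings are the sketch's own.

```python
from dataclasses import dataclass


@dataclass(frozen=True)
class Finding:
    # Hypothetical record produced by one review agent.
    agent: str
    path: str
    line: int
    message: str
    confidence: int  # scale: 0 to 100


def select_findings(findings: list[Finding], threshold: int = 80) -> list[Finding]:
    """Keep the most confident finding per location, if it meets the threshold."""
    best: dict[tuple[str, int], Finding] = {}
    for finding in findings:
        key = (finding.path, finding.line)
        if key not in best or finding.confidence > best[key].confidence:
            best[key] = finding
    kept = [f for f in best.values() if f.confidence >= threshold]
    # Most confident findings first.
    return sorted(kept, key=lambda f: f.confidence, reverse=True)


# Made-up sample input for illustration only.
sample = [
    Finding("bugs", "app.py", 10, "possible None access", 92),
    Finding("style", "app.py", 10, "long line", 60),
    Finding("style", "util.py", 3, "unclear name", 40),
    Finding("security", "db.py", 7, "SQL built from user input", 85),
]
reported = select_findings(sample)
print([f.agent for f in reported])  # ['bugs', 'security']
```

Raising the threshold cuts noise at the cost of missing some real issues.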

Context7

Upstash Context7 MCP server for up-to-date documentation lookup. Connects to Context7's hosted remote MCP server (https://mcp.context7.com/mcp) to pull version-specific documentation and code examples directly from source repositories into your LLM context, with no local Node.js or npx required. Authenticate with Context7 when prompted.
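
Because the server is remote, a client only needs its URL rather than a local launch command. The sketch below builds such an entry as JSON. Only the URL comes from the description; the `mcpServers` layout, the `type` and `url` keys and the server name `context7` are assumptions to check against your client's documentation.

```python
import json

CONTEXT7_URL = "https://mcp.context7.com/mcp"

# Assumed config layout for a remote HTTP MCP server; verify the key names.
config = {
    "mcpServers": {
        "context7": {        # hypothetical server name
            "type": "http",  # remote transport, so no local command to launch
            "url": CONTEXT7_URL,
        }
    }
}

config_json = json.dumps(config, indent=2)
print(config_json)
```

The entry stores no credentials, on the assumption that authentication happens through the Context7 prompt.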

Code Simplifier

Agent that simplifies and refines code for clarity, consistency, and maintainability while preserving functionality.

Playwright

Browser automation and end-to-end testing MCP server by Microsoft. Lets Claude interact with web pages, take screenshots, fill forms, click elements, and run automated browser tests.
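
To show the kind of steps involved, this sketch fills a form, clicks a button and takes a screenshot. It uses Playwright's Python library directly instead of the MCP server, so it illustrates the actions rather than the plugin's tool calls. The HTML, selectors, function names and screenshot path are hypothetical.

```python
# Hypothetical page: clicking the button writes a greeting into #out.
FORM_HTML = """
<input id="name">
<button id="go" onclick="document.querySelector('#out').textContent =
    'Hello, ' + document.querySelector('#name').value">Greet</button>
<p id="out"></p>
"""


def greet_flow(page, name: str) -> str:
    """Load the form, fill it, click, save a screenshot, return the output text."""
    page.set_content(FORM_HTML)
    page.fill("#name", name)
    page.click("#go")
    page.screenshot(path="greeting.png")  # hypothetical output path
    return page.inner_text("#out")


def main() -> None:
    # Imported here so the module loads even without Playwright installed.
    from playwright.sync_api import sync_playwright

    with sync_playwright() as p:
        browser = p.chromium.launch()
        try:
            assert greet_flow(browser.new_page(), "Ada") == "Hello, Ada"
        finally:
            browser.close()
```

Calling `main()` assumes the `playwright` package and its Chromium build are installed (`pip install playwright`, then `playwright install chromium`).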