SEO & GEO & AEO Optimizer - Automations.app

Start with the free website audit at https://automations.app/seo-optimizer/, then use 19 skills covering technical SEO, generative engine optimization (GEO), answer engine optimization (AEO), and AI search readiness. Check robots.txt, sitemaps, indexing, canonical URLs, site speed, and schema markup. Audit backlinks, improve internal linking, plan content, draft article briefs, and write concise, source-backed answers. Optional Poptin guidance helps you capture leads and follow up with opted-in subscribers.
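
To give a feel for what the robots.txt, sitemap, indexing, and canonical checks involve, here is a minimal sketch using only the Python standard library (3.8 or later). It is not the plugin's code: the names `audit_page` and `HeadScanner`, the report fields, and the example.com inputs are all hypothetical.

```python
from html.parser import HTMLParser
from urllib.robotparser import RobotFileParser


class HeadScanner(HTMLParser):
    """Hypothetical helper: records the canonical URL and any noindex directive."""

    def __init__(self):
        super().__init__()
        self.canonical = None
        self.noindex = False

    def handle_starttag(self, tag, attrs):
        # Attributes without a value arrive as None; treat them as empty strings.
        values = {key: (value or "") for key, value in attrs}
        if tag == "link" and "canonical" in values.get("rel", "").lower().split():
            self.canonical = values.get("href")
        elif tag == "meta" and values.get("name", "").lower() == "robots":
            directives = [d.strip() for d in values.get("content", "").lower().split(",")]
            # "none" is shorthand for "noindex, nofollow".
            if "noindex" in directives or "none" in directives:
                self.noindex = True


def audit_page(url, html, robots_txt, agent="*"):
    """Hypothetical audit of one page; both inputs are already-fetched text."""
    robots = RobotFileParser()
    robots.parse(robots_txt.splitlines())
    scanner = HeadScanner()
    scanner.feed(html)
    return {
        "crawlable": robots.can_fetch(agent, url),
        "sitemaps": robots.site_maps() or [],  # site_maps() is None if none are listed
        "noindex": scanner.noindex,
        "canonical": scanner.canonical,
        "self_canonical": scanner.canonical == url,  # exact string match only
    }


# Hypothetical inputs for illustration.
ROBOTS = "User-agent: *\nDisallow: /private/\nSitemap: https://example.com/sitemap.xml\n"
PAGE = '<head><link rel="canonical" href="https://example.com/a"></head>'

report = audit_page("https://example.com/a", PAGE, ROBOTS)
print(report)
```

Crawlability and indexability are reported separately because they fail independently: a crawler blocked by robots.txt never fetches the page, so it never sees a noindex tag there. A fuller audit would also read the X-Robots-Tag response header and normalize URLs before comparing canonicals.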

Other plugins

Frontend Design

Frontend design skill for UI/UX implementation

Superpowers

Core skills library for Claude Code: TDD, debugging, collaboration patterns, and proven techniques

Code Review

Automated code review for pull requests using multiple specialized agents with confidence-based scoring

Context7

Upstash Context7 MCP server for up-to-date documentation lookup. Connects to Context7's hosted remote MCP server (https://mcp.context7.com/mcp) to pull version-specific documentation and code examples directly from source repositories into your LLM context. No local Node.js or npx is required. Authenticate with Context7 when prompted.
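
A hosted server needs no local Node.js or npx because the client is given a URL to connect to rather than a command to launch. The sketch below builds such an entry. Only the URL comes from the listing; the `mcpServers`, `type`, and `url` keys are an assumed config layout, the `context7` entry name and the `add_remote_server` helper are hypothetical, and the plugin may well set this up for you.

```python
import json


def add_remote_server(config, name, url):
    """Hypothetical helper: return a copy of config with a remote server entry added."""
    # Assumption: the client reads servers from an "mcpServers" object.
    servers = dict(config.get("mcpServers", {}))
    # Assumption: a remote entry is a transport type plus a URL, with no command to run.
    servers[name] = {"type": "http", "url": url}
    return {**config, "mcpServers": servers}


# "context7" is a hypothetical entry name; the URL is from the listing.
config = add_remote_server({}, "context7", "https://mcp.context7.com/mcp")
print(json.dumps(config, indent=2))
```

No credentials are stored in the entry, on the assumption that authentication happens at the prompt the listing mentions. Check your client's documentation for the exact keys it expects.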

Code Simplifier

Agent that simplifies and refines code for clarity, consistency, and maintainability while preserving functionality

Playwright

Browser automation and end-to-end testing MCP server by Microsoft. Enables Claude to interact with web pages, take screenshots, fill forms, click elements, and perform automated browser testing workflows.