SEO Optimize Listing for Etsy

Optimize an Etsy listing for search: check its SEO, write a clear title and 13 tags from keyword data, improve the description, and set the right category and attributes. Work on one listing or a whole group at once. You approve every change.
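
To give a feel for the simplest part of an SEO check, here is a minimal sketch that flags unused tag slots, duplicate tags, and over-long text. It is not the plugin's own logic. The 13-tag count comes from the description above; the 140-character title limit, the 20-character tag limit, and the check_listing helper are assumptions for illustration, so confirm the limits against Etsy's current rules.

```python
MAX_TAGS = 13        # tag count from the description above
MAX_TAG_LEN = 20     # assumption: per-tag character limit
MAX_TITLE_LEN = 140  # assumption: title character limit


def check_listing(title: str, tags: list[str]) -> list[str]:
    """Hypothetical helper: report issues without rewriting anything."""
    issues = []
    if len(title) > MAX_TITLE_LEN:
        issues.append(f"title over {MAX_TITLE_LEN} characters")
    if len(tags) > MAX_TAGS:
        issues.append(f"more than {MAX_TAGS} tags")
    elif len(tags) < MAX_TAGS:
        issues.append(f"{MAX_TAGS - len(tags)} of {MAX_TAGS} tag slots unused")

    seen = set()
    for tag in tags:
        key = tag.strip().lower()  # compare tags ignoring case and outer spaces
        if len(tag) > MAX_TAG_LEN:
            issues.append(f"tag over {MAX_TAG_LEN} characters: {tag}")
        if key in seen:
            issues.append(f"duplicate tag: {tag}")
        seen.add(key)
    return issues


# Made-up listing data, for illustration only
issues = check_listing(
    "Handmade Ceramic Mug",
    ["ceramic mug", "Ceramic Mug", "handmade stoneware coffee mug"],
)
print(issues)
```

A check like this only covers limits and repetition. Choosing tags that buyers actually search for still depends on keyword data.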

What’s included

  • Makebox: Connects to mcp.makebox.ai

  • category-and-attributes: Check whether an Etsy listing is in the right category and fill in its attributes such as colour, occasion or size. Use when a seller asks about categories, attributes, item details, or why a listing…
  • check-listing-seo: Check the SEO of one Etsy listing and say what to fix first and why, without rewriting it. Use when a seller asks to check, audit, score or review a listing, asks why it is not found, or pastes a list…
  • improve-description: Rewrite an Etsy listing description so buyers and Etsy search understand it, keeping every size, material, care, licence and delivery detail. Use when a seller asks to improve, rewrite, shorten or str…
  • optimize-many-listings: Improve the titles, tags and descriptions of many Etsy listings in one go, with a preview and approval before Etsy. Use when a seller wants to optimize several listings, a section or the whole shop, o…
  • write-title-and-tags: Write or improve an Etsy listing title and its 13 tags, using MakeBox keyword data when signed in and showing the source of each keyword. Use when a seller asks for a better title, new tags, keywords…
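
The preview-then-approve pattern that optimize-many-listings describes could look roughly like the sketch below. It assumes each listing is a plain dictionary of fields and that approval is a yes/no callback per change. The preview and apply_approved helpers, the listing IDs, and the data are all hypothetical; nothing here calls Etsy or MakeBox.

```python
from typing import Any, Callable

# (listing_id, field, old_value, new_value); hypothetical shape
Change = tuple[str, str, Any, Any]


def preview(listings: dict, proposals: dict) -> list[Change]:
    """Hypothetical helper: list only proposals that differ from the current value."""
    changes = []
    for listing_id, fields in proposals.items():
        for field, new in fields.items():
            old = listings[listing_id].get(field)
            if new != old:
                changes.append((listing_id, field, old, new))
    return changes


def apply_approved(listings: dict, changes: list[Change],
                   approve: Callable[[Change], bool]) -> dict:
    """Hypothetical helper: return updated copies holding approved changes only."""
    updated = {lid: dict(fields) for lid, fields in listings.items()}
    for change in changes:
        if approve(change):
            listing_id, field, _, new = change
            updated[listing_id][field] = new
    return updated


# Made-up data, for illustration only
listings = {
    "a": {"title": "Mug", "description": "A mug."},
    "b": {"title": "Linen Apron", "description": "One size."},
}
proposals = {
    "a": {"title": "Handmade Ceramic Mug", "description": "A ceramic mug."},
    "b": {"title": "Linen Apron"},  # same as current, so not previewed
}

changes = preview(listings, proposals)
# Stand-in for the seller: accept title changes, decline everything else
result = apply_approved(listings, changes, lambda c: c[1] == "title")
```

Keeping the preview separate from the apply step means the seller can review the full list of changes first, and any declined field keeps its original text.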

Other plugins

Shopify

Build, manage, and analyze your Shopify store

HubSpot

Auto-connect

CRM context for every answer, insight, and action

Firecrawl

Search and extract web data

Playwright

Browser automation and end-to-end testing MCP server by Microsoft. Enables Claude to interact with web pages, take screenshots, fill forms, click elements, and perform automated browser testing workflows.

Netlify

Create, deploy, manage, and secure websites on Netlify.

Lovable

Auto-connect

Build, iterate, inspect, and deploy Lovable apps
