Seo Pop

SEO and AI search for one site or many: site audits, keywords, backlinks, competitors, rank tracking, content briefs, mentions in ChatGPT, Gemini and Perplexity, and Business Profile and Maps rank grids.

What’s included

  • Seo Pop: Connects to seopop.io

  • seo-pop: Use when the user asks about a website's SEO or AI search presence: site audits, keywords, backlinks, competitors, Google rankings, content briefs, brand mentions in ChatGPT, Gemini, Perplexity and Go…

Shopify

Build, manage, and analyze your Shopify store

Vercel

Auto-connect

Analyze, debug, and manage projects and deployments

HubSpot

Auto-connect

CRM context for every answer, insight, and action

Firecrawl

Search and extract web data

Metricool Social Media Management

Schedule posts, and analyze and manage social media with AI

Context7

Up-to-date docs for LLMs and AI code editors
