SEO Skills
Anthropic verified
9 SEO & Search Console skills for AI agents: settled-window comparisons, striking-distance wins, CTR bleed audits, branded splits, cannibalization, 301 migrations, and H1 alignment.
- Made by Surendran B
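
The listing names these skills without defining them, so here is a minimal sketch of how two of them are commonly understood, not the plugin's own logic. It assumes "striking distance" means an average position of roughly 11 to 20 with meaningful impressions, and "cannibalization" means several pages on one site ranking for the same query. The `Row` type, function names, thresholds, and sample rows are all hypothetical.

```python
from collections import defaultdict
from dataclasses import dataclass


@dataclass(frozen=True)
class Row:
    """Hypothetical shape of one query/page row from a performance export."""
    query: str
    page: str
    impressions: int
    position: float  # average ranking position, lower is better


def striking_distance(rows, low=11.0, high=20.0, min_impressions=100):
    """Return rows in the assumed position band, highest impressions first."""
    # The band and the impression floor are assumptions; tune them per site.
    hits = [
        r for r in rows
        if low <= r.position <= high and r.impressions >= min_impressions
    ]
    return sorted(hits, key=lambda r: r.impressions, reverse=True)


def cannibalized_queries(rows):
    """Map each query served by more than one page to its sorted page list."""
    pages = defaultdict(set)
    for r in rows:
        pages[r.query].add(r.page)
    return {q: sorted(p) for q, p in pages.items() if len(p) > 1}


# Made-up rows for illustration only.
sample = [
    Row("seo audit", "/audit", 900, 12.4),
    Row("seo audit", "/blog/audit-guide", 300, 18.0),
    Row("h1 tags", "/h1", 50, 14.0),    # below the impression floor
    Row("redirects", "/301", 700, 3.2),  # already ranks above the band
]

print([r.page for r in striking_distance(sample)])
print(cannibalized_queries(sample))
```

Sorting by impressions puts the pages with the most existing search demand first. A query with several pages is only a candidate for cannibalization, since the overlap may be intentional.
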
Other plugins
Frontend Design
Anthropic verified
Frontend design skill for UI/UX implementation.
Superpowers
Anthropic verified
Core skills library for Claude Code: TDD, debugging, collaboration patterns, and proven techniques.
Code Review
Anthropic verified
Automated code review for pull requests using multiple specialized agents with confidence-based scoring.
Context7
Anthropic verified
Upstash Context7 MCP server for up-to-date documentation lookup. Connects to Context7's hosted remote MCP server (https://mcp.context7.com/mcp), so no local Node.js or npx is required, and pulls version-specific documentation and code examples directly from source repositories into your LLM context. Authenticate with Context7 when prompted.
Code Simplifier
Anthropic verified
Agent that simplifies and refines code for clarity, consistency, and maintainability while preserving functionality.
Playwright
Anthropic verified
Browser automation and end-to-end testing MCP server by Microsoft. Lets Claude interact with web pages, take screenshots, fill forms, click elements, and run automated browser testing workflows.
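
The Context7 entry notes that its server is remote, so a client needs only a URL rather than a local process. Here is a minimal sketch of what such a client entry might look like. Only the URL comes from the listing; the `mcpServers`, `type`, and `url` keys and the `context7` entry name are assumptions about the client's config format, not the plugin's confirmed configuration.

```python
import json

# Assumed config layout: check your MCP client's documentation for exact keys.
config = {
    "mcpServers": {
        "context7": {  # hypothetical entry name
            "type": "http",  # assumed label for a remote server
            "url": "https://mcp.context7.com/mcp",  # URL from the listing
        }
    }
}

# Serialize the entry as JSON and print it.
config_json = json.dumps(config, indent=2)
print(config_json)
```

The entry launches no local command, which matches the note that Node.js and npx are not required. It also stores no credentials, since the listing says to authenticate when prompted.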