SEO Toolkit & AI Visibility - Automations.app

120 skills for SEO (search engine optimization), AEO (answer engine optimization) and GEO (generative engine optimization), covering search measurement, technical SEO, content and AI visibility. The skills are instruction-only, with no built-in network client or telemetry. Your AI host may still process inputs remotely, and optional authorized tools may send queries, URLs or report parameters to selected providers.

What’s included

  • agency-data-scope-register: Plan client search analysis with verified owner permissions and separate datasets. Inputs: Client-approved sources, exact properties, user roles, purpose of use and retention rules.
  • ai-answer-fact-drift-review: Identify materially outdated statements in observed AI-generated answers about a business. Inputs: Actual dated example answers, current primary facts and proof of change.
  • ai-citation-evidence-scoring: Evaluate whether the citations in observed AI answers actually support the claims made. Inputs: Dated answer screenshots or transcripts and the referenced public sources.
  • ai-content-evidence-worthiness: Evaluate whether a page adds unique, verifiable information that helps both AI and human search. Inputs: Page draft, primary sources, original data and audience task.
  • ai-crawler-policy-matrix: Review access preferences for search, training and user-triggered crawlers independently of one another. Inputs: Owner's published-content policy, robots.txt, provider crawler docs and verified public access.
  • ai-entity-fact-reconciliation: Reconcile verified business facts across the owned pages that AI systems use. Inputs: Approved business identity, URLs, policies, product facts and page snapshots.
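
To illustrate the kind of review ai-crawler-policy-matrix describes, here is a minimal sketch that compares an owner's intended access for each purpose with what robots.txt permits. It is not part of the plugin, which is instruction-only. The crawler names, the robots.txt rules, the policy values, the URL and the `policy_matrix` helper are all hypothetical; real user-agent tokens would come from each provider's crawler docs.

```python
from urllib.robotparser import RobotFileParser

# Hypothetical robots.txt: blocks one training crawler entirely
# and keeps every other crawler out of /private/.
ROBOTS_TXT = """\
User-agent: ExampleTrainingBot
Disallow: /

User-agent: *
Disallow: /private/
"""

# Hypothetical owner policy: purpose -> (user-agent token, intended access).
OWNER_POLICY = {
    "search": ("ExampleSearchBot", True),
    "training": ("ExampleTrainingBot", False),
    "user-triggered": ("ExampleUserFetcher", False),
}


def policy_matrix(robots_txt, policy, url):
    """Hypothetical helper: return one row per purpose for the given URL."""
    parser = RobotFileParser()
    parser.parse(robots_txt.splitlines())  # parses local text, no network call
    rows = {}
    for purpose, (agent, intended) in policy.items():
        allowed = parser.can_fetch(agent, url)
        rows[purpose] = {
            "agent": agent,
            "intended": intended,
            "allowed": allowed,
            "mismatch": intended != allowed,
        }
    return rows


if __name__ == "__main__":
    matrix = policy_matrix(ROBOTS_TXT, OWNER_POLICY, "https://example.com/blog/post")
    for purpose, row in matrix.items():
        print(purpose, row)
```

With these assumed inputs, only the user-triggered row is flagged: the owner intends to block that crawler, but it falls under the `*` group, which allows the URL. Since robots.txt states a preference rather than enforcing it, a review like this would still need the provider docs and a check of actual public access.
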