Sequence

Billing, invoicing, and revenue data tools for Sequence

The Sequence connector lets Claude work with your billing and revenue data, so you can answer revenue and billing questions in plain language instead of navigating dashboards and exports.

Key features:

• Look up customers — Find customers and their aliases and pull account details for context.

• Track invoices — Review invoices to find outstanding and overdue revenue.

• Inspect billing setup — Explore billing schedules, products, and price lists to see how customers are billed.

• Review credit notes — Check credit notes and adjustments alongside their related invoices.

• Report on revenue — Pull invoiced revenue to support reporting and analysis.
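
To make the invoice and credit note features concrete, here is a minimal sketch of how outstanding and overdue amounts could be derived from that kind of data. The Invoice and CreditNote shapes, their field names, the helper function, and the sample figures are all hypothetical and are not Sequence's schema. The sketch assumes a single currency, that a credit note reduces the balance of the invoice it relates to, and that an invoice is overdue once its due date has passed with a balance remaining.

```python
from collections import defaultdict
from dataclasses import dataclass
from datetime import date
from decimal import Decimal


@dataclass(frozen=True)
class Invoice:
    # Hypothetical shape, not Sequence's actual schema.
    invoice_id: str
    total: Decimal
    paid: Decimal
    due: date


@dataclass(frozen=True)
class CreditNote:
    # Hypothetical shape: each credit note points at one invoice.
    invoice_id: str
    amount: Decimal


def outstanding_and_overdue(invoices, credit_notes, today):
    """Hypothetical helper returning (outstanding, overdue) totals."""
    # Sum the credited amount for each invoice.
    credited = defaultdict(Decimal)
    for note in credit_notes:
        credited[note.invoice_id] += note.amount

    outstanding = Decimal(0)
    overdue = Decimal(0)
    for inv in invoices:
        # Assumption: credits reduce the balance, which is floored at zero.
        balance = max(inv.total - inv.paid - credited[inv.invoice_id], Decimal(0))
        outstanding += balance
        # Assumption: overdue means the due date is strictly before today.
        if inv.due < today:
            overdue += balance
    return outstanding, overdue


# Made-up sample data, for illustration only.
invoices = [
    Invoice("A", Decimal("1000.00"), Decimal("400.00"), date(2025, 1, 31)),
    Invoice("B", Decimal("250.00"), Decimal("0.00"), date(2025, 3, 1)),
    Invoice("C", Decimal("300.00"), Decimal("300.00"), date(2025, 1, 15)),
]
credit_notes = [CreditNote("A", Decimal("100.00"))]

outstanding, overdue = outstanding_and_overdue(invoices, credit_notes, date(2025, 2, 15))
print(outstanding, overdue)  # 750.00 500.00
```

Under these assumptions the overdue total is always part of the outstanding total: invoice B is unpaid but not yet due, so it counts only as outstanding. Decimal is used instead of float to avoid binary rounding errors in currency amounts.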

Note: more tools are coming soon.

Tools

  • getBillingSchedule
  • getCreditNote
  • getCustomer
  • getInvoice
  • getInvoicedRevenue
  • getOutstandingInvoices
  • getProduct
  • getRevenueJournal
  • getRevenueWaterfall
  • listCreditNotes
  • listCustomerAliases
  • listCustomers
  • listInvoices
  • listPrices
  • listProducts
  • listRevenueJournals
  • whoami
  • listBillingSchedules

Only use plugins from developers you trust. Anthropic does not control which tools developers make available and cannot verify that they will work as intended or that they won’t change.

Other plugins

[Retiring] Intuit QuickBooks

Retiring January 2027. Send QuickBooks invoices, estimates, and payment links; get reports, bills, customers, leads, payroll, benchmarks, and loans. Move to Intuit QuickBooks to keep working in Claude.

Small Business

Pre-built small business workflows to help you run and grow your business. Supports a majority of the tools you already use. You approve every step that touches money or customers. Install and then ask Claude to help you get onboarded.

Stripe

Payment processing and financial infrastructure tools

Shopify

Build, manage, and analyze your Shopify store

HubSpot

CRM context for every answer, insight, and action

monday.com

monday.com project management & CRM for projects, tasks, portfolios, boards, workflows, milestones, dependencies, forms, dashboards, cross-project portfolio status, and critical paths.
