Sequenzy
Anthropic verified
Run Sequenzy email marketing from Claude: subscribers, segments, campaigns, sequences, templates, transactional email and delivery stats.
- Made by Sequenzy
Other plugins
Frontend Design
Anthropic verified
Frontend design skill for UI/UX implementation
Superpowers
Anthropic verified
Core skills library for Claude Code: TDD, debugging, collaboration patterns, and proven techniques
Code Review
Anthropic verified
Automated code review for pull requests using multiple specialized agents with confidence-based scoring
Context7
Anthropic verified
Upstash Context7 MCP server for up-to-date documentation lookup. Connects to Context7's hosted remote MCP server (https://mcp.context7.com/mcp) to pull version-specific documentation and code examples directly from source repositories into your LLM context. No local Node.js or npx is required. Authenticate with Context7 when prompted.
Code Simplifier
Anthropic verified
Agent that simplifies and refines code for clarity, consistency, and maintainability while preserving functionality
Playwright
Anthropic verified
Browser automation and end-to-end testing MCP server by Microsoft. Enables Claude to interact with web pages, take screenshots, fill forms, click elements, and perform automated browser testing workflows.
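
To illustrate why a hosted server such as Context7's needs no local Node.js or npx, here is a minimal sketch of a client configuration that holds only a URL rather than a command to launch. The URL comes from the Context7 listing. The key names ("mcpServers", "type", "url"), the "http" transport value, the server label "context7", and the helper function are assumptions for illustration; they may differ from what the plugin itself configures.

```python
import json


def remote_mcp_config(name: str, url: str) -> dict:
    """Hypothetical helper: describe one remote MCP server by its URL."""
    # Assumption: the client expects an "mcpServers" map whose entries
    # carry a transport "type" and a "url". Check your client's docs.
    # There is no launch command because nothing runs locally.
    return {"mcpServers": {name: {"type": "http", "url": url}}}


# "context7" is an assumed label; the URL is the one given in the listing.
config = remote_mcp_config("context7", "https://mcp.context7.com/mcp")
print(json.dumps(config, indent=2))
```

The sketch stores no credentials, since the listing says to authenticate with Context7 when prompted.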