Serena

Semantic code analysis MCP server that provides code understanding, refactoring suggestions, and codebase navigation through Language Server Protocol (LSP) integration.

  • Installs: 89,147

Serena gives Claude IDE-like capabilities as a coding agent. This MCP server provides semantic code retrieval and editing tools that work at the symbol level (classes, functions, methods), so Claude can navigate large codebases without reading entire files. Serena supports over 30 programming languages, including Python, JavaScript, TypeScript, Java, Rust, Go, and C++, and relies on Language Server Protocol integration to resolve symbols precisely.
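To show what a Language Server Protocol query looks like on the wire, here is a minimal sketch that frames a standard textDocument/references request. The method name, parameter shape, and Content-Length framing follow the LSP specification. The helper lsp_frame, the file URI, and the cursor position are hypothetical, and this is not Serena's own client code.

```python
import json


def lsp_frame(request_id: int, method: str, params: dict) -> bytes:
    """Hypothetical helper: encode one JSON-RPC request with LSP framing."""
    payload = {"jsonrpc": "2.0", "id": request_id, "method": method, "params": params}
    body = json.dumps(payload).encode("utf-8")
    # Content-Length counts bytes of the body; a blank line ends the header.
    header = f"Content-Length: {len(body)}\r\n\r\n".encode("ascii")
    return header + body


message = lsp_frame(
    1,
    "textDocument/references",
    {
        # Assumption: illustrative file URI and position, not from a real project.
        "textDocument": {"uri": "file:///project/user_service.py"},
        "position": {"line": 0, "character": 6},  # LSP positions are zero-based
        "context": {"includeDeclaration": False},
    },
)
print(message.decode("utf-8"))
```

A language server answers such a request with locations (a URI plus a range) rather than file contents, which is what lets a client read only the relevant lines.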

Key features include symbol-level code extraction with tools like find_symbol and find_referencing_symbols, precise editing operations such as insert_after_symbol, and token-efficient codebase interaction. The toolkit uses the relational structure of code (which symbols define or reference which others) to help Claude work effectively on complex projects.
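The idea behind these three tools can be sketched on a single file. This toy version swaps in Python's built-in ast module for a language server and matches symbols by bare name only. The helpers (locate, symbol_body, referencing_symbols, insert_after) and the sample source are hypothetical and do not mirror Serena's actual signatures.

```python
import ast

# Hypothetical sample module.
SOURCE = """\
class UserService:
    def authenticate(self, name):
        return bool(name)


def login(name):
    return UserService().authenticate(name)
"""

DEFS = (ast.FunctionDef, ast.AsyncFunctionDef, ast.ClassDef)


def locate(source: str, name: str):
    """Hypothetical helper: first class or function definition called `name`."""
    for node in ast.walk(ast.parse(source)):
        if isinstance(node, DEFS) and node.name == name:
            return node
    raise KeyError(name)


def symbol_body(source: str, name: str) -> str:
    """Return only the definition's lines (decorators excluded), not the whole file."""
    node = locate(source, name)
    return "\n".join(source.splitlines()[node.lineno - 1:node.end_lineno])


def referencing_symbols(source: str, name: str) -> list:
    """List other top-level definitions that use `name` as a bare identifier."""
    return [
        d.name
        for d in ast.parse(source).body
        if isinstance(d, DEFS)
        and d.name != name
        and any(isinstance(n, ast.Name) and n.id == name for n in ast.walk(d))
    ]


def insert_after(source: str, name: str, text: str) -> str:
    """Insert `text` directly after the last line of the definition."""
    lines = source.splitlines()
    end = locate(source, name).end_lineno
    return "\n".join(lines[:end] + text.splitlines() + lines[end:]) + "\n"


print(symbol_body(SOURCE, "authenticate"))
print(referencing_symbols(SOURCE, "UserService"))  # ['login']
updated = insert_after(SOURCE, "authenticate", "\n    def logout(self):\n        return True")
```

Name matching cannot tell apart two symbols that share a name, and it misses attribute access and import aliases. Resolving those cases across files is the job a language server does.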

How to use: Once installed, Claude gains semantic code tools automatically. Ask Claude to find symbol definitions, locate references across your codebase, or make targeted edits. Example prompts:

  • "Find all references to the UserService class"
  • "Show me where the authenticate function is defined"
  • "Insert a logging statement after the validateInput method"

Other plugins

Frontend Design

Frontend design skill for UI/UX implementation

Superpowers

Core skills library for Claude Code: TDD, debugging, collaboration patterns, and proven techniques

Code Review

Automated code review for pull requests using multiple specialized agents with confidence-based scoring

Context7

Upstash Context7 MCP server for up-to-date documentation lookup. Connects to Context7's hosted remote MCP server (https://mcp.context7.com/mcp) to pull version-specific documentation and code examples directly from source repositories into your LLM context. No local Node.js or npx is required. Authenticate with Context7 when prompted.

Code Simplifier

Agent that simplifies and refines code for clarity, consistency, and maintainability while preserving functionality

Playwright

Browser automation and end-to-end testing MCP server by Microsoft. Enables Claude to interact with web pages, take screenshots, fill forms, click elements, and perform automated browser testing workflows.