Server4Agent

Publish the apps your AI builds. Web pages, sites, APIs, bots and scheduled jobs go live at their own URL on a server that keeps them running.

What’s included

  • Server4agent: Connects to mcp.server4agent.com

  • server4agent: Build and host web pages, sites, apps, APIs, bots and scheduled jobs at a live URL on a persistent server that keeps them running after the conversation ends. Use when the user asks to put something o…

Netlify

Create, deploy, manage, and secure websites on Netlify.

Lovable

Auto-connect

Build, iterate, inspect, and deploy Lovable apps

Supabase

Auto-connect

Manage databases, authentication, and storage

Shopify

Build, manage, and analyze your Shopify store

Vercel

Auto-connect

Analyze, debug, and manage projects and deployments

HubSpot

Auto-connect

CRM context for every answer, insight, and action
