ServiceNow

Trigger, automate, and orchestrate enterprise workflows

Connect to ServiceNow directly in Claude via ServiceNow Action Fabric. Run governed, cross-departmental workflows and actions across IT, HR, Customer Service, Security, Risk, and more, while respecting your existing ServiceNow permissions and security controls.

Use out-of-the-box, domain-specific MCP Servers built by ServiceNow app teams, or build your own custom ServiceNow MCP Servers with the platform capabilities your teams already use.

If your ServiceNow admin provisioned this connector for your organization, the tools available to you reflect that admin's configuration.

Atlassian

Auto-connect

Search, read, and update Jira, Confluence, Bitbucket, Loom, and other Atlassian apps with your existing Atlassian permissions.

By Atlassian

HubSpot

Auto-connect

CRM context for every answer, insight, and action

By HubSpot

Linear

Auto-connect

Manage issues, projects & team workflows in Linear

By Linear (Linear Orbit, Inc.)

Asana

Auto-connect

Connect to Asana to coordinate tasks, projects, and goals

By Asana

ClickUp

Auto-connect

Project management & collaboration for teams & agents

By ClickUp

monday.com

Auto-connect

monday.com project management & CRM for projects, tasks, portfolios, boards, workflows, milestones, dependencies, forms, dashboards, cross-project portfolio status, and critical paths.

By monday.com
