ServiceNow SDK

Create, edit, and deploy ServiceNow applications with the Fluent SDK through Claude. Helps developers build, extend, and manage ServiceNow applications, workflows, and agents using the ServiceNow SDK.

What’s included

now-sdk (Skill)

Use whenever the user mentions fluent, ServiceNow, or the now-sdk, OR when the user prompts for edits within a fluent application (identified by a now.config.json at the project root). Also use when t…
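
The two trigger conditions spelled out in the skill description can be read as a simple predicate. This is a minimal sketch, not how Claude actually selects skills: the names is_fluent_app, should_use_now_sdk, and asks_for_edits are hypothetical, case-insensitive whole-word keyword matching is an assumption, and the truncated "Also use when" condition is not modeled.

```python
import re
from pathlib import Path

# Assumption: a "mention" is a case-insensitive, whole-word keyword match.
KEYWORDS = re.compile(r"\b(fluent|servicenow|now-sdk)\b", re.IGNORECASE)


def is_fluent_app(project_root: str) -> bool:
    """Hypothetical helper: True if now.config.json is at the project root."""
    return (Path(project_root) / "now.config.json").is_file()


def should_use_now_sdk(prompt: str, project_root: str, asks_for_edits: bool) -> bool:
    """Hypothetical predicate for the two fully stated trigger conditions.

    asks_for_edits is a hypothetical flag supplied by the caller.
    """
    # Condition 1: the prompt mentions fluent, ServiceNow, or the now-sdk.
    if KEYWORDS.search(prompt):
        return True
    # Condition 2: the prompt asks for edits inside a Fluent application.
    return asks_for_edits and is_fluent_app(project_root)
```

The file check looks only at the root, so a now.config.json in a subdirectory does not count. The keyword check is deliberately crude: it would also fire on ordinary English such as "fluent in French".
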

Other plugins

Supabase

Auto-connect

Manage databases, authentication, and storage

Vercel

Auto-connect

Analyze, debug, and manage projects and deployments

Cloudflare

Build websites and applications, and manage your Cloudflare account

Netlify

Create, deploy, manage, and secure websites on Netlify

Superpowers

Core skills library for Claude Code: TDD, debugging, collaboration patterns, and proven techniques

Playwright

Browser automation and end-to-end testing MCP server by Microsoft. Enables Claude to interact with web pages, take screenshots, fill forms, click elements, and perform automated browser testing workflows.
