Session Notes

A private notepad for each Claude Code session (/notes), saved as a plain file on your computer and never sent to Claude
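
To illustrate the idea of one plain local file per session, here is a minimal sketch. It is not the plugin's actual code. The function names (notePath, appendNote, readNotes), the session ID format, the .txt extension, and the storage directory are all hypothetical assumptions.

```typescript
import { appendFileSync, existsSync, mkdirSync, mkdtempSync, readFileSync } from "node:fs";
import { tmpdir } from "node:os";
import { join } from "node:path";

// Hypothetical helper: map a session ID to its own file inside notesDir.
// Assumption: IDs use only letters, digits, "_" and "-". Anything else is
// rejected so an ID such as "../x" cannot point outside notesDir.
function notePath(notesDir: string, sessionId: string): string {
  if (!/^[A-Za-z0-9_-]+$/.test(sessionId)) {
    throw new Error(`Invalid session ID: ${sessionId}`);
  }
  return join(notesDir, `${sessionId}.txt`); // assumed file extension
}

// Hypothetical helper: append one line to the session's note file,
// creating the directory and the file if they do not exist yet.
function appendNote(notesDir: string, sessionId: string, text: string): void {
  const file = notePath(notesDir, sessionId);
  mkdirSync(notesDir, { recursive: true });
  appendFileSync(file, text + "\n", "utf8");
}

// Hypothetical helper: return the session's notes, or "" if there are none.
function readNotes(notesDir: string, sessionId: string): string {
  const file = notePath(notesDir, sessionId);
  return existsSync(file) ? readFileSync(file, "utf8") : "";
}

// Demo in a throwaway directory (the real storage location is not stated).
const demoDir = mkdtempSync(join(tmpdir(), "session-notes-"));
appendNote(demoDir, "session-a", "check the failing test");
appendNote(demoDir, "session-a", "ask about the release date");
console.log(readNotes(demoDir, "session-a"));
```

The sketch touches only the local file system and makes no network calls, which is one way to keep notes on your computer. Because each session has its own file, notes from one session do not show up in another.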

What’s included

register.tsx (Hook)

Other plugins

Notion

Auto-connect

Connect your Notion workspace to search, update, and power workflows across tools

Zoom for Claude

Auto-connect

Search, recap, and act on your Zoom meetings

Google Drive

Search, read, and upload files instantly

Microsoft 365

Access SharePoint, OneDrive, Outlook, and Teams directly in Claude

Slack

Auto-connect

Send messages, create canvases, and fetch Slack data

Atlassian

Auto-connect

Search, read, and update Jira, Confluence, Bitbucket, Loom, and other Atlassian apps with your existing Atlassian permissions
