Session Report

Generate an explorable HTML report of Claude Code session usage — tokens, cache efficiency, subagents, skills, and the most expensive prompts — from local ~/.claude/projects transcripts.

  • Installs: 11,694
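
To give a feel for the token and cache-efficiency part of such a report, here is a minimal sketch, not the plugin's actual implementation. It assumes the transcripts are .jsonl files with one JSON record per line, that token counts sit under message.usage with the four field names listed in the code, and that "cache efficiency" means the share of input tokens read from cache. The function names are hypothetical.

```python
import html
import json
from collections import Counter
from pathlib import Path

# Assumption: these counters appear under record["message"]["usage"].
USAGE_FIELDS = (
    "input_tokens",
    "output_tokens",
    "cache_creation_input_tokens",
    "cache_read_input_tokens",
)


def sum_usage(lines):
    """Hypothetical helper: add up token counters over JSONL lines."""
    totals = Counter({field: 0 for field in USAGE_FIELDS})
    for line in lines:
        try:
            record = json.loads(line)
        except json.JSONDecodeError:
            continue  # skip blank or truncated lines
        message = record.get("message") if isinstance(record, dict) else None
        usage = message.get("usage") if isinstance(message, dict) else None
        if not isinstance(usage, dict):
            continue  # this record carries no token counts
        for field in USAGE_FIELDS:
            totals[field] += usage.get(field) or 0
    return totals


def cache_hit_ratio(totals):
    """Assumed metric: cache reads divided by all input-side tokens."""
    read = totals["cache_read_input_tokens"]
    all_input = read + totals["input_tokens"] + totals["cache_creation_input_tokens"]
    return read / all_input if all_input else 0.0


def render_report(root):
    """Hypothetical helper: one HTML table row per transcript, largest first."""
    root = Path(root).expanduser()
    sessions = []
    # Assumption: each *.jsonl file under root is one transcript.
    for path in root.rglob("*.jsonl"):
        with path.open(encoding="utf-8") as handle:
            sessions.append((str(path.relative_to(root)), sum_usage(handle)))
    sessions.sort(key=lambda item: sum(item[1].values()), reverse=True)
    rows = "".join(
        f"<tr><td>{html.escape(name)}</td>"
        f"<td>{sum(totals.values())}</td>"
        f"<td>{cache_hit_ratio(totals):.0%}</td></tr>"
        for name, totals in sessions
    )
    header = "<tr><th>Transcript</th><th>Tokens</th><th>Cache hits</th></tr>"
    return f"<table>{header}{rows}</table>"
```

Calling render_report("~/.claude/projects") returns an HTML table that can be saved to a file and opened in a browser. The sketch counts every usage block it finds, so if a transcript repeats the same block on several lines, those lines would need deduplicating first.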

Other plugins

Frontend Design

Frontend design skill for UI/UX implementation

Superpowers

Core skills library for Claude Code: TDD, debugging, collaboration patterns, and proven techniques

Code Review

Automated code review for pull requests using multiple specialized agents with confidence-based scoring

Context7

Upstash Context7 MCP server for up-to-date documentation lookup. Connects to Context7's hosted remote MCP server (https://mcp.context7.com/mcp) to pull version-specific documentation and code examples directly from source repositories into your LLM context. No local Node.js or npx is required. Authenticate with Context7 when prompted.

Code Simplifier

Agent that simplifies and refines code for clarity, consistency, and maintainability while preserving functionality

Playwright

Browser automation and end-to-end testing MCP server by Microsoft. Enables Claude to interact with web pages, take screenshots, fill forms, click elements, and perform automated browser testing workflows.