Shadcn UI

A Model Context Protocol (MCP) server for shadcn/ui components, providing AI assistants with access to component source code, demos, blocks, and metadata.

  • Developer tier: Verified (verified plugins come from developers whose identity Anthropic has verified)
  • Made by Janardhan Pollle
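
To show how an assistant might retrieve component source code from an MCP server like this one, here is a minimal sketch of the messages involved. MCP uses JSON-RPC 2.0, and `tools/list` and `tools/call` are standard MCP methods. The tool name and its argument name are placeholders, since this listing does not name the server's tools, and the helper functions and sample response are for illustration only. The sketch uses the newline-delimited framing of MCP's stdio transport and shows only these two requests.

```python
import json


def make_request(request_id, method, params=None):
    """Example helper: serialize a JSON-RPC 2.0 request as one line.

    On the stdio transport, messages are newline-delimited.
    """
    message = {"jsonrpc": "2.0", "id": request_id, "method": method}
    if params is not None:
        message["params"] = params
    return json.dumps(message) + "\n"


def extract_text(response_line):
    """Example helper: join the text items of a tools/call result."""
    result = json.loads(response_line)["result"]
    text = "".join(
        item["text"] for item in result["content"] if item["type"] == "text"
    )
    # A tool that fails during execution sets isError on its result.
    if result.get("isError"):
        raise RuntimeError(text)
    return text


# Step 1: ask the server which tools it exposes.
list_request = make_request(1, "tools/list")

# Step 2: call a tool. The tool and argument names here are placeholders.
call_request = make_request(
    2,
    "tools/call",
    {"name": "<tool name>", "arguments": {"<argument name>": "button"}},
)

# Placeholder reply for illustration only, not real server output.
sample_response = json.dumps({
    "jsonrpc": "2.0",
    "id": 2,
    "result": {"content": [{"type": "text", "text": "<component source>"}]},
})

print(list_request, end="")
print(call_request, end="")
print(extract_text(sample_response))
```

A client would normally take the real tool names and argument schemas from the `tools/list` response rather than hard-coding them.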

Other plugins

Google Drive

Search, read, and upload files instantly

By Google

Gmail

Draft replies, summarize threads, and search your inbox

By Google

Google Calendar

Manage your schedule and coordinate meetings effortlessly

By Google

Microsoft 365

Access SharePoint, OneDrive, Outlook, and Teams directly in Claude

By Anthropic

Canva

Auto-connect

Search, create, autofill, and export Canva designs

By Canva

Slack

Auto-connect

Send messages, create canvases, and fetch Slack data

By Slack
