Shapes

Analyse your live people data, right in Claude

Shapes MCP connects Claude directly to your live HR data. Ask about headcount, attrition risk, compensation gaps, time off and more, and get instant answers without switching tools. Your existing Shapes permissions carry through to every conversation, so everyone sees only what they're already allowed to see. Connect in minutes, no engineering required.

Tools

  • get_employees
  • get_employee
  • get_current_user
  • get_employee_field_types
  • get_employee_field_values
  • get_entities
  • get_profile_picture
  • employee_insights
  • get_reporting_chain
  • search_in_hierarchy
  • get_performance_review_cycles
  • get_performance_review_participants
  • get_performance_review_reviewers
  • performance_review_cycle_insights
  • performance_review_participation_insights
  • get_time_away_bookings
  • get_time_away_reasons
  • time_away_insights
  • get_time_away_reason_policies
  • get_time_away_policy_assignments
  • get_time_away_balance
  • get_time_away_days_grants
  • get_time_away_holidays
  • get_attendances

Only use plugins from developers you trust. Anthropic does not control which tools developers make available and cannot verify that they will work as intended or that they won’t change.

Other plugins

Gusto

Query and analyze your Gusto data

By Gusto

Ashby

Search, analyze, and act on your recruiting data

By Ashby

Lattice

Lattice, wherever you work.

By Lattice

BambooHR

Look up employees, check time off, run reports, and manage goals and hiring

By BambooHR LLC

Deel

Manage your global workforce, right in Claude.

By Deel

Metaview

The AI platform for recruiting.

By Metaview
