ShipBob

Your orders, inventory, and shipments from any prompt

Manage your fulfillment operations and get answers about them in seconds, without opening a dashboard. The ShipBob connector gives Claude live access to orders, inventory, products, and shipments across every channel and fulfillment center on your account. Ask a question and get back the data you'd otherwise have to build a report for.

With the connector, you can:

  • Manage orders and inventory without switching tools.
  • Spot SKUs that are about to stock out.
  • Investigate orders in exception status.
  • Pull transit breakdowns of last week's shipments.

The connector is built and maintained by ShipBob and is included for every ShipBob merchant. It uses OAuth, so your data stays secure and scoped to your account.

Tools

  • channels-get-channel
  • inventory-get-inventory
  • inventory-get-inventory-by-inventoryid
  • inventory-get-inventory-level
  • inventory-get-inventory-level-by-inventoryid
  • inventory-get-locations
  • inventory-get-locations-by-inventoryid
  • inventory-get-lots
  • inventory-get-lots-by-inventoryid
  • orders-get-shipping-method
  • orders-get-store-order-json-by-orderid
  • orders-get-logs-by-orderid-shipmentid
  • orders-get-logs-by-shipmentid
  • orders-get-timeline-by-orderid-shipmentid
  • orders-get-timeline-by-shipmentid
  • products-get-product
  • products-get-product-by-productid
  • products-get-variants-by-productid
  • products-get-taxonomy
  • products-get-packaging-requirement
  • products-get-parent-by-id
  • products-get-taxonomy-by-id
  • ask-analytics
  • billing-get-invoices

Only use plugins from developers you trust. Anthropic does not control which tools developers make available and cannot verify that they will work as intended or that they won’t change.

Other plugins

Shopify

Build, manage, and analyze your Shopify store

By Shopify

Shippo

Multi-carrier shipping, from a single package to high volume: compare live rates across USPS, UPS, FedEx, DHL, and 40+ carriers, then buy labels, validate addresses, and track packages.

By Shippo

AfterShip Post-Purchase

Track shipments and returns with AfterShip context

By AfterShip

Zillow

Search homes, rentals, neighborhoods, and affordability

By Zillow Inc.

Squarespace

Find a domain name for your next idea and manage your Squarespace store's orders, products, and customers, all from Claude.

By Squarespace

SlickTrip

Search flights, hotels, and seats, then get alerted the moment a price drops.

By SlickTrip
