ShipHero MCP

Manage your ShipHero operations from Claude.

Connect Claude to your ShipHero account to check warehouse activity and act on it.

Look up inventory by SKU, review unfulfilled orders, investigate holds, track shipments, and check purchase orders and returns.

With optional write access, you can create and update orders, manage holds and tags, adjust inventory, move stock, build kits, create purchase orders, process returns, record shipments, and add 3PL charges.

ShipHero MCP connects to the ShipHero Public API. Sign in with your ShipHero credentials and choose read-only or read-write access during authorization.

Requires a ShipHero account with API access enabled.

Tools

  • shiphero_mcp_instructions
  • shiphero_mutation_execute
  • shiphero_query_execute
  • shiphero_schema_describe
  • shiphero_schema_search
  • shiphero_schema_validate

Only use plugins from developers you trust. Anthropic does not control which tools developers make available and cannot verify that they will work as intended or that they won’t change.

Other plugins

Wispr Flow

Auto-connect

Your meetings, notes, and tasks from Wispr Flow, now available as native context for Claude.

By Wispr Flow

Notion

Auto-connect

Connect your Notion workspace to search and update content and power workflows across tools.

By Notion

Atlassian

Auto-connect

Search, read, and update Jira, Confluence, Bitbucket, Loom, and other Atlassian apps with your existing Atlassian permissions.

By Atlassian

HubSpot

Auto-connect

CRM context for every answer, insight, and action.

By HubSpot

Linear

Auto-connect

Manage issues, projects, and team workflows in Linear.

By Linear (Linear Orbit, Inc.)

Granola

Auto-connect

The AI notepad for meetings, now in Claude. Ask about your notes, transcripts, and meeting context.

By Granola
