Shippo

Ship packages with Shippo. Supports multi-carrier rate shopping, label generation, package tracking, address validation, customs declarations, and batch processing from CSV files.

  • Installs: 6

Shippo connects you to 40+ carriers, including USPS, UPS, FedEx, and DHL, so you can handle a shipment end to end inside Claude. Compare live rates and pick the cheapest or best-fitting option, buy and print domestic and international labels (with customs declarations), validate and standardize addresses, and track packages across carriers. Just ask in plain language: rate-shop a parcel, buy the right label, check a delivery status, or confirm an address before you ship. Whether you run a store or need to send a single package, Shippo turns a pile of carrier accounts into one simple conversation.
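
To give a feel for what rate shopping involves, here is a minimal sketch of choosing among carrier quotes, assuming "best" means the cheapest quote that meets an optional delivery deadline. The Rate type, its fields, the pick_rate helper, and the sample quotes are all hypothetical; they are not Shippo's API, the plugin's actual logic, or real prices.

```python
from dataclasses import dataclass
from decimal import Decimal
from typing import Iterable, Optional


@dataclass(frozen=True)
class Rate:
    """Hypothetical quote record (assumed shape, not Shippo's schema)."""
    carrier: str
    service: str
    amount: Decimal  # Decimal avoids binary float rounding on money
    days: int        # estimated transit time in days


def pick_rate(rates: Iterable[Rate], max_days: Optional[int] = None) -> Optional[Rate]:
    """Hypothetical helper: cheapest rate within the deadline, or None if none fits."""
    # Assumption: "best" means cheapest among quotes that arrive in time.
    eligible = [r for r in rates if max_days is None or r.days <= max_days]
    # Sort key: lowest price first, faster delivery breaks ties.
    return min(eligible, key=lambda r: (r.amount, r.days), default=None)


# Made-up quotes, for illustration only.
quotes = [
    Rate("Carrier A", "Ground", Decimal("7.50"), 5),
    Rate("Carrier B", "Priority", Decimal("9.25"), 3),
    Rate("Carrier C", "Express", Decimal("24.00"), 1),
]

print(pick_rate(quotes).carrier)              # Carrier A
print(pick_rate(quotes, max_days=3).carrier)  # Carrier B
```

With no deadline the cheapest quote wins; a three-day deadline rules out the ground service, so the next cheapest quote is chosen instead.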

Other plugins

Frontend Design

Frontend design skill for UI/UX implementation

Superpowers

Core skills library for Claude Code: TDD, debugging, collaboration patterns, and proven techniques

Code Review

Automated code review for pull requests using multiple specialized agents with confidence-based scoring

Context7

Upstash Context7 MCP server for up-to-date documentation lookup. Connects to Context7's hosted remote MCP server (https://mcp.context7.com/mcp) to pull version-specific documentation and code examples directly from source repositories into your LLM context. No local Node.js or npx is required. Authenticate with Context7 when prompted.

Code Simplifier

Agent that simplifies and refines code for clarity, consistency, and maintainability while preserving functionality

Playwright

Microsoft's MCP server for browser automation and end-to-end testing. Enables Claude to interact with web pages, take screenshots, fill forms, click elements, and run automated browser testing workflows.