Shippo

Multi-carrier shipping, from a single package to high volume: compare live rates across USPS, UPS, FedEx, DHL, and 40+ other carriers, then buy labels, validate addresses, and track packages.

Shippo is multi-carrier shipping software that lets e-commerce businesses, marketplaces, and platforms connect to shipping carriers around the world (USPS, UPS, FedEx, DHL, and 40+ more) from one API.

This connector brings those capabilities to Claude: compare real-time rates, create shipments, buy or refund labels, validate and standardize addresses, track packages, handle customs for international orders, schedule pickups, generate manifests, and run batch shipments, all against your Shippo account.

Read and write operations are exposed as separate tools, so state-changing actions (such as buying or refunding a label) can require approval. Sign in to Shippo once via OAuth.
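
Here is a minimal sketch of how a client could use the read/write split to gate approvals. Only the four tool names come from this page. The gated_call, fake_call, and deny_all helpers, the result format, and the assumption that the list, describe, and read tools never change state are all hypothetical; this is not how Claude or Shippo necessarily implements approval.

```python
from typing import Callable

# Assumption: these three tools do not change state in the Shippo account.
READ_ONLY_TOOLS = {
    "shippo_list_tools",
    "shippo_describe_tool",
    "shippo_read_execute_tool",
}


def gated_call(
    tool: str,
    args: dict,
    call_tool: Callable[[str, dict], dict],
    approve: Callable[[str, dict], bool],
) -> dict:
    """Hypothetical helper: run read-only tools directly, ask before anything else."""
    if tool not in READ_ONLY_TOOLS and not approve(tool, args):
        return {"status": "denied"}
    return call_tool(tool, args)


calls = []  # Records which tools were actually invoked.


def fake_call(tool: str, args: dict) -> dict:
    """Hypothetical stand-in for a real connector call."""
    calls.append(tool)
    return {"status": "ok"}


def deny_all(tool: str, args: dict) -> bool:
    """Hypothetical approval prompt where the user always declines."""
    return False


read_result = gated_call("shippo_read_execute_tool", {}, fake_call, deny_all)
write_result = gated_call("shippo_write_execute_tool", {}, fake_call, deny_all)
print(read_result, write_result)  # {'status': 'ok'} {'status': 'denied'}
```

Listing the read-only tools, rather than the write tools, means any tool the client does not recognize needs approval by default.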

Tools

  • shippo_list_tools
  • shippo_describe_tool
  • shippo_read_execute_tool
  • shippo_write_execute_tool

Only use plugins from developers you trust. Anthropic does not control which tools developers make available and cannot verify that they will work as intended or that they won’t change.

Other plugins

Shopify

Build, manage, and analyze your Shopify store

By Shopify

ShipBob

Your orders, inventory, and shipments from any prompt

By ShipBob

AfterShip Post-Purchase

Track shipments and returns with AfterShip context

By AfterShip

Zillow

Search homes, rentals, neighborhoods, and affordability

By Zillow Inc.

Squarespace

Find a domain name for your next idea, and run your Squarespace store's orders, products and customers, all from Claude.

By Squarespace

SlickTrip

Search flights, hotels and seats, then get alerted the moment a price drops.

By SlickTrip
