ShipStatic
Anthropic verified
Upload your HTML and get a link to share.
- Made by ShipStatic
Other plugins
Frontend Design
Anthropic verified
Frontend design skill for UI/UX implementation
Superpowers
Anthropic verified
Core skills library for Claude Code: TDD, debugging, collaboration patterns, and proven techniques
Code Review
Anthropic verified
Automated code review for pull requests using multiple specialized agents with confidence-based scoring
Context7
Anthropic verified
Upstash Context7 MCP server for up-to-date documentation lookup. Connects to Context7's hosted remote MCP server (https://mcp.context7.com/mcp) to pull version-specific documentation and code examples directly from source repositories into your LLM context. No local Node.js or npx is required. Authenticate with Context7 when prompted.
Code Simplifier
Anthropic verified
Agent that simplifies and refines code for clarity, consistency, and maintainability while preserving functionality
Playwright
Anthropic verified
Browser automation and end-to-end testing MCP server by Microsoft. Enables Claude to interact with web pages, take screenshots, fill forms, click elements, and perform automated browser testing workflows.
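
The Context7 entry above needs no local Node.js or npx because the client only has to point at a hosted URL. The following is a minimal sketch of what such a remote server entry might look like, not the plugin's actual configuration. Only the URL comes from the listing; the key names ("mcpServers", "type", "url"), the "http" value, the server name "context7", and the helper remote_server_config are assumptions for illustration.

```python
import json

# URL taken from the Context7 listing.
CONTEXT7_URL = "https://mcp.context7.com/mcp"


def remote_server_config(name: str, url: str) -> dict:
    """Hypothetical helper: build a config entry for a remote MCP server."""
    # Assumption: these key names and the "http" value match the client's
    # config schema. The entry holds a URL and no local command to launch.
    return {"mcpServers": {name: {"type": "http", "url": url}}}


# Assumption: "context7" is an arbitrary label chosen for this entry.
config = remote_server_config("context7", CONTEXT7_URL)
print(json.dumps(config, indent=2))
```

The sketch stores no credentials, since the listing says to authenticate with Context7 when prompted.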