Shipt

Groceries and more, delivered same-day from your favorite local stores.

Through Claude, Shipt helps users find available grocery retailers, browse products, build and edit a private cart, and continue to checkout in the Shipt shopping experience.

Tools

  • Browse
  • Shop

Only use plugins from developers you trust. Anthropic does not control which tools developers make available and cannot verify that they will work as intended or that they won’t change.

Other plugins

Zillow

Search homes, rentals, neighborhoods, and affordability.

By Zillow Inc.

Squarespace

Find a domain name for your next idea, and manage your Squarespace store's orders, products, and customers, all from Claude.

By Squarespace

SlickTrip

Search flights, hotels and seats, then get alerted the moment a price drops.

By SlickTrip

Kajabi

Build and grow your Kajabi business with Claude.

By Kajabi

Bling MCP

Access and manage your Bling account directly in Claude.

By Bling

Adspirer Search Ads

PPC and paid search agent for Google Ads and Microsoft Advertising (Bing Ads) that researches competitor ads and plans, launches, and autonomously runs your search advertising campaigns.

By Adspirer
