Shop

All your favorite brands

Find exactly what you're shopping for with Shop for Claude. Just enter your search (Gift ideas? Snowproof boots?) and get product recommendations from sellers ranging from local stores to the world's biggest brands. When you're ready to buy, check out instantly with Shop.app. Best of all, each purchase directly supports the brands you love.

Tools

  • create_checkout
  • get_checkout
  • update_checkout
  • complete_checkout
  • create_cart
  • get_cart
  • update_cart
  • search_catalog
  • lookup_catalog
  • get_product
  • search_orders
  • get_account
  • create_spend_request
  • get_spend_request
  • update_spend_request
  • cancel_spend_request
  • complete_spend_request
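
The tool names above appear to follow an action_resource pattern. The minimal sketch below groups them on that assumption, so it is easier to see which actions each resource seems to offer. Only the tool names come from the listing; the naming interpretation and the group_by_resource helper are hypothetical, and nothing here calls the plugin or describes its parameters.

```python
from collections import defaultdict

# Tool names copied from the listing.
TOOLS = [
    "create_checkout", "get_checkout", "update_checkout", "complete_checkout",
    "create_cart", "get_cart", "update_cart",
    "search_catalog", "lookup_catalog",
    "get_product", "search_orders", "get_account",
    "create_spend_request", "get_spend_request", "update_spend_request",
    "cancel_spend_request", "complete_spend_request",
]


def group_by_resource(names):
    """Hypothetical helper: map each resource to its actions, in listing order."""
    groups = defaultdict(list)
    for name in names:
        # Assumption: text before the first underscore is the action and the
        # rest is the resource, so "spend_request" stays in one piece.
        action, _, resource = name.partition("_")
        groups[resource].append(action)
    return dict(groups)


for resource, actions in group_by_resource(TOOLS).items():
    print(f"{resource}: {', '.join(actions)}")
```

Read this way, checkouts and spend requests are the only resources with a complete action, and spend requests are the only ones with a cancel action.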

Only use plugins from developers you trust. Anthropic does not control which tools developers make available and cannot verify that they will work as intended or that they won’t change.

Zillow

Search homes, rentals, and neighborhoods, and check affordability.

By Zillow Inc.

Squarespace

Find a domain name for your next idea, and run your Squarespace store's orders, products and customers, all from Claude.

By Squarespace

SlickTrip

Search flights, hotels and seats, then get alerted the moment a price drops.

By SlickTrip

Kajabi

Build and grow your Kajabi business with Claude.

By Kajabi

Bling MCP

Access and manage Bling directly in Claude.

By Bling

Adspirer Search Ads

PPC and paid search agent for Google Ads and Microsoft Advertising (Bing Ads). It researches competitor ads, then plans, launches, and autonomously runs your search advertising campaigns.

By Adspirer
