Shopify

Build, manage, and analyze your Shopify store

Shopify for Claude makes starting, running, and growing an online store as easy as having a conversation. Turn a small business idea into an ecommerce website with Shopify’s AI store builder: describe what you sell, create your store, add products, and start selling online.

Already have a Shopify store? Connect it to manage inventory across locations, create discount codes, review orders and customer details, and pull analytics on your store’s performance.

Shopify supports selling online, in person, B2B, on marketplaces, and internationally. Whether you run a print-on-demand business, sell digital products, operate an online boutique, dropship, or serve wholesale buyers, Shopify gives you the foundation to build, sell, and grow.

Tools

  • search_products
  • get-shop-info
  • get-product
  • create-product
  • update-product
  • list-orders
  • get-order
  • list-customers
  • get-inventory-levels
  • set-inventory
  • create-discount
  • add-to-collection
  • run-analytics-query
  • bulk-update-product-status
  • search_collections
  • get-collection
  • create-collection
  • update-collection
  • upload-image
  • switch-shop
  • graphql_schema
  • graphql_query
  • graphql_mutation
  • validate_graphql_codeblocks
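
The list names graphql_query but does not show its inputs. The following is a minimal sketch of the kind of read-only product search such a tool might run. It assumes a standard GraphQL request body (a query plus variables) and a products connection shaped like the one in Shopify’s Admin GraphQL API. The helpers build_request and product_titles, the search string, and the sample response are hypothetical, and the tool’s actual parameters may differ.

```python
import json

# Assumption: the schema exposes a "products" connection with "first" and
# "query" arguments and "id"/"title" fields on each node.
PRODUCT_SEARCH = """
query ProductSearch($first: Int!, $search: String) {
  products(first: $first, query: $search) {
    edges { node { id title } }
  }
}
"""


def build_request(search, first=5):
    """Hypothetical helper: serialize the query and its variables as JSON."""
    return json.dumps({
        "query": PRODUCT_SEARCH,
        "variables": {"first": first, "search": search},
    })


def product_titles(response_text):
    """Hypothetical helper: extract product titles from a GraphQL response."""
    payload = json.loads(response_text)
    # GraphQL reports failures in a top-level "errors" entry.
    if payload.get("errors"):
        raise RuntimeError(payload["errors"])
    edges = payload["data"]["products"]["edges"]
    return [edge["node"]["title"] for edge in edges]


# Made-up response used only to exercise the parser; no request is sent.
sample_response = json.dumps({
    "data": {"products": {"edges": [
        {"node": {"id": "example-1", "title": "Example Mug"}},
    ]}}
})

request_body = build_request("mug")
titles = product_titles(sample_response)
print(titles)  # prints ['Example Mug']
```

Passing the search term as a variable keeps the query text fixed.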

Only use plugins from developers you trust. Anthropic does not control which tools developers make available and cannot verify that they will work as intended or that they won’t change.

Other plugins

HubSpot

Auto-connect

CRM context for every answer, insight, and action

By HubSpot

Firecrawl

Search and extract web data

By Firecrawl

monday.com

Auto-connect

monday.com project management & CRM for projects, tasks, portfolios, boards, workflows, milestones, dependencies, forms, dashboards, cross-project portfolio status, and critical paths.

By monday.com

Netlify

Create, deploy, manage, and secure websites on Netlify.

By Netlify

Lovable

Auto-connect

Build, iterate, inspect, and deploy Lovable apps

By Lovable

[Retiring] Intuit QuickBooks

Retiring January 2027. Send QuickBooks invoices, estimates, and payment links; get reports, bills, customers, leads, payroll, benchmarks, and loans. Move to Intuit QuickBooks to keep working in Claude.

By Intuit QuickBooks