Shopify AI Toolkit

  • Installs: 5,358

Shopify's AI Toolkit provides 18 development skills for building on the Shopify platform, covering documentation search, API schema access, GraphQL and Liquid code validation, Hydrogen storefronts, Polaris UI extensions, store management via CLI, and onboarding guidance for both developers and merchants.

Other plugins

Frontend Design

Frontend design skill for UI/UX implementation

Superpowers

Core skills library for Claude Code: TDD, debugging, collaboration patterns, and proven techniques

Code Review

Automated code review for pull requests, using multiple specialized agents and confidence-based scoring
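
Code Review scores each finding on a 0 to 100 confidence scale and posts only high-confidence issues (default threshold: 80) as comments. Here is a minimal sketch of one way confidence scores could filter findings from several agents. The Finding type, the filter_findings helper, and the duplicate-merging rule are hypothetical and are not the plugin's implementation.

```python
from dataclasses import dataclass

# The plugin uses a 0-100 confidence scale with a default threshold of 80.
MIN_CONFIDENCE = 80


@dataclass(frozen=True)
class Finding:
    """Hypothetical record of one issue reported by one review agent."""

    agent: str
    location: str
    message: str
    confidence: int


def filter_findings(findings, threshold=MIN_CONFIDENCE):
    """Hypothetical helper: merge duplicates, drop low scores, rank the rest."""
    best = {}
    for finding in findings:
        # Assumption: same location and message means the same issue.
        key = (finding.location, finding.message)
        if key not in best or finding.confidence > best[key].confidence:
            best[key] = finding  # keep the highest-confidence report

    kept = [f for f in best.values() if f.confidence >= threshold]
    return sorted(kept, key=lambda f: f.confidence, reverse=True)
```

Raising the threshold reduces noisy comments, at the cost of dropping real issues that no agent scored highly.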

Context7

Upstash Context7 MCP server for up-to-date documentation lookup. Connects to Context7's hosted remote MCP server (https://mcp.context7.com/mcp) to pull version-specific documentation and code examples directly from source repositories into your LLM context. No local Node.js or npx is required. Authenticate with Context7 when prompted.
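
To illustrate why no local runtime is needed, here is a minimal sketch of a client config entry for a remote MCP server: it holds a URL rather than a command to launch. Only the URL comes from the listing. The mcpServers, type, and url keys are assumed from a common MCP client config layout and may differ in your client; the server name "context7" and the remote_server_config helper are hypothetical.

```python
import json


def remote_server_config(name, url):
    """Hypothetical helper: build a config entry for a remote MCP server."""
    # Assumption: the client reads "mcpServers" entries with "type" and "url".
    # There is no local command to run, so nothing is spawned on this machine.
    return {"mcpServers": {name: {"type": "http", "url": url}}}


# "context7" is an assumed label; the URL is the hosted endpoint from the listing.
config = remote_server_config("context7", "https://mcp.context7.com/mcp")
print(json.dumps(config, indent=2))
```

The sketch leaves credentials out because authentication happens when Context7 prompts for it.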

Code Simplifier

Agent that simplifies and refines code for clarity, consistency, and maintainability while preserving functionality

Playwright

Browser automation and end-to-end testing MCP server by Microsoft. Enables Claude to interact with web pages, take screenshots, fill forms, click elements, and run automated browser tests.