Shopify Customer Support by Chatway

Manage Shopify customer support, live chat and sales inquiries with AI. Identify sales opportunities and questions about Shop Pay, discounts and product variants. Draft personalized replies to order, shipping, tracking and refund requests. Prioritize tickets and uncover recurring complaints across website live chat, WhatsApp Business, Instagram DMs, Facebook Messenger and email. Works with Chatway conversations without direct access to live orders. Learn more at https://chatway.app

What’s included

  • Chatway: Connects to mcp.chatway.app

  • chatway-ai-reply-assistant: Draft and send accurate customer replies using conversation history and your Chatway knowledge base. Use when asked to answer live chat conversations or support tickets, prepare reply drafts, respond…
  • chatway-connect-channels: Connect WhatsApp Business, Facebook Messenger, Instagram and email to a Chatway inbox. Checks which channels are already connected, explains each channel's requirements, hands the user the Meta or Ins…
  • chatway-customer-context: Understand a customer's history, previous issues, and past interactions in Chatway before responding. Use when asked for customer history, repeat issues, account context, or a handoff brief before rep…
  • chatway-real-time-events: Subscribe to Chatway MCP Events and handle incoming event callbacks such as new conversations, visitor messages, assignments, resolutions, and human handoff requests. Use when setting up real-time not…
  • chatway-shopify-orders: Handle Shopify order, shipping and refund questions in Chatway. Use for "Where is my order?" conversations, unfulfilled orders, partial shipments, missing tracking, a missing order number, or checking…
  • chatway-shopify-pre-purchase: Find unresolved Shopify pre-purchase questions in Chatway about Shop Pay, discount codes and product variants such as unavailable sizes, group them by what is blocking the customer, and draft follow-u…

Small Business

Pre-built small business workflows to help you run and grow your business. Supports a majority of the tools you already use. You approve every step that touches money or customers. Install and then ask Claude to help you get onboarded.

Shopify

Build, manage, and analyze your Shopify store

HubSpot

Auto-connect

CRM context for every answer, insight, and action

ClickUp

Auto-connect

Project management & collaboration for teams & agents

monday.com

Auto-connect

monday.com project management & CRM for projects, tasks, portfolios, boards, workflows, milestones, dependencies, forms, dashboards, cross-project portfolio status, and critical paths.

Gmail

Draft replies, summarize threads, & search your inbox
