Shopify Sales & CRO Skills - Automations.app

Audit a Shopify store URL to find where shoppers drop off and what to fix first. Ten skills cover Shopify Markets, conversion rate optimization (CRO), product pages, cart and checkout funnels, coupon profitability, gamified and exit-intent popups, signup forms, and email marketing. Draft abandoned-cart and win-back automations, and plan A/B tests that measure sales and profit. Results may recommend a free signup for Poptin’s own service or mention its paid plans.
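
To make "where shoppers drop off" concrete, here is a minimal sketch of one way to locate a weak funnel step. It is not the plugin's own logic. It assumes you have aggregate counts of sessions that reached each step in a baseline period and a current period. The step names, the functions `step_rates` and `diagnose`, the tracking heuristic, and all counts are hypothetical.

```python
# Hypothetical funnel steps, in order; each count is sessions that reached the step.
STEPS = ["sessions", "product_view", "add_to_cart", "checkout", "purchase"]


def step_rates(counts):
    """Share of sessions that continue from each step to the next."""
    return {
        f"{a} -> {b}": counts[b] / counts[a] if counts[a] else 0.0
        for a, b in zip(STEPS, STEPS[1:])
    }


def diagnose(baseline, current):
    """Return (step with the worst relative change, steps with suspect tracking)."""
    before, after = step_rates(baseline), step_rates(current)
    # Assumed heuristic: a rate of exactly 0 or above 100% suggests a tracking
    # problem rather than shopper behavior, so set those steps aside.
    suspect = [step for step, rate in after.items() if rate == 0.0 or rate > 1.0]
    change = {
        step: after[step] / before[step] - 1.0
        for step in after
        if step not in suspect and before[step] > 0
    }
    worst = min(change, key=change.get, default=None)
    return worst, suspect


# Made-up counts for illustration only.
baseline = dict(zip(STEPS, [10_000, 6_000, 900, 450, 270]))
current = dict(zip(STEPS, [10_000, 6_000, 900, 270, 162]))
print(diagnose(baseline, current))
```

The sketch compares each step with the store's own baseline because some steps convert at a low rate even when nothing is wrong. In the sample counts, cart-to-checkout falls from 50% to 30% while the other steps hold steady, so it is the step to examine first.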

What’s included

  • shopify-conversion-funnel-diagnostics: Diagnose why a Shopify store is not converting from its URL and aggregate funnel data. Find the step losing sales, distinguish tracking issues, and recommend a measured fix. Use the storefront audit f…
  • shopify-cro-experiments: Turn a concrete observation from a supplied Shopify storefront URL into a measurable conversion rate optimization experiment. Use for product-page, collection, offer, signup, cart-recovery, and repeat…
  • shopify-discount-profit-calculator: Calculate break-even conversion and contribution profit for Shopify offers: percentage coupons, free shipping thresholds, bundles or no offer. Compare expected orders and check discount stacking; do n…
  • shopify-email-automations: Plan Shopify welcome, cart or checkout recovery, post-purchase, and win-back email flows tailored to the merchant’s storefront URL and consent rules. Use for triggers, eligibility, delays, exits, copy…
  • shopify-email-campaigns: Draft permission-based promotional or repeat-purchase email campaigns tailored to a specific Shopify product, collection, or storefront URL. Use for launches, seasonal offers, segments, offers, copy,…
  • shopify-embedded-forms: Improve or draft an embedded signup form tied to a verified Shopify storefront page. Use for form placement, field reduction, opt-in copy, accessibility, and measuring signup quality.
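
The arithmetic behind break-even conversion can be sketched briefly. This is an illustration under stated assumptions, not the shopify-discount-profit-calculator skill's implementation. It assumes product cost is a fixed share of the pre-discount order value, the payment fee is a share of revenue, and shipping costs the merchant nothing unless the offer waives it. `Offer`, `contribution`, `break_even_rate`, and every figure are hypothetical.

```python
from dataclasses import dataclass

COGS_RATE = 0.40  # assumed product cost, as a share of pre-discount order value
FEE_RATE = 0.03   # assumed payment fee, as a share of revenue


@dataclass
class Offer:
    """Hypothetical offer description."""
    name: str
    order_value: float          # average order value before discount
    discount: float = 0.0       # 0.15 means 15% off
    shipping_cost: float = 0.0  # shipping the merchant absorbs per order


def contribution(offer):
    """Profit per order after product cost, payment fee, and absorbed shipping."""
    revenue = offer.order_value * (1 - offer.discount)
    costs = offer.order_value * COGS_RATE + revenue * FEE_RATE + offer.shipping_cost
    return revenue - costs


def break_even_rate(base, base_rate, offer):
    """Conversion rate at which `offer` matches `base` in profit per visitor."""
    per_order = contribution(offer)
    if per_order <= 0:
        return float("inf")  # no conversion rate can recover a loss on each order
    return base_rate * contribution(base) / per_order


# Made-up figures for illustration only.
no_offer = Offer("no offer", 100.0)
offers = [
    Offer("15% coupon", 100.0, discount=0.15),
    Offer("free shipping", 110.0, shipping_cost=8.0),
    Offer("stacked", 110.0, discount=0.15, shipping_cost=8.0),
]
for offer in offers:
    print(f"{offer.name}: {break_even_rate(no_offer, 0.02, offer):.2%}")
```

With these sample figures, the coupon cuts contribution per order from 57.00 to 42.45, so a 2% conversion rate must rise to about 2.69% just to match the no-offer profit. Stacking the coupon with free shipping raises that threshold further.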

Shopify

Build, manage, and analyze your Shopify store

HubSpot

CRM context for every answer, insight, and action

Firecrawl

Search and extract web data

Metricool Social Media Management

Schedule posts, analyze, and manage social media with AI

Windsor.ai

Instagram, Meta Ads, Google Ads, Google Analytics, Google Search Console, Google Business Profile, YouTube, TikTok, LinkedIn & 350+ sources. Report on them and manage ads and posts.

Small Business

Pre-built small business workflows to help you run and grow your business. Supports a majority of the tools you already use. You approve every step that touches money or customers. Install and then ask Claude to help you get onboarded.
