Shopping by Supraise

Shop Amazon, Walmart, Target, Best Buy and more in one place: compare prices, find gifts, and pay on Supraise.

Shopping by Supraise lets Claude shop for you across major US retailers. Ask for a product or a gift idea, and a single search returns real products as cards right in the chat, with photos, prices from each seller, ratings and a short summary. Each product opens its own Supraise page, where you pick a size or colour and pay by card, Apple Pay, Google Pay or your gift wallet.

Nothing is bought inside Claude: you always review and pay on supraise.com, and Supraise then orders from the retailer.

You can also build a cart over the course of a conversation, track orders, and set up one-time or recurring gifts for yourself, someone you know or a stranger. Gift plans created in Claude stay paused until you turn them on at supraise.com.

Searching works without an account; carts, checkouts, orders and gift plans need a Supraise account. Products come from US retailers, and prices are in USD.

Tools

  • create_cart
  • create_checkout
  • create_surprise_plan
  • get_account
  • get_cart
  • get_checkout
  • get_product
  • lookup_catalog
  • search_catalog
  • search_orders
  • update_cart
  • update_checkout
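
The account rule (searching is open to everyone, while carts, checkouts, orders and gift plans need a Supraise account) can be read against these tool names. Here is a minimal sketch of that reading, covering the search, cart, checkout, order and gift plan tools. The helper can_call and its signed_in parameter are hypothetical rather than part of the plugin.

```python
# Searching works without an account.
OPEN_TOOLS = frozenset({"search_catalog"})

# Carts, checkouts, orders and gift plans
# all need a Supraise account.
ACCOUNT_TOOLS = frozenset({
    "create_cart", "get_cart", "update_cart",
    "create_checkout", "get_checkout", "update_checkout",
    "search_orders", "create_surprise_plan",
})


def can_call(tool: str, signed_in: bool) -> bool:
    """Hypothetical helper: report whether a tool is usable right now."""
    if tool in OPEN_TOOLS:
        return True  # no account needed
    if tool in ACCOUNT_TOOLS:
        return signed_in  # usable only with an account
    raise ValueError(f"tool not covered by this sketch: {tool}")
```

With this grouping, can_call("search_catalog", signed_in=False) is True, while can_call("create_cart", signed_in=False) is False. Being signed in unlocks the cart, checkout, order and gift plan tools; payment still happens on supraise.com.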

Only use plugins from developers you trust. Anthropic does not control which tools developers make available and cannot verify that they will work as intended or that they won’t change.

Shopify

Build, manage, and analyze your Shopify store

By Shopify

Zillow

Search homes, rentals, neighborhoods, and affordability

By Zillow Inc.

Squarespace

Find a domain name for your next idea, and run your Squarespace store's orders, products and customers, all from Claude.

By Squarespace

SlickTrip

Search flights, hotels and seats, then get alerted the moment a price drops.

By SlickTrip

Kajabi

Build and grow your Kajabi business with Claude

By Kajabi

Bling MCP

Access and manage your Bling account directly in Claude.

By Bling
