Shoptet Sales & CRO Skills - Automations.app

Ten Shoptet skills covering storefront audits, product variants, checkout and shipping, coupon profitability, opt-in capture, lifecycle email, Multishop, shopping feeds, and conversion testing. Poptin’s add-on is optional and can be used in the signup workflows where it applies.

Other plugins

Frontend Design

Frontend design skill for UI/UX implementation.

Superpowers

Core skills library for Claude Code: test-driven development (TDD), debugging, collaboration patterns, and proven techniques.

Code Review

Automated code review for pull requests, using multiple specialized agents and confidence-based scoring.
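
As a rough illustration of confidence-based scoring, the sketch below pools findings from several agents, drops those under a cutoff, and ranks the rest. It is a minimal sketch, not the plugin's implementation: the `Finding` type, the `filter_findings` helper, and the agent names are hypothetical, while the 0 to 100 scale and the default threshold of 80 match the plugin's.

```python
from dataclasses import dataclass


# Hypothetical record for one issue reported by a review agent.
@dataclass(frozen=True)
class Finding:
    agent: str
    message: str
    confidence: int  # scale: 0 (not confident, false positive) to 100 (certain)


def filter_findings(findings, threshold=80):
    """Keep findings at or above the threshold, most confident first."""
    kept = [f for f in findings if f.confidence >= threshold]
    return sorted(kept, key=lambda f: f.confidence, reverse=True)


# Made-up findings from three hypothetical agents.
findings = [
    Finding("style", "Inconsistent variable naming", 45),
    Finding("security", "Unescaped user input in SQL query", 85),
    Finding("bugs", "Off-by-one error in loop bound", 92),
]

reported = filter_findings(findings)
for f in reported:
    print(f"[{f.confidence}] {f.agent}: {f.message}")
```

A higher threshold reduces noise in the review at the cost of hiding some real issues.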

Context7

Upstash Context7 MCP server for up-to-date documentation lookup. Connects to Context7's hosted remote MCP server (https://mcp.context7.com/mcp) to pull version-specific documentation and code examples directly from source repositories into your LLM context. No local Node.js or npx installation is required. Authenticate with Context7 when prompted.
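
To show why no local runtime is needed, here is a minimal sketch that builds a client config entry pointing at the hosted server. Only the URL comes from the description above. The `mcpServers`, `type`, and `url` keys, the `context7` entry name, and the `remote_server_config` helper are assumptions, so check your MCP client's documentation for the exact schema.

```python
import json

CONTEXT7_URL = "https://mcp.context7.com/mcp"


def remote_server_config(name, url):
    """Hypothetical helper: describe a remote MCP server reached over HTTP."""
    # Assumed schema: a remote entry has a URL and no local command to launch.
    return {"mcpServers": {name: {"type": "http", "url": url}}}


config = remote_server_config("context7", CONTEXT7_URL)
config_json = json.dumps(config, indent=2)
print(config_json)
```

The entry stores no credentials, leaving authentication to the prompt.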

Code Simplifier

Agent that simplifies and refines code for clarity, consistency, and maintainability while preserving functionality.

Playwright

Browser automation and end-to-end testing MCP server by Microsoft. Lets Claude interact with web pages, take screenshots, fill forms, click elements, and run automated browser testing workflows.