Shortcut

Manage Stories, Epics, Docs, and Workflows in Shortcut

Manage stories, epics, iterations, and docs in Shortcut with natural language. Create and update stories, write and edit docs, plan iterations, track progress toward objectives, and search across your workspace to keep planning and documentation in step with the work your team is shipping.

Ask Claude what's left in your current sprint, or have it find the open bugs assigned to you, file a story from a bug report and add it to the sprint, summarize the discussion on a story, or draft release notes from everything your team finished this week. In Claude Code, pull up the story you're working on, get its suggested branch name, and move it to Done when you ship.

Claude works with your own Shortcut account and permissions, so it sees and changes only what you can.

Tools

  • create_doc
  • create_epic
  • create_epic_comment
  • create_iteration
  • create_label
  • create_story
  • create_story_checklist_item
  • create_story_comment
  • create_story_link
  • delete_epic
  • delete_iteration
  • delete_workspace_token
  • get_current_iterations
  • get_doc
  • get_epic
  • get_file
  • get_iteration
  • get_member
  • get_objective
  • get_project
  • get_story
  • get_story_history
  • get_team
  • get_upcoming_iterations
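
The tool names above start with one of three verbs, which gives a quick way to see which ones probably only read data and which ones change it. This is a minimal sketch, assuming the prefix reflects each tool's effect (get reads, create writes, delete removes); the listing does not state this. The tool names come from the list, while the effect labels and the helpers effect_of and group_by_effect are hypothetical.

```python
from collections import defaultdict

# Tool names copied from the list above.
TOOLS = [
    "create_doc", "create_epic", "create_epic_comment", "create_iteration",
    "create_label", "create_story", "create_story_checklist_item",
    "create_story_comment", "create_story_link",
    "delete_epic", "delete_iteration", "delete_workspace_token",
    "get_current_iterations", "get_doc", "get_epic", "get_file",
    "get_iteration", "get_member", "get_objective", "get_project",
    "get_story", "get_story_history", "get_team", "get_upcoming_iterations",
]

# Assumption: the verb prefix indicates what a tool does. Labels are hypothetical.
EFFECT_BY_PREFIX = {"get": "read", "create": "write", "delete": "destructive"}


def effect_of(tool: str) -> str:
    """Hypothetical helper: guess a tool's effect from the text before the first underscore."""
    prefix = tool.split("_", 1)[0]
    # Unrecognized prefixes are reported as "unknown" rather than assumed harmless.
    return EFFECT_BY_PREFIX.get(prefix, "unknown")


def group_by_effect(tools: list) -> dict:
    """Hypothetical helper: map each effect label to the tools that carry it."""
    groups = defaultdict(list)
    for tool in tools:
        groups[effect_of(tool)].append(tool)
    return dict(groups)


groups = group_by_effect(TOOLS)
for effect, names in groups.items():
    print(f"{effect}: {len(names)}")
# write: 9
# destructive: 3
# read: 12
```

Under that assumption, half of the listed tools only read, and three (delete_epic, delete_iteration, delete_workspace_token) remove something.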

Only use plugins from developers you trust. Anthropic does not control which tools developers make available and cannot verify that they will work as intended or that they won’t change.

Atlassian

Auto-connect

Search, read, and update Jira, Confluence, Bitbucket, Loom, and other Atlassian apps with your existing Atlassian permissions.

By Atlassian

Linear

Auto-connect

Manage issues, projects, and team workflows in Linear

By Linear (Linear Orbit, Inc.)

Wispr Flow

Auto-connect

Your meetings, notes, and tasks from Wispr Flow, now available to Claude as native context.

By Wispr Flow

Notion

Auto-connect

Connect your Notion workspace to search, update, and power workflows across tools

By Notion

Supabase

Auto-connect

Manage databases, authentication, and storage

By Supabase

Vercel

Auto-connect

Analyze, debug, and manage projects and deployments

By Vercel
