Shutterstock

Spark ideas with Shutterstock

Search and download premium images, videos, music, and sound effects for any project: fast, simple, and ready to use.

Tools

  • search

Only use plugins from developers you trust. Anthropic does not control which tools developers make available and cannot verify that they will work as intended or that they won’t change.

Other plugins

Canva

Auto-connect

Search, create, autofill, and export Canva designs

By Canva

Figma

Auto-connect

Generate diagrams and better code from Figma context

By Figma

vidIQ

Research and create for YouTube, Instagram & TikTok

By vidIQ

Adobe

Design, combine, and edit with Adobe pro tools

By Adobe Inc.

Spotify

Music and podcast recommendations, just for you

By Spotify

Miro

Access and create new content on Miro boards

By Miro
