Sight Reading

New piano sight-reading exercises on demand, at six levels from first lessons to intermediate, engraved as a printable PDF with playback, plus lesson plans for any piece. The PDFs and playback pages carry a SightTune credit and a mention of its iPad app.

What’s included

  • piano-exercises: Write new piano sight-reading exercises at a chosen level (1 to 6, from first lessons to about four years of playing) and make a PDF to print and a page to play them aloud. Use when a piano teacher, s…
  • piano-lesson-plan: Plan a piano lesson and the week's practice for a student, for any piece, from what the teacher says about the student and the problems, an attached score (MusicXML or PDF), or a SightTune practice su…

Other plugins

Adobe

Design, combine, and edit with Adobe pro tools

Small Business

Pre-built small business workflows to help you run and grow your business. Supports a majority of the tools you already use. You approve every step that touches money or customers. Install and then ask Claude to help you get onboarded.

Miro

Access and create new content on Miro boards

Google Drive

Search, read, and upload files instantly

Microsoft 365

Access SharePoint, OneDrive, Outlook, and Teams directly in Claude

Canva

Search, create, autofill, and export Canva designs
