Sigma
Anthropic verified
Build finished Sigma dashboards and data apps from a conversation, connected to your Sigma organization.
- Made by Sigma Computing
Other plugins
Frontend Design
Anthropic verified
Frontend design skill for UI/UX implementation.
Superpowers
Anthropic verified
Core skills library for Claude Code: TDD, debugging, collaboration patterns, and proven techniques.
Code Review
Anthropic verified
Automated code review for pull requests using multiple specialized agents with confidence-based scoring.
Context7
Anthropic verified
Upstash Context7 MCP server for up-to-date documentation lookup. Connects to Context7's hosted remote MCP server (https://mcp.context7.com/mcp) to pull version-specific documentation and code examples directly from source repositories into your LLM context. No local Node.js or npx is required. Authenticate with Context7 when prompted.
Code Simplifier
Anthropic verified
Agent that simplifies and refines code for clarity, consistency, and maintainability while preserving functionality.
Playwright
Anthropic verified
Browser automation and end-to-end testing MCP server by Microsoft. Enables Claude to interact with web pages, take screenshots, fill forms, click elements, and perform automated browser testing workflows.
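
To show why the Context7 plugin needs no local Node.js or npx, here is a minimal sketch that contrasts a hosted remote MCP server entry with a locally launched one. Only the Context7 URL comes from this listing. The `mcpServers` layout, the `type`, `url`, `command`, and `args` keys, the server names, and launching Playwright through `npx @playwright/mcp@latest` are assumptions for illustration, and may differ from what the plugins actually ship.

```python
import json

# Hosted remote server: the client only needs a URL, so nothing runs locally.
# The URL is from the listing; the "type" and "url" keys are assumptions.
context7 = {"type": "http", "url": "https://mcp.context7.com/mcp"}

# Assumed local server: the client starts a process, so Node.js and npx
# must be installed. The command and package name are assumptions.
playwright = {"command": "npx", "args": ["@playwright/mcp@latest"]}

# The "mcpServers" wrapper and both server names are assumed for illustration.
config = {"mcpServers": {"context7": context7, "playwright": playwright}}

# Serialize to the JSON text a client configuration file would hold.
config_json = json.dumps(config, indent=2)
print(config_json)
```

Under these assumptions, the remote entry contains no credentials, since authentication with Context7 happens when prompted.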