Sigma

Query, search, and explore your data with Sigma

Explore, search, and query your Sigma data directly from the Claude interface, then have Claude build a Sigma workbook that saves your analysis in a dashboard you can share with others. You can search across your organization for relevant data, iterate on complex questions, or kick off agentic workflows by calling a Sigma agent. Run detailed analysis in natural language and uncover insights without writing SQL. Ask, build, and share so you can act on your data faster.

Tools

  • begin_session
  • describe
  • list_documents
  • query
  • search
  • screenshot
  • list_resources
  • read_resource
  • call_agent
  • build_workbook

Only use plugins from developers you trust. Anthropic does not control which tools developers make available and cannot verify that they will work as intended or that they won’t change.

Notion

Auto-connect

Connect your Notion workspace to search it, update it, and power workflows across tools

By Notion

Small Business

Pre-built workflows to help you run and grow your small business. Supports most of the tools you already use. You approve every step that touches money or customers. Install it, then ask Claude to help you get started.

Skills · anthropics/knowledge-work-plugins

Google Drive

Search, read, and upload files instantly

By Google

Microsoft 365

Access SharePoint, OneDrive, Outlook, and Teams directly in Claude

By Anthropic

Slack

Auto-connect

Send messages, create canvases, and fetch Slack data

By Slack

Atlassian

Auto-connect

Search, read, and update Jira, Confluence, Bitbucket, Loom, and other Atlassian apps using your existing Atlassian permissions

By Atlassian
