SignalWire

Build SignalWire voice, messaging, video, and AI agent applications: SWML call flows, REST APIs, the Server and Browser SDKs, SWAIG functions, and debugging, with production patterns and the traps to avoid.
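
As a rough illustration of what an SWML call flow looks like, here is a minimal sketch that builds one as JSON: answer the call, speak a greeting, hang up. The document shape (version, sections, main), the answer, play, and hangup methods, and the "say:" prefix are assumptions not taken from this listing, so check them against the current SWML reference. The greeting_flow helper and the greeting text are hypothetical.

```python
import json


def greeting_flow(message: str) -> dict:
    """Hypothetical helper: build a three-step SWML call flow."""
    # Assumption: the version string, section layout, and method names
    # below follow the SWML schema; verify against the SWML reference.
    return {
        "version": "1.0.0",
        "sections": {
            "main": [
                {"answer": {}},                       # pick up the call
                {"play": {"url": f"say:{message}"}},  # speak the message
                {"hangup": {}},                       # end the call
            ]
        },
    }


# Hypothetical greeting text.
swml = greeting_flow("Thanks for calling.")
swml_json = json.dumps(swml, indent=2)
print(swml_json)
```

Keeping the steps in a list rather than a mapping preserves their order, which matters because a call flow is a sequence of actions.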

Other plugins

Frontend Design

Frontend design skill for UI/UX implementation.

Superpowers

Core skills library for Claude Code: test-driven development (TDD), debugging, collaboration patterns, and proven techniques.

Code Review

Automated code review for pull requests, using multiple specialized agents with confidence-based scoring.

Context7

Upstash Context7 MCP server for up-to-date documentation lookup. Connects to Context7's hosted remote MCP server (https://mcp.context7.com/mcp) to pull version-specific documentation and code examples directly from source repositories into your LLM context. No local Node.js or npx is required. Authenticate with Context7 when prompted.

Code Simplifier

Agent that simplifies and refines code for clarity, consistency, and maintainability while preserving functionality.

Playwright

Browser automation and end-to-end testing MCP server by Microsoft. Enables Claude to interact with web pages, take screenshots, fill forms, click elements, and perform automated browser testing workflows.
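
To show why the hosted Context7 server needs no local Node.js or npx, here is a minimal sketch that builds an MCP client configuration with one remote server and one locally launched server. Only the Context7 URL comes from this listing. The mcpServers layout, the type, url, command, and args keys, and launching Playwright through npx with the @playwright/mcp package are assumptions, not necessarily how these plugins are configured; the needs_local_runtime helper is hypothetical.

```python
import json

# Assumption: this key layout (mcpServers, type, url, command, args) matches
# what your MCP client expects; check the client's documentation.
config = {
    "mcpServers": {
        # Remote server: the client only needs a URL to connect to.
        "context7": {
            "type": "http",
            "url": "https://mcp.context7.com/mcp",
        },
        # Local server: the client spawns a process on this machine.
        # Assumption: the npx command and package name.
        "playwright": {
            "command": "npx",
            "args": ["@playwright/mcp@latest"],
        },
    }
}


def needs_local_runtime(server: dict) -> bool:
    """Hypothetical helper: True if the entry launches a local command."""
    return "command" in server


local_servers = [
    name
    for name, server in config["mcpServers"].items()
    if needs_local_runtime(server)
]
print(json.dumps(config, indent=2))
```

Under these assumptions, only the entry with a command depends on software installed locally; the remote entry depends on network access and on authenticating with Context7 instead.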