Signeasy

Track contract status, activity, and signers

Check contract status, recent activity, and signer progress using natural language. See which contracts need your action, which are waiting on others, and which have been completed. Quickly see who has signed and who is still pending, so you can stay on top of contract workflows without switching tools.

Tools

  • signeasy_aggregate_contracts
  • signeasy_cancel_request
  • signeasy_count_contracts
  • signeasy_create_signature_request
  • signeasy_create_signature_request_preview
  • signeasy_get_account_info
  • signeasy_get_account_summary
  • signeasy_get_contract_details
  • signeasy_get_contract_field_values
  • signeasy_get_document_download_url
  • signeasy_get_document_signers
  • signeasy_get_pending_details
  • signeasy_get_repository_filters
  • signeasy_get_template_details
  • signeasy_list_document_sources
  • signeasy_list_documents
  • signeasy_list_expired
  • signeasy_list_pending
  • signeasy_list_signed
  • signeasy_list_templates
  • signeasy_list_workspaces
  • signeasy_pending_for_me
  • signeasy_pending_for_others
  • signeasy_query_contracts

Only use plugins from developers you trust. Anthropic does not control which tools developers make available and cannot verify that they will work as intended or that they won’t change.

Google Drive

Search, read, and upload files instantly

By Google

Microsoft 365

Access SharePoint, OneDrive, Outlook, and Teams directly in Claude

By Anthropic

Slack

Auto-connect

Send messages, create canvases, and fetch Slack data

By Slack

Notion

Auto-connect

Connect your Notion workspace to search, update, and power workflows across tools

By Notion

Atlassian

Auto-connect

Search, read, and update Jira, Confluence, Bitbucket, Loom, and other Atlassian apps with your existing Atlassian permissions

By Atlassian

Linear

Auto-connect

Manage issues, projects, and team workflows in Linear

By Linear (Linear Orbit, Inc.)
