SignNow

Automate eSignature workflows directly from Claude

Get documents signed faster without switching between tools. The SignNow MCP (Model Context Protocol) server connects Claude directly to your SignNow account, so you can manage the entire eSignature workflow through conversation. Describe what you need in plain language to send signature requests, create and pre-fill documents from templates, track invite statuses, and retrieve signed files. Whether you're working with contracts, agreements, or approvals, Claude performs the SignNow actions so you can focus on your work instead of chasing signatures.
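
To make the connection concrete, here is a minimal sketch of the kind of message an MCP client sends when a request such as "has my contract been signed?" becomes a tool invocation. The JSON-RPC 2.0 envelope and the tools/call method come from MCP, and get_invite_status is one of this server's tools. The build_tool_call helper belongs to this sketch, and the argument name and its value are left as placeholders, since the argument schema is not given here.

```python
import json


def build_tool_call(request_id: int, tool: str, arguments: dict) -> str:
    """Serialize an MCP tools/call request as JSON-RPC 2.0."""
    return json.dumps({
        "jsonrpc": "2.0",
        "id": request_id,  # lets the client match the response to this request
        "method": "tools/call",
        "params": {"name": tool, "arguments": arguments},
    })


# Replace the placeholders with the arguments from the tool's input schema.
message = build_tool_call(1, "get_invite_status", {"<argument name>": "<value>"})
print(message)
```

The real argument names come from the input schema the server publishes for each tool in its tools/list response.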

Tools

  • list_all_templates
  • list_documents
  • send_invite
  • create_embedded_invite
  • create_embedded_sending
  • create_embedded_editor
  • create_from_template
  • send_invite_from_template
  • create_embedded_sending_from_template
  • create_embedded_editor_from_template
  • create_embedded_invite_from_template
  • get_invite_status
  • get_document_download_link
  • get_signing_link
  • get_document
  • update_document_fields

Only use plugins from developers you trust. Anthropic does not control which tools developers make available and cannot verify that they will work as intended or that they won’t change.
