SignWell

A Model Context Protocol (MCP) server that orchestrates SignWell's e-signature workflows: create, send, track, and manage documents and templates.

Tools

  • document_create
  • document_list
  • document_get
  • document_send_draft
  • document_send_reminder
  • document_completed_pdf
  • template_create
  • template_update
  • template_get
  • template_list
  • template_delete
  • template_create_document
  • file_store
  • file_validate_text_tags

Only use plugins from developers you trust. Anthropic does not control which tools developers make available and cannot verify that they will work as intended or that they won’t change.
