Similarweb

Real-time web, mobile app, and market data.

Research any website or app using Similarweb's market intelligence data. Analyze competitor traffic, uncover top keywords, explore audience demographics, and benchmark performance across industries, all through simple prompts. Ask "Show me Nike's traffic sources breakdown" or "What keywords is Adidas ranking for?" and get real-time insights without switching tools. Whether you're a marketer, analyst, investor, or strategist, Similarweb helps you answer competitive questions instantly.

Tools

  • get-websites-traffic-and-engagement
  • get-websites-traffic-sources
  • get-websites-website-rank
  • get-website-content-subdomains-agg
  • get-websites-similar-sites-agg
  • get-websites-referrals-agg
  • get-websites-audience-interests-agg
  • get-websites-audience-overlap-agg
  • get-websites-deduplicated-audience
  • get-pages-leading-folders-agg
  • get-pages-popular-pages-agg
  • get-websites-ppc-spend
  • get-segments-traffic-and-engagement
  • get-segments-traffic-sources
  • get-website-analysis-ad-networks-agg
  • get-websites-geography-agg
  • get-website-content-technologies-agg
  • get-websites-demographics-agg
  • get-websites-traffic-by-demographics-agg
  • get-websites-top-sites-by-category-agg
  • get-app-engagement-installs-penetration
  • get-app-app-store-rank

Only use plugins from developers you trust. Anthropic does not control which tools developers make available and cannot verify that they will work as intended or that they won’t change.

Other plugins

Metricool Social Media Management

Use AI to schedule posts and to analyze and manage social media.

By Metricool

Windsor.ai

Report on Instagram, Meta Ads, Google Ads, Google Analytics, Google Search Console, Google Business Profile, YouTube, TikTok, LinkedIn, and 350+ sources, and manage ads and posts.

By Windsor.ai

Windsor.ai for Social Media

Analyze and post organic social content across Instagram, Facebook, TikTok, YouTube, LinkedIn, Threads, and Google Business Profile. Reply to comments and reviews, and update videos and listings.

By Windsor.ai

Supermetrics Marketing Analytics

Analyze and manage ad campaigns and social media, with PPC, SEO, ecommerce, and social media analytics. Covers Google Ads, Meta Ads, Facebook Ads, TikTok Ads, LinkedIn Ads, Instagram, Google Analytics, Search Console, and more.

By Supermetrics

Buffer

Plan, schedule, and analyze your social media posts.

By Buffer

Klaviyo

Report, strategize, and create with real-time Klaviyo data.

By Klaviyo
