SingleStore

Official SingleStore plugin for Claude Code: hosted MCP, schema exploration, read-only Starter queries, and local Docker helpers.

  • Developer tier: Verified. Verified plugins come from developers whose identity Anthropic has verified.
  • Made by SingleStore

What’s included

  • SingleStore: Connects to mcp.singlestore.com.

  • singlestore-cloud-deploy: Use when a user wants to deploy SingleStore to the cloud, go to production, use SingleStore Helios, host a managed SingleStore service, create a Helios cluster, or migrate from a local SingleStore (Do…
  • singlestore-integrations: Use when the user wants to connect an app, driver, ORM, framework, or tool to SingleStore, or asks how a specific connector works.
  • singlestore-knowledge: SingleStore fundamentals and performance: architecture (aggregators, leaves, Helios clusters), shard/sort keys, rowstore vs columnstore, reference tables, indexes, projections, MySQL compatibility gap…
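
Shard keys and sort keys, both covered by singlestore-knowledge, do different jobs: the shard key decides which partition a row lands in, and the sort key orders rows within storage. The toy model here is a minimal sketch of that split, not SingleStore's implementation. CRC32 stands in for the real hash function, sorting a whole partition simplifies how columnstore segments are actually ordered, and the partition count, function names, and columns are all hypothetical.

```python
import zlib
from collections import defaultdict

NUM_PARTITIONS = 4  # hypothetical partition count


def partition_for(value):
    # Assumption: CRC32 is only a stand-in for the database's own hash.
    return zlib.crc32(str(value).encode("utf-8")) % NUM_PARTITIONS


def place_rows(rows, shard_key, sort_key):
    """Hypothetical helper: group rows by shard key, then order by sort key."""
    partitions = defaultdict(list)
    for row in rows:
        # Equal shard-key values always hash to the same partition.
        partitions[partition_for(row[shard_key])].append(row)
    for bucket in partitions.values():
        # Simplification: sort the whole partition in one pass.
        bucket.sort(key=lambda r: r[sort_key])
    return dict(partitions)


# Hypothetical rows with a user_id and an integer timestamp.
events = [
    {"user_id": 7, "ts": 30},
    {"user_id": 9, "ts": 20},
    {"user_id": 7, "ts": 10},
]
layout = place_rows(events, shard_key="user_id", sort_key="ts")
```

In this model, a filter on user_id needs to touch only one partition, and a range filter on ts reads rows that are already in order.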

  • /singlestore-explore: Summarize the database schema, including shard keys, sort keys, and indexes.
  • /singlestore-local: Explain how to run SingleStore Free in Docker for local development.
  • /singlestore-query: Translate natural language into read-only SQL via MCP.
  • /singlestore-setup: Connect to SingleStore via hosted MCP. Verify OAuth sign-in, select an organization, and report capabilities.
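
The listing does not say how /singlestore-query keeps generated SQL read-only. One way a client could screen statements before sending them is a conservative keyword allowlist; this is a minimal sketch under that assumption, not the plugin's mechanism. The function name and the keyword set are hypothetical.

```python
import re

# Assumption: only statements starting with these keywords are accepted.
ALLOWED_KEYWORDS = {"SELECT", "SHOW", "DESCRIBE"}


def looks_read_only(sql):
    """Hypothetical pre-check; it rejects some harmless queries by design."""
    text = sql.strip().rstrip(";").strip()
    # A remaining semicolon may separate a second statement.
    if ";" in text:
        return False
    # Reject comment markers outright instead of trying to parse them.
    if any(marker in text for marker in ("--", "/*", "#")):
        return False
    # SELECT ... INTO can write results to a destination.
    if re.search(r"\bINTO\b", text, re.IGNORECASE):
        return False
    first_word = re.match(r"[A-Za-z]+", text)
    return bool(first_word) and first_word.group().upper() in ALLOWED_KEYWORDS


print(looks_read_only("SELECT COUNT(*) FROM events;"))  # True
print(looks_read_only("DELETE FROM events"))            # False
```

A text check like this is only a first filter. Database privileges on the connecting user are the more reliable place to enforce read-only access.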

Other plugins

Supabase

Auto-connect

Manage databases, authentication, and storage

Cloudflare

Build websites and applications, and manage your Cloudflare account

Notion

Auto-connect

Connect your Notion workspace to search, update, and power workflows across tools

Atlassian

Auto-connect

Search, read, and update Jira, Confluence, Bitbucket, Loom, and other Atlassian apps with your existing Atlassian permissions.

Superpowers

Core skills library for Claude Code: TDD, debugging, collaboration patterns, and proven techniques

Vercel

Auto-connect

Analyze, debug, and manage projects and deployments
