Sisense MCP

Ask Sisense questions in natural language and get visuals and insights

Sisense connects Claude to your organization's analytics, so you can ask questions of governed company data in plain language and get answers grounded in the models your data team maintains. No query language, no dashboard hunting.

Admins, one setting first: add https://*.claudemcpcontent.com to Sisense's CORS allowed origins. Without it, charts and dashboards don't render and users get text only.

Self-hosted Sisense: the Add to Claude button works only for Sisense Managed Cloud. Self-hosted customers instead add a custom connector with their own /mcp URL: https://docs.sisense.com/main/SisenseLinux/mcp-connect-ai-agent.htm

What you can do:

- Discover the data sources your account can access.

- Inspect a model's tables and fields, and how they join.

- Ask a business question in plain language. Sisense builds and runs the query and returns the numbers.

- Chart the result, then refine it: add a filter, switch the chart type, break a metric down another way. Each turn builds on the last.

- Open an existing dashboard, or build one from charts in the chat, then filter it or add an AI summary. Dashboards are drafts in the chat and are never saved to Sisense.

- Check your Pulses (Sisense alerts): see what fired, why it fired, and the data behind it.
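One way to picture "each turn builds on the last" is a chart description that every follow-up copies and adjusts. This is only a mental model, not how the connector stores state: ChartSpec, add_filter, the chart type names and the field names are all hypothetical.

```python
from dataclasses import dataclass, replace


@dataclass(frozen=True)
class ChartSpec:
    """Hypothetical description of a chart in the conversation."""
    measure: str
    breakdown: str
    chart_type: str = "column"
    filters: tuple = ()  # (field, value) pairs


def add_filter(spec, field, value):
    """Hypothetical helper: return a copy of spec with one more filter."""
    return replace(spec, filters=spec.filters + ((field, value),))


# Field names below are made up for illustration.
turn1 = ChartSpec(measure="Revenue", breakdown="Region")      # "Revenue by region"
turn2 = add_filter(turn1, "Year", 2024)                       # "Only 2024"
turn3 = replace(turn2, chart_type="line", breakdown="Month")  # "As a monthly line"
print(turn3)
```

In this model a request changes only what it mentions, so the third turn keeps the measure and the filter from the first two.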

Charts and dashboards render as live Sisense visualizations in the conversation, using the same engine as your Sisense dashboards, so you can explore them instead of looking at a static image.

Access and governance: every request runs as the signed-in Sisense user, and existing permissions and data security apply unchanged. The connector never creates, edits or deletes dashboards, widgets, models or data in Sisense. One side effect to note: running a Pulse on demand sends its notifications if it fires.

Before you connect, you need a Sisense account on an instance with Sisense Intelligence (Cloud-Linked Features) enabled, and access to the data you want to ask about.

Tools

  • getDataSources
  • getDataSourceFields
  • getDataPreview
  • buildQuery
  • loadSkill
  • createWidget
  • updateWidgetTitle
  • updateChartType
  • rebindWidgetQuery
  • updateWidgetSorting
  • updateChartTrendForecast
  • updateWidgetStyle
  • updateWidgetDataOptions
  • updateChartMeasureTypes
  • loadDashboard
  • createDashboard
  • addDashboardWidgets
  • removeDashboardWidgets
  • replaceDashboardWidgets
  • addDashboardFilters
  • addDashboardNarration
  • updateDashboardTitle
  • updateDashboardRowHeight
  • listPulses
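Claude calls these tools for you, but it can help to see the shape of a call. The sketch below builds the JSON-RPC 2.0 messages that the Model Context Protocol uses to list and invoke tools. The tool name comes from the list above; the helper names are hypothetical, and authentication and the initialization handshake are left out.

```python
import itertools
import json

_ids = itertools.count(1)  # Each JSON-RPC request gets its own id.


def rpc_request(method, params=None):
    """Hypothetical helper: serialize one JSON-RPC 2.0 request."""
    message = {"jsonrpc": "2.0", "id": next(_ids), "method": method}
    if params is not None:
        message["params"] = params
    return json.dumps(message)


def call_tool(name, arguments=None):
    """Hypothetical helper: build an MCP tools/call request."""
    return rpc_request("tools/call", {"name": name, "arguments": arguments or {}})


# Ask the server for its tools and their input schemas.
print(rpc_request("tools/list"))
# Replace the placeholders with arguments from the tool's input schema.
print(call_tool("getDataSourceFields", {"<argument_name>": "<value>"}))
```

The tools/list response describes each tool's input schema, so it is the place to look for the real argument names.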

Only use plugins from developers you trust. Anthropic does not control which tools developers make available and cannot verify that they will work as intended or that they won’t change.
