Sitelas

Build, edit and publish real websites from the conversation. Describe a site and Sitelas designs, writes and hosts it, publishing once you approve. It then helps you edit the site, answer its contact-form messages and connect your own domain.

Other plugins

Frontend Design

Frontend design skill for UI/UX implementation.

Superpowers

Core skills library for Claude Code: test-driven development (TDD), debugging, collaboration patterns, and proven techniques.

Code Review

Automated code review for pull requests, using multiple specialized agents with confidence-based scoring.
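
As a rough illustration of confidence-based scoring, the sketch below merges findings from several agents and keeps only the high-confidence ones. It is not the plugin's implementation: the Finding type, the report function and the agent names are all hypothetical. The 0 to 100 scale and the cutoff of 80 match the plugin's confidence scale and default threshold.

```python
from dataclasses import dataclass

# The plugin scores findings on a 0-100 scale; its default threshold is 80.
THRESHOLD = 80


@dataclass(frozen=True)
class Finding:
    """Hypothetical record of one issue raised by one review agent."""
    agent: str
    location: str
    message: str
    confidence: int


def report(findings, threshold=THRESHOLD):
    """Hypothetical helper: deduplicate, filter by confidence, then rank."""
    best = {}
    for finding in findings:
        key = (finding.location, finding.message)
        # When agents raise the same issue, keep the most confident copy.
        if key not in best or finding.confidence > best[key].confidence:
            best[key] = finding
    kept = [f for f in best.values() if f.confidence >= threshold]
    return sorted(kept, key=lambda f: f.confidence, reverse=True)


# Hypothetical sample input from three made-up agents.
findings = [
    Finding("bugs", "app.py:10", "possible None dereference", 85),
    Finding("security", "app.py:10", "possible None dereference", 92),
    Finding("style", "app.py:42", "name could be clearer", 40),
]

for f in report(findings):
    print(f.location, f.message, f.confidence)
# prints: app.py:10 possible None dereference 92
```

Raising the cutoff produces fewer comments but risks hiding real issues; lowering it does the reverse.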

Context7

Upstash Context7 MCP server for up-to-date documentation lookup. Connects to Context7's hosted remote MCP server (https://mcp.context7.com/mcp) to pull version-specific documentation and code examples directly from source repositories into your LLM context. No local Node.js or npx is required. Authenticate with Context7 when prompted.
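
Because the server is hosted, a client only needs its URL rather than a local command to launch. A minimal sketch of such a client entry, assuming an MCP client that reads an "mcpServers" object with "type" and "url" keys: only the URL comes from this listing, while the key names, the "context7" label and the remote_server_config helper are assumptions to check against your client's documentation.

```python
import json
from urllib.parse import urlparse

CONTEXT7_URL = "https://mcp.context7.com/mcp"


def remote_server_config(name, url):
    """Hypothetical helper: build a config entry for a remote MCP server."""
    if urlparse(url).scheme != "https":
        raise ValueError("expected an https URL for a hosted server")
    # Assumption: the "mcpServers", "type" and "url" keys vary by client.
    # There is no launch command because nothing runs locally.
    return {"mcpServers": {name: {"type": "http", "url": url}}}


# Assumption: "context7" is an arbitrary label for the entry.
config = remote_server_config("context7", CONTEXT7_URL)
print(json.dumps(config, indent=2))
```

The sketch stores no credentials, since authentication happens when Context7 prompts for it.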

Code Simplifier

Agent that simplifies and refines code for clarity, consistency, and maintainability while preserving its functionality.

Playwright

Microsoft's MCP server for browser automation and end-to-end testing. Enables Claude to interact with web pages, take screenshots, fill forms, click elements, and run automated browser testing workflows.