Sketch

Connect to Sketch's local MCP server to explore your designs, organize your documents, generate code, export assets, and more.

With Sketch's MCP server, you can explore, edit, and export your designs with Claude.

You can:

• Explore designs and Libraries: compare the components in your code with those in Sketch and fix inconsistencies

• Expand and iterate on existing designs: try out new directions, generate alternative flows, and more

• Replace placeholders with lifelike data, or even pull from real data sets

• Organize and export assets

• Generate screens and components as code

• …and much more.
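
To make the code-versus-design comparison in the list above concrete, here is a minimal example of one way to check it, assuming you already have both sets of component names as plain lists. It matches names after ignoring case, spaces, punctuation, and any slash-separated group prefix. The matching rule, the helper functions (`normalize`, `compare_components`), and the sample names are all hypothetical; this is not how Sketch or Claude performs the comparison.

```python
import re


def normalize(name):
    """Hypothetical matching rule: keep the last slash-separated segment,
    lowercase it, and drop everything except letters and digits."""
    leaf = name.split("/")[-1]
    return re.sub(r"[^a-z0-9]", "", leaf.lower())


def compare_components(code_names, design_names):
    """Hypothetical helper: list the components found on only one side."""
    # Map each normalized key back to its original spelling for reporting.
    code = {normalize(n): n for n in code_names}
    design = {normalize(n): n for n in design_names}
    return {
        "only_in_code": sorted(code[k] for k in code.keys() - design.keys()),
        "only_in_design": sorted(design[k] for k in design.keys() - code.keys()),
    }


# Hypothetical sample names, not taken from any real project or Library.
report = compare_components(
    ["PrimaryButton", "Avatar", "Tooltip"],
    ["Buttons/Primary Button", "Avatar", "Cards/Product Card"],
)
print(report["only_in_code"])    # ['Tooltip']
print(report["only_in_design"])  # ['Cards/Product Card']
```

Matching on the last segment alone treats two design names such as "Buttons/Small" and "Icons/Small" as the same component, so a Library that reuses names across groups would need a stricter rule.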

To get started:

1. Make sure Sketch is running

2. Open a document

3. Press **S** to open the command bar, type "MCP", and select "Start MCP Server"

The Sketch MCP server is built into the Sketch Mac app, runs locally on your device, and works with any open document.
