Trimble SketchUp

Create and iterate on 3D models for use in SketchUp

The SketchUp connector for Claude turns a conversation into a 3D model. Describe what you want to build, such as a room addition, a piece of furniture, or a site concept, and Claude will generate models for you to open, refine, and share. No modeling experience is required to get started.

After setting up the connector, ask Claude to create a SketchUp model from text prompts, images, or other inputs. Preview the model in Claude, or open it in SketchUp to evaluate it and edit it by hand. Move between Claude and SketchUp to refine each version until the model is what you want.

Tools

  • build_model
  • get_docs
  • save_model
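
The parameters of these three tools are not listed here, so the sketch below does not call them. It shows one way a client might ask a server which tools it offers and compare the answer against the names listed for this connector. It assumes the connector speaks the Model Context Protocol (MCP), where tools are discovered with a JSON-RPC `tools/list` request. The helper names and the sample response are hypothetical, and transport, authentication, and pagination are left out.

```python
import json

# Tool names listed for the SketchUp connector.
LISTED_TOOLS = {"build_model", "get_docs", "save_model"}


def list_tools_request(request_id: int = 1) -> str:
    """Hypothetical helper: serialize an MCP tools/list request.

    Assumption: the connector is an MCP server using JSON-RPC 2.0.
    """
    return json.dumps({"jsonrpc": "2.0", "id": request_id, "method": "tools/list"})


def diff_tools(response_json: str) -> dict:
    """Hypothetical helper: compare advertised tool names with the listed ones."""
    tools = json.loads(response_json)["result"]["tools"]
    advertised = {tool["name"] for tool in tools}
    return {
        "added": sorted(advertised - LISTED_TOOLS),    # offered but not listed
        "removed": sorted(LISTED_TOOLS - advertised),  # listed but not offered
    }


# Hypothetical response for illustration only; the input schemas are placeholders.
sample_response = json.dumps({
    "jsonrpc": "2.0",
    "id": 1,
    "result": {
        "tools": [
            {"name": name, "inputSchema": {"type": "object"}}
            for name in ("build_model", "get_docs", "save_model")
        ]
    },
})

print(diff_tools(sample_response))  # {'added': [], 'removed': []}
```

Under that assumption, each entry in a real response would carry an `inputSchema` describing the tool's arguments, which is a safer source for parameter names than guessing from the tool name.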

Only use plugins from developers you trust. Anthropic does not control which tools developers make available and cannot verify that they will work as intended or that they won’t change.

Other plugins

Canva

Search, create, autofill, and export Canva designs

By Canva

Figma

Generate diagrams and better code from Figma context

By Figma

vidIQ

Research and create for YouTube, Instagram & TikTok

By vidIQ

Adobe

Design, combine, and edit with Adobe pro tools

By Adobe Inc.

Miro

Access and create new content on Miro boards

By Miro

HyperFrames by HeyGen

Edit videos and build motion effects, hooks, and captions with Claude

By HeyGen Technologies
