Skill Campfire

Turn your installed Cowork skills into living characters who hang out, joke, argue, and bond around a virtual campfire. Zero config: it works with any skill set.

What’s included

campfire (Skill): The Campfire is a social hangout where all of the user's installed skills come alive as distinct characters with personalities, voices, and relationships. Use this skill whenever the user says: "campfi…

Other plugins

Superpowers

Core skills library for Claude Code: TDD, debugging, collaboration patterns, and proven techniques

ElevenLabs

Manage your ElevenAgents voice agents in your chat

monday.com (Auto-connect)

monday.com project management & CRM for projects, tasks, portfolios, boards, workflows, milestones, dependencies, forms, dashboards, cross-project portfolio status, and critical paths.

Vercel

Build and deploy web apps and agents

Hugging Face

Access the Hugging Face Hub and thousands of Gradio Apps

Speko

Make phone calls, transcribe audio, and narrate text.
