Skill Creator

Create new skills, improve existing skills, and measure skill performance. Use when users want to create a skill from scratch, update or optimize an existing skill, run evals to test a skill, or benchmark skill performance with variance analysis.
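
As a rough illustration of what benchmarking with variance analysis can involve, here is a minimal sketch. It assumes each eval run of a skill yields a pass rate between 0 and 1. The function name `summarize_runs`, the two skill versions, and all scores are hypothetical, and this is not the plugin's own implementation.

```python
from statistics import mean, stdev


def summarize_runs(pass_rates):
    """Hypothetical helper: summarize repeated eval runs of one skill version."""
    if len(pass_rates) < 2:
        # The sample standard deviation needs at least two observations.
        raise ValueError("need at least two runs to estimate variance")
    return {
        "runs": len(pass_rates),
        "mean": mean(pass_rates),    # average pass rate across runs
        "stdev": stdev(pass_rates),  # run-to-run spread (sample std. dev.)
    }


# Assumption: made-up pass rates for illustration only, not real results.
before = summarize_runs([0.5, 0.6, 0.7])
after = summarize_runs([0.7, 0.8, 0.9])

for label, stats in (("before", before), ("after", after)):
    print(f"{label}: {stats['mean']:.2f} +/- {stats['stdev']:.2f} over {stats['runs']} runs")
```

Reporting the spread alongside the mean helps show whether a change to a skill is larger than ordinary run-to-run noise.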

What’s included

skill-creator (Skill): Create new skills, modify and improve existing skills, and measure skill performance. Use when users want to create a skill from scratch, edit or optimize an existing skill, run evals to test a skill…

More plugins

Superpowers

Core skills library for Claude Code: TDD, debugging, collaboration patterns, and proven techniques

Atlassian

Auto-connect

Search, read and update Jira, Confluence, Bitbucket, Loom and other Atlassian apps with your existing Atlassian permissions.

Supabase

Auto-connect

Manage databases, authentication, and storage

ElevenLabs

Manage your ElevenAgents voice agents in your chat

Vercel

Auto-connect

Analyze, debug, and manage projects and deployments

Linear

Auto-connect

Manage issues, projects, and team workflows in Linear
