Slack

Slack AI tools for users and developers: interact with your workspace via the Slack MCP server and use skills to develop Slack apps.

The Slack plugin connects Claude Cowork directly to your Slack workspace through the official Slack MCP (Model Context Protocol) server. Surface insights from live conversations, summarize channel activity, and draft structured updates where your team already collaborates. Analyze discussions, identify key themes, and turn what is said in Slack into shared, actionable messages without leaving your workflow.
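To make the connection concrete: MCP clients and servers exchange JSON-RPC 2.0 messages, and a client invokes a server tool with a tools/call request. Here is a minimal sketch of such a request. The helper tool_call, the tool name your_tool, and its your_argument argument are placeholders.

```python
import json


def tool_call(request_id: int, name: str, arguments: dict) -> str:
    """Hypothetical helper: serialize an MCP tools/call request as JSON-RPC 2.0."""
    return json.dumps({
        "jsonrpc": "2.0",
        "id": request_id,  # lets the client match the response to this request
        "method": "tools/call",
        "params": {"name": name, "arguments": arguments},
    })


# "your_tool" and "your_argument" are placeholders.
request = tool_call(1, "your_tool", {"your_argument": "Q3 planning"})
print(request)
```

In practice a client learns the real tool names and argument schemas by sending a tools/list request to the server first.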

Key capabilities include generating channel summaries and digests, surfacing discussions, drafting announcements and standups, and composing and editing messages to send in Slack. With Slack-native search and messaging built in, the plugin makes Slack the place where an agent's findings become work the whole team can see.
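As a rough picture of what a digest involves, the sketch below groups messages by channel and keeps the most active threads. It is not the plugin's method: ranking by reply count is a simple stand-in for model-written summaries, and the sample messages, their fields, and the build_digest helper are all hypothetical.

```python
from collections import defaultdict

# Assumption: made-up messages with a hypothetical shape, for illustration only.
messages = [
    {"channel": "#eng", "text": "Deploy moved to Thursday", "replies": 7},
    {"channel": "#eng", "text": "Lunch order", "replies": 0},
    {"channel": "#eng", "text": "Flaky test fixed", "replies": 1},
    {"channel": "#sales", "text": "Renewal call notes", "replies": 4},
]


def build_digest(items: list, top_n: int = 2) -> str:
    """Hypothetical helper: list the top_n most-replied messages per channel."""
    by_channel = defaultdict(list)
    for item in items:
        by_channel[item["channel"]].append(item)

    lines = []
    for channel in sorted(by_channel):  # alphabetical channel order
        lines.append(channel)
        # Reply count serves as a crude proxy for importance.
        ranked = sorted(by_channel[channel], key=lambda m: m["replies"], reverse=True)
        lines.extend(f"- {m['text']} (replies: {m['replies']})" for m in ranked[:top_n])
    return "\n".join(lines)


digest = build_digest(messages)
print(digest)
```

With the default of two messages per channel, the zero-reply lunch thread drops out of the #eng section.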

How to use:
After connecting your Slack workspace, ask about your channels and conversations in plain language. Try prompts like "Summarize the latest activity in #product", "Find discussions about Q3 planning", "Draft an announcement about the new release", "Generate my standup update from yesterday's activity", or "Create a digest of #eng and #sales this week". The plugin handles authentication, permissions, and Slack formatting automatically.
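Formatting needs handling because Slack's mrkdwn syntax differs from standard Markdown: bold uses single asterisks, links are written as an angle-bracketed URL and label, and the characters &, <, and > must be escaped. A minimal sketch of that translation follows; the to_mrkdwn helper and the example URL are hypothetical, it covers only these three rules, and it is not the plugin's own converter.

```python
import re


def to_mrkdwn(text: str) -> str:
    """Hypothetical helper: convert a small Markdown subset to Slack mrkdwn."""
    # Escape control characters first, so the link brackets added below survive.
    text = text.replace("&", "&amp;").replace("<", "&lt;").replace(">", "&gt;")
    # [label](url) becomes <url|label>
    text = re.sub(r"\[([^\]]+)\]\(([^)\s]+)\)", r"<\2|\1>", text)
    # **bold** becomes *bold*
    return re.sub(r"\*\*(.+?)\*\*", r"*\1*", text)


# Assumption: sample draft text with a placeholder URL.
draft = "**v2** is out: see [notes](https://example.com/notes) for Q&A"
formatted = to_mrkdwn(draft)
print(formatted)
# prints: *v2* is out: see <https://example.com/notes|notes> for Q&amp;A
```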

Other plugins

Frontend Design

Frontend design skill for UI/UX implementation

Superpowers

Core skills library for Claude Code: TDD, debugging, collaboration patterns, and proven techniques

Code Review

Automated code review for pull requests using multiple specialized agents with confidence-based scoring

Context7

Upstash Context7 MCP server for up-to-date documentation lookup. Connects to Context7's hosted remote MCP server (https://mcp.context7.com/mcp), with no local Node.js or npx required, to pull version-specific documentation and code examples directly from source repositories into your LLM context. Authenticate with Context7 when prompted.

Code Simplifier

Agent that simplifies and refines code for clarity, consistency, and maintainability while preserving functionality

Playwright

Microsoft's MCP server for browser automation and end-to-end testing. Enables Claude to interact with web pages, take screenshots, fill forms, click elements, and run automated browser tests.
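The Context7 entry in this list needs no local Node.js or npx because the client reaches a hosted server by URL instead of launching a process. As a sketch, a client configuration for such a server might look like the one generated here. Only the URL comes from the listing; the mcpServers, type, and url keys and the context7 label are assumptions, since configuration formats vary by client.

```python
import json

# Assumption: key names and the "context7" label follow a common MCP client
# layout; check your client's documentation for its exact schema.
config = {
    "mcpServers": {
        "context7": {
            "type": "http",  # remote server: no local command to launch
            "url": "https://mcp.context7.com/mcp",
        }
    }
}

config_json = json.dumps(config, indent=2)
print(config_json)
```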