Slack

Send messages, create canvases, and fetch Slack data

Connect Claude to Slack to share messages and create canvases directly, simplifying collaboration and boosting productivity. Search and retrieve messages, channels, threads, files, and users so that Claude has the context it needs to streamline your work.

Tools

  • slack_send_message
  • slack_search_public_and_private
  • slack_search_users
  • slack_search_channels
  • slack_search_public
  • slack_read_channel
  • slack_read_thread
  • slack_create_canvas
  • slack_update_canvas
  • slack_read_canvas
  • slack_read_user_profile

Only use plugins from developers you trust. Anthropic does not control which tools developers make available and cannot verify that they will work as intended or that they won’t change.
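
Because a plugin's tools can change, one way to notice is to keep the list you reviewed and compare it with what the plugin reports later. The following is a minimal sketch, assuming you can obtain the current tool names as strings. The reviewed names are the ones listed on this page; `REVIEWED_TOOLS`, `diff_tools`, `reported`, and `example_new_tool` are hypothetical names and are not part of any Slack or Anthropic API.

```python
# Tool names copied from the Tools list on this page.
REVIEWED_TOOLS = frozenset({
    "slack_send_message",
    "slack_search_public_and_private",
    "slack_search_users",
    "slack_search_channels",
    "slack_search_public",
    "slack_read_channel",
    "slack_read_thread",
    "slack_create_canvas",
    "slack_update_canvas",
    "slack_read_canvas",
    "slack_read_user_profile",
})


def diff_tools(current, reviewed=REVIEWED_TOOLS):
    """Hypothetical helper: report tool names added or removed since review."""
    current = set(current)
    return {
        "added": sorted(current - reviewed),    # present now, never reviewed
        "removed": sorted(reviewed - current),  # reviewed, no longer present
    }


# Assumption: a made-up later listing that drops one tool and adds another.
reported = (REVIEWED_TOOLS - {"slack_read_canvas"}) | {"example_new_tool"}
print(diff_tools(reported))
# {'added': ['example_new_tool'], 'removed': ['slack_read_canvas']}
```

This check compares names only, so it would not catch a tool that keeps its name but changes its behavior.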

Other plugins

Microsoft 365

Access SharePoint, OneDrive, Outlook, and Teams directly in Claude

By Anthropic

ClickUp

Auto-connect

Project management and collaboration for teams and agents

By ClickUp

Google Drive

Search, read, and upload files instantly

By Google

Gmail

Draft replies, summarize threads, and search your inbox

By Google

Notion

Auto-connect

Connect your Notion workspace to search it, update it, and power workflows across tools

By Notion

Atlassian

Auto-connect

Search, read, and update Jira, Confluence, Bitbucket, Loom, and other Atlassian apps with your existing Atlassian permissions

By Atlassian
