SlickTrip

Search flights, hotels and seats, then get alerted the moment a price drops.

SlickTrip watches travel prices so you do not have to refresh a search.

Search flights and hotels with live prices, see the cheapest days for a route on a calendar, look up which seats are still open on a specific flight, and read a trip someone shared with you.

Then set an alert and SlickTrip keeps checking on its own. An alert can watch a specific fare, a hotel stay, a single seat or a row with two seats together, or a bucket-list route or place with flexible dates and a price you are willing to pay. When the price drops or a seat opens, SlickTrip emails or texts you.

At any time you can ask what you are tracking, change an alert's price threshold or notification channel, stop an alert, or share a trip as a link. Connecting requires a free SlickTrip account (Google, Apple or email). After that, search, alerts and saved lists all work right inside Claude.

SlickTrip does not sell tickets and takes no payment. When you are ready to buy, it lists the sellers currently offering that itinerary or stay and hands you to the airline's or seller's own checkout.

Tools

  • search_flights
  • track_flight
  • price_calendar
  • search_hotels
  • explore_destinations
  • add_flight_bucket_list
  • track_hotel
  • seat_availability
  • booking_options
  • search_return_flights
  • track_seats
  • hotel_booking_options
  • hotel_details
  • hotel_price_calendar
  • add_hotel_bucket_list
  • flight_lookup
  • route_airlines
  • find_places
  • recent_deals
  • check_my_watches
  • watch_list
  • watch_details
  • watch_change
  • watch_stop

Only use plugins from developers you trust. Anthropic does not control which tools developers make available and cannot verify that they will work as intended or that they won’t change.
