SlidesGPT

Make presentations and slides, then export them to PowerPoint

Use SlidesGPT to generate presentations with AI. First, name the topic of your presentation. SlidesGPT then generates the slides. Finally, you can export the result to PowerPoint. Available features include generating a structure and outline for a presentation; choosing layouts and themes; refining slide content in a chat-based conversation; exporting and downloading as PowerPoint, Google Slides, or PDF; and more.

Tools

  • create_slides
  • apply_theme

Only use plugins from developers you trust. Anthropic does not control which tools developers make available and cannot verify that they will work as intended or that they won’t change.

Google Drive

Search, read, and upload files instantly

By Google

Microsoft 365

Access SharePoint, OneDrive, Outlook, and Teams directly in Claude

By Anthropic

Slack

Auto-connect

Send messages, create canvases, and fetch Slack data

By Slack

Notion

Auto-connect

Connect your Notion workspace to search, update, and power workflows across tools

By Notion

Atlassian

Auto-connect

Search, read, and update Jira, Confluence, Bitbucket, Loom, and other Atlassian apps with your existing Atlassian permissions

By Atlassian

Linear

Auto-connect

Manage issues, projects, and team workflows in Linear

By Linear (Linear Orbit, Inc.)
