Slideworks

Build consulting-grade PowerPoint decks from Slideworks' curated library. The plugin browses the library's reference slides and core layouts for each slide, renders the deck on the Slideworks master, and inserts it once.

What’s included

  • Slideworks: Connects to mcp.slideworks.io

  • slideworks-deck: Build consulting-grade PowerPoint slides and decks with the Slideworks connector, which picks curated layouts on the Slideworks master and renders them. Use whenever the user asks for a deck, presenta…

Canva

Auto-connect

Search, create, autofill, and export Canva designs

Figma

Auto-connect

Generate diagrams and better code from Figma context

Frontend Design

Frontend design skill for UI/UX implementation

vidIQ

Research and create for YouTube, Instagram & TikTok

Adobe

Design, combine, and edit with Adobe pro tools

Design

Accelerate design workflows from exploration to pixel-perfect specs: critique, design system management, UX writing, accessibility audits, research synthesis, and dev handoff.
