Slint AI Plugins

Enhances Claude's ability to work with, debug, and build Slint GUI applications

  • Developer tier: Verified (verified plugins come from developers whose identity Anthropic has verified)
  • Categories: Engineering, Code

What’s included

  • Slint Docs: Connects to docs.slint.dev

  • slint: Use when writing, editing, debugging, or reviewing `.slint` UI code, or when wiring it to Rust/C++/JS/Python. Covers the Slint language, layout, compile-time gotchas, interop, and the MCP server for runtime chec…

Other plugins

Superpowers

Core skills library for Claude Code: TDD, debugging, collaboration patterns, and proven techniques

Supabase

Auto-connect

Manage databases, authentication, and storage

Cloudflare

Build websites and applications, and manage your Cloudflare account

Playwright

Browser automation and end-to-end testing MCP server by Microsoft. Enables Claude to interact with web pages, take screenshots, fill forms, click elements, and perform automated browser testing workflows.

Atlassian

Auto-connect

Search, read and update Jira, Confluence, Bitbucket, Loom and other Atlassian apps with your existing Atlassian permissions.

Figma

Auto-connect

Generate diagrams and better code from Figma context
