Small Business

Pre-built workflows to help you run and grow your small business. Supports most of the tools you already use. You approve every step that touches money or customers. Install it, then ask Claude to help you get onboarded.

Claude for Small Business gives you 43 ready-to-run workflows for operating and growing your business, inside the tools you already use. Describe the job in plain English or run a command, and Claude does the work. Every workflow starts in approval mode: Claude drafts and stages the work, and nothing sends, posts, or pays until you say so. Once you trust a workflow, you can let it run on its own schedule. Full spec here: https://academy.claude.com/tutorials/how-to-install-the-claude-for-small-business-plugin

Run the business

- /monday-brief: puts cash, sales, pipeline, your calendar, and the one thing that most needs you on one page

- /close-month: reconciles your books against your payment processors and writes the close packet for your accountant

- /plan-payroll: checks that you'll have the cash, chases overdue invoices, and gets the payroll run ready for you to submit

- /pay-the-bills, /restock, and /tax-prep: handle bills, reorders, and quarterly taxes or 1099s

Grow the business

- /speed-to-lead: answers new inquiries on nights and weekends with real meeting times and logs them to your CRM

- /grow-pipeline and /call-list: find prospects that look like your best customers, write outreach in your voice, and tell you who to call today

- /marketing-monday: tells you what's working, what customers are saying, and what competitors changed

- Ask Claude to "turn this into a proposal," "plan next week's content," or "win back customers who stopped buying"

Make it yours

Run /smb-onboard (or say "set me up") and Claude learns your business and helps you connect your tools. If a tool you rely on doesn't have a connector, `build-connector` links it through Zapier. `build-agent` turns a task you do by hand every week into a workflow you can run by name or on a schedule.

Connectors

Works with 37 partner connectors, including Intuit QuickBooks, PayPal, HubSpot, Shopify, Salesforce, Gusto, Square, Stripe, Xero, Canva, Docusign, Google Workspace, Microsoft 365, Slack, and Zapier. No connectors? Upload a spreadsheet or statement and most workflows still run.

What’s included

  • `ad-manager`: The ads consultant that becomes an ads agent. Reads paid-ad performance natively through the TikTok Ads connector, or via a build-connector Zapier connection for other ad platforms, explains in plain…
  • `ap-processor`: Works the bill pile end to end: reads bills and vendor statements out of the AP inbox or from uploaded PDFs and phone photos, pulls out vendor, amount, due date, and line detail, codes each one to the…
  • `brand-style`: Sets and updates the owner's brand look and output preferences, which every page and document the plugin produces then follows automatically. Captures the brand from a pasted website link or a plain-w…
  • `build-agent`: Turns a task the owner keeps doing by hand into a named, reusable skill they can trigger by name or put on a schedule. Watches them do it once or listens to them describe it, works out what varies and…
  • `build-connector`: Gets Claude talking to a tool nobody built an official connector for. Works out what the system is, checks the Claude connector directory for an existing connector first, and when there isn't one conn…
  • `business-pulse`: Produces a one-page cross-functional business snapshot for SMB owners: cash position (the ledger: MYOB, NetSuite, QuickBooks, Xero, or Zoho Books), sales trend (PayPal/Square/Stripe), pipeline moveme…

ClickUp

Auto-connect

Project management & collaboration for teams & agents

monday.com

Auto-connect

monday.com project management & CRM for projects, tasks, portfolios, boards, workflows, milestones, dependencies, forms, dashboards, cross-project portfolio status, and critical paths.

Microsoft 365

Access SharePoint, OneDrive, Outlook, and Teams directly in Claude

Slack

Auto-connect

Send messages, create canvases, and fetch Slack data

Notion

Auto-connect

Connect your Notion workspace to search, update, and power workflows across tools

Atlassian

Auto-connect

Search, read and update Jira, Confluence, Bitbucket, Loom and other Atlassian apps with your existing Atlassian permissions.
