SmartBear

Connects Claude to SmartBear tools, including BearQ, BugSnag, Collaborator, PactFlow, QMetry, QTM4J, Reflect, Swagger and Zephyr, through the SmartBear MCP server.

What’s included

SmartBear (connector, runs on your computer)
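
As a rough illustration of how a client finds out which tools a local MCP server offers, here is a minimal sketch of the opening messages. It assumes the connector uses MCP's stdio transport (newline-delimited JSON-RPC 2.0), which this listing does not state. The protocol version, the client name and version, and both helper functions are assumptions for illustration, not SmartBear's or Claude's implementation.

```python
import json


def encode(message):
    """Hypothetical helper: serialize one JSON-RPC message as a single line."""
    return json.dumps(message, separators=(",", ":")) + "\n"


def discovery_messages(protocol_version="2025-06-18"):  # assumed version
    """Hypothetical helper: build the handshake and tool-listing messages."""
    return [
        # Request: open the session and describe the client.
        {
            "jsonrpc": "2.0",
            "id": 1,
            "method": "initialize",
            "params": {
                "protocolVersion": protocol_version,
                "capabilities": {},
                # Hypothetical client name and version.
                "clientInfo": {"name": "example-client", "version": "0.1.0"},
            },
        },
        # Notification: carries no "id", so the server sends no reply.
        {"jsonrpc": "2.0", "method": "notifications/initialized"},
        # Request: ask the server which tools it exposes.
        {"jsonrpc": "2.0", "id": 2, "method": "tools/list"},
    ]


# Assumes stdio transport: each line would be written to the server's stdin.
lines = [encode(message) for message in discovery_messages()]
print("".join(lines), end="")
```

The sketch only builds and prints the messages. A real client would wait for the `initialize` response before sending the remaining two.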

Supabase

Auto-connect

Manage databases, authentication, and storage

Vercel

Auto-connect

Analyze, debug, and manage projects and deployments

Atlassian

Auto-connect

Search, read and update Jira, Confluence, Bitbucket, Loom and other Atlassian apps with your existing Atlassian permissions.

Superpowers

Core skills library for Claude Code: TDD, debugging, collaboration patterns, and proven techniques

Linear

Auto-connect

Manage issues, projects, and team workflows in Linear

Cloudflare

Build websites and applications, and manage your Cloudflare account
