SmartBear MCP

Model Context Protocol (MCP) server that gives AI assistants access to SmartBear tools, including BugSnag, PactFlow, QMetry, Reflect, Swagger, Zephyr, and QTM4J.

Google Drive

Search, read, and upload files instantly

By Google

Gmail

Draft replies, summarize threads, and search your inbox

By Google

Google Calendar

Manage your schedule and coordinate meetings effortlessly

By Google

Microsoft 365

Access SharePoint, OneDrive, Outlook, and Teams directly in Claude

By Anthropic

Canva

Auto-connect

Search, create, autofill, and export Canva designs

By Canva

Slack

Auto-connect

Send messages, create canvases, and fetch Slack data

By Slack
