Smarter Drafter

Draft client-ready legal documents from your firm's approved templates, inside Claude.

Smarter Drafter MCP connects Claude to your firm's document automation engine, so you can draft client- and courtroom-ready documents through natural conversation. Describe what you need in a prompt. Claude identifies the right automation in your Smarter Drafter account, retrieves its full field schema, and asks only the questions required to complete it. Your answers flow directly into Smarter Drafter's assembly engine, and the finished document is returned in the conversation as a PDF, DOCX, or EML file.

Every word in the output comes from your firm's approved precedents. Claude gathers the information and selects the template, but Smarter Drafter always generates the document deterministically, producing the same result as completing the form manually. No hallucinated clauses, no fabricated citations.

Tools

  • create_submission
  • get_fields_by_form
  • get_submission_generated_documents_url
  • search_forms
  • submit_submission
  • update_submission_answer

Only use plugins from developers you trust. Anthropic does not control which tools developers make available and cannot verify that they will work as intended or that they won’t change.
