Smartling

Translate content and manage Smartling projects, jobs, and quality issues directly from your AI assistant.

Smartling is a cloud-based translation management platform that global brands use to translate content and manage its localized versions at scale. This Model Context Protocol (MCP) server brings Smartling's translation and localization tools directly into your AI assistant.

What you can do:

- Translate text instantly using Smartling's machine translation (MT) API, applying your glossary, style guide, and preferred terminology

- Search, tag, and review strings across your projects

- Create, monitor, and manage translation jobs: add or remove content, authorize work, and review job history

- Raise, track, and resolve the string issues and quality questions exchanged between reviewers and linguists

- Look up glossaries, style guides, translation memory, and linguistic packages to check terminology and brand voice

- Review vendor and translator assignments, word count reports, and workflow details

- List projects, users, and accounts across your Smartling organization

Who it's for:

Localization managers, project managers, and engineers who already work in Smartling and want fast answers or bulk actions without leaving their AI assistant, such as checking a job's status, triaging quality issues, pulling a report, or getting an instant translation.

Tools

- smartling_execute_read_only_tool
- smartling_execute_write_tool
- smartling_get_tools_definition
- smartling_list_skills
- smartling_list_tools
- smartling_load_skill
- smartling_search_tools

Only use plugins from developers you trust. Anthropic does not control which tools developers make available and cannot verify that they will work as intended or that they won’t change.
