Smartsheet

Analyze and manage Smartsheet data with Claude

Make Smartsheet a native part of your AI workflow. Ask Claude to analyze project timelines and create graphs that summarize your sheet data, all through conversation. The Smartsheet connector eliminates manual data entry and repetitive updates, so you can focus on decisions while Claude handles the details. Manage projects with AI that understands your Smartsheet data and can act on it.

Tools

  • search
  • list_workspaces
  • get_sheet_summary
  • add_rows
  • update_rows
  • delete_rows
  • get_columns
  • add_columns
  • update_column
  • delete_column
  • browse_workspace
  • browse_folder
  • create_workspace
  • get_cell_history
  • get_sheet_version
  • add_comment
  • update_comment
  • delete_comment
  • get_discussion
  • delete_discussion
  • list_discussions
  • create_discussion
  • list_dashboards
  • get_dashboard
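The tool names suggest a split between tools that read Smartsheet data and tools that change it. The following is a minimal sketch of that split, assuming each name's leading verb reflects what the tool does; the listing gives names only, so it does not confirm this. The categories and the classify helper are hypothetical and not part of the connector.

```python
from collections import defaultdict

# Tool names copied from the listing.
TOOLS = [
    "search", "list_workspaces", "get_sheet_summary", "add_rows",
    "update_rows", "delete_rows", "get_columns", "add_columns",
    "update_column", "delete_column", "browse_workspace", "browse_folder",
    "create_workspace", "get_cell_history", "get_sheet_version",
    "add_comment", "update_comment", "delete_comment", "get_discussion",
    "delete_discussion", "list_discussions", "create_discussion",
    "list_dashboards", "get_dashboard",
]

# Assumption: the leading verb indicates the tool's effect on data.
# These category labels are hypothetical, not defined by Smartsheet.
VERB_CATEGORY = {
    "search": "read", "list": "read", "get": "read", "browse": "read",
    "add": "write", "update": "write", "create": "write",
    "delete": "delete",
}


def classify(tool: str) -> str:
    """Hypothetical helper: map a tool name to a category by its first word."""
    verb = tool.split("_", 1)[0]
    # Unrecognized verbs are reported as "unknown" rather than assumed safe.
    return VERB_CATEGORY.get(verb, "unknown")


# Group the listed tools by category, preserving their listed order.
groups = defaultdict(list)
for name in TOOLS:
    groups[classify(name)].append(name)

for category, names in groups.items():
    print(category, len(names))
# read 12
# write 8
# delete 4
```

Under that assumption, half of the 24 tools only read data, while the other half add, update, create, or delete it.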

Only use plugins from developers you trust. Anthropic does not control which tools developers make available and cannot verify that they will work as intended or that they won’t change.

Atlassian

Auto-connect

Search, read and update Jira, Confluence, Bitbucket, Loom and other Atlassian apps with your existing Atlassian permissions.

By Atlassian

HubSpot

Auto-connect

CRM context for every answer, insight, and action

By HubSpot

Linear

Auto-connect

Manage issues, projects & team workflows in Linear

By Linear (Linear Orbit, Inc.)

Asana

Auto-connect

Connect to Asana to coordinate tasks, projects, and goals

By Asana

ClickUp

Auto-connect

Project management & collaboration for teams & agents

By ClickUp

monday.com

Auto-connect

monday.com project management & CRM for projects, tasks, portfolios, boards, workflows, milestones, dependencies, forms, dashboards, cross-project portfolio status, and critical paths.

By monday.com
