Smooth UX

Make a web app feel responsive: visible feedback on every click (pressed, busy, done), optimistic UI that reverts on failure, content-shaped skeletons, instant route feedback, and cheap motion. For React and Next.js front ends.
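
One way to picture the pressed, busy, done cycle is as a small state machine. This is a minimal sketch, not the plugin's own code: the `idle` phase, the event names, `buttonReducer`, and `buttonProps` are all hypothetical names chosen for illustration.

```typescript
// Assumption: "idle" is added as the resting phase; event names are hypothetical.
type Phase = "idle" | "pressed" | "busy" | "done";
type ButtonEvent =
  | "pointerDown"
  | "pointerLeave"
  | "click"
  | "resolve"
  | "reject"
  | "reset";

// Allowed transitions per phase; any event not listed leaves the phase unchanged.
const transitions: Record<Phase, Partial<Record<ButtonEvent, Phase>>> = {
  // Keyboard activation fires a click with no preceding pointer event.
  idle: { pointerDown: "pressed", click: "busy" },
  pressed: { pointerLeave: "idle", click: "busy" },
  busy: { resolve: "done", reject: "idle" },
  done: { reset: "idle" },
};

// Hypothetical pure reducer with the (state, action) => state shape.
function buttonReducer(phase: Phase, event: ButtonEvent): Phase {
  return transitions[phase][event] ?? phase;
}

// Hypothetical helper: attributes to spread onto a <button> for styling and accessibility.
function buttonProps(phase: Phase) {
  return {
    "data-phase": phase, // CSS hook, e.g. button[data-phase="pressed"]
    "aria-busy": phase === "busy",
    disabled: phase === "busy", // blocks a second submit while work is in flight
  };
}
```

Because the reducer is pure, it could be passed to React's `useReducer`, with `click` dispatched before the request starts, `resolve` or `reject` when it settles, and `reset` after a short timer.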

  • Developer tier: Verified (verified plugins come from developers whose identity Anthropic has verified)
  • Made by: Thinh Le
  • Categories: Engineering, Code

What’s included

smooth-ux (Skill): Make a web app feel responsive and alive. Every click answers (pressed, busy, done), predictable actions update optimistically and revert on failure, slow data shows content-shaped skeletons, route ch…
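
The "update optimistically and revert on failure" pattern can be sketched as snapshot, predict, commit, and roll back. This is a framework-free sketch under stated assumptions, not the skill's implementation: `runOptimistic`, `Post`, and `toggleLike` are hypothetical, and it assumes only one request per piece of state is in flight at a time.

```typescript
// Hypothetical example state: a post with a like toggle.
type Post = { liked: boolean; likes: number };

// A predictable action: the likely result is known before the server answers.
function toggleLike(post: Post): Post {
  return { liked: !post.liked, likes: post.likes + (post.liked ? -1 : 1) };
}

// Hypothetical helper. Assumption: no overlapping calls for the same state.
// Resolves to true if the commit succeeded, false if the change was reverted.
async function runOptimistic<S>(
  get: () => S,
  set: (next: S) => void,
  predict: (current: S) => S,
  commit: (predicted: S) => Promise<S>,
): Promise<boolean> {
  const snapshot = get(); // remembered so a failure can be undone
  const predicted = predict(snapshot);
  set(predicted); // shown immediately, before any network round trip
  try {
    set(await commit(predicted)); // the server's answer replaces the guess
    return true;
  } catch {
    set(snapshot); // revert to the state from before the action
    return false;
  }
}
```

The boolean result lets the caller show an error message after a revert. If requests can overlap, restoring an old snapshot may discard a newer change, so the control would need to be disabled while busy or the updates queued.
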

Other plugins

Superpowers

Core skills library for Claude Code: TDD, debugging, collaboration patterns, and proven techniques

Supabase

Auto-connect

Manage databases, authentication, and storage

Playwright

Browser automation and end-to-end testing MCP server by Microsoft. Enables Claude to interact with web pages, take screenshots, fill forms, click elements, and perform automated browser testing workflows.

Cloudflare

Build websites and applications, and manage your Cloudflare account

Atlassian

Auto-connect

Search, read and update Jira, Confluence, Bitbucket, Loom and other Atlassian apps with your existing Atlassian permissions.

Figma

Auto-connect

Generate diagrams and better code from Figma context
