Snagajob

Find your next job.

Find hourly jobs on Snagajob without leaving the chat. Search by job title, location, or industry and browse listings from employers actively hiring near you. View job details, pay, and shift information, then head to Snagajob to apply when you're ready.

With Snagajob in the conversation, you can:

  • Search for hourly and part-time jobs near you
  • Filter by location, industry, and job type
  • View pay, hours, and employer details
  • Jump to Snagajob to apply in seconds

Whether you're looking for a first job, a side gig, or a full-time hourly role, Snagajob connects you to opportunities fast.

Tools

  • get_job_details
  • search_jobs

Only use plugins from developers you trust. Anthropic does not control which tools developers make available and cannot verify that they will work as intended or that they won’t change.

Indeed

Search for jobs on Indeed

By Indeed

Upwork

Post jobs, hire talent, or find work

By Upwork

ZipRecruiter

Search ZipRecruiter jobs and apply without leaving Claude. Find remote, part-time, and full-time jobs near you.

By ZipRecruiter Inc.

Dice

Find active tech jobs on Dice

By Dice.com

BoardWise

Calm board-defense guidance for licensed pros.

By BoardWise

Google Drive

Search, read, and upload files instantly

By Google
