Snapchat Ads – Automations.app

12 Snapchat Ads skills for campaign planning, vertical creative, targeting, pacing, Snap Pixel and Conversions API QA, reporting, testing, and optimization.

What’s included

  • snapchat-ads-api-report-plan: Draft Snapchat Marketing API reporting requests and check stats grain, windows, pagination, and spend units.
  • snapchat-ads-app-measurement: Review Snapchat Ads app acquisition, install-to-event funnel, and app attribution setup from aggregate reports.
  • snapchat-ads-audience-review: Review Snapchat Ads ad-set audiences for overlap, prospecting, retargeting, and test design.
  • snapchat-ads-campaign-planning: Turn a business goal into a Snapchat Ads campaign brief with an objective, ad-set optimization goal, KPI, and landing experience.
  • snapchat-ads-commerce-catalog: Review Snapchat Ads commerce feed health, Collection Ads concepts, and product-level results.
  • snapchat-ads-creative-direction: Draft or review Snapchat Ads creative, hooks, scripts, and format choices for mobile-first ads.
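
The reporting checks named for snapchat-ads-api-report-plan (grain, windows, pagination, spend units) can be illustrated with a minimal sketch. It is not the skill's implementation or the Marketing API's response format: the functions, the field names (rows, next, grain, window, spend_micros), the field values, and the sample figures are all hypothetical, and it assumes spend is reported in micro-currency.

```python
from decimal import Decimal

# Assumption: spend arrives in micro-currency (1,000,000 micros = 1 currency unit).
MICROS_PER_UNIT = Decimal(1_000_000)


def iter_rows(fetch, cursor):
    """Hypothetical helper: yield rows from every page until no next cursor remains."""
    while cursor:
        page = fetch(cursor)
        yield from page["rows"]
        cursor = page.get("next")  # hypothetical field; absent on the last page


def total_spend(rows, grain, window):
    """Hypothetical helper: sum spend, rejecting rows with another grain or window."""
    micros = 0
    for row in rows:
        if (row["grain"], row["window"]) != (grain, window):
            raise ValueError(f"unexpected grain or window: {row}")
        micros += row["spend_micros"]
    # Sum integers first and convert once, so no rounding happens per row.
    return Decimal(micros) / MICROS_PER_UNIT


# Made-up pages standing in for API responses.
pages = {
    "page-1": {
        "rows": [{"grain": "day", "window": "7d", "spend_micros": 12_500_000}],
        "next": "page-2",
    },
    "page-2": {
        "rows": [{"grain": "day", "window": "7d", "spend_micros": 7_250_000}],
    },
}

spend = total_spend(iter_rows(pages.__getitem__, "page-1"), "day", "7d")
print(spend)  # 19.75
```

Stopping after the first page would understate spend, and adding daily rows to a total row for the same period would double-count it, so the sketch reads every page and fails on a mismatch.
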

Shopify

Build, manage, and analyze your Shopify store

Metricool Social Media Management

Schedule posts, and analyze and manage social media with AI

Windsor.ai

Report on Instagram, Meta Ads, Google Ads, Google Analytics, Google Search Console, Google Business Profile, YouTube, TikTok, LinkedIn, and 350+ sources, and manage ads and posts.

Small Business

Pre-built workflows to help you run and grow your small business. Supports most of the tools you already use. You approve every step that touches money or customers. Install the plugin, then ask Claude to help you get onboarded.

Windsor.ai for Social Media

Analyze and post organic social content across Instagram, Facebook, TikTok, YouTube, LinkedIn, Threads and Google Business Profile. Reply to comments and reviews, update videos and listings.

Realize Plugin

Use natural language to query Realize campaigns, pull performance reports, and create or update campaigns, ad items, and conversion rules. Powered by the Realize remote MCP server.
