Snapchat Ads by Markifact

Create, manage and report on Snapchat Ads in Claude. Markifact's Snapchat Ads MCP builds campaigns, ad squads and ads (image, video, story and collection); manages budgets, audiences and lead forms; and pulls reports. Every change waits for your approval.
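
The approval step can be pictured as a gate between a proposed change and the account it would modify. This is a minimal sketch of that pattern, not Markifact's implementation: BudgetChange, apply_if_approved, the in-memory budgets dictionary and the sample values are all hypothetical.

```python
from dataclasses import dataclass
from typing import Callable, Dict


@dataclass(frozen=True)
class BudgetChange:
    """Hypothetical proposed edit to one ad squad's daily budget."""
    ad_squad: str
    new_daily_budget: float


def apply_if_approved(
    budgets: Dict[str, float],
    change: BudgetChange,
    approve: Callable[[str], bool],
) -> bool:
    """Hypothetical gate: write the change only if `approve` returns True."""
    old = budgets.get(change.ad_squad)
    summary = f"{change.ad_squad}: daily budget {old} -> {change.new_daily_budget}"
    if not approve(summary):
        return False  # Rejected: budgets is left untouched.
    budgets[change.ad_squad] = change.new_daily_budget
    return True


# Assumption: a dictionary stands in for the real ad account.
budgets = {"squad-a": 50.0}
change = BudgetChange("squad-a", 75.0)

# The lambdas stand in for a person answering the approval prompt.
rejected = apply_if_approved(budgets, change, lambda summary: False)
accepted = apply_if_approved(budgets, change, lambda summary: True)
print(rejected, accepted, budgets)  # False True {'squad-a': 75.0}
```

Building the summary before any write means the reviewer sees both the old and the new value, and a rejection needs no rollback.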

Other plugins

Frontend Design

Frontend design skill for UI/UX implementation

Superpowers

Core skills library for Claude Code: test-driven development (TDD), debugging, collaboration patterns, and proven techniques

Code Review

Automated code review for pull requests, using multiple specialized agents and confidence-based scoring
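
One plausible way to combine several agents with confidence scores is to pool their findings and report only those above a cutoff. The sketch below assumes a 0 to 100 scale and a threshold of 80; Finding, filter_findings and the sample findings are hypothetical and are not the plugin's API.

```python
from dataclasses import dataclass
from typing import Dict, Iterable, List, Tuple


@dataclass(frozen=True)
class Finding:
    """Hypothetical issue reported by one review agent."""
    path: str
    line: int
    message: str
    confidence: int  # Assumption: scored from 0 to 100.


def filter_findings(
    per_agent: Iterable[List[Finding]],
    threshold: int = 80,  # Assumption: illustrative cutoff.
) -> List[Finding]:
    """Merge identical findings, then drop those below the threshold."""
    best: Dict[Tuple[str, int, str], Finding] = {}
    for findings in per_agent:
        for finding in findings:
            key = (finding.path, finding.line, finding.message)
            # When agents report the same issue, keep the highest score.
            if key not in best or finding.confidence > best[key].confidence:
                best[key] = finding
    kept = [f for f in best.values() if f.confidence >= threshold]
    return sorted(kept, key=lambda f: f.confidence, reverse=True)


# Hypothetical output from two specialized agents.
style_agent = [
    Finding("app.py", 10, "unused variable", 40),
    Finding("app.py", 22, "possible None dereference", 70),
]
bug_agent = [Finding("app.py", 22, "possible None dereference", 90)]

reported = filter_findings([style_agent, bug_agent])
print([(f.line, f.confidence) for f in reported])  # [(22, 90)]
```

Raising the threshold trades missed issues for fewer false positives in the review.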

Context7

Upstash Context7 MCP server for up-to-date documentation lookup. Connects to Context7's hosted remote MCP server (https://mcp.context7.com/mcp) to pull version-specific documentation and code examples directly from source repositories into your LLM context. No local Node.js or npx is required. Authenticate with Context7 when prompted.
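
Because the server is hosted, a client entry needs only a URL rather than a local command to launch. A minimal sketch, assuming the client reads a JSON file with "mcpServers", "type" and "url" keys; those keys, the entry name "context7" and the helper remote_server_entry are assumptions, so check your client's documentation. Only the URL comes from the listing.

```python
import json


def remote_server_entry(name: str, url: str) -> dict:
    """Hypothetical helper that builds a config entry for a remote MCP server."""
    # Assumption: the client accepts these key names for HTTP servers.
    return {"mcpServers": {name: {"type": "http", "url": url}}}


# No launch command appears in the entry, since nothing runs locally.
config = remote_server_entry("context7", "https://mcp.context7.com/mcp")
config_json = json.dumps(config, indent=2)
print(config_json)
```

The sketch stores no credentials, since authentication happens when Context7 prompts for it.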

Code Simplifier

Agent that simplifies and refines code for clarity, consistency, and maintainability while preserving functionality

Playwright

Microsoft's MCP server for browser automation and end-to-end testing. Enables Claude to interact with web pages, take screenshots, fill forms, click elements, and run automated browser testing workflows.
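
MCP clients invoke such actions as JSON-RPC 2.0 "tools/call" requests. This sketch only builds the messages for a two-step workflow (open a page, take a screenshot) and does not send them. The tool names browser_navigate and browser_take_screenshot and their arguments are assumptions to confirm against the server's tool list; tool_call and the example URL are hypothetical.

```python
import itertools
import json

# JSON-RPC requests carry an id so responses can be matched to them.
_request_ids = itertools.count(1)


def tool_call(name: str, arguments: dict) -> dict:
    """Hypothetical helper that builds one MCP tools/call request."""
    return {
        "jsonrpc": "2.0",
        "id": next(_request_ids),
        "method": "tools/call",
        "params": {"name": name, "arguments": arguments},
    }


# Assumption: tool names and argument shapes; verify with tools/list.
workflow = [
    tool_call("browser_navigate", {"url": "https://example.com"}),
    tool_call("browser_take_screenshot", {}),
]

for request in workflow:
    print(json.dumps(request))
```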