SNOMED CT Terminology

Search, validate, and expand SNOMED CT concepts directly from SNOMED International

SNOMED CT is the world's most comprehensive clinical terminology, used in electronic health records across more than 80 countries. This connector gives Claude direct access to it through SNOMED International's terminology server.

Use it to look up concepts by code or name, validate that a code exists and is active, test subsumption (whether one concept is a subtype of another), navigate the hierarchy (ancestors, children, descendants), and expand value sets using Expression Constraint Language (ECL). It works across all SNOMED CT editions available on the connected backend, including the International, US, and Australian editions.
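
To show how hierarchy navigation, subsumption, and ECL expansion relate, here is a minimal sketch over a five-concept toy graph. The codes are real SNOMED CT identifiers, but the is-a links are simplified (intermediate concepts and extra parents are omitted), the function names are hypothetical, and only five ECL operators are handled. It illustrates the concepts and is not the connector's code.

```python
# Assumption: simplified is-a links (child -> parents), not the full SNOMED CT hierarchy.
PARENTS = {
    "404684003": set(),         # Clinical finding (treated as the root here)
    "64572001": {"404684003"},  # Disease
    "73211009": {"64572001"},   # Diabetes mellitus
    "46635009": {"73211009"},   # Type 1 diabetes mellitus
    "44054006": {"73211009"},   # Type 2 diabetes mellitus
}


def ancestors(code: str) -> set:
    """Hypothetical helper: every concept reachable by following is-a links upward."""
    seen, stack = set(), list(PARENTS[code])
    while stack:
        parent = stack.pop()
        if parent not in seen:  # a concept may be reachable through several parents
            seen.add(parent)
            stack.extend(PARENTS[parent])
    return seen


def children(code: str) -> set:
    """Hypothetical helper: direct subtypes only."""
    return {c for c, parents in PARENTS.items() if code in parents}


def descendants(code: str) -> set:
    """Hypothetical helper: direct and indirect subtypes."""
    return {c for c in PARENTS if code in ancestors(c)}


def subsumes(code_a: str, code_b: str) -> str:
    """Hypothetical helper: returns one of the FHIR subsumption outcome codes."""
    if code_a == code_b:
        return "equivalent"
    if code_a in ancestors(code_b):
        return "subsumes"
    if code_b in ancestors(code_a):
        return "subsumed-by"
    return "not-subsumed"


def expand(ecl: str) -> set:
    """Hypothetical helper: evaluates only the form '<operator> <code>'."""
    op, code = ecl.split()
    operators = {
        "<": lambda c: descendants(c),         # descendant of
        "<<": lambda c: descendants(c) | {c},  # descendant or self of
        "<!": lambda c: children(c),           # child of
        ">": lambda c: ancestors(c),           # ancestor of
        ">>": lambda c: ancestors(c) | {c},    # ancestor or self of
    }
    return operators[op](code)


print(subsumes("73211009", "44054006"))  # subsumes
print(sorted(expand("<< 73211009")))     # ['44054006', '46635009', '73211009']
```

Each concept maps to a set of parents because SNOMED CT concepts can have more than one.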

Every tool is read-only: the connector never modifies terminology data. It runs as a stateless proxy to the configured instance of Snowstorm, SNOMED International's terminology server, and holds no query content or personal data between requests.

Built and maintained by SNOMED International, the owner of SNOMED CT.

Tools

  • fhir_metadata
  • list_terminologies
  • server_capabilities
  • server_health
  • snomed_expand
  • snomed_get_ancestors
  • snomed_get_children
  • snomed_get_descendants
  • snomed_lookup
  • snomed_subsumes
  • snomed_validate_code
  • snowstorm_get_concept_native
  • snowstorm_list_codesystems
  • snowstorm_list_versions
  • snowstorm_search_concepts
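
The names snomed_lookup, snomed_validate_code, snomed_subsumes, and snomed_expand resemble standard FHIR terminology operations. The sketch below builds FHIR R4 request URLs for those standard operations. The base URL is a placeholder and the helper names are hypothetical; they are not the tools' actual signatures.

```python
from urllib.parse import quote, urlencode

BASE = "https://snowstorm.example.org/fhir"  # placeholder server URL
SCT = "http://snomed.info/sct"               # FHIR system URI for SNOMED CT


def lookup_url(code: str) -> str:
    """Hypothetical helper: request a concept's details."""
    return f"{BASE}/CodeSystem/$lookup?" + urlencode({"system": SCT, "code": code})


def validate_url(code: str) -> str:
    """Hypothetical helper: ask whether the code is valid in the code system."""
    return f"{BASE}/CodeSystem/$validate-code?" + urlencode({"url": SCT, "code": code})


def subsumes_url(code_a: str, code_b: str) -> str:
    """Hypothetical helper: ask how code_a relates to code_b in the hierarchy."""
    params = {"system": SCT, "codeA": code_a, "codeB": code_b}
    return f"{BASE}/CodeSystem/$subsumes?" + urlencode(params)


def expand_url(ecl: str) -> str:
    """Hypothetical helper: expand the implicit value set defined by an ECL expression."""
    # The ECL is URI-encoded inside the value set URL, then the whole URL
    # is encoded again because it is passed as a query parameter.
    value_set = f"{SCT}?fhir_vs=ecl/{quote(ecl, safe='')}"
    return f"{BASE}/ValueSet/$expand?" + urlencode({"url": value_set})


print(lookup_url("73211009"))     # 73211009 is Diabetes mellitus
print(expand_url("<< 73211009"))  # that concept and all of its descendants
```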

Only use plugins from developers you trust. Anthropic does not control which tools developers make available and cannot verify that they will work as intended or that they won’t change.
