Snowflake

Retrieve both structured and unstructured data

The Snowflake MCP server lets you securely and easily retrieve both structured and unstructured data from your Snowflake account. You can use natural language to execute SQL queries, which makes analytics accessible to everyone, including business users. With support for Cortex Agents, the server helps teams draw deeper insights from their data.
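
To give a sense of how a natural-language question could reach an MCP server, here is a minimal sketch that builds the two JSON-RPC 2.0 messages an MCP client uses to discover tools (`tools/list`) and invoke one (`tools/call`). The helper `mcp_request`, the tool name `ask_sales_agent`, and its `question` argument are hypothetical and are not taken from Snowflake's server. The sketch only builds the messages; it leaves out transport, session initialization, and authentication.

```python
import json
from itertools import count

# JSON-RPC matches each response to its request by id, so ids must be unique.
_request_ids = count(1)


def mcp_request(method, params=None):
    """Hypothetical helper: serialize one JSON-RPC 2.0 request as a string."""
    message = {"jsonrpc": "2.0", "id": next(_request_ids), "method": method}
    if params is not None:
        message["params"] = params
    return json.dumps(message)


# Step 1: ask the server which tools it exposes.
list_tools = mcp_request("tools/list")

# Step 2: call one tool with a plain-language question.
# ASSUMPTION: "ask_sales_agent" and "question" are made-up names; real names
# and argument schemas come from the server's tools/list response.
call_tool = mcp_request(
    "tools/call",
    {
        "name": "ask_sales_agent",
        "arguments": {"question": "What was total revenue by region last quarter?"},
    },
)

print(list_tools)
print(call_tool)
```

Listing tools first means the client reads tool names and input schemas from the server instead of hard-coding them. When you use the plugin, Claude acts as the client and handles this exchange for you.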

Tools

  • Cortex Agents
  • Cortex Search

Only use plugins from developers you trust. Anthropic does not control which tools developers make available and cannot verify that they will work as intended or that they won’t change.

Google Cloud BigQuery

BigQuery: Advanced analytical insights for agents

By Google

Notion

Auto-connect

Connect your Notion workspace to search, update, and power workflows across tools

By Notion

Supabase

Auto-connect

Manage databases, authentication, and storage

By Supabase

Airtable

Bring your structured data to Claude

By Airtable

Cloudflare

Build websites and applications, and manage your Cloudflare account

By Cloudflare

Lovable

Auto-connect

Build, iterate, inspect, and deploy Lovable apps

By Lovable
