Snowflake Cortex Code

  • Installs: 1,784

Automatically routes Snowflake prompts from Claude Code to Cortex Code for execution. Provides slash commands for code review and task delegation, plus routing, run, and setup skills.

Other plugins

Frontend Design

Frontend design skill for UI/UX implementation.

Superpowers

Core skills library for Claude Code: test-driven development (TDD), debugging, collaboration patterns, and proven techniques.

Code Review

Automated code review for pull requests, using multiple specialized agents with confidence-based scoring.

Context7

Upstash Context7 MCP server for up-to-date documentation lookup. Connects to Context7's hosted remote MCP server (https://mcp.context7.com/mcp) to pull version-specific documentation and code examples directly from source repositories into your LLM context. No local Node.js or npx is required. Authenticate with Context7 when prompted.
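
To show why no local runtime is needed, here is a minimal sketch of a remote MCP server entry. Only the URL comes from the listing; the server name context7 and the mcpServers, type, and url keys are assumptions modeled on Claude Code's .mcp.json layout, and the plugin's own configuration may differ.

```python
import json

# Assumption: the key names and the "context7" server name are illustrative.
config = {
    "mcpServers": {
        "context7": {
            # A remote entry names a transport and a URL, not a local command to launch.
            "type": "http",
            "url": "https://mcp.context7.com/mcp",
        }
    }
}

# Serialize the entry as it would appear in a JSON configuration file.
rendered = json.dumps(config, indent=2)
print(rendered)
```

A locally run server would instead specify a command such as npx, which is where a Node.js dependency would come from.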

Code Simplifier

Agent that simplifies and refines code for clarity, consistency, and maintainability while preserving functionality.

Playwright

Browser automation and end-to-end testing MCP server by Microsoft. Enables Claude to interact with web pages, take screenshots, fill forms, click elements, and perform automated browser testing workflows.