Snyk Security

Find and fix security issues in your applications using the Snyk platform.

Snyk MCP (Model Context Protocol) lets AI assistants run security scans on code, dependencies, infrastructure, and containers. Add it to your AI-assisted development workflow to identify and fix vulnerabilities early, during code generation and review.

Supported scanning types:

- **SAST (Static Application Security Testing)**: Analyze source code for security vulnerabilities

- **SCA (Software Composition Analysis)**: Detect vulnerabilities in open source dependencies

- **IaC (Infrastructure as Code)**: Find security misconfigurations in cloud infrastructure

- **Container Security**: Scan container images for vulnerabilities

- **SBOM/AIBOM**: Generate and test Software/AI Bills of Materials
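
Each scanning type targets a different kind of artifact, so a workflow might choose scans based on which files changed. The minimal sketch below shows one way to do that. The `scan_types_for` helper, the file-name and suffix sets, and the sample paths are all hypothetical; they are not part of Snyk and do not reflect its full list of supported files.

```python
from pathlib import PurePosixPath

# Assumption: illustrative, incomplete sets; not Snyk's own detection rules.
DEPENDENCY_MANIFESTS = {"package.json", "requirements.txt", "pom.xml", "go.mod"}
IAC_SUFFIXES = {".tf"}
SOURCE_SUFFIXES = {".py", ".js", ".ts", ".java", ".go"}


def scan_types_for(changed_files):
    """Hypothetical helper: return the sorted scan types relevant to a change."""
    scans = set()
    for name in changed_files:
        path = PurePosixPath(name)
        if path.name in DEPENDENCY_MANIFESTS:
            scans.add("SCA")        # open source dependencies may have changed
        elif path.name == "Dockerfile":
            scans.add("Container")  # the image built from it may have changed
        elif path.suffix in IAC_SUFFIXES:
            scans.add("IaC")        # cloud infrastructure definitions
        elif path.suffix in SOURCE_SUFFIXES:
            scans.add("SAST")       # first-party source code
    return sorted(scans)


# Hypothetical change set.
print(scan_types_for(["src/app.py", "requirements.txt", "infra/main.tf"]))
# prints ['IaC', 'SAST', 'SCA']
```

SBOM/AIBOM is left out of this sketch because a bill of materials describes a whole project rather than an individual changed file.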

Tools

- `snyk_version`
- `snyk_auth`
- `snyk_logout`
- `snyk_trust`
- `snyk_code_scan`
- `snyk_sca_scan`
- `snyk_iac_scan`
- `snyk_container_scan`
- `snyk_sbom_scan`
- `snyk_aibom`
- `snyk_send_feedback`
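
An MCP client invokes tools like these with a JSON-RPC 2.0 `tools/call` request. The minimal sketch below only builds such a message; it does not connect to a server. The tool names come from the list above, while the `build_tool_call` helper is written for this example.

```python
import json
from itertools import count

# Tool names as listed for this plugin.
SNYK_TOOLS = {
    "snyk_version", "snyk_auth", "snyk_logout", "snyk_trust",
    "snyk_code_scan", "snyk_sca_scan", "snyk_iac_scan",
    "snyk_container_scan", "snyk_sbom_scan", "snyk_aibom",
    "snyk_send_feedback",
}

_request_ids = count(1)  # a fresh id per request lets replies be matched up


def build_tool_call(tool, arguments=None):
    """Hypothetical helper: serialize an MCP tools/call request as JSON."""
    if tool not in SNYK_TOOLS:
        raise ValueError(f"unknown tool: {tool}")
    request = {
        "jsonrpc": "2.0",
        "id": next(_request_ids),
        "method": "tools/call",
        "params": {"name": tool, "arguments": arguments or {}},
    }
    return json.dumps(request)


message = build_tool_call("snyk_code_scan")
print(message)
```

In practice the assistant's MCP client sends these messages for you after initializing the session. The real argument names are defined by each tool's input schema, which the server returns from `tools/list`.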

Only use plugins from developers you trust. Anthropic does not control which tools developers make available and cannot verify that they will work as intended or that they won’t change.
