Social Ads by OG: TikTok, LinkedIn, Meta, Snapchat, Pinterest & Reddit Ads

Create, manage and report on TikTok Ads, LinkedIn Ads, Meta Ads (Facebook and Instagram), Snapchat Ads, Pinterest Ads and Reddit Ads in Claude, working on your live accounts. It covers campaigns, budgets, rejected ads, pixels and cross-platform paid social reports. New campaigns start paused (or as drafts on LinkedIn), and account changes show a preview before they are applied.

What’s included

  • linkedin-ads: LinkedIn Ads with Opus Growth - campaign groups, campaigns (ad sets), Company Page posts and dark posts, sponsored content, text ads, targeting by job title, function, seniority, industry and company,…
  • meta-ads: Meta Ads (Facebook and Instagram) with Opus Growth - campaigns, ad sets, ads, Instagram post ads, click-to-WhatsApp, Messenger and Instagram Direct ads, lead forms, audiences, pixels and conversions,…
  • pinterest-ads: Pinterest Ads with Opus Growth - ad accounts, campaigns, ad groups, ads and shopping ads with their review status, performance and targeting reports, search trends and keyword volumes, creating ads fr…
  • reddit-ads: Reddit Ads with Opus Growth - ad accounts, campaigns, ad groups and ads with their status and rejection reasons, performance reports and change history, pausing, budgets and edits, posts and the asset…
  • snapchat-ads: Snapchat Ads with Opus Growth - ad accounts, campaigns, ad squads and ads with delivery and review status, performance reports with breakdowns and attribution windows, creatives and media, audiences a…
  • tiktok-ads: TikTok Ads with Opus Growth - campaigns, ad groups, ads, Spark ads from existing posts, video and image uploads, identities, pixels and events, lead forms, direct message and WhatsApp ads, Smart+, aud…

Small Business

Pre-built workflows to help you run and grow your small business. Supports most of the tools you already use. You approve every step that touches money or customers. Install it, then ask Claude to help you get onboarded.

Canva

Auto-connect

Search, create, autofill, and export Canva designs

Atlassian

Auto-connect

Search, read and update Jira, Confluence, Bitbucket, Loom and other Atlassian apps with your existing Atlassian permissions.

Figma

Auto-connect

Generate diagrams and better code from Figma context

Supabase

Auto-connect

Manage databases, authentication, and storage

Frontend Design

Frontend design skill for UI/UX implementation
