Social Media & Scheduling - Automations.app

Plan and schedule social media content with 10 skills. Turn a website URL, article, or launch into two weeks of posts for Instagram, Facebook, LinkedIn, TikTok, YouTube, X (Twitter), Threads, Pinterest, Bluesky, Snapchat, Reddit, and Mastodon. Write captions, threads, carousels, and scripts for Reels and Shorts. Build a posting calendar, export it as a review-ready CSV, and track clicks, signups, and sales.

Other plugins

Frontend Design

Frontend design skill for UI/UX implementation.

Superpowers

Core skills library for Claude Code: test-driven development (TDD), debugging, collaboration patterns, and proven techniques.

Code Review

Automated code review for pull requests, performed by multiple specialized agents with confidence-based scoring.
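
With confidence-based scoring, each finding is scored and only high-scoring ones are reported. The sketch below uses the plugin's 0 to 100 scale and its default threshold of 80; the Finding type and the sample findings are hypothetical.

```python
from dataclasses import dataclass


@dataclass(frozen=True)
class Finding:
    """Hypothetical record of one issue reported by one review agent."""
    agent: str
    path: str
    line: int
    message: str
    confidence: int  # 0 to 100


def report(findings, threshold=80):  # default threshold of 80
    """Drop findings that score below the threshold."""
    kept = [f for f in findings if f.confidence >= threshold]
    # Most confident findings come first.
    return sorted(kept, key=lambda f: f.confidence, reverse=True)


# Hypothetical sample input from three agents.
findings = [
    Finding("bugs", "app.py", 10, "possible None dereference", 85),
    Finding("style", "app.py", 10, "unclear variable name", 40),
    Finding("style", "util.py", 3, "long function", 55),
    Finding("security", "db.py", 22, "unparameterized SQL query", 95),
]
reported = report(findings)
for item in reported:
    print(item.confidence, item.path, item.line, item.message)
```

A higher threshold trades coverage for fewer false positives in the review.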

Context7

Upstash Context7 MCP server for up-to-date documentation lookup. Connects to Context7's hosted remote MCP server (https://mcp.context7.com/mcp) to pull version-specific documentation and code examples directly from source repositories into your LLM context. No local Node.js or npx is required. Authenticate with Context7 when prompted.
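
Because the server is hosted remotely, a client entry mainly needs its URL rather than a local command to launch. This minimal sketch builds such an entry as JSON. Only the URL comes from the description above; the mcpServers layout, the "http" transport type, and the server name "context7" are assumptions to check against your client's documentation.

```python
import json

# Assumption: "mcpServers" layout, "http" type, and server name are illustrative.
config = {
    "mcpServers": {
        "context7": {
            "type": "http",  # remote transport, so no command or args to run locally
            "url": "https://mcp.context7.com/mcp",
        }
    }
}

config_json = json.dumps(config, indent=2)
print(config_json)
```

The entry stores no credentials, leaving authentication to the Context7 prompt.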

Code Simplifier

Agent that simplifies and refines code for clarity, consistency, and maintainability while preserving functionality.

Playwright

Microsoft's MCP server for browser automation and end-to-end testing. Enables Claude to interact with web pages, take screenshots, fill forms, click elements, and run automated browser tests.
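
As a rough illustration of how a client might register this server, the sketch below builds an entry that launches it as a local process. The mcpServers layout, the server name "playwright", and launching the @playwright/mcp package through npx (which needs Node.js) are assumptions; the plugin may configure this differently.

```python
import json

# Assumption: layout, server name, and npx launch command are illustrative.
config = {
    "mcpServers": {
        "playwright": {
            "command": "npx",  # the client starts this command as a child process
            "args": ["@playwright/mcp@latest"],
        }
    }
}

config_json = json.dumps(config, indent=2)
print(config_json)
```

Pinning a specific package version instead of @latest would make test runs more reproducible.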