Social Posts Skills - Automations.app

15 platform-neutral Agent Skills for organic social post briefs, hooks, copy variants, carousel storyboards, short-video captions, threads, repurposing, calendars, accessibility, community drafts, UGC rights, analytics, experiments, link and CTA review, and editorial approval. Instruction-only; no built-in network client or telemetry.

What’s included

  • social-accessibility-review: Review organic post copy, visual briefs and captions for clear, inclusive, understandable content, and provide actionable corrections.
  • social-carousel-storyboard: Turn a coherent concept into an accessible multi-card organic social carousel with a narrative, slide copy, layout notes and handoff.
  • social-community-reply-drafts: Triage supplied comments and draft respectful, human-reviewed public replies or private follow-up suggestions without sending or moderating content.
  • social-content-calendar: Develop a realistic organic social editorial calendar and approval workflow based on themes, production capacity and known goals.
  • social-editorial-experiment: Design a practical organic social content experiment with one controllable editorial variable, an outcome contract and honest interpretation limits.
  • social-link-cta-review: Assess whether organic post copy, link intent, destination and tracking plan support a clear, honest next action.

Notion (Auto-connect): Connect your Notion workspace to search, update, and power workflows across tools.

Zoom for Claude (Auto-connect): Search, recap, and act on your Zoom meetings.

Google Drive: Search, read, and upload files instantly.

Microsoft 365: Access SharePoint, OneDrive, Outlook, and Teams directly in Claude.

Slack (Auto-connect): Send messages, create canvases, and fetch Slack data.

Atlassian (Auto-connect): Search, read and update Jira, Confluence, Bitbucket, Loom and other Atlassian apps with your existing Atlassian permissions.
