Socialinsider

Social media analytics for Instagram, Facebook, TikTok, YouTube, LinkedIn, and X. Pull live engagement, reach, and follower data from your Socialinsider account, then have Claude audit profiles, benchmark competitors, and recap campaigns.

Other plugins

Frontend Design

Frontend design skill for implementing UI/UX.

Superpowers

Core skills library for Claude Code: test-driven development (TDD), debugging, collaboration patterns, and proven techniques.

Code Review

Automated code review for pull requests using multiple specialized agents with confidence-based scoring

Context7

Upstash Context7 MCP server for up-to-date documentation lookup. Connects to Context7's hosted remote MCP server (https://mcp.context7.com/mcp) to pull version-specific documentation and code examples directly from source repositories into your LLM context. No local Node.js or npx is required. Authenticate with Context7 when prompted.
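
A minimal sketch of why no local runtime is needed: a remote server entry points at a URL instead of naming a command to launch. Only the URL comes from the description; the `mcpServers`, `type`, and `url` keys and the server name `context7` are assumptions about the client's config format, so check your MCP client's documentation.

```python
import json

# URL taken from the plugin description.
CONTEXT7_URL = "https://mcp.context7.com/mcp"

# Assumption: key names and the "context7" label follow a common MCP client
# config layout; your client may use different ones.
config = {
    "mcpServers": {
        "context7": {
            "type": "http",       # remote transport, so no local process
            "url": CONTEXT7_URL,  # no "command" entry such as npx
        }
    }
}

# Serialize the entry as JSON text for a config file.
config_text = json.dumps(config, indent=2)
print(config_text)
```

The sketch stores no credentials, since authentication happens when Context7 prompts for it.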

Code Simplifier

Agent that simplifies and refines code for clarity, consistency, and maintainability while preserving its functionality.

Playwright

Microsoft's MCP server for browser automation and end-to-end testing. Lets Claude interact with web pages, take screenshots, fill forms, click elements, and run automated browser testing workflows.