Socket

Socket MCP server for scanning dependencies

__Secure your code by default.__

The Socket MCP server brings real-time dependency scanning directly into Claude. Audit packages from npm, PyPI, Cargo, and more right inside your chats, with zero setup. Built on the Model Context Protocol (MCP), the server automatically evaluates packages for:

- Vulnerabilities and malware

- Supply chain risks

- Code quality and maintenance

- License compliance

With a single command, Claude returns detailed security scores (0–100) across five critical dimensions, helping you make informed decisions and avoid risky dependencies before they hit production.
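
One way to act on those scores is a simple gate that flags any weak dimension before you adopt a package. This is a minimal sketch under several assumptions: the five dimension names, the threshold of 70, the reading that a higher score is safer, the `failing_dimensions` helper, and the sample scores are all hypothetical, not Socket's actual output or policy.

```python
# Assumption: hypothetical names for the five scored dimensions.
DIMENSIONS = ("supply_chain", "quality", "maintenance", "vulnerability", "license")


def failing_dimensions(scores, threshold=70):
    """Hypothetical helper: list dimensions that are missing or below threshold.

    Assumes a higher score is safer; the default threshold of 70 is arbitrary.
    """
    failing = []
    for name in DIMENSIONS:
        score = scores.get(name)
        if score is not None and not 0 <= score <= 100:
            raise ValueError(f"{name} score {score} is outside 0-100")
        # A missing score counts as a failure rather than a silent pass.
        if score is None or score < threshold:
            failing.append(name)
    return failing


# Made-up scores for illustration only; these are not real Socket results.
sample_scores = {
    "supply_chain": 92,
    "quality": 81,
    "maintenance": 55,
    "vulnerability": 100,
    "license": 90,
}

print(failing_dimensions(sample_scores))  # prints ['maintenance']
```

Checking each dimension separately, rather than averaging, keeps one low score from being hidden by four high ones.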

Tools

- depscore

Only use plugins from developers you trust. Anthropic does not control which tools developers make available and cannot verify that they will work as intended or that they won’t change.
