Softr

Build internal tools, workflows, and databases in one platform

Softr is an AI app builder that turns your data into apps, portals, and automations. This connector gives Claude direct access to your Softr workspace, so you can go from an idea to a working, published app in a single conversation.

Databases: create tables and fields to match your project, structure and import records, and browse data sources you have already connected.
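
To make the table, field, and record relationship concrete, here is a minimal in-memory sketch: define typed fields first, then import records against them. The `Table` class, the type check, and the sample rows are hypothetical and do not reflect Softr's actual data model or validation rules.

```python
from dataclasses import dataclass, field


# Hypothetical model for illustration only; not Softr's API.
@dataclass
class Table:
    name: str
    fields: dict[str, type]  # field name -> expected value type
    records: list[dict] = field(default_factory=list)

    def import_records(self, rows: list[dict]) -> list[dict]:
        """Store rows that match the schema and return the ones that do not."""
        rejected = []
        for row in rows:
            # Assumed rule: same field names, and each value has the declared type.
            matches = row.keys() == self.fields.keys() and all(
                isinstance(row[key], kind) for key, kind in self.fields.items()
            )
            (self.records if matches else rejected).append(row)
        return rejected


clients = Table("Clients", {"name": str, "seats": int})
rejected = clients.import_records([
    {"name": "Acme", "seats": 12},        # made-up sample row
    {"name": "Globex", "seats": "many"},  # wrong type for "seats"
])
print(len(clients.records), len(rejected))  # 1 1
```

Returning the rejected rows instead of raising an error lets one bad row be fixed without blocking the rest of the import.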

Applications: generate an app on top of your data, add and arrange pages and blocks, configure sign-up and login, set user groups and page permissions, and manage app users. Extend any page with a custom code block that Claude writes for you, with every version saved so you can roll back.
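
One common way to get "every version saved so you can roll back" is an append-only history. The sketch below assumes that design; the `VersionedBlock` class and its methods are hypothetical, and Softr may store versions differently.

```python
# Hypothetical append-only history; not Softr's implementation.
class VersionedBlock:
    def __init__(self, source: str) -> None:
        self.versions = [source]  # version 1 is at index 0

    @property
    def current(self) -> str:
        return self.versions[-1]

    def save(self, source: str) -> int:
        """Store a new version and return its 1-based number."""
        self.versions.append(source)
        return len(self.versions)

    def roll_back(self, number: int) -> int:
        """Re-save an earlier version as the newest one; nothing is deleted."""
        if not 1 <= number <= len(self.versions):
            raise ValueError(f"no version {number}")
        return self.save(self.versions[number - 1])


block = VersionedBlock("<p>Hello</p>")
block.save("<p>Hello, broken")
restored = block.roll_back(1)
print(restored, block.current)  # 3 <p>Hello</p>
```

Because a rollback is saved as a new version here, the rollback itself can be undone.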

Workflows: build multi-step automations with triggers, actions, and branching logic, test each step against real data, and publish the workflow once it works.
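
A workflow of this kind can be pictured as a small graph of action and branch nodes. This is a minimal sketch under that assumption: the node classes, node names, and the 1000 threshold are hypothetical, and calling `run_workflow` with a record stands in for the trigger.

```python
from dataclasses import dataclass
from typing import Callable, Optional


# Hypothetical node types; not Softr's workflow format.
@dataclass
class Action:
    run: Callable[[dict], dict]
    next: Optional[str] = None  # None ends the workflow


@dataclass
class Branch:
    condition: Callable[[dict], bool]
    if_true: str
    if_false: str


def run_workflow(nodes: dict, start: str, record: dict) -> tuple[dict, list[str]]:
    """Walk the graph from `start`; return the final record and the nodes visited."""
    trace = []
    current = start
    while current is not None:
        trace.append(current)
        node = nodes[current]
        if isinstance(node, Branch):
            current = node.if_true if node.condition(record) else node.if_false
        else:
            record = node.run(record)
            current = node.next
    return record, trace


nodes = {
    "normalize": Action(lambda r: {**r, "amount": int(r["amount"])}, "check_amount"),
    "check_amount": Branch(lambda r: r["amount"] > 1000, "request_review", "approve"),
    "request_review": Action(lambda r: {**r, "status": "needs review"}),
    "approve": Action(lambda r: {**r, "status": "approved"}),
}

result, trace = run_workflow(nodes, "normalize", {"amount": "5000"})
print(trace)  # ['normalize', 'check_amount', 'request_review']
```

The trace shows which branch a record took, and each node can also be called on its own, which is what testing step by step amounts to in this model.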

Claude can preview the result and, when you ask, publish it live. Everything it makes appears in Softr Studio exactly like work done by hand, so you and your team can keep editing in the visual builder afterward; nothing is locked into the chat.

Day to day, Claude can also work with your data directly: search, filter, and aggregate records, and create or update them in bulk.
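
As a rough illustration of what those operations mean, the sketch below searches, filters, aggregates, and bulk-updates a plain list of records. The helper functions, field names, and sample orders are all hypothetical; they are not the connector's tools or parameters.

```python
from collections import defaultdict

# Made-up sample records for illustration.
orders = [
    {"id": 1, "region": "EU", "status": "open", "amount": 120},
    {"id": 2, "region": "US", "status": "open", "amount": 80},
    {"id": 3, "region": "EU", "status": "closed", "amount": 200},
    {"id": 4, "region": "EU", "status": "open", "amount": 30},
]


# Hypothetical helpers; not Softr's API.
def search(records, key, text):
    """Case-insensitive substring match on one field."""
    return [r for r in records if text.lower() in str(r[key]).lower()]


def sum_by(records, group_key, value_key):
    """Total `value_key` for each distinct value of `group_key`."""
    totals = defaultdict(int)
    for r in records:
        totals[r[group_key]] += r[value_key]
    return dict(totals)


def bulk_update(records, predicate, changes):
    """Apply `changes` in place to every matching record; return the count."""
    matched = [r for r in records if predicate(r)]
    for r in matched:
        r.update(changes)
    return len(matched)


open_totals = sum_by(search(orders, "status", "OPEN"), "region", "amount")
print(open_totals)  # {'EU': 150, 'US': 80}

updated = bulk_update(
    orders, lambda r: r["status"] == "open" and r["amount"] < 100, {"status": "closed"}
)
print(updated)  # 2
```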

Every action runs with your own permissions, and you choose the access level per workspace when you connect: read-only, edit, or full access.

Tools

  • add_application_user
  • add_branch_node
  • add_node
  • aggregate_data
  • configure_application_email_sender
  • configure_application_sign_up
  • connect_vibe_coding_block_data_source
  • create_application
  • create_branch
  • create_database
  • create_field
  • create_page
  • create_record
  • create_records
  • create_table
  • create_vibe_coding_block
  • create_workflow
  • delete_database
  • delete_field
  • delete_node
  • delete_record
  • delete_records
  • delete_table
  • disconnect_vibe_coding_block_data_source

Only use plugins from developers you trust. Anthropic does not control which tools developers make available and cannot verify that they will work as intended or that they won’t change.

Other plugins

Atlassian

Auto-connect

Search, read and update Jira, Confluence, Bitbucket, Loom and other Atlassian apps with your existing Atlassian permissions.

By Atlassian

Linear

Auto-connect

Manage issues, projects, and team workflows in Linear.

By Linear (Linear Orbit, Inc.)

Wispr Flow

Auto-connect

Your meetings, notes, and tasks from Wispr Flow, now available as native context for Claude.

By Wispr Flow

Notion

Auto-connect

Connect your Notion workspace to search and update it and to power workflows across tools.

By Notion

Supabase

Auto-connect

Manage databases, authentication, and storage.

By Supabase

Vercel

Auto-connect

Analyze, debug, and manage projects and deployments.

By Vercel
