Solidity Workbench

Solidity skills for coding agents. Solidity Storage Optimizer reduces what a contract pays for storage by using fewer slots per record and reusing freed slots.
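
One common way to reuse freed slots is a free list, sketched below as an off-chain model in Python. The free-list technique and the names RecordStore, add, and remove are assumptions made for illustration; the listing does not say how the plugin itself reuses slots.

```python
class RecordStore:
    """Hypothetical model (assumption): record slots plus a free list of reusable indices."""

    def __init__(self):
        self.slots = []  # every slot written so far
        self.free = []   # indices released by remove(), available for reuse

    def add(self, value):
        if self.free:
            index = self.free.pop()    # overwrite a previously freed slot
            self.slots[index] = value
        else:
            index = len(self.slots)    # nothing freed: take a new slot
            self.slots.append(value)
        return index

    def remove(self, index):
        if not 0 <= index < len(self.slots) or index in self.free:
            raise KeyError(index)
        self.free.append(index)        # old value stays in place until overwritten


store = RecordStore()
first = store.add("a")
second = store.add("b")
store.remove(first)
third = store.add("c")                 # lands in the slot that "a" occupied
print(third, len(store.slots))         # prints "0 2"
```

On the EVM, overwriting a slot that already holds a non-zero value costs less gas than writing a non-zero value into an empty slot, which is why reuse can pay off. An on-chain version would also have to account for the storage cost of the free list itself.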

What’s included

storage-optimizer (Skill): Reduces the storage a Solidity contract pays for by packing struct fields into fewer 256-bit slots, quantizing uint256 values with uint-quantization-lib where exact packing is not enough, and reusing…
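
To make packing and quantizing concrete, here is a minimal Python sketch. It counts slots for value-type fields laid out in declaration order, then models quantization as dropping low-order bits so a value fits a narrower integer. The functions count_slots, quantize, and dequantize, the shift-based scheme, and the example field sizes are all hypothetical; they are not the uint-quantization-lib API.

```python
SLOT_BYTES = 32  # one 256-bit storage slot


def count_slots(field_sizes):
    """Slots used by value-type fields (sizes in bytes) in declaration order."""
    slots, used = 0, SLOT_BYTES
    for size in field_sizes:
        if used + size > SLOT_BYTES:  # field does not fit: start a new slot
            slots += 1
            used = 0
        used += size
    return slots


def quantize(value, shift, bits):
    """Hypothetical scheme (assumption): drop `shift` low bits, require a `bits`-wide fit."""
    q = value >> shift
    if q >= 1 << bits:
        raise OverflowError("value does not fit the target width")
    return q


def dequantize(q, shift):
    """Restore the magnitude; the dropped low bits come back as zeros."""
    return q << shift


# Exact packing: reorder uint128, uint256, uint128 so the two uint128s share a slot.
print(count_slots([16, 32, 16]))  # prints 3
print(count_slots([16, 16, 32]))  # prints 2

# Quantizing: address + uint256 cannot share a slot, but address + uint96 can.
print(count_slots([20, 32]))      # prints 2
print(count_slots([20, 12]))      # prints 1

amount = 10**18 + 12345
restored = dequantize(quantize(amount, shift=16, bits=96), shift=16)
error = amount - restored         # non-negative and below 2**16
```

Reordering fields is lossless, while quantizing trades precision for space, so it fits only values where an error below 2**shift is acceptable.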

Other plugins

Superpowers

Core skills library for Claude Code: TDD, debugging, collaboration patterns, and proven techniques

Supabase

Auto-connect

Manage databases, authentication, and storage

Cloudflare

Build websites and applications, and manage your Cloudflare account

Playwright

Browser automation and end-to-end testing MCP server by Microsoft. Enables Claude to interact with web pages, take screenshots, fill forms, click elements, and perform automated browser testing workflows.

Atlassian

Auto-connect

Search, read and update Jira, Confluence, Bitbucket, Loom and other Atlassian apps with your existing Atlassian permissions.

Figma

Auto-connect

Generate diagrams and better code from Figma context
