solstone

let Claude work from your solstone journal: the people, projects and conversations in it, all kept on your own computer.

solstone is a personal journal platform. with this connector, Claude can work from your journal: look someone up before you meet them, catch up on a project, or find what was said in a conversation. ask Claude to remember something and it saves a note in your journal.

you choose what Claude can see: all of your journal, or just parts of it. every request Claude makes shows up in your journal, and you can disconnect at any time.
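
those three controls (limited visibility, a record of every request, and disconnecting) can be pictured with a minimal sketch. it assumes a journal is just named parts holding notes; the `Connection` class, its fields and the sample notes are all hypothetical, not solstone's code.

```python
from dataclasses import dataclass, field
from typing import Dict, List, Optional, Set


@dataclass
class Connection:
    """Hypothetical model of one Claude connection (assumption, not solstone's code)."""

    journal: Dict[str, List[str]]        # assumed shape: part name -> notes
    visible: Optional[Set[str]] = None   # None means the whole journal is shared
    connected: bool = True
    log: List[str] = field(default_factory=list)

    def search(self, term: str) -> List[str]:
        # Record the request first, so refused requests are logged too.
        self.log.append(f"search: {term}")
        if not self.connected:
            raise PermissionError("disconnected")
        # Only look inside the parts the owner chose to share.
        return [
            note
            for part, notes in self.journal.items()
            if self.visible is None or part in self.visible
            for note in notes
            if term.lower() in note.lower()
        ]


# Made-up sample data.
journal = {
    "work": ["met Ada about the roadmap"],
    "family": ["Ada's birthday is in May"],
}
conn = Connection(journal, visible={"work"})
print(conn.search("ada"))  # ['met Ada about the roadmap']
print(conn.log)            # ['search: ada']
```

in this sketch the filter runs on the journal's side, so notes outside the shared parts never appear in a result.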

you'll need the solstone journal on your mac, windows or linux computer, plus solstone.me, a paid service that gives your journal an address Claude can reach. solstone.me relays the traffic but can't read it. prefer to reach your journal another way? the setup guide on support.solstone.app covers both options.

solstone is open source.

Tools

  • fetch
  • get_activity_sources
  • get_entity
  • get_transcript
  • get_week
  • list_activities
  • list_entities
  • list_facets
  • list_transcripts
  • recall_memory
  • save_memory
  • search
  • suggest_correction
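
to show how one of these tools might be invoked, here is a minimal sketch, assuming the connector speaks the Model Context Protocol (MCP), where a tool call is a JSON-RPC 2.0 `tools/call` request. the tool names come from the list above; the `tool_call` helper is hypothetical, and each tool's real parameters aren't listed here.

```python
import json
from typing import Any, Dict

# Tool names as listed for the connector.
TOOLS = {
    "fetch", "get_activity_sources", "get_entity", "get_transcript",
    "get_week", "list_activities", "list_entities", "list_facets",
    "list_transcripts", "recall_memory", "save_memory", "search",
    "suggest_correction",
}


def tool_call(request_id: int, name: str, arguments: Dict[str, Any]) -> str:
    """Hypothetical helper: serialize an MCP-style tools/call request (MCP is assumed)."""
    if name not in TOOLS:
        raise ValueError(f"unknown tool: {name}")
    return json.dumps({
        "jsonrpc": "2.0",
        "id": request_id,
        "method": "tools/call",
        "params": {"name": name, "arguments": arguments},
    })
```

in MCP, a client would normally learn each tool's real input schema from a `tools/list` request rather than hard-coding it.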

Only use plugins from developers you trust. Anthropic does not control which tools developers make available and cannot verify that they will work as intended or that they won’t change.
