Solve Intelligence

Search, draft, and chart patents

Connect to Solve Intelligence to run patent workflows directly in Claude. Search across patent and non-patent literature, legal texts and case law, technical standards relevant to standard-essential patents (SEPs), and the open web. Ask Claude to find prior art or infringing products, conduct legal research, map claims to standards, and analyze or draft patent documents.

Tools

  • search_patents
  • get_patent_content
  • search_npl
  • lookup_patent_search_entities
  • list_patent_law_and_standards
  • read_patent_law_and_standard
  • search_patent_law_and_standards
  • grep_patent_law_and_standards
  • get_patent_search_guidance

Only use plugins from developers you trust. Anthropic does not control which tools developers make available and cannot verify that they will work as intended or that they won’t change.

Other plugins

Vercel

Auto-connect

Analyze, debug, and manage projects and deployments

By Vercel

PubMed

Search biomedical literature from PubMed

By Anthropic

Firecrawl

Search and extract web data

By Firecrawl

Context7

Up-to-date docs for LLMs and AI code editors

By Context7

Stripe

Payment processing and financial infrastructure tools

By Stripe

Consensus

Explore scientific research

By Consensus
