SonarQube

Automatically enforce SonarQube code quality and security in the agent coding loop.

  • Made by: SonarSource
  • Installs: 6,433

SonarQube uses multi-layered analysis built on deterministic verification and complemented by AI-powered capabilities, which lets Sonar enforce organizational standards consistently, repeatably, and automatically. The SonarQube plugin holds every line of code Claude produces to the same quality standards that already govern developer-written code: 7,500+ rules, secrets scanning, agentic analysis, and quality gates across 40+ languages.

With Agentic Analysis enabled, PostToolUse hooks run SonarQube analysis after every file edit, catching issues the moment they're introduced instead of later in a CI pipeline or pull request. Every file Claude reads and every prompt you enter is automatically scanned against 450+ secret patterns before the content reaches the LLM context window, which keeps detected secrets from leaking to the model. Slash commands give you on-demand access to quality gate status, open issues, coverage, duplication metrics, and dependency risks without leaving the terminal.
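
To give a rough sense of how an after-edit check can work, here is a minimal sketch of a PostToolUse-style handler. It is not the plugin's actual hook. The event fields (tool_name, tool_input, file_path), the set of edit tool names, and the use of exit code 2 to send findings back to the agent are assumptions about the hook interface, and handle_post_tool_use and fake_analyze are hypothetical names, with fake_analyze standing in for the real SonarQube analysis.

```python
import json
from typing import Callable

# Assumption: these tool names are the ones that modify files.
EDIT_TOOLS = {"Edit", "Write"}


def handle_post_tool_use(
    raw_event: str, analyze: Callable[[str], list[str]]
) -> tuple[int, str]:
    """Hypothetical handler: return (exit_code, report) for one hook event."""
    event = json.loads(raw_event)

    # Ignore tool calls that did not edit a file.
    if event.get("tool_name") not in EDIT_TOOLS:
        return 0, ""

    # Assumption: the edited path is found at tool_input.file_path.
    path = event.get("tool_input", {}).get("file_path")
    if not path:
        return 0, ""

    issues = analyze(path)
    if not issues:
        return 0, ""

    # Assumption: exit code 2 tells the host to show the report to the agent.
    report = "\n".join(f"{path}: {issue}" for issue in issues)
    return 2, report


def fake_analyze(path: str) -> list[str]:
    """Hypothetical stand-in for SonarQube analysis with one hard-coded finding."""
    return ["unused variable"] if path.endswith("app.py") else []


if __name__ == "__main__":
    sample = json.dumps({"tool_name": "Edit", "tool_input": {"file_path": "app.py"}})
    print(handle_post_tool_use(sample, fake_analyze))  # (2, 'app.py: unused variable')
```

Because the check is scoped to the one file that just changed, the agent can see a finding and fix it while that edit is still in its working context.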

The plugin includes the SonarQube CLI, MCP Server, skills, hooks, slash commands, and secrets scanning. Analysis covers code smells, duplication, complexity, static application security testing (SAST), and secrets detection across 40+ languages.
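
The secrets scanning mentioned above can be pictured as a pattern check that runs before text is handed to the model. The sketch below uses plain regular expressions as a simplified stand-in for the plugin's 450+ patterns. The two patterns, the names find_secrets, guard_context, and SecretDetected, and the choice to block rather than redact are all illustrative assumptions, not the plugin's implementation.

```python
import re

# Illustrative patterns only; these are not the plugin's actual rules.
SECRET_PATTERNS = {
    "aws-access-key-id": re.compile(r"\bAKIA[0-9A-Z]{16}\b"),
    "pem-private-key": re.compile(r"-----BEGIN (?:[A-Z]+ )*PRIVATE KEY-----"),
}


class SecretDetected(Exception):
    """Hypothetical error raised when text should not reach the model."""


def find_secrets(text: str) -> list[str]:
    """Return the names of all patterns that match somewhere in the text."""
    return [name for name, pattern in SECRET_PATTERNS.items() if pattern.search(text)]


def guard_context(text: str) -> str:
    """Return clean text unchanged; block text that matches any pattern."""
    hits = find_secrets(text)
    if hits:
        # Assumption: block outright. Report pattern names, never the matched value.
        raise SecretDetected(", ".join(hits))
    return text


if __name__ == "__main__":
    # AKIAIOSFODNN7EXAMPLE is a placeholder value, not a working credential.
    print(find_secrets("key = AKIAIOSFODNN7EXAMPLE"))  # ['aws-access-key-id']
```

Reporting only the pattern name matters here: echoing the matched value in an error message would put the secret right back into the context window.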

How to use: After installation, run /sonarqube:integrate to walk through setup, which covers installing the CLI, authenticating, and wiring up the MCP Server and hooks. From there, use slash commands such as /sonarqube:quality-gate to check quality gates, or ask in natural language with prompts like "analyze my code for issues," "show open SonarQube findings," or "check my coverage." With Agentic Analysis enabled, verification runs automatically after each edit, with no manual invocation required.
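
For a sense of the kind of information a quality gate check returns, here is a minimal sketch that queries a SonarQube instance directly. It assumes the Web API endpoint api/qualitygates/project_status, bearer-token authentication, and a projectStatus response with per-metric conditions; verify these against your SonarQube version. How /sonarqube:quality-gate retrieves its data is not described here, so this is only an analogy. The function names are hypothetical and the sample payload is made up.

```python
import json
from urllib.parse import urlencode
from urllib.request import Request, urlopen


def fetch_gate_status(base_url: str, project_key: str, token: str) -> dict:
    """Hypothetical helper: fetch quality gate status for one project."""
    # Assumption: endpoint path, parameter name, and bearer-token auth.
    query = urlencode({"projectKey": project_key})
    request = Request(
        f"{base_url}/api/qualitygates/project_status?{query}",
        headers={"Authorization": f"Bearer {token}"},
    )
    with urlopen(request, timeout=10) as response:
        return json.load(response)


def summarize_gate(payload: dict) -> tuple[str, list[str]]:
    """Return the overall gate status and the metric keys that failed."""
    # Assumption: response shape is projectStatus -> status, conditions[].
    project_status = payload["projectStatus"]
    failed = [
        condition["metricKey"]
        for condition in project_status.get("conditions", [])
        if condition["status"] == "ERROR"
    ]
    return project_status["status"], failed


# Made-up payload so the summary can be tried without a server.
SAMPLE = {
    "projectStatus": {
        "status": "ERROR",
        "conditions": [
            {"metricKey": "new_coverage", "status": "ERROR"},
            {"metricKey": "new_duplicated_lines_density", "status": "OK"},
        ],
    }
}

if __name__ == "__main__":
    print(summarize_gate(SAMPLE))  # ('ERROR', ['new_coverage'])
```

Against a live instance, you would pass the result of fetch_gate_status to summarize_gate in place of SAMPLE.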

Prerequisites: A SonarQube instance (Server, Cloud, or Community Build). Agentic Analysis requires SonarQube Cloud, with the feature enabled in your organization’s admin settings.

Other plugins

Frontend Design

Frontend design skill for UI/UX implementation

Superpowers

Core skills library for Claude Code: TDD, debugging, collaboration patterns, and proven techniques

Code Review

Automated code review for pull requests using multiple specialized agents with confidence-based scoring

Context7

Upstash Context7 MCP server for up-to-date documentation lookup. Connects to Context7's hosted remote MCP server (https://mcp.context7.com/mcp) — no local Node.js or npx required — to pull version-specific documentation and code examples directly from source repositories into your LLM context. Authenticate with Context7 when prompted.

Code Simplifier

Agent that simplifies and refines code for clarity, consistency, and maintainability while preserving functionality

Playwright

Browser automation and end-to-end testing MCP server by Microsoft. Enables Claude to interact with web pages, take screenshots, fill forms, click elements, and perform automated browser testing workflows.