SonarQube Agent Plugins

  • Installs: 1,170

Integrate SonarQube code quality and security analysis into Claude Code with namespaced slash commands, a guided skill for setting up the SonarQube CLI, and a startup check for CLI wiring. The SonarQube CLI registers the MCP server and installs the secrets-scanning hooks as part of setup.

Other plugins

Frontend Design

Frontend design skill for UI/UX implementation

Superpowers

Core skills library for Claude Code: TDD, debugging, collaboration patterns, and proven techniques

Code Review

Automated code review for pull requests using multiple specialized agents with confidence-based scoring

Context7

Upstash Context7 MCP server for up-to-date documentation lookup. Connects to Context7's hosted remote MCP server (https://mcp.context7.com/mcp) to pull version-specific documentation and code examples directly from source repositories into your LLM context. No local Node.js or npx is required. Authenticate with Context7 when prompted.

Code Simplifier

Agent that simplifies and refines code for clarity, consistency, and maintainability while preserving functionality

Playwright

Microsoft's MCP server for browser automation and end-to-end testing. Lets Claude interact with web pages, take screenshots, fill forms, click elements, and run automated browser testing workflows.
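
Context7 and Playwright are both MCP servers, but Context7 is reached at a hosted URL. A minimal sketch of how a hosted entry might differ from a locally launched one, assuming a JSON config with an `mcpServers` map: only the Context7 URL comes from the listing. The field names, the server keys, the `npx @playwright/mcp@latest` launch command, and the helper `build_mcp_config` are assumptions, not the plugins' own configuration.

```python
import json


def build_mcp_config() -> dict:
    """Hypothetical helper: build a config with one hosted and one local server."""
    # Assumption: the "mcpServers" layout and its field names are illustrative.
    return {
        "mcpServers": {
            # Hosted server: only a URL, so no local process is launched.
            "context7": {
                "type": "http",
                "url": "https://mcp.context7.com/mcp",
            },
            # Local server. Assumption: it is started through npx with this package.
            "playwright": {
                "command": "npx",
                "args": ["@playwright/mcp@latest"],
            },
        }
    }


if __name__ == "__main__":
    print(json.dumps(build_mcp_config(), indent=2))
```

The hosted entry has no command to run, which is why it needs no local Node.js or npx.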