Sonatype Guide

Sonatype Guide MCP server for software supply chain intelligence and dependency security analysis. Scan dependencies for vulnerabilities, get version recommendations, and check component quality metrics.

  • Installs: 7,484

Sonatype Guide connects Claude Code to Sonatype's software supply chain intelligence platform via MCP. It lets you scan your project's dependencies for known vulnerabilities, get secure version recommendations, and evaluate open-source components on security, licensing, and quality metrics, all without leaving your editor.

The plugin connects to Sonatype's hosted MCP server, which provides access to Sonatype's comprehensive component database. It authenticates with an API token from guide.sonatype.com, which you supply through the SONATYPE_GUIDE_TOKEN environment variable.
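A missing or badly pasted token is easy to catch before you start a session. Here is a minimal sketch of a local pre-flight check, assuming Claude Code is launched from the same shell environment the script runs in. Only the variable name comes from this page; the token_status helper is hypothetical and not part of the plugin, and it does not confirm that Sonatype accepts the token.

```python
import os

# Variable name documented for the plugin.
TOKEN_VAR = "SONATYPE_GUIDE_TOKEN"


def token_status(env):
    """Hypothetical helper: return (ok, message) without revealing the token."""
    value = env.get(TOKEN_VAR)
    if value is None:
        return False, f"{TOKEN_VAR} is not set"
    if not value.strip():
        return False, f"{TOKEN_VAR} is empty"
    # Assumption: surrounding whitespace is a copy-paste mistake, not part of the token.
    if value != value.strip():
        return False, f"{TOKEN_VAR} has leading or trailing whitespace"
    return True, f"{TOKEN_VAR} is set ({len(value)} characters)"


if __name__ == "__main__":
    # Check the current process environment and report the result.
    ok, message = token_status(os.environ)
    print("OK:" if ok else "Problem:", message)
```

The check reports only the token's length, so the secret itself stays out of terminal output and logs.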

How to use: After installing the plugin and setting your API token, try prompts like these:

  • "What vulnerabilities exist in log4j 2.14.0?"
  • "Scan my package.json for vulnerable dependencies"
  • "What's the most secure version of lodash?"
  • "Evaluate the quality and licensing of this npm package"
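To ask about packages one at a time instead of scanning the whole manifest, you can generate the per-package prompts from package.json. This is a minimal sketch, assuming the standard npm "dependencies" and "devDependencies" sections. The dependency_prompts helper and the sample manifest are hypothetical; the script only builds prompt text locally and does not reflect how the plugin performs its own scan.

```python
import json


def dependency_prompts(package_json_text):
    """Hypothetical helper: build one vulnerability prompt per declared dependency."""
    manifest = json.loads(package_json_text)
    prompts = []
    # Assumption: only these two sections matter; peer and optional dependencies are skipped.
    for section in ("dependencies", "devDependencies"):
        for name, spec in sorted(manifest.get(section, {}).items()):
            prompts.append(f"What vulnerabilities exist in {name} {spec}?")
    return prompts


# Hypothetical sample manifest; the second package name and both versions are illustrative.
SAMPLE = """
{
  "dependencies": {"lodash": "^4.17.0"},
  "devDependencies": {"example-dev-tool": "1.2.3"}
}
"""

for prompt in dependency_prompts(SAMPLE):
    print(prompt)
# What vulnerabilities exist in lodash ^4.17.0?
# What vulnerabilities exist in example-dev-tool 1.2.3?
```

package.json often declares version ranges such as ^4.17.0 rather than exact versions. To ask about what is actually installed, take the resolved versions from your lockfile instead.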

Other plugins

Frontend Design

Frontend design skill for UI/UX implementation

Superpowers

Core skills library for Claude Code: TDD, debugging, collaboration patterns, and proven techniques

Code Review

Automated code review for pull requests using multiple specialized agents with confidence-based scoring

Context7

Upstash Context7 MCP server for up-to-date documentation lookup. Connects to Context7's hosted remote MCP server (https://mcp.context7.com/mcp) to pull version-specific documentation and code examples directly from source repositories into your LLM context. No local Node.js or npx is required. Authenticate with Context7 when prompted.

Code Simplifier

Agent that simplifies and refines code for clarity, consistency, and maintainability while preserving functionality

Playwright

Browser automation and end-to-end testing MCP server by Microsoft. Enables Claude to interact with web pages, take screenshots, fill forms, click elements, and perform automated browser testing workflows.