Song Generator

Vocal arranger: mixes your own voice recording with your accompaniment audio, adjusts the levels, and saves the result in your MegaScenes library. It does not create speech or music from a prompt.

  • Developer tier: Verified. Verified plugins come from developers whose identity Anthropic has verified.
  • Made by MegaScenes

What’s included

  • Song Generator Megascenes: Connects to megascenes.com

  • vocal-accompaniment-megascenes: Use when the person wants to mix their own voice recording with accompaniment audio and adjust levels. Create the finished file with MegaScenes and give them the link to it.
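
The listing does not say how MegaScenes mixes audio internally. As a minimal sketch of what "mix and adjust levels" generally means, the example here applies a decibel gain to each track and sums the samples. It assumes mono tracks at the same sample rate, already decoded to floats in the range -1.0 to 1.0. The function names, the parameters, and the peak normalization step are hypothetical and are not part of the MegaScenes plugin.

```python
from itertools import zip_longest


def db_to_gain(db):
    """Convert a level change in decibels to a linear amplitude factor."""
    return 10 ** (db / 20)


# Hypothetical helper for illustration only, not a MegaScenes API.
# Assumption: both inputs are mono float samples at the same sample rate.
def mix(voice, accompaniment, voice_db=0.0, accompaniment_db=0.0):
    voice_gain = db_to_gain(voice_db)
    accompaniment_gain = db_to_gain(accompaniment_db)

    # Sum the scaled samples, padding the shorter track with silence.
    mixed = [
        v * voice_gain + a * accompaniment_gain
        for v, a in zip_longest(voice, accompaniment, fillvalue=0.0)
    ]

    # Assumption: if the sum exceeds full scale, scale the whole mix down.
    peak = max((abs(s) for s in mixed), default=0.0)
    if peak > 1.0:
        mixed = [s / peak for s in mixed]
    return mixed


# Keep the voice as recorded and lower the accompaniment by 20 dB (factor 0.1).
result = mix([0.5, -0.5, 0.25], [0.5, 0.5], accompaniment_db=-20.0)
print([round(s, 3) for s in result])  # [0.55, -0.45, 0.25]
```

Scaling the whole mix by its peak, rather than clipping individual samples, keeps the chosen balance between voice and accompaniment intact.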

Canva

Auto-connect

Search, create, autofill, and export Canva designs

Figma

Auto-connect

Generate diagrams and better code from Figma context

Frontend Design

Frontend design skill for UI/UX implementation

vidIQ

Research and create for YouTube, Instagram & TikTok

Adobe

Design, combine, and edit with Adobe pro tools

Spotify

Music and podcast recommendations, just for you.
