Sonos

Control your Sonos system

Control your Sonos system directly from Claude. Play music and radio from your connected music services, or play your Sonos favorites and Sonos playlists. Group and ungroup rooms for synchronized multi-room listening, move music from one room to another, and see what's playing anywhere in your home. Set the volume of a speaker or group, or mute it.

Everything you need to enjoy Sonos, without leaving the conversation.

Tools

  • add_players_to_group
  • adjust_group_volume
  • adjust_player_volume
  • get_group_volume
  • get_households_and_groups_and_players
  • get_night_sound_and_speech_enhancement
  • get_now_playing
  • get_player_volume
  • get_registered_music_services
  • get_shuffle_repeat_crossfade
  • get_sonos_favorites
  • get_sonos_playlists
  • move_audio_to_players
  • pause
  • play_album
  • play_artist
  • play_player_line_in
  • play_playlist
  • play_radio
  • play_sonos_favorite
  • play_sonos_playlist
  • play_station
  • play_track
  • remove_players_from_group

Only use plugins from developers you trust. Anthropic does not control which tools developers make available and cannot verify that they will work as intended or that they won’t change.

Other plugins

Spotify

Music and podcast recommendations, just for you.

By Spotify

Splice

Search Splice's sound catalog, build stacks, and more!

By Splice

Play Sheet Music

Ask Claude to generate sheet music, display it visually, and play it for you.

By Model Context Protocol Community

Melon

Browse music charts and your personalized music picks.

By Kakao Entertainment

Descript

Transcribe, edit, clean up, and clip videos and podcasts.

By Descript

beehiiv

Connect your beehiiv workspace to draft, design, analyze, and more.

By beehiiv
