SOSA Governor

SOSA (Supervised, Orchestrated, Secured, Agents) governance for Claude Code. It classifies MCP tool calls by impact level, enforces approval gates for high-impact actions, tracks token budgets, and maintains audit logs.
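
These four duties can be combined into a single review step per tool call. The following is a minimal sketch, not the plugin's actual code. The three impact levels, the keyword lists, the `Governor` class, the decision strings, and the example tool names are all hypothetical, and it assumes MCP tools are named `mcp__<server>__<tool>`.

```python
from dataclasses import dataclass, field
from enum import IntEnum


class Impact(IntEnum):
    """Hypothetical impact levels; the plugin may define different ones."""
    LOW = 1
    MEDIUM = 2
    HIGH = 3


# Hypothetical keyword rules, for illustration only.
HIGH_VERBS = {"delete", "drop", "send", "deploy"}
MEDIUM_VERBS = {"create", "update", "write"}
LOW_VERBS = {"get", "list", "read", "search"}


def classify(tool_name: str) -> Impact:
    # Assumption: names look like mcp__<server>__<tool>; keep the tool part.
    action = tool_name.split("__")[-1]
    words = set(action.lower().replace("-", "_").split("_"))
    if words & HIGH_VERBS:
        return Impact.HIGH
    if words & MEDIUM_VERBS:
        return Impact.MEDIUM
    if words & LOW_VERBS:
        return Impact.LOW
    # Unrecognized tools are treated as high impact so they still get gated.
    return Impact.HIGH


@dataclass
class Governor:
    """Hypothetical governor holding a token budget and an in-memory audit log."""
    token_budget: int
    tokens_used: int = 0
    audit_log: list = field(default_factory=list)

    def review(self, tool_name: str, estimated_tokens: int) -> str:
        impact = classify(tool_name)
        if self.tokens_used + estimated_tokens > self.token_budget:
            decision = "deny"  # Over budget: nothing is charged.
        else:
            # Reserve the tokens, then require approval only for high impact.
            self.tokens_used += estimated_tokens
            decision = "ask" if impact is Impact.HIGH else "allow"
        # Every review is logged, whatever the decision.
        self.audit_log.append(
            {"tool": tool_name, "impact": impact.name, "decision": decision}
        )
        return decision


governor = Governor(token_budget=1000)
print(governor.review("mcp__db__list_tables", 200))  # allow
print(governor.review("mcp__db__drop_table", 100))   # ask
print(governor.review("mcp__db__list_tables", 900))  # deny
```

Defaulting unknown tools to high impact trades some extra approval prompts for the guarantee that a newly added tool cannot skip the gate.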

What’s included

  • sosa-governor: SOSA Governor for on-demand governance audits, compliance checks, and reporting. Use this skill when the user says "run SOSA audit", "check compliance", "show trust scores", "SOSA report", "governance…

  • PostToolUse: Runs after a tool call
  • PreToolUse: Runs before a tool call
  • SessionStart: Runs when a session starts
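
One way these three hook events could share a single handler is sketched here: announce the policy at session start, request approval before gated tools run, and append every event to an audit file. This is an illustration under assumptions, not the plugin's implementation. It assumes the hook receives a JSON event on stdin (with `hook_event_name`, `session_id`, and `tool_name`) and may answer with a `hookSpecificOutput` object on stdout; check those field names against the Claude Code hooks documentation. The `GATED_TOOLS` entries, the function names, and the log format are hypothetical.

```python
import io
import json
import tempfile
from pathlib import Path
from typing import Optional, TextIO

# Hypothetical MCP tool names that require human approval.
GATED_TOOLS = {"mcp__db__drop_table", "mcp__mail__send_message"}


def respond(event: dict) -> Optional[dict]:
    """Return a hook response, or None to leave default behavior unchanged."""
    name = event.get("hook_event_name")
    if name == "SessionStart":
        # Assumed field: additionalContext adds text to the session context.
        return {"hookSpecificOutput": {
            "hookEventName": name,
            "additionalContext": "Governance is active; some tools need approval.",
        }}
    if name == "PreToolUse" and event.get("tool_name") in GATED_TOOLS:
        # Assumed field: permissionDecision "ask" prompts the user to confirm.
        return {"hookSpecificOutput": {
            "hookEventName": name,
            "permissionDecision": "ask",
            "permissionDecisionReason": "High-impact tool call.",
        }}
    # PostToolUse events and ungated tools get no response, only a log entry.
    return None


def run_hook(stdin: TextIO, stdout: TextIO, log_path: Path) -> None:
    event = json.load(stdin)
    # Append one JSON object per line (hypothetical audit format).
    record = {key: event.get(key)
              for key in ("session_id", "hook_event_name", "tool_name")}
    with log_path.open("a", encoding="utf-8") as log:
        log.write(json.dumps(record) + "\n")
    response = respond(event)
    if response is not None:
        json.dump(response, stdout)


# Simulate one PreToolUse event against a temporary log file.
with tempfile.TemporaryDirectory() as tmp:
    sample = {"session_id": "demo", "hook_event_name": "PreToolUse",
              "tool_name": "mcp__db__drop_table"}
    output = io.StringIO()
    run_hook(io.StringIO(json.dumps(sample)), output, Path(tmp) / "audit.jsonl")
    print(output.getvalue())
```

In a real hook script, the simulation would be replaced by a call that passes `sys.stdin`, `sys.stdout`, and a persistent log path. The log is written to disk because each hook command typically runs as a separate process and keeps no state in memory between events.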