Sourcegraph

Use the Sourcegraph MCP server from Claude Code for code search, navigation, history, and Deep Search.

  • Installs: 13,515

Search, navigate, and understand code across all your repositories directly from Claude Code. This plugin connects to your Sourcegraph instance via the Model Context Protocol (MCP), giving you semantic search, keyword and regex search, commit and diff history, symbol navigation, reference tracing, and Sourcegraph's Deep Search, all without leaving your terminal.

With twelve integrated tools spanning search, code navigation, and analysis, you can explore unfamiliar codebases, trace how symbols are used across repositories, investigate incidents through commit history, audit code for security patterns, and assess the impact of refactors before making changes.
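
To make the refactor use case concrete, here is a minimal sketch of keyword queries that could size up a change to one symbol: where it is defined, which repositories mention it, and which recent diffs touched it. The impact_queries helper is hypothetical and not part of the plugin, the one-month window is an arbitrary choice, and the sketch assumes your instance accepts Sourcegraph's standard type:, select:, and after: filters.

```shell
#!/bin/sh
# impact_queries is a hypothetical helper (not part of the plugin).
# It only prints query strings; it does not contact Sourcegraph.
impact_queries() {
    symbol="$1"
    # Symbol search: where is it defined?
    printf 'type:symbol %s\n' "$symbol"
    # Collapse text matches to repositories: who mentions it?
    printf '%s select:repo\n' "$symbol"
    # Diff search: recent changes mentioning it (the window is an assumption).
    printf 'type:diff after:"1 month ago" %s\n' "$symbol"
}

impact_queries handleAuth
# Prints:
#   type:symbol handleAuth
#   handleAuth select:repo
#   type:diff after:"1 month ago" handleAuth
```

The second query matches text, so it can also hit comments and unrelated symbols with the same name; reference tracing is the more precise follow-up.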

How to use: Set your SOURCEGRAPH_ENDPOINT and SOURCEGRAPH_ACCESS_TOKEN environment variables, then try these commands and prompts:

  • /sourcegraph:sg-search runs a Sourcegraph search using natural language or keyword syntax (e.g., "find all callers of parseConfig across our Go services").
  • /sourcegraph:sg-file retrieves and summarizes a file from any repository, highlighting key symbols and suggesting related files to explore.
  • "Search for all uses of the deprecated handleAuth function and show me which repos still depend on it."
  • "Find recent commits that modified database migration files across all backend repos."
  • "Trace where the UserSession type is defined and list every file that references it."
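
The environment setup can be sketched as follows, assuming a POSIX shell and that the endpoint is your instance's base URL. The URL and token are placeholders, and check_sourcegraph_env is a hypothetical helper, not part of the plugin.

```shell
#!/bin/sh
# Placeholder values (assumptions): substitute your own URL and token.
export SOURCEGRAPH_ENDPOINT="https://sourcegraph.example.com"
export SOURCEGRAPH_ACCESS_TOKEN="replace-with-your-token"

# Hypothetical helper: returns 1 if either variable is unset, empty,
# or not exported (printenv only sees exported variables).
check_sourcegraph_env() {
    missing=0
    for name in SOURCEGRAPH_ENDPOINT SOURCEGRAPH_ACCESS_TOKEN; do
        if [ -z "$(printenv "$name")" ]; then
            echo "missing: $name" >&2
            missing=1
        fi
    done
    return "$missing"
}

check_sourcegraph_env && echo "Sourcegraph variables are set"
```

Run or source these lines in the same shell that starts Claude Code, because a process inherits only the variables exported before it launches. Keep the real token out of version control.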

Other plugins

Frontend Design

Frontend design skill for UI/UX implementation.

Superpowers

Core skills library for Claude Code: TDD, debugging, collaboration patterns, and proven techniques.

Code Review

Automated code review for pull requests, using multiple specialized agents with confidence-based scoring.

Context7

Upstash Context7 MCP server for up-to-date documentation lookup. Connects to Context7's hosted remote MCP server (https://mcp.context7.com/mcp) to pull version-specific documentation and code examples directly from source repositories into your LLM context, with no local Node.js or npx required. Authenticate with Context7 when prompted.

Code Simplifier

Agent that simplifies and refines code for clarity, consistency, and maintainability while preserving functionality.

Playwright

Browser automation and end-to-end testing MCP server by Microsoft. Enables Claude to interact with web pages, take screenshots, fill forms, click elements, and perform automated browser testing workflows.