Sourcegraph

Give Claude full enterprise-scale codebase context.

Connect Claude to Sourcegraph's code intelligence APIs for semantic code search, symbol lookup, file retrieval, and repository navigation across your entire codebase, including private and multi-repo setups.
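
As a rough illustration of what a multi-repo search can look like, here is a minimal sketch that builds one query string scoped to several repositories. It uses Sourcegraph's `repo:` (regular expression) and `lang:` search filters. The helper `multi_repo_query`, the repository names, and the search term are hypothetical.

```python
import re


def multi_repo_query(repos, pattern, lang=None):
    """Hypothetical helper: build one search string covering several repos."""
    # Escape each name so dots match literally, then anchor the alternation
    # so that "acme/api" does not also match "acme/api2".
    repo_regex = "^(" + "|".join(re.escape(r) for r in repos) + ")$"
    # Use Sourcegraph's repo: and lang: search filters.
    parts = [f"repo:{repo_regex}"]
    if lang:
        parts.append(f"lang:{lang}")
    parts.append(pattern)
    return " ".join(parts)


# Hypothetical repositories and search term.
repos = ["github.com/acme/api", "github.com/acme/web"]
query = multi_repo_query(repos, "ParseConfig", lang="go")
print(query)
# repo:^(github\.com/acme/api|github\.com/acme/web)$ lang:go ParseConfig
```

Anchoring the pattern keeps the results limited to the named repositories rather than every repository whose name merely contains one of them.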

Tools

  • commit_search
  • compare_revisions
  • deepsearch
  • deepsearch_read
  • diff_search
  • find_references
  • get_contributor_repos
  • go_to_definition
  • keyword_search
  • list_files
  • list_repos
  • nls_search
  • read_file

Only use plugins from developers you trust. Anthropic does not control which tools developers make available and cannot verify that they will work as intended or that they won’t change.

Other plugins

Superpowers

Core skills library for Claude Code: test-driven development (TDD), debugging, collaboration patterns, and proven techniques.

Supabase

Auto-connect

Manage databases, authentication, and storage.

Playwright

Microsoft's MCP server for browser automation and end-to-end testing. Lets Claude interact with web pages, take screenshots, fill forms, click elements, and run automated browser testing workflows.

Cloudflare

Build websites and applications, and manage your Cloudflare account.

Atlassian

Auto-connect

Search, read, and update Jira, Confluence, Bitbucket, Loom, and other Atlassian apps with your existing Atlassian permissions.

Figma

Auto-connect

Generate diagrams and better code from Figma context.
