S&P Global

Financial data and analytics skills, including company tear sheets, earnings previews, and transaction summaries

Plugin skills include company tear sheets, industry transaction summaries, and earnings call previews, with more coming soon. Built for financial professionals who need institutional-grade research and analysis, grounded in the data that moves markets.

Generate a company tear sheet on demand:
"Make a corporate development tear sheet on BNY Mellon" returns a cleanly formatted document with financials, peer comps, fit analysis, and integration considerations, sourced from S&P Capital IQ.

Get an industry deal flow digest:
"What deals closed in AI/ML this month?" returns a single-slide .pptx summarizing recent funding round activity across the sector, with key takeaways, sourced from S&P Capital IQ.

Preview earnings before they are released:
"Prep me for Salesforce's Q3 earnings" returns a research report covering recent performance, competitor landscape, consensus estimates, and key themes to watch, sourced from S&P Capital IQ.

What’s included

  • Spglobal: Connects to kfinance.kensho.com

  • earnings-preview-single: Generate a concise 4-5 page equity research earnings preview for a single company. Analyzes the most recent earnings transcript, competitor landscape, valuation, and recent news to produce a professio…
  • funding-digest: Generate a polished one-page PowerPoint slide summarizing key takeaways from recent funding rounds and notable capital markets activity across a user's watched sectors or companies. Use this skill whe…
  • tear-sheet: Generate professional company tear sheets using S&P Capital IQ data via the Kensho LLM-ready API MCP server. Use this skill whenever the user asks for a tear sheet, company one-pager, company profile,…

More plugins

Stripe

Payment processing and financial infrastructure tools

[Retiring] Intuit QuickBooks

Retiring January 2027. Send QuickBooks invoices, estimates, and payment links; get reports, bills, customers, leads, payroll, benchmarks, and loans. Move to Intuit QuickBooks to keep working in Claude.

Vercel

Auto-connect

Analyze, debug, and manage projects and deployments

Context7

Up-to-date docs for LLMs and AI code editors

Small Business

Pre-built small business workflows to help you run and grow your business. Supports a majority of the tools you already use. You approve every step that touches money or customers. Install and then ask Claude to help you get onboarded.

Equibles

Stock research on live market data: prices, options, financials, filings with line citations, earnings calls, 13F and insider ownership, screens and valuations, every figure dated and sourced.
