Spacefast

Build and share your AI work

Turn an idea into a website, dashboard, report, or small web tool you can share. Build it in your conversation, or bring something you already made, and publish it with Spacefast.

Keep improving it through chat. Change the content or design, share a preview, choose who can open it, connect your own domain, or restore an earlier version.

Connect your Spacefast account to publish and manage your team’s Spaces.

Tools

  • abandonSpaceTagRevision
  • abandonTeamTagRevision
  • acceptSpaceTransfer
  • acceptTeamInvitation
  • acknowledgeSpaceContentSync
  • addSpaceCustomDomain
  • addSpaceLabel
  • addSubTeamMember
  • analyzeSpaceSourceConnection
  • applyDomainDnsRecordBatch
  • applySpaceRuntimeChanges
  • applySpaceTagConfig
  • applyTeamTagConfig
  • approveSpaceAccessRequest
  • approveSpaceTagRevision
  • approveTeamTagRevision
  • archiveSpace
  • askDocs
  • attachDomainDnsProviderZone
  • cancelBuild
  • cancelSpaceTransfer
  • checkDomainAvailabilityBatch
  • checkSpaceGrantAccess
  • choose_space

Only use plugins from developers you trust. Anthropic does not control which tools developers make available and cannot verify that those tools will work as intended or that they won’t change.

Other plugins

Canva

Auto-connect

Search, create, autofill, and export Canva designs

By Canva

Atlassian

Auto-connect

Search, read, and update Jira, Confluence, Bitbucket, Loom, and other Atlassian apps with your existing Atlassian permissions

By Atlassian

Figma

Auto-connect

Generate diagrams and better code from Figma context

By Figma

Linear

Auto-connect

Manage issues, projects, and team workflows in Linear

By Linear (Linear Orbit, Inc.)

Adobe

Design, combine, and edit with Adobe pro tools

By Adobe Inc.

Wispr Flow

Auto-connect

Use your meetings, notes, and tasks from Wispr Flow as native context for Claude

By Wispr Flow
