Spanner

Connect to and interact with Spanner data using natural language.

  • Developer tier: Verified (verified plugins come from developers whose identity Anthropic has verified)
  • Categories: Databases
  • Installs: 241

What’s included

Spanner (connector, runs on your computer)

Other plugins

Notion

Auto-connect

Connect your Notion workspace to search, update, and power workflows across tools

Supabase

Auto-connect

Manage databases, authentication, and storage

Small Business

Pre-built workflows to help you run and grow your small business. Supports most of the tools you already use. You approve every step that touches money or customers. Install it, then ask Claude to help you get onboarded.

Cloudflare

Build websites and applications, and manage your Cloudflare account

Airtable

Bring your structured data to Claude

Lovable

Auto-connect

Build, iterate, inspect, and deploy Lovable apps
