Spara

Build the agents that run your GTM.

Spara is the platform for agent-led growth. Go-to-market (GTM) teams, from high-growth startups to the Fortune 500, win more revenue by putting AI agents to work across the full sales cycle while their reps stay focused on the deals that need them. Spara agents talk directly to buyers over chat, phone, email, and text. They engage and qualify every website visitor, run interactive AI product demos, reactivate dormant leads, follow up after events, and handle customer onboarding.

Tools

  • analyze
  • askQuestion
  • create_agent_folder
  • create_channel
  • getPage
  • get_agent_config
  • get_channel
  • get_conversations
  • get_lead
  • list_agents
  • list_channels
  • list_conversations
  • list_crm_fields
  • list_data_model_fields
  • list_leads
  • list_product_demo_features
  • list_voices
  • propose_instruction_edit
  • searchDocumentation
  • submit_feedback
  • update_channel
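
The tool names mix snake_case and camelCase, but each begins with a verb. A minimal sketch of sorting them by that leading verb, assuming the verb hints at whether a tool only reads data or may change it. The verb sets, the group labels, and the helper names (`leading_verb`, `group_tools`) are hypothetical and are not part of Spara's documentation.

```python
import re

# Tool names copied from the list above.
TOOLS = [
    "analyze", "askQuestion", "create_agent_folder", "create_channel",
    "getPage", "get_agent_config", "get_channel", "get_conversations",
    "get_lead", "list_agents", "list_channels", "list_conversations",
    "list_crm_fields", "list_data_model_fields", "list_leads",
    "list_product_demo_features", "list_voices", "propose_instruction_edit",
    "searchDocumentation", "submit_feedback", "update_channel",
]

# Assumption: these verb sets are guesses from naming, not documented behavior.
READ_VERBS = {"get", "list", "search"}
WRITE_VERBS = {"create", "update", "submit"}


def leading_verb(name):
    """Hypothetical helper: return the lowercase run before '_' or a capital."""
    match = re.match(r"[a-z]+", name)
    return match.group() if match else ""


def group_tools(names):
    """Hypothetical helper: bucket names as likely read, likely write, or unclear."""
    groups = {"read": [], "write": [], "unclear": []}
    for name in names:
        verb = leading_verb(name)
        if verb in READ_VERBS:
            groups["read"].append(name)
        elif verb in WRITE_VERBS:
            groups["write"].append(name)
        else:
            # The name alone is not enough to guess; leave it for manual review.
            groups["unclear"].append(name)
    return groups


for label, names in group_tools(TOOLS).items():
    print(label, len(names), names)
```

A name is only a hint, so the "unclear" group exists to avoid guessing: `analyze`, `askQuestion`, and `propose_instruction_edit` land there under these assumed verb sets.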

Only use plugins from developers you trust. Anthropic does not control which tools developers make available and cannot verify that they will work as intended or that they won’t change.

Google Cloud BigQuery

BigQuery: Advanced analytical insights for agents

By Google

Notion

Auto-connect

Connect your Notion workspace to search, update, and power workflows across tools

By Notion

Supabase

Auto-connect

Manage databases, authentication, and storage

By Supabase

HubSpot

Auto-connect

CRM context for every answer, insight, and action

By HubSpot

Metricool Social Media Management

Schedule posts, analyze, and manage social media with AI

By Metricool

Windsor.ai

Instagram, Meta Ads, Google Ads, Google Analytics, Google Search Console, Google Business Profile, YouTube, TikTok, LinkedIn & 350+ sources. Report on them and manage ads and posts.

By Windsor.ai
