Spark

Connect Claude to your inbox to read, draft, triage, and act on email, calendars, meetings, and contacts.

Connect Claude to Spark on macOS or Windows to give your agent access to your email. Ask about your inbox, then let Claude read threads, organize messages, and draft replies without leaving the conversation.

Tools are discovered dynamically while Spark Desktop is running, so Claude always sees the tools that are actually available.
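A minimal sketch of what dynamic discovery could look like from the client side: ask the running app for its tools each time instead of relying on a hard-coded list. `FakeDesktop`, `list_tools`, and `discover_tools` are hypothetical names, not Spark's API.

```python
class FakeDesktop:
    """Hypothetical stand-in for Spark Desktop (not a real API)."""

    def __init__(self, tools):
        self.tools = list(tools)

    def list_tools(self):
        return list(self.tools)


def discover_tools(desktop):
    """Hypothetical helper: query the app on every call, with no caching."""
    return sorted(desktop.list_tools())


desktop = FakeDesktop(["emails", "accounts"])
before = discover_tools(desktop)   # ['accounts', 'emails']
desktop.tools.append("draft")      # the app starts exposing another tool
after = discover_tools(desktop)    # ['accounts', 'draft', 'emails']
```

Because nothing is cached in this sketch, a change on the desktop side shows up on the next lookup.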

Key Features:

• **Connect any account**: Give Claude access to any email account in Spark, including Gmail, Outlook, Exchange, iCloud, Yahoo, and IMAP.

• **Read and search your workspace**: Browse and search emails, list folders, read full threads with bodies and attachments, look up contacts, and review meeting transcripts.

• **Check schedules and availability**: Look up calendar events and find mutual availability with teammates.

• **Manage your calendar**: Create, update, delete, and RSVP to events, and invite or remove attendees (requires send access).

• **Compose, send, and share drafts**: Create new emails, replies, and forwards (with attachments or from saved templates), send them now or schedule them for later, and share them with teammates for review.

• **Triage conversations**: Archive, pin, snooze, move, label, mark as done, share with the team, and assign or delegate messages.

• **Organize and manage**: Reclassify smart categories and manage contacts (block or accept, set category, mark as important or primary, toggle auto-summary).

• **Collaborate in context**: Post team chat comments on shared threads.

**Access and Permissions**: Each account and shared inbox has its own access level (read-only, triage, or send), which you configure in Spark Desktop > Settings > AI Agents. Write access (drafting, triage, and contact management) and send access (sending drafts and managing calendar events) are available only on the accounts and shared inboxes where you’ve enabled them.

Tools

  • accounts
  • folders
  • emails
  • search
  • thread
  • attachment
  • events
  • event
  • availability
  • contacts
  • team
  • meetings
  • meeting
  • templates
  • template
  • draft
  • comment
  • action
  • contact-action

Only use plugins from developers you trust. Anthropic does not control which tools developers make available and cannot verify that they will work as intended or that they won’t change.
