spArxx.io | Zero-Knowledge Blockchain Timestamping

Prove you made it first. Timestamp your creative work on the blockchain via Claude or any MCP-enabled AI agent.

A tool for human creators to register and protect what they brought into existence. Your file is never uploaded, watermarked, or altered. Our process is zero-knowledge by design: only your file's cryptographic fingerprint ever reaches spArxx.io. What comes back is a timestamp, your independently verifiable record of having registered it first. The contents of your files remain private to you.
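
Here is a minimal sketch of how a fingerprint can be computed on your own machine so the file never leaves it. It uses SHA-256 only to illustrate hashing, since this listing does not name the hash algorithm spArxx.io uses, and the `fingerprint` helper and sample file are hypothetical.

```python
import hashlib
import tempfile
from pathlib import Path


def fingerprint(path, chunk_size=1 << 20):
    """Hypothetical helper: return the hex digest of a local file."""
    digest = hashlib.sha256()  # An example cryptographic hash.
    # Open read-only, so the file is never modified.
    with Path(path).open("rb") as f:
        # Read in 1 MiB chunks so large files need not fit in memory.
        while chunk := f.read(chunk_size):
            digest.update(chunk)
    return digest.hexdigest()


with tempfile.TemporaryDirectory() as folder:
    work = Path(folder) / "draft.txt"  # Hypothetical sample file.
    work.write_bytes(b"abc")
    original = fingerprint(work)
    untouched = work.read_bytes() == b"abc"  # Hashing left the bytes intact.

    work.write_bytes(b"abd")  # Change a single byte.
    edited = fingerprint(work)

print(original)
print(edited)
```

Changing one byte yields a different digest, so a timestamp covers the exact version you registered. Keep that version, because a later edit will not match it.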

Built on MCP (Model Context Protocol, the same open standard Claude uses for secure, authenticated tool access), the spArxx.io connector lets your AI register timestamps, check your balance, retrieve receipts, and verify blockchain anchors, all mid-conversation and without switching apps. Every timestamp is anchored to the Polygon blockchain and stays independently verifiable from then on: you need to trust only the public chain, not spArxx.io.

spArxx.io is built for human creators, and that shows in how it's provisioned, not just in its purpose: connecting gives your AI access to the tools, but a human still provisions the account behind the connection. This is deliberate: a registration only means something with a human behind it.

Priced to be used: agentic timestamps cost 20 spArks (~$0.20) each, the lowest rate on the platform.
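
That rate works out to roughly one cent per spArk. As a rough budgeting sketch at the listed rate (the `plan` helper and the sample balance are hypothetical):

```python
SPARKS_PER_TIMESTAMP = 20  # Listed agentic rate.
CENTS_PER_TIMESTAMP = 20   # Listed as ~$0.20, so approximate.


def plan(balance_sparks):
    """Hypothetical helper; applies the listed rate."""
    count, leftover = divmod(balance_sparks, SPARKS_PER_TIMESTAMP)
    # Work in whole cents to avoid floating-point rounding.
    return count, leftover, count * CENTS_PER_TIMESTAMP


count, leftover, cents = plan(250)  # Hypothetical balance.
print(count, leftover, cents)  # 12 10 240
```

At the listed rate, a balance of 250 spArks would cover 12 timestamps (about $2.40) and leave 10 spArks over.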

Tools

  • create_timestamp
  • get_balance
  • get_evidence
  • get_pricing
  • list_evidence
  • verify_certificate
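
An MCP client invokes tools like these with a JSON-RPC 2.0 `tools/call` request. The sketch below only builds that message; connection setup and authentication are left out. The tool names come from the list above, while the `tool_call` helper is hypothetical. The arguments are left empty, since this listing does not publish the input schemas.

```python
import json

TOOLS = {
    "create_timestamp", "get_balance", "get_evidence",
    "get_pricing", "list_evidence", "verify_certificate",
}


def tool_call(request_id, name, arguments=None):
    """Hypothetical helper: serialize an MCP tools/call request."""
    if name not in TOOLS:
        raise ValueError(f"unknown tool: {name}")
    return json.dumps({
        "jsonrpc": "2.0",
        "id": request_id,
        "method": "tools/call",
        "params": {"name": name, "arguments": arguments or {}},
    })


request = tool_call(1, "get_balance")
print(request)
```

In practice, a client reads each tool's actual input schema from the server's `tools/list` response rather than hard-coding argument names.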

Only use plugins from developers you trust. Anthropic does not control which tools developers make available and cannot verify that they will work as intended or that they won’t change.
