Speak AI

Search transcripts, summarize meetings, extract quotes, create clips, and manage Speak AI media through MCP.

  • Made by Speak AI
  • Installs: 93

Other plugins

Frontend Design

Frontend design skill for UI/UX implementation.

Superpowers

Core skills library for Claude Code: test-driven development (TDD), debugging, collaboration patterns, and proven techniques.

Code Review

Automated code review for pull requests, using multiple specialized agents and confidence-based scoring.
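
Code Review scores each finding on a 0 to 100 confidence scale and posts only high-confidence issues, with a default threshold of 80. The sketch here applies that cutoff; the agent names, the sample findings, and the `select_findings` helper are hypothetical and are not taken from the plugin.

```python
def select_findings(findings, threshold=80):
    """Filter findings scored 0-100; the default cutoff is 80."""
    kept = [f for f in findings if f["confidence"] >= threshold]
    # Most confident findings come first.
    return sorted(kept, key=lambda f: f["confidence"], reverse=True)


# Made-up sample input from two hypothetical agents.
sample = [
    {"agent": "bugs", "file": "app.py", "line": 10, "confidence": 90},
    {"agent": "style", "file": "app.py", "line": 10, "confidence": 60},
    {"agent": "style", "file": "util.py", "line": 3, "confidence": 40},
]
reported = select_findings(sample)
print(reported)
```

A higher cutoff trades some missed issues for fewer false positives in the review.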

Context7

Upstash Context7 MCP server for up-to-date documentation lookup. Connects to Context7's hosted remote MCP server (https://mcp.context7.com/mcp) to pull version-specific documentation and code examples directly from source repositories into your LLM context. No local Node.js or npx is required. Authenticate with Context7 when prompted.
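
Because the server is hosted, a client entry needs a URL rather than a local command to launch. A rough sketch of such an entry, assuming a client that reads an `mcpServers` map with `type` and `url` keys; only the URL comes from this listing, while the key names and the `context7` label are assumptions, and the plugin's own configuration may differ.

```python
import json

# Assumption: the "mcpServers", "type", and "url" keys and the "context7" label
# depend on the client and are not taken from the listing.
config = {
    "mcpServers": {
        "context7": {
            "type": "http",
            "url": "https://mcp.context7.com/mcp",
        }
    }
}

# There is no launch command (such as npx), since nothing runs locally.
config_json = json.dumps(config, indent=2)
print(config_json)
```

No credentials appear in the entry because the listing has you authenticate when prompted.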

Code Simplifier

Agent that simplifies and refines code for clarity, consistency, and maintainability while preserving its functionality.

Playwright

Microsoft's MCP server for browser automation and end-to-end testing. Enables Claude to interact with web pages, take screenshots, fill forms, click elements, and run automated browser testing workflows.