SpecSheriff

Spec-anchored development: the skills, the SpecSheriff guidelines and the SpecSheriff tools that hold a specification, its tests and its code to one another.

What’s included

  • Specsheriff: Runs on your computer

  • spec: The guidelines that say how this project's specification is kept and implemented. Load this skill before writing or changing a node of the specification, before writing or changing code or a test that…
  • spec-adopt: Turning a project's existing documents (a specification, requirements, design notes) into nodes of the specification, and binding its existing code and tests to the rules with SpecTags. Use when a p…
  • spec-doctor: Checking a repository's setup for SpecSheriff and going over its instruction files for agents with the user. Use when the user suspects that the SpecSheriff tools no longer check the repository, or wh…
  • spec-init: Setting a repository up for SpecSheriff (its git hooks, the plugin declared for every clone, its settings and its own guidelines naming the owner). Use when a project takes up the method, before anyth…
  • spec-remove: Taking SpecSheriff out of a repository, the reverse of spec-init (its git hooks, the plugin declared for every clone and its settings), leaving its specification as it is. Use when a project is to st…
  • spec-review: How to work on the specification with its owners (drafting a node, showing it and getting it approved, one node at a time). Use whenever a node is drafted or changed, whenever a node is shown to an ow…
  • spec-settings: Showing and changing the settings that only an owner of the specification changes (its approval status, its strict flag and the extensions of the guidelines that the project has chosen). Use when an o…

  • PostToolUse: Runs after a tool call
  • PreToolUse: Runs before a tool call
  • SessionStart: Runs when a session starts
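
As a rough sketch of how a plugin might attach commands to these three events, the script here builds a hook configuration, assuming the Claude Code plugin hooks layout (event name, optional tool matcher, command). The `Write|Edit` matcher, the script names and the `command_hook` helper are hypothetical; this listing does not say which tools SpecSheriff watches or which commands it runs.

```python
import json


def command_hook(script, matcher=None):
    """Hypothetical helper: one hook entry that runs a script shipped with the plugin."""
    # Assumption: ${CLAUDE_PLUGIN_ROOT} expands to the plugin's install directory.
    command = "${CLAUDE_PLUGIN_ROOT}/scripts/" + script
    entry = {"hooks": [{"type": "command", "command": command}]}
    if matcher is not None:
        # The matcher limits the hook to tools whose names match the pattern.
        entry["matcher"] = matcher
    return entry


# Hypothetical script names and matcher, not SpecSheriff's real configuration.
config = {
    "hooks": {
        "SessionStart": [command_hook("load-guidelines.sh")],
        "PreToolUse": [command_hook("check-before-edit.sh", matcher="Write|Edit")],
        "PostToolUse": [command_hook("check-after-edit.sh", matcher="Write|Edit")],
    }
}

print(json.dumps(config, indent=2))
```
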

Other plugins

Superpowers

Core skills library for Claude Code: TDD, debugging, collaboration patterns, and proven techniques

Supabase

Auto-connect

Manage databases, authentication, and storage

Vercel

Auto-connect

Analyze, debug, and manage projects and deployments

Context7

Up-to-date docs for LLMs and AI code editors

Cloudflare

Build websites and applications, and manage your Cloudflare account

Playwright

Browser automation and end-to-end testing MCP server by Microsoft. Enables Claude to interact with web pages, take screenshots, fill forms, click elements, and perform automated browser testing workflows.
