Specter

Company discovery & research

Discover and research companies, founders, and investors with Specter’s proprietary data and live signals, directly in Claude. Find your next investment, identify promising hires, or build a targeted prospect list.

Spot founders building in stealth, fast-growing companies, and emerging investor interest. Explore funding histories, talent moves, revenue and valuation estimates, and competitors. See your team’s connections to the people behind a business and find warm introduction paths through network tracking.

Describe what you’re looking for in plain English. Find contact details, build lists of companies and people, and revisit saved searches to discover new matches, all within your conversation.

Tools

  • create_list
  • create_saved_search
  • delete_list
  • delete_saved_search
  • find_company
  • find_investor
  • find_person
  • get_company_acquisitions
  • get_company_competitors
  • get_company_funding_rounds
  • get_company_intelligence
  • get_company_investor_interest_signals
  • get_company_ipos
  • get_company_latest_revenue
  • get_company_latest_valuation
  • get_company_news_signals
  • get_company_profile
  • get_entity_memberships
  • get_investor_funding_rounds
  • get_investor_interest_signals
  • get_investor_profile
  • get_list_items
  • get_lists
  • get_person_email

Only use plugins from developers you trust. Anthropic does not control which tools developers make available and cannot verify that they will work as intended or that they won’t change.

Intuit QuickBooks

Categorize bank transactions, reconcile accounts, send invoices, and run reports with QuickBooks in Claude.

By Intuit QuickBooks

Intuit Accountant Suite

Beta

Categorize, reconcile, close, and report on QuickBooks client books. Built for accounting and bookkeeping firms.

By Intuit QuickBooks

Pennylane

Ask Claude about your Pennylane data with read-only access: invoices, bank transactions, ledger, financial statements, and VAT.

By Pennylane

AnythingMCP

Connect Claude to SAP, weclapp, DATEV, Odoo, Etsy, Shopware, Billbee, Sendcloud, Deutsche Bahn, Telegram, Bundesbank, and 180+ business APIs, or turn any REST, SOAP, GraphQL, or SQL API into MCP tools.

By helpcode.ai

Gemini

Connect AI assistants to live crypto markets, prediction markets, and your trading accounts, all through our secure read-only plugin.

By Gemini Space Station, LLC

etoro

etoro. Where Our Collective Intelligence Meets Your Claude

By etoro
