Speeda

Bring Speeda's trusted business intelligence into your AI apps and tools: standardized company financials, industry reports, expert insights, and startup data.

The Speeda connector brings Speeda's trusted business intelligence on companies, industries, and markets directly into your AI apps and tools. Access standardized company financials, analyst-written industry and trend reports, expert insights, and primary sources such as securities reports and timely disclosures. New data and features are added continuously.

Tools

  • bulk_lookup_companies
  • bulk_lookup_kpis
  • fetch_company_report
  • fetch_insights
  • fetch_kpis_by_single_company
  • fetch_single_company
  • fetch_single_insight
  • fetch_single_report
  • get_as_reported_financial_statements
  • get_business_segments
  • get_company
  • get_company_financial_indicators
  • get_company_financial_reports
  • get_company_industries
  • get_company_issue_by_id
  • get_company_issues
  • get_daily_quotes
  • get_element_value
  • get_financial_results_briefing_long_summary
  • get_flash_earnings_report_content
  • get_industry
  • get_industry_report
  • get_industry_segments
  • get_integrated_report_long_summary
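
To illustrate how a client might invoke one of these tools, here is a minimal sketch that builds the request messages without sending them. It assumes the connector speaks the Model Context Protocol (MCP), which uses JSON-RPC 2.0 with the tools/list and tools/call methods; this page does not state that. The tool names come from the list above. The helper functions are hypothetical, and the call's arguments are left empty, since the listing does not document argument schemas.

```python
import json
from itertools import count

# A subset of the tool names listed on this page.
KNOWN_TOOLS = {
    "get_company",
    "get_company_financial_indicators",
    "get_daily_quotes",
    "get_industry_report",
}

# Each JSON-RPC request gets a unique id so responses can be matched to it.
_request_ids = count(1)


def build_request(method, params=None):
    """Hypothetical helper: wrap a method call in a JSON-RPC 2.0 envelope."""
    request = {"jsonrpc": "2.0", "id": next(_request_ids), "method": method}
    if params is not None:
        request["params"] = params
    return request


def build_tool_call(name, arguments):
    """Hypothetical helper: build a tools/call request (assumes MCP)."""
    if name not in KNOWN_TOOLS:
        raise ValueError(f"unknown tool: {name}")
    return build_request("tools/call", {"name": name, "arguments": arguments})


# Step 1: ask the server which tools it exposes and what inputs they accept.
list_request = build_request("tools/list")

# Step 2: call one tool. The arguments are left empty here; fill them in
# from the argument schema that the tools/list response gives for this tool.
call_request = build_tool_call("get_company", {})

print(json.dumps(list_request))
# {"jsonrpc": "2.0", "id": 1, "method": "tools/list"}
print(json.dumps(call_request))
```

Under the MCP assumption, a real client would take tool names and argument schemas from the tools/list response rather than hard-coding them, which also keeps it working if the set of tools changes.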

Only use plugins from developers you trust. Anthropic does not control which tools developers make available and cannot verify that they will work as intended or that they won’t change.

Other plugins

Stripe

Payment processing and financial infrastructure tools

By Stripe

[Retiring] Intuit QuickBooks

Retiring January 2027. Send QuickBooks invoices, estimates, and payment links; get reports, bills, customers, leads, payroll, benchmarks, and loans. Move to Intuit QuickBooks to keep working in Claude.

By Intuit QuickBooks

Xero

Access your Xero financials from any conversation

By Xero Limited

Hostinger Connector

Manage your Hostinger services via Claude: deploy websites, launch eCommerce stores, configure domains and DNS, control VPS servers, run email marketing campaigns, and manage your subscriptions.

By Hostinger

Interactive Brokers (IBKR)

Trade, invest, analyze, and manage global markets

By Interactive Brokers

NetSuite

Connect Claude to NetSuite data for analysis & insights

By Oracle NetSuite
