Speko

Make phone calls, transcribe audio, and narrate text.

Speko is a voice AI platform for agents that make and take phone calls, with one API across 73 text-to-speech, 54 speech-to-text, and 20 speech-to-speech models.

Connect it and Claude can make phone calls, transcribe audio, and narrate text. Say “Call this number and ask if they are open on Sunday” and Claude calls from a number on your Speko account, then brings back the transcript and recording. Paste a link and say “Transcribe this Dropbox recording with word timestamps” to get the transcript. Paste a script, pick one of 100+ voices, and get the audio file back.

Claude can also build voice agents and test them in a simulated conversation (no phone rings), buy a phone number after a short business declaration so an agent can take inbound calls, and turn a Vapi, Retell, LiveKit, or Pipecat config into a Speko draft.

Sign in once with OAuth; you can sign up with Google or GitHub during the same flow. There are no API keys to paste.

Start by typing: “Narrate this paragraph in a calm voice.”

Prompts to try first:

1. Call this number and ask if they are open on Sunday.

2. Transcribe this Drive recording and give me word timestamps.

3. Narrate this paragraph in a calm voice and send me the audio file.

Tools

  • agent_access.oauth_grant.revoke
  • agent_access.overview
  • agents.apply_prompt_fix
  • agents.apply_stack_fix
  • agents.calls.list
  • agents.config_structure.get
  • agents.create
  • agents.delete
  • agents.deploy
  • agents.duplicate
  • agents.evals.character.set
  • agents.evals.create
  • agents.evals.delete
  • agents.evals.generate
  • agents.evals.list
  • agents.evals.run
  • agents.evals.runs.list
  • agents.evals.runs.suggest_fix
  • agents.evals.suggest_prompt_fix
  • agents.evals.trends.get
  • agents.evals.update
  • agents.get
  • agents.graph.get
  • agents.graph.replace

Only use plugins from developers you trust. Anthropic does not control which tools developers make available and cannot verify that they will work as intended or that they won’t change.
