Spinach AI

The system of action for conversation data

Connect Claude to your Spinach AI meeting history. Access summaries, key decisions, and action items from your team syncs directly in your workflow. Ask Claude about recent discussions, track open tasks, and recall specific project details. Use your meeting context to draft follow-up emails, project updates, and strategy documents without leaving the chat.

Tools

  • TestConnection
  • Search
  • Fetch

Only use plugins from developers you trust. Anthropic does not control which tools developers make available and cannot verify that they will work as intended or that they won’t change.

Other plugins

Notion

Auto-connect

Connect your Notion workspace to search, update, and power workflows across tools.

By Notion

Granola

Auto-connect

The AI notepad for meetings, now in Claude. Ask about your notes, transcripts, and meeting context.

By Granola

Zoom for Claude

Auto-connect

Search, recap, and act on your Zoom meetings.

By Zoom

Wispr Flow

Auto-connect

Your meetings, notes, and tasks from Wispr Flow, now available as native context for Claude.

By Wispr Flow

Fathom – Your Meeting Intelligence Layer

Your meeting notes, transcripts, and context, now part of every Claude conversation.

By Fathom

Plaud

Search and extract insights from your Plaud recordings.

By Plaud
