Splice

Search Splice's sound catalog, build stacks & more!

Splice MCP Server gives music creators discovery and ideation tools built on Splice's extensive catalog of royalty-free samples. The Describe a Sound (Beta) tool lets you search in natural language to find just the right sound. The Create tool builds stacks of complementary sounds that can inspire your next project. More tools will be added to the Splice MCP Server over time, bringing more of Splice's capabilities to your workflows.

Tools

  • describe_a_sound
  • create_stack
  • prompt_to_stack
  • share_stack
  • download_asset
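
As a rough illustration of how a client would address these tools, the sketch below builds the JSON-RPC 2.0 `tools/call` message that the Model Context Protocol uses for tool invocation. It does not contact the server. Only the tool names come from this listing; the helper `build_tool_call` and the sample text are hypothetical, and `<argument_name>` stands for the argument name in the tool's input schema.

```python
import json

# Tool names as listed for the Splice MCP Server.
SPLICE_TOOLS = {
    "describe_a_sound",
    "create_stack",
    "prompt_to_stack",
    "share_stack",
    "download_asset",
}


def build_tool_call(request_id: int, name: str, arguments: dict) -> dict:
    """Hypothetical helper: wrap a tool invocation in an MCP JSON-RPC request."""
    if name not in SPLICE_TOOLS:
        raise ValueError(f"unknown tool: {name}")
    return {
        "jsonrpc": "2.0",
        "id": request_id,
        "method": "tools/call",
        "params": {"name": name, "arguments": arguments},
    }


request = build_tool_call(1, "describe_a_sound", {"<argument_name>": "warm vinyl drum loop"})
print(json.dumps(request, indent=2))
```

In practice, a client would first send a `tools/list` request and read each tool's `inputSchema` to learn the real argument names.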

Only use plugins from developers you trust. Anthropic does not control which tools developers make available and cannot verify that they will work as intended or that they won’t change.

Spotify

Music and podcast recommendations, just for you.

By Spotify

Sonos

Control your Sonos system

By Sonos, Inc.

Play Sheet Music

Ask Claude to generate sheet music, play it, and display it visually

By Model Context Protocol Community

Melon

Browse music charts & your personalized music picks

By Kakao Entertainment

Descript

Transcribe, edit, clean up, and clip videos and podcasts

By Descript

beehiiv

Connect your beehiiv workspace to draft, design, analyze, and more.

By beehiiv
