SpotDraft

Search, review, and manage contracts from your SpotDraft workspace, right inside Claude.

Connect Claude to SpotDraft to work with your contracts directly in the conversation. Pull up contract details, metadata, and version history; search and filter across your entire contract repository; look up counterparties and templates; and kick off approvals or send contracts out for signature. Claude can also look up legal intake requests and tasks, and run analytics queries against your contract data for reporting.

Built for legal, sales, and ops teams who live in SpotDraft daily and want contract context without leaving their workflow.

Tools

  • add_contract_comment
  • create_contract_approvals
  • create_legal_intake
  • delete_legal_intake
  • get_analytics_catalog
  • get_contract_activity_log
  • get_contract_approvals
  • get_contract_content
  • get_contract_details
  • get_contract_download_link
  • get_contract_key_pointers
  • get_contract_list
  • get_contract_status
  • get_contract_types
  • get_contract_versions
  • get_counter_parties
  • get_counter_party_details
  • get_key_pointers
  • get_legal_intake_by_id
  • get_legal_intakes
  • get_related_contracts
  • get_template_details
  • get_template_metadata
  • get_templates

Only use plugins from developers you trust. Anthropic does not control which tools developers make available and cannot verify that they will work as intended or that they won’t change.

Arca FDA, Trials & PubMed

Free biomedical research and regulatory intelligence: FDA guidance, warning letters, drug labels, device approvals & scientific literature, with original-source citations. No account needed.

By Arca

Clio

Research the law, analyze dockets and develop case strategy with Clio Library and Clio Docket, with citations back to the sources.

By Themis Solutions Inc. (DBA Clio)

DocSend

Manage data rooms, track engagement, and move deals forward with Dropbox DocSend in Claude.

By Dropbox DocSend

Airwallex

Manage global finances.

By Airwallex

Zoho Sign

Zoho Sign MCP Server lets AI assistants manage document signing workflows using natural language.

By Zoho Corporation

GleanMark

Live USPTO trademark search, conflict screening, and TTAB and office-action research across 14M records.

By GleanMark
