Spotify

Music and podcast recommendations, just for you.

Explore a new way to discover music, podcasts, and audiobooks, with recommendations that are uniquely you. Want music to power your next run, study session, or party? Just ask, and Spotify will drop the right songs, artists, or playlists into your conversation.

With Spotify in Claude, you can:

  • Ask for songs, artists, albums, or playlists and play them in Spotify.
  • Find podcasts and audiobooks that match your interests.
  • Describe a vibe and get a personalized playlist made to match (for Spotify Premium listeners).
  • Easily see where Spotify is playing and switch devices to keep listening wherever you are.

Tools

  • create_playlist
  • get_currently_playing
  • search
  • add_to_library
  • fetch_tracks
  • Remove_from_library

Only use plugins from developers you trust. Anthropic does not control which tools developers make available and cannot verify that they will work as intended or that they won’t change.

Other plugins

Sonos

Control your Sonos system

By Sonos, Inc.

Splice

Search Splice's sound catalog, build stacks & more!

By Splice

Play Sheet Music

Ask Claude to generate sheet music, display it, and play it for you

By Model Context Protocol Community

Melon

Browse music charts & your personalized music picks

By Kakao Entertainment

Descript

Transcribe, edit, clean up, and clip videos and podcasts

By Descript

beehiiv

Connect your beehiiv workspace to draft, design, analyze, and more.

By beehiiv
