Spotify Ads API

Manage Spotify ad campaigns, audiences, measurement, account access, assets, and reporting with natural language and OAuth.

  • Developer tier: Verified (verified plugins come from developers whose identity Anthropic has verified)
  • Installs: 1,297

Manage Spotify ad campaigns with natural language. Create campaigns, ad sets, and ads, pull reports, and handle OAuth, all through conversation.
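
To give a sense of what handling OAuth can involve, here is a minimal sketch of the first half of a standard OAuth 2.0 authorization code flow: building the authorization URL and checking the callback. The choice of this flow is an assumption, and the endpoint, client ID, redirect URI, and function names are hypothetical placeholders rather than the plugin's or Spotify's actual values.

```python
import secrets
from urllib.parse import parse_qs, urlencode, urlparse

# Hypothetical placeholder, not a real Spotify endpoint.
AUTHORIZE_URL = "https://auth.example.com/authorize"


def build_authorize_url(client_id, redirect_uri):
    """Hypothetical helper: return the URL to open and the state to remember."""
    state = secrets.token_urlsafe(16)  # Random value tying the callback to this request.
    query = urlencode({
        "response_type": "code",
        "client_id": client_id,
        "redirect_uri": redirect_uri,
        "state": state,
    })
    return f"{AUTHORIZE_URL}?{query}", state


def extract_code(callback_url, expected_state):
    """Hypothetical helper: return the authorization code from the callback URL."""
    params = parse_qs(urlparse(callback_url).query)
    # Reject callbacks that do not belong to the request we started.
    if params.get("state") != [expected_state]:
        raise ValueError("state mismatch")
    # The server reports a refusal through the "error" parameter.
    if "error" in params:
        raise ValueError(params["error"][0])
    return params["code"][0]


# Hypothetical client ID, redirect URI, and simulated callback.
redirect = "http://127.0.0.1:8080/callback"
url, state = build_authorize_url("demo-client", redirect)
code = extract_code(f"{redirect}?code=abc123&state={state}", state)
```

In this flow, the returned code would then be exchanged for an access token, a step the sketch leaves out.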

What’s included

  • Spotify Ads API Reference: This skill should be used when the user asks to "call the Spotify Ads API", "create a Spotify ad campaign", "manage Spotify ads", "pull Spotify ad reports", "set up ad sets or ads", "upload ad assets"…
  • account-admin: Administer Spotify Ads API businesses and ad accounts: discover businesses and accounts, inspect or update supported profile and billing fields, create businesses or ad accounts, list members and role…
  • ads: List or get Spotify Ads API ad sets and ads, and stage their creation or updates through drafts by default. Use direct live writes only when explicitly requested.
  • assets: Upload, list, and manage Spotify Ads API creative assets (audio, video, and images) for ad campaigns.
  • audiences: Manage Spotify Ads API audiences: upload or replace customer lists, create custom web-event or ad-engagement audiences, create lookalikes, list/get/edit audiences, inspect eligible datasets, and delet…
  • build-campaign: Create a full campaign (campaign + ad sets + ads) from a plain-text description. Parses natural language into structured API calls. Prefers the draft workflow for safer creation with batch validation.…

  • spotify-ads-request-builder: Use this agent when the user describes an advertising task in natural language and needs it translated into Spotify Ads API calls.

  • PreToolUse (hook): Runs before a tool call.