Spotify Ads by Markifact

Create, manage and report on Spotify Ads in Claude. Markifact's Spotify Ads MCP builds campaigns, ad sets and ads (audio, video, display and carousel); manages budgets, targeting and audiences; and pulls reports. Every change waits for your approval.
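
The approval step can be pictured as a queue: a change is proposed, held, and applied only once you accept it. This is a minimal sketch of that pattern, not Markifact's implementation. The `Change` and `ApprovalQueue` classes, the `daily_budget` field and the amounts are all hypothetical.

```python
from dataclasses import dataclass, field
from typing import Callable, List


@dataclass
class Change:
    """Hypothetical proposed edit: a readable summary plus the action to run."""
    description: str
    apply: Callable[[], None]


@dataclass
class ApprovalQueue:
    """Hypothetical queue that holds changes until a person reviews them."""
    pending: List[Change] = field(default_factory=list)

    def propose(self, change: Change) -> None:
        # Proposing only records the change; nothing is modified yet.
        self.pending.append(change)

    def review(self, approve: Callable[[str], bool]) -> List[str]:
        # Apply approved changes in order and discard rejected ones.
        applied = []
        while self.pending:
            change = self.pending.pop(0)
            if approve(change.description):
                change.apply()
                applied.append(change.description)
        return applied


# Assumed stand-in for a campaign; field name and values are illustrative.
campaign = {"daily_budget": 50}
queue = ApprovalQueue()
queue.propose(Change("Raise daily budget to 80",
                     lambda: campaign.update(daily_budget=80)))

budget_before_review = campaign["daily_budget"]  # still 50: the change is pending
applied = queue.review(lambda description: True)  # stands in for clicking "approve"
print(campaign["daily_budget"])  # prints 80
```

Keeping the proposal separate from the action means a rejected change never touches the campaign.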

Other plugins

Frontend Design

Frontend design skill for UI/UX implementation

Superpowers

Core skills library for Claude Code: TDD, debugging, collaboration patterns, and proven techniques

Code Review

Automated code review for pull requests, performed by multiple specialized agents with confidence-based scoring
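
One plausible use of confidence-based scoring is to pool the findings from every agent and report only those above a cutoff. This sketch assumes a 0 to 100 scale and a threshold of 80; the `Finding` class, the `report` function, the agent names and the sample findings are hypothetical, not taken from the plugin.

```python
from dataclasses import dataclass
from typing import List


@dataclass
class Finding:
    """Hypothetical review comment produced by one agent."""
    agent: str
    message: str
    confidence: int  # assumed scale: 0 (likely noise) to 100 (certain)


def report(findings: List[Finding], threshold: int = 80) -> List[Finding]:
    """Keep findings at or above the assumed threshold, most confident first."""
    kept = [f for f in findings if f.confidence >= threshold]
    return sorted(kept, key=lambda f: f.confidence, reverse=True)


# Illustrative input pooled from several hypothetical agents.
findings = [
    Finding("style", "Variable name could be clearer", 40),
    Finding("bugs", "Possible off-by-one in loop bound", 85),
    Finding("security", "SQL built from unescaped input", 95),
]

for finding in report(findings):
    print(f"[{finding.confidence}] {finding.agent}: {finding.message}")
```

Raising the threshold gives fewer false positives at the cost of missing some real issues.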

Context7

Upstash Context7 MCP server for up-to-date documentation lookup. Connects to Context7's hosted remote MCP server (https://mcp.context7.com/mcp) to pull version-specific documentation and code examples directly from source repositories into your LLM context. No local Node.js or npx is required. Authenticate with Context7 when prompted.
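
Because the server is hosted, a client needs only its URL rather than a local command to launch. This sketch builds such a configuration entry. The URL comes from the description; the `mcpServers`, `type` and `url` keys, the `context7` label and the `remote_mcp_config` helper are assumptions, so check your client's documentation for the exact format.

```python
import json


def remote_mcp_config(name: str, url: str) -> dict:
    """Hypothetical helper: describe a remote MCP server reached over HTTP."""
    # Assumed key names; a remote entry has no local command (such as npx) to run.
    return {"mcpServers": {name: {"type": "http", "url": url}}}


config = remote_mcp_config("context7", "https://mcp.context7.com/mcp")
print(json.dumps(config, indent=2))  # JSON text for a client config file
```

No credentials appear in the entry, on the assumption that authentication happens at the prompt.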

Code Simplifier

Agent that simplifies and refines code for clarity, consistency, and maintainability while preserving functionality

Playwright

Browser automation and end-to-end testing MCP server by Microsoft. Enables Claude to interact with web pages, take screenshots, fill forms, click elements, and perform automated browser testing workflows.