Sprinto helps authorized users in an organization inspect compliance status, search policies and evidence, answer security questionnaires, and manage audits, controls, risks, vendors, people, policies, tasks, evidence, and more.
Tools
- action__ACCESS_USER_REVIEW_ACTION
- action__ADD_BULK_ORG_RISK_ITEMS
- action__ADD_CONTROL_FRAMEWORK_MAP
- action__ADD_CONTROL_TO_AUDIT
- action__ADD_CUSTOM_CHECK
- action__ADD_CUSTOM_ORG_RISK_ITEM
- action__ADD_FRAMEWORK_PRINCIPLE
- action__ADD_MANUAL_BG_CHECK
- action__ADD_MANUAL_EVIDENCE
- action__ADD_MONITOR_CUSTOM_EVIDENCE
- action__ADD_MONITOR_EXCEPTION
- action__ADD_ORG_RISK_MITIGATING_NOTE
- action__ADD_POLICY
- action__ADD_POLICY_EXCEPTION
- action__ADD_PROGRAMMABLE_MONITOR
- action__ADD_STAFF_ROLE
- action__ADD_SYSTEM_GROUP_MEMBERSHIP
- action__ADD_VENDORS
- action__ADD_VENDOR_DOCUMENTS
- action__ADD_VULNERABILITY_SCANNING_PROVIDERS
- action__APPROVE_POLICY_V2
- action__APPROVE_RISK_V2
- action__ARCHIVE_ORG_EVIDENCE_REQUEST
- action__ASSIGN_POLICY_ACK_TO_EMPLOYEES
Only use plugins from developers you trust. Anthropic does not control which tools developers make available and cannot verify that they will work as intended or that they won’t change.
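
Because the available tools may change, one option is to record the tool names you have reviewed and compare them with what the plugin currently offers. This is a minimal sketch, assuming you can obtain the offered tool names as plain strings. `REVIEWED_TOOLS`, `diff_tools`, and the sample `offered` list are hypothetical and are not part of Sprinto's or Anthropic's tooling; only the tool names come from the list above.

```python
from collections.abc import Iterable

# Assumption: a hypothetical, hand-reviewed subset of the listed tool names.
REVIEWED_TOOLS = frozenset({
    "action__ADD_MANUAL_EVIDENCE",
    "action__ADD_POLICY",
    "action__ADD_VENDORS",
})


def diff_tools(
    offered: Iterable[str],
    reviewed: frozenset[str] = REVIEWED_TOOLS,
) -> tuple[list[str], list[str]]:
    """Hypothetical helper: return (unreviewed, missing) tool names, sorted."""
    current = set(offered)
    unreviewed = sorted(current - reviewed)  # offered now, never reviewed
    missing = sorted(reviewed - current)     # reviewed, no longer offered
    return unreviewed, missing


# Assumption: sample input standing in for the plugin's current tool list.
offered = [
    "action__ADD_POLICY",
    "action__ADD_VENDORS",
    "action__APPROVE_POLICY_V2",
]
unreviewed, missing = diff_tools(offered)
print(unreviewed)  # ['action__APPROVE_POLICY_V2']
print(missing)     # ['action__ADD_MANUAL_EVIDENCE']
```

Comparing names only catches tools that were added, removed, or renamed. It cannot detect a tool that keeps its name but changes its behavior.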

