Sprites

Let Claude manage your Sprites

A Sprite is a hardware-isolated execution environment for arbitrary code: a persistent Linux computer. When you are working with Claude on your next great idea, Sprites are the simplest answer to "Where should I run this blob of code?" This MCP server gives you full access to safely create and manage all of your Sprites.

Tools

  • checkpoint_create
  • checkpoint_get
  • checkpoint_list
  • checkpoint_restore
  • create_sprite
  • destroy_sprite
  • exec
  • exec_kill
  • exec_list
  • list_sprites
  • policy_network_get
  • policy_network_update
  • service_create
  • service_get
  • service_list
  • service_logs
  • service_start
  • service_stop

Only use plugins from developers you trust. Anthropic does not control which tools developers make available and cannot verify that they will work as intended or that they won’t change.

Supabase

Auto-connect

Manage databases, authentication, and storage

By Supabase

Vercel

Auto-connect

Analyze, debug, and manage projects and deployments

By Vercel

Cloudflare

Build websites and applications, and manage your Cloudflare account

By Cloudflare

Datadog

Auto-connect

Debug and resolve issues using Datadog telemetry

By Datadog

Netlify

Create, deploy, manage, and secure websites on Netlify

By Netlify

Atlassian

Auto-connect

Search, read, and update Jira, Confluence, Bitbucket, Loom, and other Atlassian apps with your existing Atlassian permissions

By Atlassian
