Sprouts Data Intelligence

From query to qualified lead in seconds.

Access Sprouts.ai's B2B prospect database through natural-language queries. Search for contacts and companies by job title, industry, location, company size, and more.

Tools

  • sprouts_data_intelligence
  • move_to_sprouts
  • query_templates
  • query_refinement
  • search_history
  • icp_analysis
  • sprouts_user_preferences

Only use plugins from developers you trust. Anthropic does not control which tools developers make available and cannot verify that they will work as intended or that they won’t change.

Other plugins

HubSpot

Auto-connect

CRM context for every answer, insight, and action.

By HubSpot

Apollo.io

Auto-connect

Find leads by hiring and funding signals, enrich contacts, and manage outreach sequences.

By Apollo.io

Shopify

Build, manage, and analyze your Shopify store.

By Shopify

monday.com

Auto-connect

monday.com project management and CRM, covering projects, tasks, portfolios, boards, workflows, milestones, dependencies, forms, dashboards, cross-project portfolio status, and critical paths.

By monday.com

[Retiring] Intuit QuickBooks

Retiring January 2027. Send QuickBooks invoices, estimates, and payment links; get reports, bills, customers, leads, payroll, benchmarks, and loans. Move to Intuit QuickBooks to keep working in Claude.

By Intuit QuickBooks

Salesforce - Beta

Sell, serve, and operate at scale with Salesforce.

By Salesforce
