Square

Search and manage transaction, merchant, and payment data

Access Square’s commerce platform to view transaction data, manage customer profiles, track inventory, process payments, and analyze sales patterns. Handle point-of-sale operations, generate financial reports, and manage business operations by describing what you need to Claude in natural language.

Tools

  • get_service_info
  • get_type_info
  • make_api_request

Only use plugins from developers you trust. Anthropic does not control which tools developers make available and cannot verify that they will work as intended or that they won’t change.

[Retiring] Intuit QuickBooks

Retiring January 2027. Send QuickBooks invoices, estimates, and payment links; get reports, bills, customers, leads, payroll, benchmarks, and loans. Move to Intuit QuickBooks to keep working in Claude.

By Intuit QuickBooks

Shopify

Build, manage, and analyze your Shopify store

By Shopify

HubSpot

Auto-connect

CRM context for every answer, insight, and action

By HubSpot

monday.com

Auto-connect

monday.com project management & CRM for projects, tasks, portfolios, boards, workflows, milestones, dependencies, forms, dashboards, cross-project portfolio status, and critical paths.

By monday.com

Stripe

Payment processing and financial infrastructure tools

By Stripe

Apollo.io

Auto-connect

Find leads by hiring and funding signals, enrich contacts, and manage outreach sequences

By Apollo.io
