Squarespace

Find a domain name for your next idea, and run your Squarespace store's orders, products and customers, all from Claude.

Find a name and a domain for your next idea. Ask Claude whether a domain is available and what it costs, or get name ideas that fit your business.

Already selling on Squarespace? See your latest orders, add and update products, and keep your customer contacts up to date, all in the same conversation.

Tools

  • account_websites_list
  • squarespace_create_contact
  • squarespace_create_gift_card_product
  • squarespace_create_physical_product
  • squarespace_create_service_product
  • squarespace_generate_domain_names
  • squarespace_get_contact
  • squarespace_get_order
  • squarespace_get_product
  • squarespace_list_store_pages
  • squarespace_query_contacts
  • squarespace_query_orders
  • squarespace_query_products
  • squarespace_search_domains
  • squarespace_update_contact
  • squarespace_update_product

Only use plugins from developers you trust. Anthropic does not control which tools developers make available and cannot verify that they will work as intended or that they won’t change.

HubSpot

Auto-connect

CRM context for every answer, insight, and action.

By HubSpot

Wispr Flow

Auto-connect

Your meetings, notes, and tasks from Wispr Flow, now available as native context for Claude.

By Wispr Flow

Notion

Auto-connect

Connect your Notion workspace to search, update, and power workflows across tools.

By Notion

Atlassian

Auto-connect

Search, read and update Jira, Confluence, Bitbucket, Loom and other Atlassian apps with your existing Atlassian permissions.

By Atlassian

Shopify

Build, manage, and analyze your Shopify store.

By Shopify

Linear

Auto-connect

Manage issues, projects, and team workflows in Linear.

By Linear (Linear Orbit, Inc.)
