Stack Internal

Access trusted knowledge

  • Developer tier: Verified (verified plugins come from developers whose identity Anthropic has verified)
  • Made by: Stack Exchange, Inc.
  • Categories: Reference docs

What’s included

  • Stack Internal MCP EU: Connects to mcp.eu.stackinternal.com
  • Stack Internal MCP US: Connects to mcp.stackinternal.com

  • search: Search Stack Internal when the user asks about their organization's knowledge, policies, technical decisions, or documentation, or explicitly asks to look something up in Stack Internal.

Other plugins

Vercel

Auto-connect

Analyze, debug, and manage projects and deployments

Context7

Up-to-date docs for LLMs and AI code editors

Stripe

Payment processing and financial infrastructure tools

Microsoft Learn

Search trusted Microsoft docs to power your development

Marketing

Create content, plan campaigns, and analyze performance across marketing channels. Maintain brand voice consistency, track competitors, and report on what's working.

Exa

Auto-connect

Web Search + Code Docs Search
