Stack Overflow

Access Stack Overflow's trusted content

Enables AI tools and agents to access trusted developer knowledge from Stack Overflow.

Tools

  • so_search
  • get_content
  • answers

Only use plugins from developers you trust. Anthropic does not control which tools developers make available and cannot verify that those tools will work as intended or that they won’t change.

Vercel

Auto-connect

Analyze, debug, and manage projects and deployments

Context7

Up-to-date docs for LLMs and AI code editors

Atlassian

Auto-connect

Search, read, and update Jira, Confluence, Bitbucket, Loom, and other Atlassian apps with your existing Atlassian permissions

Superpowers

Core skills library for Claude Code: TDD, debugging, collaboration patterns, and proven techniques

Supabase

Auto-connect

Manage databases, authentication, and storage

Linear

Auto-connect

Manage issues, projects, and team workflows in Linear
