StackHawk API

Query the StackHawk platform API for security posture reporting, findings analysis, and app management. The plugin guides agents through authentication, data retrieval, and result presentation.

What’s included

api (Skill): Use this skill when a user or agent needs to query the StackHawk platform for security reporting, findings analysis, or app management. Triggers include: "stackhawk api", "security posture", "findings…

Other integrations for Claude

Atlassian

Auto-connect

Search, read and update Jira, Confluence, Bitbucket, Loom and other Atlassian apps with your existing Atlassian permissions.

Supabase

Auto-connect

Manage databases, authentication, and storage

Vercel

Auto-connect

Analyze, debug, and manage projects and deployments

HubSpot

Auto-connect

CRM context for every answer, insight, and action

Linear

Auto-connect

Manage issues, projects & team workflows in Linear

Asana

Auto-connect

Connect to Asana to coordinate tasks, projects, and goals
