StackHawk HawkScan

Configure and run HawkScan dynamic application security testing (DAST) scans, and interpret their results, inside Claude Code. Generates stackhawk.yml configs, runs scans via the CLI or Docker, and turns security findings into prioritized fix tasks for your coding agent.

  • Installs: 43
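
To make the workflow concrete, here is a minimal sketch of two of its steps: rendering a small stackhawk.yml and ordering findings into fix tasks. It is not the plugin's own code. The config keys (app, applicationId, env, host) are assumed to match HawkScan's schema, and the Finding type, the helper functions, the severity labels, the ranking rule, and the sample values are all hypothetical.

```python
from dataclasses import dataclass

# Assumed severity labels; a lower rank means "fix sooner".
SEVERITY_RANK = {"High": 0, "Medium": 1, "Low": 2}


def render_config(app_id: str, env: str, host: str) -> str:
    """Hypothetical helper: return the text of a minimal stackhawk.yml."""
    # Key names are assumptions; check them against the HawkScan config reference.
    return (
        "app:\n"
        f"  applicationId: {app_id}\n"
        f"  env: {env}\n"
        f"  host: {host}\n"
    )


@dataclass(frozen=True)
class Finding:
    """Hypothetical shape of one scan finding (not HawkScan's output format)."""
    name: str
    severity: str
    paths: tuple[str, ...]


def to_fix_tasks(findings: list[Finding]) -> list[str]:
    """Hypothetical helper: turn findings into ordered, one-line fix tasks."""
    ordered = sorted(
        findings,
        key=lambda f: (
            SEVERITY_RANK.get(f.severity, len(SEVERITY_RANK)),  # unknown labels sort last
            -len(f.paths),  # within a severity, more affected paths come first
            f.name,         # alphabetical tie-breaker keeps the order deterministic
        ),
    )
    return [f"[{f.severity}] Fix {f.name} on {', '.join(f.paths)}" for f in ordered]


# Placeholder values and invented findings, for illustration only.
config = render_config("YOUR-APPLICATION-ID", "Development", "http://localhost:3000")
tasks = to_fix_tasks([
    Finding("Missing security header", "Low", ("/",)),
    Finding("Reflected XSS", "High", ("/search",)),
    Finding("SQL injection", "High", ("/login", "/orders")),
])

print(config)
print("\n".join(tasks))
```

Sorting by severity first and by number of affected paths second is one plausible way to put the riskiest, most widespread issues at the top of the agent's queue; the plugin may weigh findings differently.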

Other plugins

Frontend Design

Frontend design skill for UI/UX implementation

Superpowers

Core skills library for Claude Code: TDD, debugging, collaboration patterns, and proven techniques

Code Review

Automated code review for pull requests using multiple specialized agents with confidence-based scoring

Context7

Upstash Context7 MCP server for up-to-date documentation lookup. Connects to Context7's hosted remote MCP server (https://mcp.context7.com/mcp) to pull version-specific documentation and code examples directly from source repositories into your LLM context. No local Node.js or npx is required. Authenticate with Context7 when prompted.
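
As a rough illustration of why no local Node.js or npx is needed, this sketch builds a client entry that points at the hosted URL instead of launching a local process. Only the URL comes from the listing; the JSON layout (mcpServers, type, url), the server name "context7", and the helper function are assumptions, not the plugin's actual configuration.

```python
import json


def remote_mcp_entry(name: str, url: str) -> dict:
    """Hypothetical helper: describe a remote MCP server reached over HTTP."""
    # Assumed layout: a URL and transport type, with no local command to execute.
    return {"mcpServers": {name: {"type": "http", "url": url}}}


# The name "context7" is an assumed label; the URL is the hosted endpoint.
entry = remote_mcp_entry("context7", "https://mcp.context7.com/mcp")
config_text = json.dumps(entry, indent=2)
print(config_text)
```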

Code Simplifier

Agent that simplifies and refines code for clarity, consistency, and maintainability while preserving functionality

Playwright

Browser automation and end-to-end testing MCP server by Microsoft. Enables Claude to interact with web pages, take screenshots, fill forms, click elements, and perform automated browser testing workflows.