StackQL MCP Server

SQL-native query and provisioning engine for cloud infrastructure, served over MCP via 'stackql mcp'. The multiplatform bundle contains the darwin, linux, and windows binaries; the host selects the binary for its operating system via platform_overrides.

Google Drive

Search, read, and upload files instantly

By Google

Gmail

Draft replies, summarize threads, and search your inbox

By Google

Google Calendar

Manage your schedule and coordinate meetings effortlessly

By Google

Microsoft 365

Access SharePoint, OneDrive, Outlook, and Teams directly in Claude

By Anthropic

Canva

Auto-connect

Search, create, autofill, and export Canva designs

By Canva

Slack

Auto-connect

Send messages, create canvases, and fetch Slack data

By Slack
