Starburst

Securely retrieve data from your federated data sources

The Starburst MCP server exposes a secure, read-only SQL tool for Claude. The tool supports governed data discovery, lightweight sampling, and analytical queries across Starburst catalogs. It enforces existing permissions, timeouts, and result-size limits, and it returns compact, structured results suited to AI agent workflows.
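
To make these guardrails concrete, here is a minimal sketch of how read-only access, a timeout, and a result-size limit might combine in one query function. It swaps in SQLite from the Python standard library as a stand-in engine, so it is not Starburst's implementation, and it does not model permissions. The function name run_read_only, its parameters and defaults, the result shape, and the orders table are all hypothetical.

```python
import sqlite3
import time


def run_read_only(conn, sql, max_rows=100, timeout_s=5.0):
    """Hypothetical helper: SQLite stands in for a Starburst catalog."""
    # Read-only: SQLite rejects data changes while query_only is on.
    conn.execute("PRAGMA query_only = ON")

    # Timeout: a non-zero return from the handler aborts the running query.
    deadline = time.monotonic() + timeout_s
    conn.set_progress_handler(lambda: int(time.monotonic() > deadline), 1000)

    cursor = conn.cursor()
    try:
        cursor.execute(sql)
        columns = [col[0] for col in (cursor.description or [])]
        # Size limit: fetch one extra row to detect truncation.
        rows = cursor.fetchmany(max_rows + 1)
    finally:
        cursor.close()
        conn.set_progress_handler(None, 0)

    # Compact result (assumed shape): column names once, then plain rows.
    return {
        "columns": columns,
        "rows": [list(row) for row in rows[:max_rows]],
        "truncated": len(rows) > max_rows,
    }


# Hypothetical sample data, loaded before read-only mode is enabled.
conn = sqlite3.connect(":memory:", isolation_level=None)
conn.execute("CREATE TABLE orders (id INTEGER, region TEXT)")
conn.executemany(
    "INSERT INTO orders VALUES (?, ?)", [(1, "eu"), (2, "us"), (3, "eu")]
)

sample = run_read_only(conn, "SELECT id, region FROM orders ORDER BY id", max_rows=2)
print(sample)
```

Reporting truncation explicitly lets an agent tell a complete answer from a partial sample, so it can narrow or aggregate the query before drawing conclusions.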

Tools

  • readOnlyQuery

Only use plugins from developers you trust. Anthropic does not control which tools developers make available and cannot verify that they will work as intended or that they won’t change.

Google Cloud BigQuery

BigQuery: Advanced analytical insights for agents

By Google

Notion

Auto-connect

Connect your Notion workspace to search, update, and power workflows across tools

By Notion

Supabase

Auto-connect

Manage databases, authentication, and storage

By Supabase

Airtable

Bring your structured data to Claude

By Airtable

Cloudflare

Build websites and applications, and manage your Cloudflare account

By Cloudflare

Lovable

Auto-connect

Build, iterate, inspect, and deploy Lovable apps

By Lovable
