Statement Auditor

Audits pre-generated limited partner (LP) statements before distribution

What’s included

  • audit-xls: Audit a spreadsheet for formula accuracy, errors, and common mistakes. Scopes to a selected range, a single sheet, or the entire model (including financial-model integrity checks such as balance sheet (BS) balance, cash…
  • nav-tieout: Tie an LP statement to the fund's net asset value (NAV) pack by recomputing the LP's capital account from the NAV components and flagging any line that doesn't agree. Use before LP statements are distributed.
  • xlsx-author: Produce an .xlsx file on disk (headless) instead of driving a live Excel workbook. Intended for managed-agent sessions with no open Office app.

  • statement-auditor: Audits a batch of pre-generated LP capital-account statements against the fund NAV pack before distribution. Ties out balances, allocations, and fees, and flags discrepancies. Use as the final check…
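
The tie-out that nav-tieout and statement-auditor describe can be pictured with a minimal sketch: recompute each LP's capital account from fund-level NAV components, compare it line by line with the statement, and report the lines that disagree. This is not the plugin's code. The line names, the function names, the simple pro-rata allocation, the one-cent tolerance, and all figures are hypothetical assumptions; a real fund's allocation and fee terms may differ.

```python
from decimal import Decimal, ROUND_HALF_UP

CENT = Decimal("0.01")  # Assumption: rounding unit and default tolerance.


def recompute(nav, lp):
    """Hypothetical helper: rebuild one LP's capital account from the NAV pack."""
    # Assumption: income and fees are allocated pro rata by ownership share.
    income = (nav["income_before_fees"] * lp["share"]).quantize(CENT, ROUND_HALF_UP)
    fee = (nav["management_fee"] * lp["share"]).quantize(CENT, ROUND_HALF_UP)
    closing = lp["opening"] + lp["contributions"] - lp["distributions"] + income - fee
    return {
        "opening_balance": lp["opening"],
        "contributions": lp["contributions"],
        "distributions": lp["distributions"],
        "income_allocation": income,
        "management_fee": fee,
        "closing_balance": closing,
    }


def tie_out(expected, statement, tolerance=CENT):
    """Return (line, expected, stated) for each missing or mismatched line."""
    flags = []
    for line, want in expected.items():
        got = statement.get(line)
        if got is None or abs(got - want) > tolerance:
            flags.append((line, want, got))
    return flags


def audit_batch(nav, records, statements):
    """Tie out every LP in `records`; keep only the LPs with discrepancies."""
    report = {}
    for lp_id, lp in records.items():
        # An LP with no statement has every line flagged as missing.
        flags = tie_out(recompute(nav, lp), statements.get(lp_id, {}))
        if flags:
            report[lp_id] = flags
    return report


# Made-up figures, for illustration only.
nav = {"income_before_fees": Decimal("1000000.00"), "management_fee": Decimal("200000.00")}
records = {
    "LP-A": {"share": Decimal("0.25"), "opening": Decimal("5000000.00"),
             "contributions": Decimal("500000.00"), "distributions": Decimal("250000.00")},
    "LP-B": {"share": Decimal("0.10"), "opening": Decimal("2000000.00"),
             "contributions": Decimal("0.00"), "distributions": Decimal("100000.00")},
}
statements = {
    "LP-A": {"opening_balance": Decimal("5000000.00"), "contributions": Decimal("500000.00"),
             "distributions": Decimal("250000.00"), "income_allocation": Decimal("250000.00"),
             "management_fee": Decimal("50000.00"), "closing_balance": Decimal("5450000.00")},
    # LP-B's fee is overstated by 2,000, which also understates its closing balance.
    "LP-B": {"opening_balance": Decimal("2000000.00"), "contributions": Decimal("0.00"),
             "distributions": Decimal("100000.00"), "income_allocation": Decimal("100000.00"),
             "management_fee": Decimal("22000.00"), "closing_balance": Decimal("1978000.00")},
}

report = audit_batch(nav, records, statements)
for lp_id, flags in report.items():
    for line, want, got in flags:
        print(f"{lp_id} {line}: expected {want}, statement shows {got}")
# LP-B management_fee: expected 20000.00, statement shows 22000.00
# LP-B closing_balance: expected 1980000.00, statement shows 1978000.00
```

The sketch uses Decimal rather than floats so that cent-level comparisons are exact. Checking every line, not just the closing balance, points to the source of a difference (here, the fee) and catches offsetting errors that would net to zero in the total.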

Small Business

Pre-built workflows to help you run and grow your small business. Supports most of the tools you already use. You approve every step that touches money or customers. Install it, then ask Claude to help you get onboarded.

Stripe

Payment processing and financial infrastructure tools

Google Drive

Search, read, and upload files instantly

Microsoft 365

Access SharePoint, OneDrive, Outlook, and Teams directly in Claude

Slack

Auto-connect

Send messages, create canvases, and fetch Slack data

Notion

Auto-connect

Connect your Notion workspace to search, update, and power workflows across tools
