Stats Compass

Data science tools for data loading, cleaning, visualization, and machine learning (ML) workflows

Google Drive

Search, read, and upload files instantly

By Google

Gmail

Draft replies, summarize threads, and search your inbox

By Google

Google Calendar

Manage your schedule and coordinate meetings effortlessly

By Google

Microsoft 365

Access SharePoint, OneDrive, Outlook, and Teams directly in Claude

By Anthropic

Canva

Auto-connect

Search, create, autofill, and export Canva designs

By Canva

Slack

Auto-connect

Send messages, create canvases, and fetch Slack data

By Slack
