Statsig

Explore experiments, inspect feature flags, and manage Statsig project configuration from Claude.

Connect Claude to your Statsig project to inspect feature flags, experiments, dynamic configs, and metrics. Find resources by name, review targeting and configuration history, and retrieve available experiment results.

With write access, you can create resources and make authorized configuration changes. You can also discover additional supported operations for dashboards, layers, segments, Parameter Stores, and other Statsig products.

The connector uses your authorized Statsig project access, so project permissions and review requirements still apply. Updates and sensitive operations require confirmation. Available tools depend on your access and project configuration.

When connecting, sign in to Statsig and select the project and access level you want to authorize.

Tools

  • api_destructive
  • api_read
  • api_write
  • discover_tools
  • dynamic_config_create
  • dynamic_config_read
  • dynamic_config_update
  • experiment_create
  • experiment_read
  • experiment_update
  • fetch
  • gate_create
  • gate_read
  • gate_update
  • get_context
  • log_read
  • metric_read
  • search

Only use plugins from developers you trust. Anthropic does not control which tools developers make available and cannot verify that they will work as intended or that they won’t change.
