Steadybit

Explore your systems, assess service reliability, design and run chaos experiments, and explain experiment runs in Steadybit.

What’s included

  • get-started: Get a user started with Steadybit right after they connect it, when they ask to set up, try, or get started with Steadybit, or when they ask what they can do with it. Finds out where they stand (a new trial on sa…
  • steadybit: Use the Steadybit MCP server to explore a system under test, assess service reliability, design and run chaos experiments, and explain experiment runs. Covers the order of tool calls, the experiment f…

Supabase

Auto-connect

Manage databases, authentication, and storage.

Vercel

Auto-connect

Analyze, debug, and manage projects and deployments.

Datadog

Auto-connect

Debug and resolve issues using Datadog telemetry.

Netlify

Create, deploy, manage, and secure websites on Netlify.

Cloudflare

Build websites and applications, and manage your Cloudflare account.

Sentry

Search, query, and debug errors intelligently.
