Steadybit

Find reliability risks in your systems: design, run, and analyze chaos experiments.

Steadybit is a reliability and chaos engineering platform. This connector lets Claude work with your own Steadybit tenant: explore what you run, design and execute chaos experiments against it, and interpret the results.

**Discover your systems**

Browse environments, teams, and services. Search targets (hosts, containers, Kubernetes workloads, and cloud resources) with Steadybit's query language, inspect their attributes, and see which chaos actions your teams are allowed to use.
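
To show the idea behind searching targets by their attributes, here is a minimal sketch. It does not use Steadybit's query language or schema: the `Target` class, the `search` helper, the attribute keys, and the sample inventory are all hypothetical, and it assumes a simple query in which every condition is an exact match.

```python
from dataclasses import dataclass, field


# Hypothetical model of a discovered target; not Steadybit's schema.
@dataclass
class Target:
    name: str
    kind: str
    attributes: dict[str, str] = field(default_factory=dict)


def search(targets: list[Target], kind: str, required: dict[str, str]) -> list[Target]:
    """Return targets of the given kind whose attributes match every condition."""
    return [
        t for t in targets
        if t.kind == kind
        and all(t.attributes.get(key) == value for key, value in required.items())
    ]


# Made-up inventory and attribute keys, for illustration only.
inventory = [
    Target("checkout-1", "container", {"namespace": "shop", "team": "payments"}),
    Target("search-1", "container", {"namespace": "catalog", "team": "discovery"}),
    Target("node-a", "host", {"namespace": "shop"}),
]

matches = search(inventory, "container", {"namespace": "shop"})
print([t.name for t in matches])  # ['checkout-1']
```

Selecting by attribute rather than by name means the same query keeps matching as individual containers are replaced.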

**Design and run experiments**

Search and read existing experiment designs, draft new ones from a plain-language description, create them from your own templates, and start or cancel runs. Steadybit's AI can suggest experiments tailored to a service and its weak points.

**Understand what happened**

Review past executions step by step, read execution logs, query the metrics recorded during a run, and pull reliability advice and service risk reports. Ask why an experiment failed and get an analysis grounded in the actual run data, not guesswork.
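
One way to ground a failure analysis in run data is to find the first failed step and keep only the log lines and metric samples recorded while it ran. The sketch below illustrates that idea and is not the connector's actual analysis; `Step`, `failure_evidence`, the data shapes, and the sample values are all hypothetical.

```python
from dataclasses import dataclass


# Hypothetical step record; times are seconds since the run started.
@dataclass
class Step:
    name: str
    start: float
    end: float
    passed: bool


def failure_evidence(steps, logs, samples):
    """Collect logs and the peak metric value from the first failed step's window."""
    failed = next((s for s in steps if not s.passed), None)
    if failed is None:
        return None  # Every step passed, so there is nothing to explain.

    def in_window(t):
        return failed.start <= t <= failed.end

    return {
        "step": failed.name,
        "logs": [line for t, line in logs if in_window(t)],
        "peak": max((value for t, value in samples if in_window(t)), default=None),
    }


# Made-up run data, for illustration only.
steps = [Step("baseline check", 0, 30, True), Step("check under fault", 31, 60, False)]
logs = [(10, "status 200"), (45, "status 503")]
latency_ms = [(15, 120), (40, 900), (55, 1400)]

evidence = failure_evidence(steps, logs, latency_ms)
print(evidence["step"], evidence["peak"])  # check under fault 1400
```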

Everything Claude sees is scoped to your own permissions: the connector acts as you, limited to your teams, their environments, and the actions they may run. Read-only tools are annotated as such, and starting an experiment is marked destructive, so Claude asks before injecting a fault.
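
These two safeguards can be sketched as a scope check and a confirmation prompt. This is a simplified model rather than the real enforcement logic: `Tool`, `Team`, `may_call`, and the environment and action names are hypothetical.

```python
from dataclasses import dataclass
from typing import Callable


# Hypothetical stand-in for a tool and its destructive annotation.
@dataclass(frozen=True)
class Tool:
    name: str
    destructive: bool = False


# Hypothetical stand-in for what one team is allowed to touch.
@dataclass(frozen=True)
class Team:
    environments: frozenset[str]
    actions: frozenset[str]


def may_call(tool: Tool, team: Team, env: str, action: str,
             confirm: Callable[[str], bool]) -> bool:
    # Limited to the team's environments and the actions it may run.
    if env not in team.environments or action not in team.actions:
        return False
    # Destructive tools also need explicit approval from the user.
    if tool.destructive:
        return confirm(f"Allow {tool.name}: {action} in {env}?")
    return True


# Made-up team, environment, and action names.
my_team = Team(frozenset({"staging"}), frozenset({"stress-cpu"}))
run = Tool("run_experiment", destructive=True)

print(may_call(run, my_team, "staging", "stress-cpu", lambda _: True))   # True
print(may_call(run, my_team, "staging", "stress-cpu", lambda _: False))  # False
print(may_call(run, my_team, "prod", "stress-cpu", lambda _: True))      # False
```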

**Tools**

  • analyze_execution
  • cancel_execution
  • create_experiment
  • create_experiment_from_template
  • draft_experiment
  • get_action
  • get_execution
  • get_execution_artifact
  • get_execution_log
  • get_execution_metric
  • get_execution_report
  • get_experiment
  • get_reliability_advice
  • get_service
  • get_service_risk_report
  • get_target
  • get_target_stats
  • get_template
  • list_environments
  • list_execution_metrics
  • list_metric_label_values
  • list_teams
  • list_templates
  • run_experiment

Only use plugins from developers you trust. Anthropic does not control which tools developers make available and cannot verify that they will work as intended or that they won’t change.
