Stewdio
Create motion graphics, brand assets, and animations by describing them to Claude, then refine them in Stewdio's visual editor.
Design and edit motion graphics and visual assets with Stewdio. Create product launch animations, feature explainers, animated UI demos, and brand assets. Tell Claude what you want to make, then refine the result in Stewdio's visual editor, which gives you precise control over colors, typography, layout, animation timing, and more. Preview your work as you edit.
Tools
- capture
- create_assets
- create_comment
- create_file
- delete_asset
- delete_file
- edit_xml
- list_assets
- list_comment_threads
- list_files
- open_stewdio
- read_documentation
- read_xml
- rename_asset
- rename_file
- resolve_comment_thread
- send_feedback
- write_xml
Only use plugins from developers you trust. Anthropic does not control which tools developers make available and cannot verify that they will work as intended or that they won’t change.

