Store Manager for Horoshop by MakeBox

Manage your Horoshop (Хорошоп) online store from chat: orders, statuses, payments and tracking numbers (ТТН, waybill numbers), products, prices, discounts, sales and stock, price list imports, sales reports, catalog audits, and product descriptions with SEO in Ukrainian and Russian. You approve every change.

What’s included

  • Makebox Horoshop: Connects to ua.makebox.ai

  • check-catalog: Audit a Horoshop (Хорошоп) catalog without changing it, flagging products without photos, description or SEO, wrong old prices and discounts, zero prices, sold-out products still shown, hidden products in sto…
  • check-payments: Compare a bank statement or the seller's list of payments with unpaid Horoshop (Хорошоп) orders and, after approval, mark the confirmed ones as paid. Use for "check payments", "звір оплати" ("reconcile the payments"), "хто н…
  • connect-horoshop: Check that Store Manager for Horoshop by MakeBox is active and the store is connected, and explain how to add or replace the store connection and what a connector error means. Use for "connect my stor…
  • control-stock: Use recent orders and current stock to find Horoshop (Хорошоп) products that are running out, already sold out or not selling, and prepare a purchase list. Use for "what to reorder", "що закінчується" ("what is running out")…
  • import-price-list: Compare a supplier price list, a spreadsheet or a pasted table with a Horoshop (Хорошоп) catalog and, after approval, update prices and stock and add new products. Use for "update prices from this file", "онов…
  • manage-catalog: Find and edit Horoshop (Хорошоп) products and categories: create products, change names, prices, old prices, discounts, availability or stock per warehouse, images, stickers and SEO, move products be…

  • makebox-horoshop-manager: Runs a seller's own Horoshop (Хорошоп) online store from chat. It reviews the day, processes orders and tracking numbers, keeps prices, stock and the catalog in order, prepares sales, purchase lists and…
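
To make the check-catalog rules concrete, here is a minimal sketch of a read-only audit. The Product record, its field names, the audit function and the rule that an old price should exceed the current price are all assumptions for illustration, not the plugin's code or Horoshop's schema.

```python
from dataclasses import dataclass
from decimal import Decimal
from typing import Optional


# Hypothetical product record; these fields are assumptions, not Horoshop's schema.
@dataclass(frozen=True)
class Product:
    sku: str
    price: Decimal
    old_price: Optional[Decimal]  # None when there is no discount
    stock: int
    visible: bool
    photos: int
    description: str
    seo_title: str


def audit(p: Product) -> list:
    """Hypothetical helper: list the problems found, without changing the product."""
    issues = []
    if p.photos == 0:
        issues.append("no photos")
    if not p.description.strip():
        issues.append("no description")
    if not p.seo_title.strip():
        issues.append("no SEO")
    if p.price == 0:
        issues.append("zero price")
    # Assumption: an old price is "wrong" when it is not above the current price.
    if p.old_price is not None and p.old_price <= p.price:
        issues.append("wrong old price")
    if p.stock == 0 and p.visible:
        issues.append("sold out but still shown")
    return issues


# Made-up sample product.
mug = Product("MUG-1", Decimal("250"), Decimal("200"), 0, True, 0, "Ceramic mug", "Mug")
print(audit(mug))  # ['no photos', 'wrong old price', 'sold out but still shown']
```

The record is frozen, so the audit can report problems but cannot edit the product by accident.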
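
One plausible way to do what check-payments describes is to propose matches first and apply them only after approval. This sketch assumes a payment is confirmed when its purpose text names exactly one unpaid order and the amount matches; that rule, the data shapes and the function names are hypothetical, and the plugin may match differently.

```python
import re
from decimal import Decimal


def propose_matches(unpaid, payments):
    """Hypothetical helper. unpaid: {order_id: amount}; payments: [(amount, purpose)]."""
    remaining = dict(unpaid)  # work on a copy so the input is not modified
    confirmed, review = [], []
    for amount, purpose in payments:
        # Assumption: order numbers appear as digit runs in the payment purpose.
        ids = {n for n in re.findall(r"\d+", purpose) if n in remaining}
        if len(ids) == 1:
            (order_id,) = ids
            if remaining[order_id] == amount:
                confirmed.append(order_id)
                del remaining[order_id]  # an order is matched at most once
                continue
        review.append((amount, purpose))  # ambiguous or mismatched: leave to the seller
    return confirmed, review


def approved_only(order_ids, approve):
    """Keep only the orders the seller approves; approve is a hypothetical callback."""
    return [order_id for order_id in order_ids if approve(order_id)]


# Made-up sample data.
unpaid = {"1001": Decimal("500.00"), "1002": Decimal("320.00")}
payments = [(Decimal("500.00"), "Order 1001"), (Decimal("300.00"), "Order 1002")]
confirmed, review = propose_matches(unpaid, payments)
print(confirmed)  # ['1001']
```

Order 1002 goes to review because the amount is short, so nothing uncertain is marked as paid.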
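
The control-stock categories can be illustrated with a simple days-of-cover rule. The 30-day sales window, the 14-day cover target and the classify function are assumptions chosen for this sketch; the listing does not say how the plugin calculates them.

```python
import math


def classify(stock, sold, window_days=30, cover_days=14):
    """Hypothetical helper: return (status, units_to_buy) for one product.

    window_days and cover_days are assumed defaults, not plugin settings.
    """
    # Units needed to cover cover_days at the recent average sales rate.
    target = math.ceil(sold * cover_days / window_days)
    to_buy = max(0, target - stock)
    if stock == 0:
        status = "sold out"
    elif sold == 0:
        status = "not selling"
    elif stock < target:
        status = "running out"
    else:
        status = "ok"
    return status, to_buy


# Made-up sample data: sku -> (current stock, units sold in the window).
inventory = {"TEA-1": (5, 60), "CUP-2": (0, 15), "LID-3": (40, 0)}
report = {sku: classify(stock, sold) for sku, (stock, sold) in inventory.items()}
purchase_list = {sku: qty for sku, (_, qty) in report.items() if qty > 0}
print(purchase_list)  # {'TEA-1': 23, 'CUP-2': 7}
```

For TEA-1, 60 sales in 30 days is 2 per day, so 14 days needs 28 units, and with 5 in stock the list suggests buying 23.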
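
The comparison step in import-price-list can be pictured as a diff that the seller reviews before anything is updated. This sketch assumes a CSV with sku, price and stock columns and an in-memory catalog keyed by SKU; the column names and diff_price_list are hypothetical.

```python
import csv
import io
from decimal import Decimal


def diff_price_list(csv_text, catalog):
    """Hypothetical helper: return proposed changes and new products; apply nothing."""
    changes, new_products = [], []
    # Assumption: the supplier file has the columns sku, price and stock.
    for row in csv.DictReader(io.StringIO(csv_text)):
        sku = row["sku"].strip()
        incoming = {"price": Decimal(row["price"]), "stock": int(row["stock"])}
        current = catalog.get(sku)
        if current is None:
            new_products.append((sku, incoming))  # SKU not in the catalog yet
            continue
        for name, value in incoming.items():
            if current[name] != value:
                changes.append((sku, name, current[name], value))  # old, then new
    return changes, new_products


# Made-up sample data.
catalog = {"MUG-1": {"price": Decimal("250"), "stock": 4}}
supplier_csv = "sku,price,stock\nMUG-1,270,4\nCUP-2,120,10\n"
changes, new_products = diff_price_list(supplier_csv, catalog)
print(changes)  # [('MUG-1', 'price', Decimal('250'), Decimal('270'))]
```

Keeping the old and new values side by side gives the seller something concrete to approve.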

Other plugins

Small Business

Pre-built small business workflows to help you run and grow your business. Supports most of the tools you already use. You approve every step that touches money or customers. Install it, then ask Claude to help you get onboarded.

monday.com

Auto-connect

monday.com project management & CRM for projects, tasks, portfolios, boards, workflows, milestones, dependencies, forms, dashboards, cross-project portfolio status, and critical paths.

Atlassian

Auto-connect

Search, read and update Jira, Confluence, Bitbucket, Loom and other Atlassian apps with your existing Atlassian permissions.

Shopify

Build, manage, and analyze your Shopify store

HubSpot

Auto-connect

CRM context for every answer, insight, and action

Linear

Auto-connect

Manage issues, projects & team workflows in Linear
