StoreConnect Agent Skills

Portable skills and specialist agents for building, reviewing, and operating StoreConnect storefronts and point of sale (POS).

What’s included

  • StoreConnect: Connects to mcp.storeconnect.com

  • storeconnect-apex-integration: Customer-owned Apex and other Salesforce-side patterns around a StoreConnect storefront, covering deciding whether a requirement needs Apex, using supported records and automation, safely generating storefron…
  • storeconnect-components: StoreConnect reloadable Liquid components and storefront interactivity, covering the {% component %} tag and its reload events, {% context %} state that survives a reload, lazy and deferred rendering, remote…
  • storeconnect-controllers: Run server-side logic around a StoreConnect page request using Liquid controller templates, covering the before/after/final phases, the registered controller/action key rule, action tags (params, variables, r…
  • storeconnect-debug-performance: Instrument and speed up StoreConnect Liquid, covering the web Console, the debug and timer tags, drop and record introspection, cache key design and invalidation, collection and pagination cost, per-item hot…
  • storeconnect-forms: StoreConnect storefront forms, covering the Liquid form tag, registered form names and usable fields (login, register, account, add-to-cart, cart, the four checkout steps, vouchers, promo codes, account credi…
  • storeconnect-liquid: Write StoreConnect Liquid template logic and read record data, covering Drops and their exact attributes, the {% query %} tag, {% cache %}, {% component %}, {% paginate %}, {% update %}, search pages, store-r…

  • /sc-auth: Sign in to one store now and confirm the store, environment, and signed-in identity. For platform and tool-selection rules, load `storeconnect-platform`.
  • /sc-publish: Publish one staged change now (review, explicit human approval, submit, then verify live). For deployment planning and cache rules, load `storeconnect-sync-deploy`.
  • /sc-theme-review: Audit one theme path, template, or page URL now and return ranked, verified findings. For the check catalog and severity rubric, load `storeconnect-theme-review`.
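
The order of steps in /sc-publish matters because approval has to come before anything is submitted. A minimal sketch of that ordering follows. Every name in it (`StagedChange`, `publish_one`, the four callbacks, the example path, and the status strings) is hypothetical rather than part of StoreConnect's tooling.

```python
from dataclasses import dataclass
from typing import Callable


@dataclass
class StagedChange:
    """Hypothetical record for one staged change (not a StoreConnect type)."""
    path: str
    content: str


def publish_one(
    change: StagedChange,
    review: Callable[[StagedChange], list],
    approve: Callable[[StagedChange, list], bool],
    submit: Callable[[StagedChange], None],
    verify_live: Callable[[StagedChange], bool],
) -> str:
    """Hypothetical driver: review, approve, submit, then verify live."""
    findings = review(change)

    # Only an explicit True counts as approval; anything else stops here.
    if approve(change, findings) is not True:
        return "not approved"

    submit(change)

    if not verify_live(change):
        return "submitted, not verified"
    return "verified"


# A dict stands in for the live store, and the path is illustrative only.
live = {}
change = StagedChange("example/header", "<h1>Sale</h1>")
status = publish_one(
    change,
    review=lambda c: [],
    approve=lambda c, findings: True,  # stand-in for a human decision
    submit=lambda c: live.update({c.path: c.content}),
    verify_live=lambda c: True,  # stand-in for the live check
)
print(status)  # prints "verified"
```

Checking `is not True` means a missing or ambiguous answer blocks the submit step, and the separate "submitted, not verified" status keeps a successful submit from being mistaken for a confirmed live change.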

  • sc-pos-developer: Configure and extend StoreConnect POS, including outlets, registers, payments, fulfillment, layouts, views, actions, printing, sync, and hardware. Use for StoreConnect point-of-sale work.
  • sc-salesforce-manager: Manage StoreConnect records and relationships through connected StoreConnect tools or Salesforce data tooling. Use for store content, catalog, theme, and configuration data operations.
  • sc-store-designer: Plan StoreConnect builds and redesigns, coordinate content, data, theme, and quality work, and define a safe implementation sequence. Use for a new store or major redesign.
  • sc-theme-developer: Implement StoreConnect Liquid templates, theme assets, forms, components, controllers, and styling. Use for storefront theme and frontend work.
  • sc-theme-reviewer: Read-only audit of a StoreConnect storefront or theme, run in a separate context. Follows `storeconnect-theme-review`, verifies findings against source, and changes nothing.

Supabase

Auto-connect

Manage databases, authentication, and storage

Cloudflare

Build websites and applications, and manage your Cloudflare account

Playwright

Browser automation and end-to-end testing MCP server by Microsoft. Enables Claude to interact with web pages, take screenshots, fill forms, click elements, and perform automated browser testing workflows.

Lovable

Auto-connect

Build, iterate, inspect, and deploy Lovable apps

Notion

Auto-connect

Connect your Notion workspace to search, update, and power workflows across tools

Atlassian

Auto-connect

Search, read, and update Jira, Confluence, Bitbucket, Loom, and other Atlassian apps with your existing Atlassian permissions.
