Strand AI

Predict spatial proteomics from H&E histology slides

Strand AI builds models that predict missing biological readouts from data researchers already have. The first capability available through this connector is Lattice, which predicts spatially resolved protein-marker channels (virtual multiplex immunofluorescence) from routine hematoxylin and eosin (H&E) histology slides. Teams can therefore recover predicted spatial proteomics from archival tissue without additional staining or sample consumption.

In Claude, researchers can upload a de-identified whole-slide image, browse samples and available markers, estimate credits before submitting, run or cancel an inference job, request cell segmentation, and download OME-Zarr or OME-TIFF results.

OAuth binds each connection to one Strand AI user and organization. Reads, marker discovery, segmentation, and dry-run estimates cost no credits; a real (non-dry-run) submission reserves credits equal to the displayed estimate. Slide and result bytes transfer directly between the client and Strand AI-managed storage. Slides must be de-identified. For research use only; not for clinical or diagnostic procedures.
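
The credit rule above can be pictured with a minimal local sketch: a dry run returns an estimate and changes nothing, while a real submission holds that amount. The CreditLedger class, its fields, and the credit amounts are hypothetical; this is an illustration of the stated rule, not Strand AI's billing logic.

```python
from dataclasses import dataclass


@dataclass
class CreditLedger:
    """Hypothetical model of the credit rule; not part of any Strand AI API."""

    balance: int       # total credits held (illustrative unit)
    reserved: int = 0  # credits held by real submissions

    @property
    def available(self) -> int:
        # Credits not yet held by a submission.
        return self.balance - self.reserved

    def submit(self, estimate: int, dry_run: bool) -> int:
        # A dry run returns the estimate without touching the ledger.
        if not dry_run:
            self.reserved += estimate
        return estimate


# Made-up numbers, for illustration only.
ledger = CreditLedger(balance=100)
quote = ledger.submit(estimate=30, dry_run=True)
print(ledger.available)  # 100: the dry run reserved nothing
ledger.submit(estimate=quote, dry_run=False)
print(ledger.available)  # 70: the real submission reserved the estimate
```

The sketch keeps reserved credits separate from the balance because the listing says a submission reserves the estimate and does not say how the final charge is settled.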

Tools

  • cancel_job
  • download_results
  • get_job
  • get_sample
  • list_markers
  • list_samples
  • segment_sample
  • submit_job
  • update_sample
  • upload_sample

Only use plugins from developers you trust. Anthropic does not control which tools developers make available and cannot verify that they will work as intended or that they won’t change.
