Strava

Analyze, summarize, and explore your Strava data

Ask questions about your Strava performance. Claude can help you spot training patterns, suggest improvements, cheer you on, or do whatever else you can dream up.

Tools

  • health
  • get_athlete_profile
  • list_activities
  • get_athlete_zones
  • get_activity_streams
  • get_activity_performance
  • get_club_info
  • get_gear

Only use plugins from developers you trust. Anthropic does not control which tools developers make available and cannot verify that they will work as intended or that they won’t change.

Movena

Connect Claude to Movena. Gym owners and staff can ask about leads, member check-ins, bookings, and their gym; members can ask about their own training. Access is read-only and requires your approval in Movena.

athletedata

Connect Garmin, WHOOP, Oura, Apple Health, and 40+ apps so Claude can analyze your training, sleep, and HRV, and send workouts straight to your watch.

Hevy

Hevy is a mobile app for tracking gym workouts. Analyze your workouts, build programs, and save them to Hevy.

AllTrails

Find your next hike

Function Health

Lab test insights, health answers, nutrition plans

HealthEx

Connect your health records for personalized insights
