Streaming Skills Plugin

Skills for streaming application developers, covering Kafka and Flink client libraries and Schema Registry

What’s included

  • Bad_Frontmatter: Helps with stuff.
  • confluent-cloud-cdc-tableflow: Set up end-to-end Change Data Capture (CDC) pipelines on Confluent Cloud using Debezium source connectors, Flink for transformation, and Tableflow for data lake integration. Supports JSON_SR, Avro, an…
  • confluent-cloud-flink-sql: Write and debug Flink SQL that runs on Confluent Cloud, enforcing the CC-vs-Apache-Flink (OSS) dialect boundary. Use when the working directory is a Confluent Cloud Flink workspace, when a Flink SQL s…
  • confluent-cloud-provider-integration: Guide a user through setting up and validating a Confluent Cloud provider integration, so fully-managed connectors and Tableflow reach cloud provider (CSP) resources via a short-lived assumed identity…
  • confluent-skill-creator: Create Confluent-specific skills for external users. Use this skill when users want to create, build, or author a new skill related to Confluent Cloud, Confluent Platform, Apache Kafka, WarpStream, Fl…
  • confluent-skill-reviewer: Review a Confluent agent skill in this repo against the Agent Skills spec (agentskills.io), Confluent conventions in CLAUDE.md, the PR template gates, and the evals-as-contract rule. Use this skill wh…
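
To illustrate the CDC idea behind confluent-cloud-cdc-tableflow, here is a minimal sketch of folding a stream of Debezium-style change events into the current state of a table. It assumes events are already deserialized into dicts with Debezium's op, before, and after fields. The function name, the id key, and the sample rows are hypothetical, and an in-memory dict stands in for the Flink and Tableflow stages, so this is not code from the skill.

```python
def apply_change_events(events, key="id"):
    """Hypothetical helper: fold change events into {primary key: latest row}."""
    table = {}  # assumption: in-memory stand-in for the downstream table
    for event in events:
        if event is None:
            continue  # skip tombstones (null-valued records after a delete)
        op = event["op"]
        if op in ("r", "c", "u"):
            # Snapshot read, create, or update: upsert the "after" image.
            row = event["after"]
            table[row[key]] = row
        elif op == "d":
            # Delete: the "before" image identifies the row to drop.
            table.pop(event["before"][key], None)
        else:
            raise ValueError(f"unhandled op: {op!r}")
    return table


# Hypothetical sample events, in the order they were produced.
events = [
    {"op": "r", "before": None, "after": {"id": 1, "status": "new"}},
    {"op": "c", "before": None, "after": {"id": 2, "status": "new"}},
    {"op": "u", "before": {"id": 1, "status": "new"},
     "after": {"id": 1, "status": "shipped"}},
    {"op": "d", "before": {"id": 2, "status": "new"}, "after": None},
    None,  # tombstone for id 2
]

state = apply_change_events(events)
print(state)  # {1: {'id': 1, 'status': 'shipped'}}
```

The result is only correct if events for the same key arrive in order, because the last write for each key wins.
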

Supabase

Auto-connect

Manage databases, authentication, and storage

Cloudflare

Build websites and applications, and manage your Cloudflare account

Lovable

Auto-connect

Build, iterate, inspect, and deploy Lovable apps

Superpowers

Core skills library for Claude Code: TDD, debugging, collaboration patterns, and proven techniques

Vercel

Auto-connect

Analyze, debug, and manage projects and deployments

Small Business

Pre-built small business workflows to help you run and grow your business. Supports a majority of the tools you already use. You approve every step that touches money or customers. Install and then ask Claude to help you get onboarded.
