Streamline Icons
Anthropic verified
Insert PNG and SVG icons, illustrations, elements and emojis from Streamline, plus open-source sets like Lucide, Heroicons, Phosphor and Font Awesome.
- Made by Streamline
Other plugins
Frontend Design
Anthropic verified
Frontend design skill for UI/UX implementation.
Superpowers
Anthropic verified
Core skills library for Claude Code: test-driven development (TDD), debugging, collaboration patterns, and proven techniques.
Code Review
Anthropic verified
Automated code review for pull requests using multiple specialized agents with confidence-based scoring.
Context7
Anthropic verified
Upstash Context7 MCP server for up-to-date documentation lookup. Connects to Context7's hosted remote MCP server (https://mcp.context7.com/mcp) to pull version-specific documentation and code examples directly from source repositories into your LLM context. No local Node.js or npx is required. Authenticate with Context7 when prompted.
Code Simplifier
Anthropic verified
Agent that simplifies and refines code for clarity, consistency, and maintainability while preserving functionality.
Playwright
Anthropic verified
Browser automation and end-to-end testing MCP server by Microsoft. Enables Claude to interact with web pages, take screenshots, fill forms, click elements, and run automated browser testing workflows.
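
The Context7 entry above points at a hosted server rather than a local process. A minimal sketch of what a client entry for such a server might look like follows. Only the URL comes from the listing; the "mcpServers", "type" and "url" keys, the "http" value, the "context7" label and the remote_server_config helper are assumptions for illustration, not the plugin's actual configuration.

```python
import json

# Endpoint taken from the Context7 listing.
CONTEXT7_URL = "https://mcp.context7.com/mcp"


def remote_server_config(name: str, url: str) -> dict:
    """Hypothetical helper: build a client entry for a remote MCP server."""
    # Assumption: the client reads an "mcpServers" map whose remote entries
    # carry a transport "type" and a "url". Check your client's schema.
    return {"mcpServers": {name: {"type": "http", "url": url}}}


# "context7" is an arbitrary label chosen for this sketch.
config = remote_server_config("context7", CONTEXT7_URL)
print(json.dumps(config, indent=2))
```

The entry names no local command to launch, which matches the note that Node.js and npx are not needed. It also stores no credentials, since the listing says to authenticate when prompted.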