Stripe

Accept payments and manage your business with Stripe. Build and debug integrations with help from the Docs. Set up hosting, domains, and databases. Incorporate your company with Stripe Atlas.

  • Installs: 61,066

The Stripe plugin connects Claude to Stripe's MCP server so that Claude can help you build payment integrations. It provides best-practice guidance for implementing checkout flows, subscriptions, webhooks, and Connect platforms, and it helps you avoid deprecated APIs and follow Stripe's recommended patterns.
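As one example of a recommended webhook pattern, here is a minimal sketch of signature verification, assuming Stripe's documented scheme: the Stripe-Signature header carries a timestamp (t) and one or more v1 signatures, each an HMAC-SHA256 of "timestamp.payload" keyed with the endpoint secret. The function name verify_stripe_signature, the sample secret, and the sample payload are hypothetical, and the 300-second tolerance is an assumed default. This is an illustration, not the plugin's output.

```python
import hashlib
import hmac
import time
from typing import Optional


def verify_stripe_signature(payload: bytes, header: str, secret: str,
                            tolerance: int = 300,  # assumed default, in seconds
                            now: Optional[float] = None) -> bool:
    """Hypothetical helper: check a Stripe-Signature header against the raw body."""
    timestamp = None
    candidates = []
    # The header looks like "t=1700000000,v1=abc...,v1=def...".
    for item in header.split(","):
        key, _, value = item.strip().partition("=")
        if key == "t":
            timestamp = value
        elif key == "v1":
            candidates.append(value)

    # Reject headers with no usable timestamp or no v1 signature.
    if timestamp is None or not (timestamp.isascii() and timestamp.isdigit()):
        return False
    if not candidates:
        return False

    # Reject timestamps outside the tolerance window to limit replay attacks.
    current = time.time() if now is None else now
    if abs(current - int(timestamp)) > tolerance:
        return False

    # Sign the raw request bytes; re-serialized JSON would not match.
    signed = timestamp.encode() + b"." + payload
    expected = hmac.new(secret.encode(), signed, hashlib.sha256).hexdigest()

    # Compare in constant time against every v1 signature in the header.
    return any(hmac.compare_digest(expected.encode(), c.encode()) for c in candidates)


# Hypothetical secret and payload, signed locally to exercise the check.
secret = "whsec_example"
body = b'{"type": "checkout.session.completed"}'
ts = "1700000000"
sig = hmac.new(secret.encode(), ts.encode() + b"." + body, hashlib.sha256).hexdigest()
print(verify_stripe_signature(body, f"t={ts},v1={sig}", secret, now=1700000010))  # True
```

In production code, the official Python library's stripe.Webhook.construct_event is usually the better choice, since it verifies the signature and parses the event in one call.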

Key features include error explanations with code examples in your programming language, test card references organized by scenario, and guidance on modern Stripe APIs such as Checkout Sessions, PaymentIntents, and Billing. The plugin steers you toward Stripe-hosted checkout and the Payment Element, and it warns against legacy patterns such as the Charges API.
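To make the Stripe-hosted checkout pattern concrete, this minimal sketch builds (but does not send) the form-encoded request that creates a Checkout Session for a one-time payment. It assumes the standard /v1/checkout/sessions REST endpoint; the helper name build_checkout_request, the API key, the price ID, and the URLs are hypothetical placeholders.

```python
from urllib.parse import urlencode
from urllib.request import Request

CHECKOUT_SESSIONS_URL = "https://api.stripe.com/v1/checkout/sessions"


def build_checkout_request(api_key: str, price_id: str, quantity: int,
                           success_url: str, cancel_url: str) -> Request:
    """Hypothetical helper: prepare a request for a hosted Checkout Session."""
    # Stripe's API takes form-encoded bodies, with brackets for nested fields.
    params = {
        "mode": "payment",  # one-time payment; recurring prices use "subscription"
        "line_items[0][price]": price_id,
        "line_items[0][quantity]": quantity,
        "success_url": success_url,
        "cancel_url": cancel_url,
    }
    return Request(
        CHECKOUT_SESSIONS_URL,
        data=urlencode(params).encode(),
        headers={
            "Authorization": f"Bearer {api_key}",
            "Content-Type": "application/x-www-form-urlencoded",
        },
        method="POST",
    )


# Placeholder values; substitute a real test-mode key and price ID.
request = build_checkout_request(
    "sk_test_placeholder",
    "price_placeholder",
    2,
    "https://example.com/success",
    "https://example.com/cancel",
)
print(request.get_method(), request.full_url)
```

Sending the request returns a session whose url field points to the hosted payment page. Redirecting the customer there means card details are collected by Stripe rather than by your server.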

How to use:

  • Use /explain-error followed by a Stripe error code or message to get a plain-English explanation, common causes, and remediation code.
  • Use /test-cards to look up test card numbers for scenarios such as declined payments, 3D Secure, or fraud testing.
  • Ask Claude about Stripe best practices while implementing payment flows, and it will guide you toward the recommended Checkout Sessions API and modern payment methods.
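The two commands pair naturally: trigger a failure with a test card, then look up the resulting error. This minimal sketch lists a few of Stripe's published test cards by scenario and picks the most specific value from an error response to pass to /explain-error. The scenario labels, the helper name explain_error_command, the sample message, and the order of preference among fields are assumptions, and the plugin's own output may be organized differently.

```python
import json

# Published Stripe test-mode card numbers; the scenario labels are hypothetical.
TEST_CARDS = {
    "success": "4242424242424242",
    "generic_decline": "4000000000000002",
    "insufficient_funds": "4000000000009995",
    "3d_secure_always": "4000002760003184",
    "fraud_blocked": "4100000000000019",
}


def explain_error_command(response_body: str) -> str:
    """Hypothetical helper: turn a Stripe error response into a slash command."""
    error = json.loads(response_body)["error"]
    # Assumed preference: decline_code narrows down code, and message is the fallback.
    for field in ("decline_code", "code", "message"):
        if error.get(field):
            return f"/explain-error {error[field]}"
    raise ValueError("response has no decline_code, code, or message")


# Illustrative card error; the message text is a placeholder.
sample = json.dumps({
    "error": {
        "type": "card_error",
        "code": "card_declined",
        "decline_code": "insufficient_funds",
        "message": "Example decline message.",
    }
})
print(TEST_CARDS["insufficient_funds"])  # 4000000000009995
print(explain_error_command(sample))     # /explain-error insufficient_funds
```

Preferring decline_code matters because many different declines share the code card_declined.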

Other plugins

Frontend Design

Frontend design skill for UI/UX implementation

Superpowers

Core skills library for Claude Code: TDD, debugging, collaboration patterns, and proven techniques

Code Review

Automated code review for pull requests using multiple specialized agents with confidence-based scoring

Context7

Upstash Context7 MCP server for up-to-date documentation lookup. Connects to Context7's hosted remote MCP server (https://mcp.context7.com/mcp) to pull version-specific documentation and code examples directly from source repositories into your LLM context. No local Node.js or npx is required. Authenticate with Context7 when prompted.

Code Simplifier

Agent that simplifies and refines code for clarity, consistency, and maintainability while preserving functionality

Playwright

Browser automation and end-to-end testing MCP server by Microsoft. Enables Claude to interact with web pages, take screenshots, fill forms, click elements, and perform automated browser testing workflows.