Stripe

Payment processing and financial infrastructure tools

The Stripe Model Context Protocol (MCP) server defines a set of tools that AI agents can use to interact with the Stripe API and search Stripe's knowledge base, including documentation and support articles.

Tools

  • stripe_implementation_planner
  • send_stripe_mcp_feedback
  • search_stripe_documentation
  • stripe_api_search
  • stripe_api_details
  • stripe_api_read
  • stripe_api_write
  • get_balance_summary
  • stripe_analytics
  • list_available_accounts_or_orgs
  • manage_stripe_accounts
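
An MCP client invokes a tool by sending a JSON-RPC 2.0 `tools/call` request that carries the tool name and its arguments. Below is a minimal sketch that builds such a request for one of the tools listed above; it does not connect to a server. The helper `build_tool_call` is hypothetical. This page does not list argument schemas, so check each tool's `inputSchema` in the server's `tools/list` response.

```python
import json

# Tool names copied from the list above.
STRIPE_TOOLS = frozenset({
    "stripe_implementation_planner",
    "send_stripe_mcp_feedback",
    "search_stripe_documentation",
    "stripe_api_search",
    "stripe_api_details",
    "stripe_api_read",
    "stripe_api_write",
    "get_balance_summary",
    "stripe_analytics",
    "list_available_accounts_or_orgs",
    "manage_stripe_accounts",
})


def build_tool_call(request_id, name, arguments):
    """Hypothetical helper: serialize an MCP tools/call request as JSON."""
    if name not in STRIPE_TOOLS:
        raise ValueError(f"unknown tool: {name}")
    return json.dumps({
        "jsonrpc": "2.0",
        "id": request_id,
        "method": "tools/call",
        "params": {"name": name, "arguments": arguments},
    })


# Replace the placeholders with arguments from the tool's inputSchema.
request = build_tool_call(1, "search_stripe_documentation", {"<argument_name>": "<value>"})
print(request)
```

Checking the name locally catches a misspelled tool before any request is sent.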

Only use plugins from developers you trust. Anthropic does not control which tools developers make available and cannot verify that they will work as intended or that they won’t change.
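
Because tools can change, a client might record the definitions it has reviewed and compare them with later ones. Below is one possible sketch that hashes each entry of a `tools/list` result and reports the differences. The helpers `fingerprint` and `diff_tools` are hypothetical, and the sample descriptions are placeholders rather than Stripe's actual tool definitions.

```python
import hashlib
import json


def fingerprint(tools):
    """Hypothetical helper: map each tool name to a SHA-256 hash of its definition."""
    return {
        tool["name"]: hashlib.sha256(
            json.dumps(tool, sort_keys=True).encode("utf-8")
        ).hexdigest()
        for tool in tools
    }


def diff_tools(pinned, current):
    """Hypothetical helper: list added, removed, and changed tool names."""
    shared = pinned.keys() & current.keys()
    return {
        "added": sorted(current.keys() - pinned.keys()),
        "removed": sorted(pinned.keys() - current.keys()),
        "changed": sorted(n for n in shared if pinned[n] != current[n]),
    }


# Assumption: placeholder definitions standing in for real tools/list entries.
reviewed = [
    {"name": "get_balance_summary", "description": "placeholder A"},
    {"name": "stripe_api_read", "description": "placeholder B"},
]
latest = [
    {"name": "get_balance_summary", "description": "placeholder A"},
    {"name": "stripe_api_read", "description": "placeholder B, edited"},
    {"name": "stripe_api_write", "description": "placeholder C"},
]

report = diff_tools(fingerprint(reviewed), fingerprint(latest))
print(report)
# {'added': ['stripe_api_write'], 'removed': [], 'changed': ['stripe_api_read']}
```

This check only detects changes to the advertised definitions; it cannot show that a tool behaves as described.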

Other plugins

[Retiring] Intuit QuickBooks

Retiring January 2027. Send QuickBooks invoices, estimates, and payment links; get reports, bills, customers, leads, payroll, benchmarks, and loans. Move to Intuit QuickBooks to keep working in Claude.

By Intuit QuickBooks

Vercel

Auto-connect

Analyze, debug, and manage projects and deployments

By Vercel

Context7

Up-to-date docs for LLMs and AI code editors

By Context7

Microsoft Learn

Search trusted Microsoft docs to power your development

By Microsoft

Pine Labs Payments Assistant

Query your Pine Labs payments data in plain language: orders, transactions, settlements, subscriptions and success rates, plus integration help for developers.

By Pine Labs

Xero

Access your Xero financials from any conversation

By Xero Limited
