stub

Super simple AI-native accounting

Perform any accounting operation via MCP: if it's possible in the application, it's possible with AI.

Tools

  • add_document_item_salestax
  • add_document_line
  • add_entity_salestax
  • add_entity_salestaxes
  • add_journal_line
  • add_salestax_to_entities
  • attach_file
  • clear_entity_tags
  • create_account
  • create_asset
  • create_bank_account
  • create_folder
  • create_income_expenses_bulk
  • create_tag
  • delete_client
  • delete_clients_bulk
  • delete_document
  • delete_document_line
  • delete_expense
  • delete_income
  • delete_journal_entry
  • delete_message
  • delete_product
  • delete_supplier
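
As a rough illustration of how a client might reach these tools, here is a minimal sketch of the JSON-RPC 2.0 messages MCP uses to list tools and to call one. Only the tool name create_tag comes from the list above. The helper mcp_request is hypothetical, and the arguments are left empty, since this listing does not show the tools' input schemas. Transport, authentication, and session initialization are left out.

```python
import json


def mcp_request(request_id, method, params):
    """Hypothetical helper: serialize one JSON-RPC 2.0 request as a string."""
    return json.dumps({
        "jsonrpc": "2.0",
        "id": request_id,
        "method": method,
        "params": params,
    })


# Ask the server which tools it exposes.
list_request = mcp_request(1, "tools/list", {})

# Invoke one tool by name.
# Fill in "arguments" from the tool's input schema in the tools/list response.
call_request = mcp_request(2, "tools/call", {
    "name": "create_tag",
    "arguments": {},
})

print(list_request)
print(call_request)
```

In practice, the tools/list response describes each tool's expected input, so a client would build the arguments from that schema rather than guessing field names.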

Only use plugins from developers you trust. Anthropic does not control which tools developers make available and cannot verify that they will work as intended or that they won’t change.

View all plugins

Google Cloud BigQuery

BigQuery: Advanced analytical insights for agents

By Google

Notion

Auto-connect

Connect your Notion workspace to search, update, and power workflows across tools

By Notion

Supabase

Auto-connect

Manage databases, authentication, and storage

By Supabase

Airtable

Bring your structured data to Claude

By Airtable

Cloudflare

Build websites and applications, and manage your Cloudflare account

By Cloudflare

Lovable

Auto-connect

Build, iterate, inspect, and deploy Lovable apps

By Lovable
