StubHub

Find tickets on the World's Largest Ticket Marketplace

StubHub makes it easy to explore live events directly from Claude. Check ticket availability, pricing, and seat view quality in real time with an assistant that remembers your preferences. With over 50 million listings across 200+ countries, you can discover concerts, sports, theater, comedy, festivals, and more, all in one place.

Tools

  • event_search
  • fetch_listings
  • highlight_listing

Only use plugins from developers you trust. Anthropic does not control which tools developers make available and cannot verify that they will work as intended or that they won’t change.

Other plugins

Google Calendar

Manage your schedule and coordinate meetings effortlessly

By Google

Microsoft 365

Access SharePoint, OneDrive, Outlook, and Teams directly in Claude

By Anthropic

Wispr Flow

Auto-connect

Your meetings, notes, and tasks from Wispr Flow, now available as native context for Claude

By Wispr Flow

Ticketmaster

Search Ticketmaster for events and view tickets

By Ticketmaster

Fever Event Discovery

Discover live entertainment events worldwide

By Fever

Calendly

Manage scheduling and access meeting recaps

By Calendly
