Studytote

Work with homework, assignments and exams from your own courses, plus flashcards, quizzes, exam prep and study plans. For university and adult learners aged 18+. Connects to the Studytote MCP server and adds five study-coaching skills.

What’s included

  • Studytote: Connects to studytote.com

  • assignment-coach: Help a student understand an assignment or homework task, its rubric and how to plan it, without doing the work for them. Use when a student asks about a specific assignment, essay, lab report, proble…
  • exam-prep: Build an exam revision plan and practice questions from the student's own syllabus, lecture notes and weak topics. Use when a student mentions an upcoming exam, midterm, final or quiz.
  • flashcard-review: Run a spaced-repetition flashcard review of the student's saved cards that are due. Use for "quiz me", "review my flashcards", "test me on my cards".
  • study-coach: How to tutor a student with Studytote. Use whenever a student asks for help with a course, homework, an assignment, an exam, flashcards or a study plan and the Studytote tools are available.
  • whats-due: Show a student what homework, assignments, quizzes and exams are due soon across all their courses and what to start first. Use for "what's due", "what homework do I have", "what should I work on toda…
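
The listing does not say which scheduling method flashcard-review uses. As a rough illustration of a spaced-repetition review of due cards, here is a minimal sketch that assumes a Leitner-box scheme. The Card fields, the function names, the intervals and the sample cards are all hypothetical; they are not Studytote's API or algorithm.

```python
from dataclasses import dataclass
from datetime import date, timedelta

# Assumption: Leitner boxes with made-up review intervals, in days.
INTERVALS = [1, 3, 7, 14, 30]


@dataclass
class Card:
    """Hypothetical saved flashcard (not Studytote's data model)."""
    front: str
    back: str
    due: date
    box: int = 0  # index into INTERVALS


def due_cards(cards: list[Card], today: date) -> list[Card]:
    """Return the cards due on or before today, most overdue first."""
    return sorted((c for c in cards if c.due <= today), key=lambda c: c.due)


def record_answer(card: Card, correct: bool, today: date) -> None:
    """Move the card up one box if correct (capped at the last box),
    reset it to the first box if wrong, then set its next due date."""
    card.box = min(card.box + 1, len(INTERVALS) - 1) if correct else 0
    card.due = today + timedelta(days=INTERVALS[card.box])


# Made-up sample deck.
today = date(2025, 3, 10)
deck = [
    Card("meiosis", "division producing gametes", date(2025, 3, 10), box=2),
    Card("mitosis", "division producing two identical cells", date(2025, 3, 8), box=1),
    Card("osmosis", "water crossing a membrane", date(2025, 3, 15)),
]

session = due_cards(deck, today)         # mitosis, then meiosis; osmosis is not due yet
record_answer(session[0], True, today)   # mitosis: box 2, next due 2025-03-17
record_answer(session[1], False, today)  # meiosis: box 0, next due 2025-03-11
```

Under this scheme, cards answered correctly come back at longer intervals and missed cards return the next day, so review time goes to the weakest material.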

Wispr Flow

Auto-connect

Your meetings, notes, and tasks from Wispr Flow, now available as native context for Claude.

Notion

Auto-connect

Connect your Notion workspace to search it, update it, and power workflows across tools.

Atlassian

Auto-connect

Search, read and update Jira, Confluence, Bitbucket, Loom and other Atlassian apps with your existing Atlassian permissions.

HubSpot

Auto-connect

CRM context for every answer, insight, and action.

Linear

Auto-connect

Manage issues, projects, and team workflows in Linear.

Granola

Auto-connect

The AI notepad for meetings, now in Claude. Ask about your notes, transcripts and meeting context.
