Stytch

Manage your Stytch Project

The Stytch MCP Server enables AI assistants to programmatically manage your Stytch Project's resources, including Redirect URLs, Email Templates, public tokens, secrets, password strength settings, and SDK configuration.

Tools

  • createProject
  • listProjects
  • createRedirectURL
  • getAllRedirectURLs
  • updateRedirectURL
  • deleteRedirectURL
  • createPublicToken
  • getAllPublicTokens
  • deletePublicToken
  • createSecret
  • deleteSecret
  • createEmailTemplate
  • getAllEmailTemplates
  • deleteEmailTemplate
  • updateEmailTemplate
  • getPasswordStrengthConfig
  • setPasswordStrengthConfig
  • getConsumerSDKConfig
  • getB2BSDKConfig
  • updateConsumerSDKConfig
  • updateB2BSDKConfig
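An MCP client reaches these tools through JSON-RPC 2.0 messages: tools/list discovers them and tools/call invokes one by name. A minimal sketch of building those messages follows, leaving out transport, session initialization, and authentication. The tool name comes from the list above. The helper functions are hypothetical.

```python
import itertools
import json

# Each JSON-RPC request carries an id so its response can be matched to it.
_ids = itertools.count(1)


def mcp_request(method, params=None):
    """Hypothetical helper: serialize one JSON-RPC 2.0 request."""
    message = {"jsonrpc": "2.0", "id": next(_ids), "method": method}
    if params is not None:
        message["params"] = params
    return json.dumps(message)


def call_tool(name, arguments=None):
    """Hypothetical helper: build a tools/call request for a named tool."""
    return mcp_request("tools/call", {"name": name, "arguments": arguments or {}})


# Ask the server which tools it offers and which inputs they accept.
discover = mcp_request("tools/list")

# Replace the placeholders with the arguments from the tool's inputSchema.
create_redirect = call_tool(
    "createRedirectURL",
    {"<argument name from inputSchema>": "<value>"},
)

for request in (discover, create_redirect):
    print(request)
```

The tools/list response includes an inputSchema for each tool, so a client would read the real argument names from there rather than hard-coding them.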

Only use plugins from developers you trust. Anthropic does not control which tools developers make available and cannot verify that they will work as intended or that they won’t change.

Other plugins

Atlassian

Auto-connect

Search, read and update Jira, Confluence, Bitbucket, Loom and other Atlassian apps with your existing Atlassian permissions.

By Atlassian

Supabase

Auto-connect

Manage databases, authentication, and storage

By Supabase

Vercel

Auto-connect

Analyze, debug, and manage projects and deployments

By Vercel

Linear

Auto-connect

Manage issues, projects & team workflows in Linear

By Linear (Linear Orbit, Inc.)

Context7

Up-to-date docs for LLMs and AI code editors

By Context7

Cloudflare

Build websites and applications, and manage your Cloudflare account

By Cloudflare
