Subbly

The all-in-one ecommerce platform

Subbly is an all-in-one ecommerce platform that lets you use AI to launch, run, and grow any ecommerce or subscription ecommerce business.

Subbly provides everything you need to start building your dream ecommerce website with AI and to grow your business. It is used by first-time entrepreneurs and by established brands that are scaling.

A free trial is available for new users.

Tools

  • apply_subscription_discount
  • apply_subscription_item_discount
  • archive_bundle
  • archive_bundle_plan
  • archive_collection
  • archive_coupon
  • archive_inventory_item
  • archive_one_time_product
  • archive_order
  • archive_plan
  • archive_subscription_product
  • archive_variant
  • batch_bundle_items
  • batch_collection_items
  • batch_order_shipping_items
  • batch_variants
  • cancel_order
  • cancel_subscription
  • change_customer_balance
  • change_subscription_item_plan
  • change_subscription_item_variant
  • change_subscription_plans
  • create_address
  • create_bundle

Only use plugins from developers you trust. Anthropic does not control which tools developers make available and cannot verify that they will work as intended or that they won’t change.

Other plugins

Shopify

Build, manage, and analyze your Shopify store

By Shopify

Zillow

Search homes, rentals, neighborhoods, and affordability

By Zillow Inc.

Bling MCP

Access and manage Bling directly in Claude.

By Bling

Yelp

Discover and connect with local services, restaurants, and nearby businesses

By Yelp Inc.

Salesforce

Sell, serve, and operate at scale with Salesforce.

By Salesforce

Print.com BV

Get inspired, configure and price print products from our full catalogue, and manage Print.com orders without leaving Claude.

By Print.com
