Subbly Ecommerce Toolkit

Connect your AI assistant to Subbly, the ecommerce platform. Manage products, bundles, subscriptions, customers, orders, coupons and webhooks in your store, and build custom storefronts with the Subbly SDK and cart widget.

What’s included

  • subbly: Start here for any Subbly task. Subbly is a subscription commerce platform for subscription boxes, memberships and one-time products. Use when the user mentions Subbly, their Subbly store, shop or adm…
  • subbly-cart-and-checkout: Helps you write storefront code for the Subbly cart and checkout: load the hosted cart widget (SubblyCart.js), add products, plans, variants, bundles and surveys to the cart with `useSubblyCart` from…
  • subbly-catalog: Create and change what a Subbly store sells: one-time products, gift cards, subscription products, variants, plans, prices, fixed and build-your-own bundles (subscription boxes, kits, curated or custo…
  • subbly-coupons: Create, change and retire Subbly coupons and discount codes: percent or amount off, first box free or discounted, free shipping, free gift products with an order, limits on who can use a code and how…
  • subbly-customers-and-orders: Look up and manage Subbly customers, orders and billing: find a customer, edit their details, tags, consent, notes, saved addresses, pickup contacts and payment methods, give or remove store credit, e…
  • subbly-store-insights: Answer business questions about a Subbly store from live data, without changing anything: how many active subscribers, new signups, cancellations and why customers cancel, revenue and paid invoices fo…

Small Business

Pre-built small business workflows to help you run and grow your business. Supports most of the tools you already use. You approve every step that touches money or customers. Install it, then ask Claude to help you get started.

Google Drive

Search, read, and upload files instantly.

Microsoft 365

Access SharePoint, OneDrive, Outlook, and Teams directly in Claude.

Slack

Auto-connect

Send messages, create canvases, and fetch Slack data.

Notion

Auto-connect

Connect your Notion workspace to search and update it, and to power workflows across tools.

Atlassian

Auto-connect

Search, read and update Jira, Confluence, Bitbucket, Loom and other Atlassian apps with your existing Atlassian permissions.
