Subframe

Design and edit UI in Subframe with the design canvas in chat. Subframe is a free Figma alternative for creating or redesigning web and mobile app screens, dashboards, and websites.

Design or redesign websites and mobile and desktop app screens that reflect your taste, not generic AI slop. Subframe is a visual design tool built on HTML and CSS. Start with inspiration from real apps and landing pages, then compare variations side by side on the design canvas in chat. Every design opens fullscreen for review and visual editing on desktop or phone. Subframe learns your preferences, and design documents record your decisions so new screens build on them.

Subframe lets you build a design system from code-ready headless components (Radix, shadcn, Base UI) and design tokens in a theme. The design system is the single source of truth: new screens use those same components and tokens, and every screen updates when a component or token changes.
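
A minimal sketch of the single-source-of-truth idea, assuming screens read their styling from one shared theme through one shared component. The token names, values, and functions (Theme, renderButton, renderAll) are hypothetical and are not Subframe's theme format or API.

```typescript
// Hypothetical token shape, for illustration only (not Subframe's format).
type Theme = { brandColor: string; radius: string };

// Hypothetical shared component: it takes its styling from the theme
// instead of hardcoding colors or radii.
function renderButton(theme: Theme, label: string): string {
  const style = `background:${theme.brandColor};border-radius:${theme.radius}`;
  return `<button style="${style}">${label}</button>`;
}

// Two hypothetical screens that reuse the same component.
const appScreens: Array<(theme: Theme) => string> = [
  (theme) => `<main>${renderButton(theme, "Sign in")}</main>`,
  (theme) => `<main>${renderButton(theme, "Pay")}</main>`,
];

// Renders every screen against the given theme.
function renderAll(theme: Theme): string[] {
  return appScreens.map((render) => render(theme));
}

const baseTheme: Theme = { brandColor: "#2563eb", radius: "8px" };
const originalHtml = renderAll(baseTheme);

// Changing one token restyles both screens; no screen code is edited.
const updatedHtml = renderAll({ ...baseTheme, brandColor: "#16a34a" });

console.log(originalHtml, updatedHtml);
```

Because no screen stores its own copy of the color, a token change cannot leave one screen out of date.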

A coding agent can implement designs in your codebase in any frontend stack, including React, Vue, or plain HTML, styled with Tailwind or CSS. You can also export a page or component as a PNG, JPG, or PDF to share the design. A Subframe account is required. MCP tool calls are unlimited on every plan.
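
One way a design could carry over to either styling option is sketched here, assuming color tokens are emitted as CSS custom properties and Tailwind colors point at those properties. The tokens, the --color- prefix, and both helper functions are hypothetical; this is not Subframe's output or what a coding agent necessarily generates.

```typescript
// Hypothetical color tokens, for illustration only.
const colorTokens: Record<string, string> = {
  brand: "#2563eb",
  surface: "#ffffff",
};

// Hypothetical helper: emits tokens as CSS custom properties on :root,
// which plain HTML, React, and Vue can all consume.
function toCssVariables(tokens: Record<string, string>): string {
  const lines = Object.keys(tokens).map(
    (key) => `  --color-${key}: ${tokens[key]};`
  );
  return `:root {\n${lines.join("\n")}\n}`;
}

// Hypothetical helper: maps each token name to a var() reference,
// shaped for theme.extend.colors in a Tailwind v3 config (assumption).
function toTailwindColors(
  tokens: Record<string, string>
): Record<string, string> {
  const colors: Record<string, string> = {};
  for (const key of Object.keys(tokens)) {
    colors[key] = `var(--color-${key})`;
  }
  return colors;
}

const cssText = toCssVariables(colorTokens);
const tailwindColors = toTailwindColors(colorTokens);

console.log(cssText);
console.log(tailwindColors);
```

Under these assumptions, plain CSS would use var(--color-brand) directly and a Tailwind class such as bg-brand would resolve to the same value, so the color is still defined in one place.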

Tools

  • add_fonts
  • add_icons
  • add_images
  • create_asset_upload
  • create_component
  • create_page
  • create_project
  • delete_canvas
  • delete_component
  • delete_design_document
  • delete_folder
  • delete_fonts
  • delete_icons
  • delete_images
  • delete_page
  • delete_project
  • delete_snippet
  • delete_theme
  • design_component
  • design_page
  • design_snippet
  • duplicate
  • edit_component
  • edit_page

Only use plugins from developers you trust. Anthropic does not control which tools developers make available and cannot verify that they will work as intended or that they won’t change.
