Substrate Claim Status

Check healthcare claim status in Claude

Check healthcare claim status without leaving Claude. Substrate routes each inquiry to the appropriate payer, requests payer-specific matching information when needed, and returns concise, normalized results for authorized revenue-cycle teams. Use it to follow up on aging claims, investigate outstanding accounts receivable (A/R), and reduce manual payer follow-up. A Substrate account is required.
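
The flow described above (route to a payer, ask for missing matching information, normalize the answer) can be pictured with a minimal sketch. It is not Substrate's implementation or API: the payer names, required fields, raw status codes, normalized labels, and the `check_claim` and `fake_lookup` helpers are all hypothetical.

```python
from typing import Callable, NamedTuple

# Assumption: every payer name, field name, and status code here is hypothetical.
PAYERS = {
    "payer_a": {
        "required": ("member_id", "date_of_service"),
        "codes": {"PD": "paid", "DN": "denied", "PN": "pending"},
    },
    "payer_b": {
        "required": ("member_id", "claim_number"),
        "codes": {"1": "paid", "2": "pending", "3": "denied"},
    },
}


class ClaimResult(NamedTuple):
    status: str          # normalized label shared across payers
    missing: tuple = ()  # matching fields the caller still has to supply


def check_claim(payer: str, inquiry: dict,
                lookup: Callable[[str, dict], str]) -> ClaimResult:
    """Hypothetical helper: route, check matching fields, normalize."""
    rules = PAYERS.get(payer)  # route: select this payer's rules
    if rules is None:
        return ClaimResult("unsupported_payer")
    # Ask for payer-specific fields that are absent or empty before querying.
    missing = tuple(f for f in rules["required"] if not inquiry.get(f))
    if missing:
        return ClaimResult("needs_info", missing)
    raw = lookup(payer, inquiry)  # the payer's own status code
    return ClaimResult(rules["codes"].get(raw, "unknown"))


def fake_lookup(payer: str, inquiry: dict) -> str:
    """Hypothetical stand-in for a payer query; returns a fixed raw code."""
    return {"payer_a": "PN", "payer_b": "2"}[payer]


print(check_claim("payer_a", {"member_id": "M1"}, fake_lookup))
# ClaimResult(status='needs_info', missing=('date_of_service',))
print(check_claim("payer_b", {"member_id": "M1", "claim_number": "C9"}, fake_lookup))
# ClaimResult(status='pending', missing=())
```

In this sketch, two different raw codes ("PN" and "2") map to the same "pending" label, so a team could review claims across payers using one vocabulary.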

Tools

  • claim_status
  • claim_status_get

Only use plugins from developers you trust. Anthropic does not control which tools developers make available and cannot verify that they will work as intended or that they won’t change.

Other plugins

Notion

Auto-connect

Connect your Notion workspace to search, update, and power workflows across tools

By Notion

Wispr Flow

Auto-connect

Your meetings, notes, and tasks from Wispr Flow, now available as native context for Claude.

By Wispr Flow

Google Cloud BigQuery

BigQuery: Advanced analytical insights for agents

By Google

Atlassian

Auto-connect

Search, read, and update Jira, Confluence, Bitbucket, Loom, and other Atlassian apps with your existing Atlassian permissions.

By Atlassian

Supabase

Auto-connect

Manage databases, authentication, and storage

By Supabase

HubSpot

Auto-connect

CRM context for every answer, insight, and action

By HubSpot
