Subtext
Anthropic verified
Review Subtext session recordings and manage privacy rules
Other plugins
Frontend Design
Anthropic verified
Frontend design skill for UI/UX implementation
Superpowers
Anthropic verified
Core skills library for Claude Code: TDD, debugging, collaboration patterns, and proven techniques
Code Review
Anthropic verified
Automated code review for pull requests using multiple specialized agents with confidence-based scoring
Context7
Anthropic verified
Upstash Context7 MCP server for up-to-date documentation lookup. Connects to Context7's hosted remote MCP server (https://mcp.context7.com/mcp) to pull version-specific documentation and code examples directly from source repositories into your LLM context. No local Node.js or npx is required. Authenticate with Context7 when prompted.
Code Simplifier
Anthropic verified
Agent that simplifies and refines code for clarity, consistency, and maintainability while preserving functionality
Playwright
Anthropic verified
Browser automation and end-to-end testing MCP server by Microsoft. Enables Claude to interact with web pages, take screenshots, fill forms, click elements, and perform automated browser testing workflows.
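
Two of these plugins, Context7 and Playwright, are MCP servers. A minimal sketch of how a hosted server differs from a locally launched one in client configuration follows. Only the Context7 URL comes from the listing. The `mcpServers` layout, the `type`, `url`, `command`, and `args` keys, and launching Playwright through `npx @playwright/mcp@latest` are assumptions, and the helper names are hypothetical; the plugins' own configuration may differ.

```python
import json


def remote_server(url):
    # Hypothetical helper. A hosted server needs only an endpoint,
    # so no local process is started. Key names are assumed.
    return {"type": "http", "url": url}


def local_server(command, *args):
    # Hypothetical helper. A local server is a process the client
    # launches, so the command must be installed. Key names are assumed.
    return {"command": command, "args": list(args)}


# Assumed top-level layout: server entries keyed by name.
config = {
    "mcpServers": {
        # URL taken from the Context7 description.
        "context7": remote_server("https://mcp.context7.com/mcp"),
        # Assumed launch command and package name.
        "playwright": local_server("npx", "@playwright/mcp@latest"),
    }
}

config_json = json.dumps(config, indent=2)
print(config_json)
```

The Context7 entry has no `command`, which matches its description: no local Node.js or npx is required. It also carries no credentials, since authentication happens when prompted.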