Subtext

Session replay, built for agents. Give Claude a session link and it investigates the real production session (DOM, screenshots, console, network) to find the root cause.

**Subtext is session replay built for agents instead of humans.**

Connect it and your Claude agents can open real production sessions and investigate them directly, with no timeline to scrub and no video to watch. Learn more at https://subtext.fullstory.com/docs/introduction

Hand your agent a Subtext link from wherever it already looks (a Sentry issue, a Linear ticket, a support thread, a PR). It jumps to the right moment, inspects screenshots and accessibility trees, diffs DOM state, and reads console and network activity to find the root cause. Then it files the fix or hands you the finding. You review the answer, not the replay.
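
To make that investigation concrete, here is a minimal sketch of two of its steps: narrowing console and network activity to a window around one moment, and diffing DOM state before and after it. The `Event` shape, the selector-to-text snapshots, the function names, the 2-second window, and the sample data are all hypothetical; they illustrate the idea rather than Subtext's actual schema or diff logic.

```python
from dataclasses import dataclass


@dataclass
class Event:
    """Hypothetical session event (assumed shape, not Subtext's schema)."""
    t_ms: int       # milliseconds since the session started
    kind: str       # "console" or "network"
    detail: str
    is_error: bool


def errors_near(events, moment_ms, window_ms=2000):
    """Keep only error events within window_ms of the moment of interest."""
    return [
        e for e in events
        if e.is_error and abs(e.t_ms - moment_ms) <= window_ms
    ]


def diff_dom(before, after):
    """Compare two snapshots, each assumed to map a CSS selector to its text."""
    shared = before.keys() & after.keys()
    return {
        "added": sorted(after.keys() - before.keys()),
        "removed": sorted(before.keys() - after.keys()),
        "changed": sorted(k for k in shared if before[k] != after[k]),
    }


# Made-up sample data for a failed checkout.
events = [
    Event(1000, "network", "GET /cart 200", False),
    Event(2500, "console", "unrelated error on page load", True),
    Event(9200, "network", "POST /pay 500", True),
    Event(9400, "console", "payment request rejected", True),
]
before = {"#pay": "Pay now", "#total": "$40"}
after = {"#pay": "Retry", "#total": "$40", "#error": "Payment failed"}

nearby = errors_near(events, moment_ms=9000)
changes = diff_dom(before, after)
print([e.detail for e in nearby])  # ['POST /pay 500', 'payment request rejected']
print(changes)  # {'added': ['#error'], 'removed': [], 'changed': ['#pay']}
```

Passing along only the nearby errors and the changed elements, instead of the whole session, keeps the evidence small enough for an agent to reason over.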

What your agent gets:

* **Session tools it calls directly**: open a session, jump to a moment, inspect and compare state. The tools are purpose-built so agents traverse dense session data efficiently, using fewer tokens than a general agent pointed at raw replay.

* **Best-in-class capture from Fullstory**: Fullcapture behavior, pixel-perfect screenshots on demand, DOM diffs, and windowed console and network context.

* **Privacy built for production**: precision tools for agents to mask or exclude sensitive fields, plus agent-friendly data loss prevention (DLP) scanning tools over the Model Context Protocol (MCP).

* **Cost-effective**: capture every session without sampling, so you never miss a critical user experience or bug report. Agents review the sessions that matter most.

Works with Claude Code or any MCP-compatible agent. Code-first install, self-serve signup, generous free tier, usage-based pricing. Bring your own agent harness; Subtext is the session context it was missing.

Session replay used to be something humans watched. Now it's evidence your agents act on.

Tools

* privacy-create
* privacy-delete
* privacy-list
* privacy-promote
* privacy-propose
* review-close
* review-snapshot
* review-list-sessions
* review-open
* review-summary
* review-zoom
* privacy-url-list
* privacy-url-create
* privacy-network-list
* privacy-network-create

Only use plugins from developers you trust. Anthropic does not control which tools developers make available and cannot verify that they will work as intended or that they won’t change.
