Subtotal: For Brands

Ask questions about the verified retail purchases your customers share with your brand, and manage which retailers appear in Subtotal Link.

Subtotal connects brands to the verified purchase history that consumers choose to share from their retailer accounts, such as Amazon, Walmart and Target. Subtotal: For Brands brings that data into Claude, so marketing, insights and operations teams can ask questions in plain English instead of writing SQL or exporting reports.

What you can do:

- Ask about purchases, items, brands, retailers and connections, for example top products, spend by retailer, monthly trends, average order value and repeat buyers

- Open a single purchase to see its items, prices and quantities

- See a connection's activity history: when it was created, activated or disconnected, and by whom

- See which retailers are enabled for your account, with their Subtotal Link URLs

- Enable or disable a retailer and control who sees it in Subtotal Link

- Manage product groups, Link tokens, webhooks, flows and team invites, and disconnect a connection
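To make the first item in the list above concrete, here is a minimal sketch of what spend by retailer, average order value and repeat buyers could mean as calculations. The field names (customer, retailer, total), the sample rows, the function names and the metric definitions are all assumptions for illustration; Subtotal's own data model and definitions may differ.

```python
from collections import Counter, defaultdict
from decimal import Decimal

# Hypothetical, made-up purchases. Field names are assumptions, not Subtotal's schema.
purchases = [
    {"customer": "c1", "retailer": "Amazon", "total": Decimal("30.00")},
    {"customer": "c1", "retailer": "Target", "total": Decimal("20.00")},
    {"customer": "c2", "retailer": "Amazon", "total": Decimal("10.00")},
]


def spend_by_retailer(rows):
    """Sum purchase totals for each retailer."""
    totals = defaultdict(Decimal)
    for row in rows:
        totals[row["retailer"]] += row["total"]
    return dict(totals)


def average_order_value(rows):
    """Assumed definition: total spend divided by the number of purchases."""
    if not rows:
        return Decimal("0")
    return sum(row["total"] for row in rows) / len(rows)


def repeat_buyers(rows):
    """Assumed definition: customers with two or more purchases."""
    counts = Counter(row["customer"] for row in rows)
    return sorted(customer for customer, n in counts.items() if n >= 2)


print(average_order_value(purchases))  # 20.00
print(repeat_buyers(purchases))  # ['c1']
```

Decimal is used instead of float so that currency amounts add up without binary rounding error.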

Every answer is scoped to your own team's data and access settings. Queries are read-only, with limits on row count, response size and run time. Tools that change your account are marked as write actions, and tools that remove or overwrite something are marked as destructive.
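As a rough illustration of how team scoping, read-only access and the three limits can fit together, here is a sketch that uses SQLite as a stand-in database. SQLite itself, the table, the columns, the function name, the sample rows and the limit values are all hypothetical; this is not Subtotal's implementation.

```python
import json
import sqlite3
import time

# Hypothetical limits; the real values are not stated on this page.
MAX_ROWS = 100
MAX_BYTES = 10_000
MAX_SECONDS = 2.0


def team_spend_by_retailer(conn, team_id):
    """Run one read-only, team-scoped query under row, size and time limits."""
    # Reject any statement that would modify the database on this connection.
    conn.execute("PRAGMA query_only = ON")
    deadline = time.monotonic() + MAX_SECONDS
    # A non-zero return value from the handler aborts the running query.
    conn.set_progress_handler(lambda: int(time.monotonic() > deadline), 1000)
    try:
        cursor = conn.execute(
            "SELECT retailer, SUM(total_cents) FROM purchases "
            "WHERE team_id = ? GROUP BY retailer ORDER BY retailer",
            (team_id,),
        )
        rows = cursor.fetchmany(MAX_ROWS)  # Return at most MAX_ROWS rows.
    finally:
        conn.set_progress_handler(None, 0)  # Remove the time-limit handler.
    payload = json.dumps(rows)
    if len(payload.encode("utf-8")) > MAX_BYTES:
        raise ValueError("response exceeds the size limit")
    return payload


# Hypothetical table with made-up rows for two teams.
conn = sqlite3.connect(":memory:")
conn.execute("CREATE TABLE purchases (team_id TEXT, retailer TEXT, total_cents INTEGER)")
conn.executemany(
    "INSERT INTO purchases VALUES (?, ?, ?)",
    [("team_a", "Amazon", 5000), ("team_a", "Target", 1200), ("team_b", "Walmart", 900)],
)
conn.commit()

print(team_spend_by_retailer(conn, "team_a"))  # [["Amazon", 5000], ["Target", 1200]]
```

In a design like this, the team identifier would come from the signed-in session rather than from the question, so a question cannot widen its own scope.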

Requires a Subtotal account with an active plan. Sign in with your Subtotal dashboard credentials and choose the team to connect.

Tools

  • ask
  • create_flow
  • create_link_token
  • create_product_group
  • create_webhook
  • delete_product_group
  • delete_simulated_connection
  • delete_webhook
  • disconnect_connection
  • get_account
  • get_connection
  • get_connection_activity
  • get_data_model
  • get_flow
  • get_metric
  • get_product
  • get_purchase
  • get_retailers
  • get_usage
  • invite_team_member
  • list_connection_purchases
  • list_connections
  • list_flow_actions
  • list_flow_activity
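The tool names above follow a verb-first pattern, which hints at how they might sort into read, write and destructive actions. The sketch below guesses a category from the name alone and asks for confirmation on anything that is not a read. The prefix mapping and both helper functions are hypothetical; the markings on the tools themselves are the authoritative source.

```python
# Hypothetical mapping inferred from the tool names, not from Subtotal's markings.
READ_PREFIXES = ("get_", "list_")
WRITE_PREFIXES = ("create_", "invite_")


def guess_category(tool_name):
    """Guess whether a tool is a read, write or destructive action."""
    if tool_name == "ask" or tool_name.startswith(READ_PREFIXES):
        return "read"
    if tool_name.startswith(WRITE_PREFIXES):
        return "write"
    # delete_*, disconnect_* and any unrecognized name get the most cautious label.
    return "destructive"


def needs_confirmation(tool_name):
    """Ask before running anything that is not a read."""
    return guess_category(tool_name) != "read"


print(guess_category("get_purchase"))  # read
print(guess_category("create_webhook"))  # write
print(guess_category("disconnect_connection"))  # destructive
```

Treating unknown names as destructive errs on the safe side if the tool list changes.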

Only use plugins from developers you trust. Anthropic does not control which tools developers make available and cannot verify that they will work as intended or that they won’t change.
