Sumble

Deep research on any account's teams, tech, and people

Research any company directly from Claude. See what technologies an organization uses, who works there, and what roles they're hiring for. Explore team structures, reporting lines, and active initiatives inside your target accounts.

Find decision-makers by job function and seniority. Enrich contacts with email addresses. Track hiring signals from job postings. Build and manage account and contact lists without leaving your conversation.

Sumble turns hours of manual account research into a single query.

Tools

  • GetAccountInformation
  • GetMyCompanyProfile
  • LogOut
  • SearchTechnologies
  • FindOrganizations
  • EnrichOrganization
  • MatchOrganizations
  • ListOrganizationLists
  • GetOrganizationList
  • CreateOrganizationList
  • AddOrganizationsToList
  • ListContactLists
  • GetContactList
  • CreateContactList
  • AddContactsToList
  • FindJobs
  • GetJobDescription
  • FindRelatedPeopleToJob
  • FindPeople
  • EnrichPerson
  • FindRelatedPeopleToPerson
  • Query
  • ListTables

Only use plugins from developers you trust. Anthropic does not control which tools developers make available and cannot verify that they will work as intended or that they won’t change.