Summ

Connect your Summ account to your AI assistant and use plain language to review crypto transactions, resolve reconciliation issues, and check tax reports.

Summ turns transaction history from exchanges, wallets, and blockchains into accountant-ready crypto tax reports. This connector gives your AI assistant direct access to your Summ account, so you can work through your data by asking rather than clicking.

Once connected, you can ask your assistant to:

• Search and filter transactions across every connected source, exchange, and chain

• Find and work through reconciliation issues such as missing purchase history, negative balances, and unpriced transactions

• Bulk-edit transactions, with a way to undo a change that doesn't produce the result you expected

• Check capital gains, income, and inventory reports for any tax year

• Review your tax settings and see how they affect a calculation

• Confirm that an import has finished syncing before you rely on the numbers
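
To see why a tax setting can change a result, here is a minimal sketch that compares two general lot-matching methods, FIFO (first in, first out) and LIFO (last in, first out). The listing doesn't say which settings Summ offers or how it calculates gains, so the `capital_gain` function, the lot format, and all figures are hypothetical. Fees, holding-period rules, and jurisdiction-specific treatment are left out.

```python
from decimal import Decimal

# Hypothetical purchase lots as (quantity, unit cost), oldest first.
# This is an assumed format, not Summ's data model.
lots = [
    (Decimal("1"), Decimal("20000")),
    (Decimal("1"), Decimal("50000")),
]


def capital_gain(lots, qty_sold, unit_price, method):
    """Return proceeds minus cost basis for one sale (hypothetical helper)."""
    if method == "FIFO":
        ordered = list(lots)            # consume the oldest lot first
    elif method == "LIFO":
        ordered = list(reversed(lots))  # consume the newest lot first
    else:
        raise ValueError(f"unknown method: {method}")

    remaining = qty_sold
    cost = Decimal(0)
    for qty, unit_cost in ordered:
        used = min(qty, remaining)      # take no more than the lot holds
        cost += used * unit_cost
        remaining -= used
        if remaining == 0:
            break

    if remaining > 0:
        # More was sold than the recorded lots cover.
        raise ValueError("missing purchase history")
    return qty_sold * unit_price - cost


for method in ("FIFO", "LIFO"):
    gain = capital_gain(lots, Decimal("1.5"), Decimal("60000"), method)
    print(f"{method}: {gain:.2f}")
# FIFO: 45000.00
# LIFO: 30000.00
```

The proceeds are 90,000 in both cases. Only the cost basis differs (45,000 under FIFO, 60,000 under LIFO), so the same sale reports two different gains.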

The connector is built for people with messy portfolios: years of history, multiple exchanges, and DeFi activity across several chains. It's equally useful for accountants reconciling a client's data before lodgement.
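
History spread over several accounts is where reconciliation issues tend to come from. The rough sketch here shows one way to detect two of them, assuming each account's balance is replayed in date order. The `Tx` record, the `find_issues` function, the account names, and the sample transactions are all hypothetical, and Summ's own checks may work differently.

```python
from collections import defaultdict
from dataclasses import dataclass
from decimal import Decimal
from typing import Optional


@dataclass
class Tx:
    """Hypothetical transaction record, not Summ's schema."""
    day: str                  # ISO date, so string order matches date order
    account: str
    asset: str
    qty: Decimal              # positive = incoming, negative = outgoing
    price: Optional[Decimal]  # None = no market price attached


def find_issues(txs):
    """Flag unpriced rows and outflows that push a balance below zero."""
    balances = defaultdict(Decimal)  # (account, asset) -> running balance
    issues = []
    for tx in sorted(txs, key=lambda t: t.day):
        if tx.price is None:
            issues.append(("unpriced", tx.day, tx.account, tx.asset))
        key = (tx.account, tx.asset)
        balances[key] += tx.qty
        if tx.qty < 0 and balances[key] < 0:
            issues.append(("negative_balance", tx.day, tx.account, tx.asset))
    return issues


# Made-up history: ETH is bought on the exchange and sold from the wallet,
# but no transfer between the two was recorded.
history = [
    Tx("2022-01-10", "exchange_a", "ETH", Decimal("2"), Decimal("3000")),
    Tx("2022-03-05", "wallet_b", "ETH", Decimal("-1"), Decimal("2600")),
    Tx("2022-04-01", "wallet_b", "TOKEN", Decimal("100"), None),
]

for issue in find_issues(history):
    print(issue)
# ('negative_balance', '2022-03-05', 'wallet_b', 'ETH')
# ('unpriced', '2022-04-01', 'wallet_b', 'TOKEN')
```

Balances are tracked per account on purpose. Summed across the whole portfolio, the ETH balance never goes negative, and the missing transfer would stay hidden.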

Tools

  • add_manual_transaction
  • bulk_edit_transactions
  • connect_exchange
  • connect_wallet
  • create_rule
  • edit_transaction
  • export_report
  • find_integration
  • get_account_import_url
  • get_accounts
  • get_amma_statement_status
  • get_data_issues
  • get_dividend_reinvestment
  • get_filter_options
  • get_import_instructions
  • get_pending_corporate_actions
  • get_plans
  • get_portfolio
  • get_summ_skill
  • get_tax_report
  • get_tax_settings
  • get_transaction_merge_plan
  • inspect_transaction
  • list_summ_rules

Only use plugins from developers you trust. Anthropic does not control which tools developers make available and cannot verify that they will work as intended or that they won’t change.
