Sumo Logic

Query logs, investigate security insights, search alerts, and manage dashboards across your Sumo Logic environment.

Connect Claude to your Sumo Logic environment to query logs, investigate security insights, and manage operational dashboards through natural language.

**Log Search** — Run Sumo Logic queries with time-range filtering, aggregation, and auto-parsing. Discover partitions, custom fields, and field extraction rules to build targeted queries.

**Cloud SIEM** — List and investigate security insights by severity, entity, or status. Update insight status and assignees. Query and create detection rules (match and threshold rules).
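
The two rule types differ in whether they keep state: a match rule evaluates each record on its own, while a threshold rule counts matches over a time window. The sketch below is a simplified model of that difference, not Cloud SIEM's engine. The record fields (`ts`, `entity`, `action`) are sample data.

```python
from collections import defaultdict, deque


def match_rule(records, predicate):
    """Stateless: fire once for every record that satisfies the predicate."""
    return [r for r in records if predicate(r)]


def threshold_rule(records, predicate, limit, window_s):
    """Stateful: fire when one entity has `limit` matches within `window_s` seconds."""
    recent = defaultdict(deque)  # entity -> timestamps of matches still in the window
    fired = []
    for r in sorted(records, key=lambda rec: rec["ts"]):
        if not predicate(r):
            continue
        times = recent[r["entity"]]
        times.append(r["ts"])
        # Drop matches that are older than the window.
        while r["ts"] - times[0] > window_s:
            times.popleft()
        if len(times) >= limit:
            fired.append((r["entity"], r["ts"]))
    return fired


def failed_login(record):
    return record["action"] == "login_failed"


# Sample records; `ts` is in seconds.
records = [
    {"ts": 0, "entity": "alice", "action": "login_failed"},
    {"ts": 0, "entity": "bob", "action": "login_failed"},
    {"ts": 20, "entity": "alice", "action": "login_failed"},
    {"ts": 40, "entity": "alice", "action": "login_failed"},
    {"ts": 50, "entity": "alice", "action": "login_ok"},
    {"ts": 500, "entity": "bob", "action": "login_failed"},
]

print(len(match_rule(records, failed_login)))        # 5
print(threshold_rule(records, failed_login, 3, 60))  # [('alice', 40)]
```

In this model the match rule fires on all five failed logins, while the threshold rule fires only on the burst of three within a minute.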

**Alerts** — Search and retrieve alerts by status, severity, and monitor name.

**Dashboards** — Create, retrieve, list, and update dashboards.

Supports OAuth 2.0 authentication with deployment-specific regional endpoints. Requires a Sumo Logic account with MCP Server access, which is enabled by default.

Tools

  • alerts___alertsReadById
  • alerts___alertsSearch
  • dashboards___createDashboard
  • dashboards___getDashboard
  • dashboards___listDashboards
  • dashboards___updateDashboard
  • discovery___listCustomFields
  • discovery___listExtractionRules
  • discovery___listPartitions
  • insights___getAllInsights
  • insights___getInsight
  • insights___getInsights
  • insights___updateInsightAssignee
  • insights___updateInsightStatus
  • log-search___runLogSearch
  • rules___createTemplatedMatchRule
  • rules___createThresholdRule
  • rules___getRule
  • rules___getRules
  • x_amz_bedrock_agentcore_search
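
Most tool names above follow a `group___action` pattern. The sketch below groups them by prefix and flags the `create` and `update` actions, which could help when deciding which calls need approval. The `other` bucket is a label introduced here for names without the separator.

```python
from collections import defaultdict

TOOLS = [
    "alerts___alertsReadById", "alerts___alertsSearch",
    "dashboards___createDashboard", "dashboards___getDashboard",
    "dashboards___listDashboards", "dashboards___updateDashboard",
    "discovery___listCustomFields", "discovery___listExtractionRules",
    "discovery___listPartitions",
    "insights___getAllInsights", "insights___getInsight", "insights___getInsights",
    "insights___updateInsightAssignee", "insights___updateInsightStatus",
    "log-search___runLogSearch",
    "rules___createTemplatedMatchRule", "rules___createThresholdRule",
    "rules___getRule", "rules___getRules",
    "x_amz_bedrock_agentcore_search",
]


def split_name(tool: str) -> tuple:
    """Split 'group___action'; names without the separator go to 'other'."""
    group, sep, action = tool.partition("___")
    return (group, action) if sep else ("other", tool)


groups = defaultdict(list)
writes = []
for tool in TOOLS:
    group, action = split_name(tool)
    groups[group].append(action)
    # Flag the create/update actions.
    if action.startswith(("create", "update")):
        writes.append(tool)

print(len(groups["insights"]))  # 5
print(len(writes))              # 6
```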

Only use plugins from developers you trust. Anthropic does not control which tools developers make available and cannot verify that they will work as intended or that they won’t change.
