Sumo Logic
Anthropic verified
Sumo Logic observability for Claude Code. Investigate logs, analyze incidents, check alerts, review security insights, and manage dashboards using the Sumo Logic MCP server.
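
An MCP server advertises its capabilities as tools, which a client discovers with a JSON-RPC 2.0 `tools/list` request. This minimal sketch builds that request and picks out tools for one task, such as checking alerts. The tool names and descriptions in the sample response and both helper functions are hypothetical, not the Sumo Logic server's actual tool set.

```python
import json


def list_tools_request(request_id: int) -> str:
    """Serialize an MCP tools/list request (JSON-RPC 2.0)."""
    return json.dumps({"jsonrpc": "2.0", "id": request_id, "method": "tools/list"})


def find_tools(response: str, keyword: str) -> list:
    """Return names of tools whose description contains the keyword (case-insensitive)."""
    tools = json.loads(response)["result"]["tools"]
    keyword = keyword.lower()
    return [t["name"] for t in tools if keyword in t.get("description", "").lower()]


# Assumption: these tools are hypothetical stand-ins for a real server's response.
sample_response = json.dumps({
    "jsonrpc": "2.0",
    "id": 1,
    "result": {
        "tools": [
            {"name": "search_logs", "description": "Run a log query",
             "inputSchema": {"type": "object"}},
            {"name": "list_alerts", "description": "List active alerts",
             "inputSchema": {"type": "object"}},
        ]
    },
})

alert_tools = find_tools(sample_response, "alert")  # ["list_alerts"]
```
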
Other plugins
Frontend Design
Anthropic verified
Frontend design skill for UI/UX implementation.
Superpowers
Anthropic verified
Core skills library for Claude Code: test-driven development (TDD), debugging, collaboration patterns, and proven techniques.
Code Review
Anthropic verified
Automated code review for pull requests using multiple specialized agents with confidence-based scoring.
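
One plausible way to combine findings from several agents by confidence is sketched here: merge duplicate reports, drop low-confidence ones, and rank the rest. The 0 to 100 scale and the default threshold of 80 match the plugin's. The `Finding` fields, the merging and ranking steps, and the sample findings are for illustration, not the plugin's actual logic.

```python
from dataclasses import dataclass


@dataclass(frozen=True)
class Finding:
    """Hypothetical record of one issue reported by one review agent."""
    agent: str
    location: str
    message: str
    confidence: int  # Scored from 0 to 100.


def rank_findings(findings, threshold=80):  # 80 is the plugin's default threshold.
    """Merge duplicates, drop findings below the threshold, sort by confidence."""
    best = {}
    for f in findings:
        key = (f.location, f.message)
        # When agents report the same issue, keep the highest-confidence report.
        if key not in best or f.confidence > best[key].confidence:
            best[key] = f
    kept = [f for f in best.values() if f.confidence >= threshold]
    return sorted(kept, key=lambda f: f.confidence, reverse=True)


# Hypothetical sample input.
reports = [
    Finding("bugs", "app.py:10", "possible None dereference", 70),
    Finding("history", "app.py:10", "possible None dereference", 85),
    Finding("style", "app.py:22", "unclear variable name", 40),
    Finding("security", "db.py:5", "unparameterized query", 95),
]

ranked = rank_findings(reports)  # db.py:5 (95), then app.py:10 (85)
```

A higher threshold yields fewer false positives at the cost of missing some real issues.
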
Context7
Anthropic verified
Upstash Context7 MCP server for up-to-date documentation lookup. Connects to Context7's hosted remote MCP server (https://mcp.context7.com/mcp) to pull version-specific documentation and code examples directly from source repositories into your LLM context. No local Node.js or npx installation is required. Authenticate with Context7 when prompted.
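
Because the server is hosted, a client needs only its URL rather than a local command to launch. This minimal sketch generates such an entry. The URL comes from the description above; the `mcpServers`, `type`, and `url` keys are an assumed config layout, and the `context7` entry name and helper function are hypothetical, so check your client's documentation for the exact format.

```python
import json


def remote_server_config(name: str, url: str) -> dict:
    """Hypothetical helper: describe a remote MCP server reached over HTTPS."""
    if not url.startswith("https://"):
        raise ValueError("expected an https:// URL for a hosted server")
    # Assumption: key names follow an mcpServers-style layout.
    # There is no command field, since nothing is launched locally.
    return {"mcpServers": {name: {"type": "http", "url": url}}}


config = remote_server_config("context7", "https://mcp.context7.com/mcp")
config_json = json.dumps(config, indent=2)
```

The entry holds no credentials; authentication happens when Context7 prompts for it.
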
Code Simplifier
Anthropic verified
Agent that simplifies and refines code for clarity, consistency, and maintainability while preserving functionality.
Playwright
Anthropic verified
Browser automation and end-to-end testing MCP server by Microsoft. Enables Claude to interact with web pages, take screenshots, fill forms, click elements, and run automated browser testing workflows.
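
A browser workflow like the one Playwright's description outlines can be pictured as an ordered series of MCP `tools/call` requests. This sketch only builds the JSON-RPC messages and does not drive a browser. The tool names, argument names, selectors, and URL are hypothetical placeholders, not the Playwright server's actual interface.

```python
def tool_call(request_id: int, name: str, arguments: dict) -> dict:
    """Build an MCP tools/call request (JSON-RPC 2.0)."""
    return {
        "jsonrpc": "2.0",
        "id": request_id,
        "method": "tools/call",
        "params": {"name": name, "arguments": arguments},
    }


# Assumption: every tool name, argument, and value here is hypothetical.
steps = [
    ("navigate", {"url": "https://example.com/search"}),
    ("fill", {"selector": "#query", "text": "plugins"}),
    ("click", {"selector": "#submit"}),
    ("screenshot", {}),
]

# Give each request a unique id so responses can be matched to their steps.
requests = [tool_call(i, name, args) for i, (name, args) in enumerate(steps, start=1)]
```

In practice a client would send these one at a time, since each step depends on the page state the previous one left behind.
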