Sumsub

Verify identities and businesses, and prevent fraud

Bring your compliance operations into Claude. Connect your Sumsub account to onboard applicants, generate verification links, and pull live data on identities, businesses, transactions, AML screening cases, and fraud networks, all in plain language. Triage your review queue by risk, assemble due-diligence dossiers, investigate suspicious activity, and draft regulatory reports without clicking through the Dashboard. Turn full-cycle verification into an AI-powered workflow that moves at the speed of conversation.

Tools

  • how_to_sumsub
  • verification_level_list
  • verification_level_get
  • questionnaire_list
  • questionnaire_get
  • vasp_list
  • applicant_status_get
  • applicant_list
  • applicant_get
  • applicant_timeline_get
  • transaction_get
  • transaction_list
  • applicant_aml_case_get
  • applicant_fraud_network_list
  • applicant_create_individual
  • applicant_create_company
  • verification_link_create
  • feedback

Only use plugins from developers you trust. Anthropic does not control which tools developers make available and cannot verify that they will work as intended or that they won’t change.

Other plugins

Stripe

Payment processing and financial infrastructure tools

By Stripe

[Retiring] Intuit QuickBooks

Retiring January 2027. Send QuickBooks invoices, estimates, and payment links; get reports, bills, customers, leads, payroll, benchmarks, and loans. Move to Intuit QuickBooks to keep working in Claude.

By Intuit QuickBooks

Xero

Access your Xero financials from any conversation

By Xero Limited

Hostinger Connector

Manage your Hostinger services via Claude: deploy websites, launch eCommerce stores, configure domains and DNS, control VPS instances, run email marketing campaigns, and manage your subscriptions.

By Hostinger

Interactive Brokers (IBKR)

Trade, invest, analyze, and manage global markets

By Interactive Brokers

NetSuite

Connect Claude to NetSuite data for analysis & insights

By Oracle NetSuite
