SumUp

Skills for SumUp payment integrations across terminal and online checkout flows

  • Installs: 2,389

Integrate SumUp payment processing into your apps with guided implementation across terminal and online checkout flows. The plugin's decision framework helps you choose the right integration path, whether you're building an in-person POS app with card readers, embedding an online checkout widget, or orchestrating payments server-side via API. It connects to SumUp's MCP server for live API access and bundles detailed reference documentation for 18 integration types:

  • Server SDKs: Node.js, Python, Go, Java, PHP, Rust, .NET
  • Terminal solutions: Android Reader SDK, iOS Terminal SDK, Tap to Pay, Cloud API, Payment Switch
  • Online options: Checkout Widget, Checkouts API, React Native SDK, Swift Checkout SDK, webhooks, alternative payment methods
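
To give a feel for what choosing a path involves, here is a minimal sketch that maps a scenario to one of the integration types. The integration names come from this listing; the Scenario fields, the suggest_integration helper, and the routing rules are hypothetical simplifications, not the plugin's actual decision framework.

```python
from dataclasses import dataclass


@dataclass(frozen=True)
class Scenario:
    """Hypothetical description of what you are building."""

    in_person: bool          # True for terminal flows, False for online flows
    platform: str            # e.g. "android", "ios", "react-native", "web", "server"
    has_reader: bool = True  # False if there is no separate card reader


def suggest_integration(scenario: Scenario) -> str:
    """Return a starting point. The rules are assumptions for illustration."""
    if scenario.in_person:
        if not scenario.has_reader:
            return "Tap to Pay"
        # Native apps get a reader SDK; anything else drives the reader remotely.
        native = {"android": "Android Reader SDK", "ios": "iOS Terminal SDK"}
        return native.get(scenario.platform, "Cloud API")

    # Online flows: use a client-side option if one fits, else call the API.
    online = {
        "web": "Checkout Widget",
        "ios": "Swift Checkout SDK",
        "react-native": "React Native SDK",
    }
    return online.get(scenario.platform, "Checkouts API")
```

Under these assumed rules, an in-person Android app with a reader maps to the Android Reader SDK, and an online web shop maps to the Checkout Widget.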

The plugin enforces SumUp's security best practices throughout development: API keys stay server-side, your code never handles raw card data, checkouts are created server-to-server, and every transaction carries a unique reference to prevent duplicates. Every implementation also includes a failure-handling strategy and a validation test plan.
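
These practices can be sketched as a small backend module that creates a checkout. The endpoint URL, the JSON field names, and the bearer-token header are assumptions to verify against SumUp's API reference; the function names, environment variables, and reference format are hypothetical.

```python
import json
import os
import urllib.request
from decimal import Decimal

# Assumption: confirm the URL and field names against SumUp's API reference.
CHECKOUTS_URL = "https://api.sumup.com/v0.1/checkouts"


def checkout_reference(order_id: str) -> str:
    """Hypothetical format: unique per order, identical if the call is repeated."""
    return f"order-{order_id}"


def build_checkout_request(
    api_key: str, merchant_code: str, order_id: str, amount: Decimal, currency: str
) -> urllib.request.Request:
    """Build the server-to-server request. The payload has no card fields."""
    payload = {
        "checkout_reference": checkout_reference(order_id),
        "amount": float(amount),  # assumed: a JSON number in major units
        "currency": currency,
        "merchant_code": merchant_code,
    }
    return urllib.request.Request(
        CHECKOUTS_URL,
        data=json.dumps(payload).encode("utf-8"),
        headers={
            "Authorization": f"Bearer {api_key}",
            "Content-Type": "application/json",
        },
        method="POST",
    )


def create_checkout(order_id: str, amount: Decimal, currency: str) -> dict:
    """Run on the backend only; the key is read from the server environment."""
    request = build_checkout_request(
        os.environ["SUMUP_API_KEY"],        # hypothetical variable name
        os.environ["SUMUP_MERCHANT_CODE"],  # hypothetical variable name
        order_id,
        amount,
        currency,
    )
    with urllib.request.urlopen(request, timeout=10) as response:
        checkout = json.load(response)
    # Return only the checkout ID (assumed field "id") to the client.
    return {"checkout_id": checkout["id"]}
```

Deriving the reference from the order ID, rather than generating a random value per call, means a repeated request carries the same reference and can be recognized as a duplicate.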

How to use: Ask Claude to help you build a SumUp integration. For example, try:

  • "Integrate SumUp card payments into my Android POS app"
  • "Add SumUp online checkout to my e-commerce site"
  • "Set up SumUp Cloud API to control a Solo card reader remotely"
  • "Add SumUp payment processing to my Node.js backend"

The plugin will identify the right integration path, walk you through the implementation end-to-end, and provide endpoint specifications with retry and error handling.
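
Retry and error handling for an endpoint might look like the following minimal sketch, which uses exponential backoff. ApiError, call_with_retry, the default timings, and the choice of which failures count as transient are all assumptions for illustration, not output from the plugin or part of a SumUp SDK.

```python
import time
from typing import Callable, TypeVar

T = TypeVar("T")


class ApiError(Exception):
    """Hypothetical error carrying the HTTP status of a failed call."""

    def __init__(self, status: int):
        super().__init__(f"HTTP {status}")
        self.status = status


def is_transient(error: Exception) -> bool:
    """Assumption: 429, 5xx, timeouts, and dropped connections are retryable."""
    if isinstance(error, ApiError):
        return error.status == 429 or error.status >= 500
    return isinstance(error, (TimeoutError, ConnectionError))


def call_with_retry(
    send: Callable[[], T],
    max_attempts: int = 4,
    base_delay: float = 0.5,
    sleep: Callable[[float], None] = time.sleep,
) -> T:
    """Call send(), doubling the wait after each transient failure."""
    for attempt in range(1, max_attempts + 1):
        try:
            return send()
        except (ApiError, TimeoutError, ConnectionError) as error:
            # Give up on permanent errors and after the final attempt.
            if attempt == max_attempts or not is_transient(error):
                raise
            sleep(base_delay * 2 ** (attempt - 1))
    # Only reachable when the loop never ran.
    raise ValueError("max_attempts must be at least 1")
```

A timeout does not prove that the request failed, so send should reuse the same transaction reference on every attempt instead of generating a new one.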

Other plugins

Frontend Design

Frontend design skill for UI/UX implementation

Superpowers

Core skills library for Claude Code: TDD, debugging, collaboration patterns, and proven techniques

Code Review

Automated code review for pull requests using multiple specialized agents with confidence-based scoring

Context7

Upstash Context7 MCP server for up-to-date documentation lookup. Connects to Context7's hosted remote MCP server (https://mcp.context7.com/mcp) to pull version-specific documentation and code examples directly from source repositories into your LLM context. No local Node.js or npx is required. Authenticate with Context7 when prompted.

Code Simplifier

Agent that simplifies and refines code for clarity, consistency, and maintainability while preserving functionality

Playwright

Browser automation and end-to-end testing MCP server by Microsoft. Enables Claude to interact with web pages, take screenshots, fill forms, click elements, and run automated browser testing workflows.