Supabase

Official Supabase plugin for Claude Code. Bundles Supabase skills and Model Context Protocol (MCP) access for project management, database work, auth, storage, and Postgres best practices.

  • Installs: 118,617

Connect Claude directly to your Supabase backend for database management, project operations, and development workflows. The plugin provides more than 20 tools, so you can manage your Supabase infrastructure by describing tasks in natural language.

Key features include:

  • SQL query execution
  • Table design with migration tracking
  • Project creation and management
  • Log retrieval for debugging
  • TypeScript type generation from your schema
  • Edge Function deployment
  • Experimental database branching for development workflows
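
To give a feel for what generating TypeScript types from a schema involves, here is a minimal sketch that turns column metadata into a row interface. It is not the plugin's generator or its output format: the `Column` shape, the `PG_TO_TS` mapping, `generateRowType`, and the `users` columns are all hypothetical.

```typescript
// Hypothetical column metadata; not the plugin's internal format.
interface Column {
  name: string;
  pgType: string;
  nullable: boolean;
}

// Assumed, partial mapping from Postgres types to TypeScript types.
// Timestamps map to string because JSON has no native date type.
const PG_TO_TS: { [pgType: string]: string | undefined } = {
  uuid: "string",
  text: "string",
  timestamptz: "string",
  int4: "number",
  bool: "boolean",
};

// Hypothetical helper: emits the source text of an interface for one table row.
function generateRowType(typeName: string, columns: Column[]): string {
  const fields = columns.map((column) => {
    // Unmapped Postgres types fall back to "unknown" rather than a guess.
    const base = PG_TO_TS[column.pgType] ?? "unknown";
    const suffix = column.nullable ? " | null" : "";
    return `  ${column.name}: ${base}${suffix};`;
  });
  return `export interface ${typeName} {\n${fields.join("\n")}\n}`;
}

// Hypothetical users table.
const usersRowSource = generateRowType("UsersRow", [
  { name: "id", pgType: "uuid", nullable: false },
  { name: "email", pgType: "text", nullable: true },
  { name: "created_at", pgType: "timestamptz", nullable: false },
]);
```

Mapping nullable columns to `| null` lets the TypeScript compiler (with `strictNullChecks` on) flag code that forgets to handle a missing value.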

How to use: After connecting your Supabase account, describe what you want in plain language. Try prompts like:

  • "List all my Supabase projects"
  • "Run a SQL query to get all users created this month"
  • "Generate TypeScript types for my database schema"
  • "Show me the logs for my Edge Functions"
  • "Create a new migration to add an email column to the users table"
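
As a rough illustration of the SQL that the query and migration prompts might correspond to, here is a minimal sketch. It assumes a `public.users` table with a `created_at` timestamp column, a `text` type for the new email column, and calendar months measured in UTC. The helper names are hypothetical, and the SQL Claude actually writes may differ.

```typescript
// Hypothetical helper: returns the half-open range [start of month, start of next month)
// as ISO strings. Assumes months are measured in UTC.
function monthBoundsUtc(now: Date): [string, string] {
  const year = now.getUTCFullYear();
  const month = now.getUTCMonth();
  // Date.UTC rolls month index 12 over to January of the next year.
  const start = new Date(Date.UTC(year, month, 1));
  const end = new Date(Date.UTC(year, month + 1, 1));
  return [start.toISOString(), end.toISOString()];
}

// "Get all users created this month". The public.users table and its
// created_at column are assumptions; $1 and $2 are Postgres placeholders.
function usersCreatedThisMonthQuery(now: Date): { text: string; values: string[] } {
  return {
    text: "select * from public.users where created_at >= $1 and created_at < $2",
    values: monthBoundsUtc(now),
  };
}

// "Add an email column to the users table". The text type is an assumption;
// the column is nullable so existing rows remain valid.
const addEmailMigration = "alter table public.users add column email text;";
```

The half-open range includes every instant of the last day of the month without counting midnight of the next month twice.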

Other plugins

Frontend Design

Frontend design skill for UI/UX implementation.

Superpowers

Core skills library for Claude Code: test-driven development (TDD), debugging, collaboration patterns, and proven techniques.

Code Review

Automated code review for pull requests, using multiple specialized agents with confidence-based scoring.

Context7

Upstash Context7 MCP server for up-to-date documentation lookup. Connects to Context7's hosted remote MCP server (https://mcp.context7.com/mcp) to pull version-specific documentation and code examples directly from source repositories into your LLM context. No local Node.js or npx is required. Authenticate with Context7 when prompted.

Code Simplifier

Agent that simplifies and refines code for clarity, consistency, and maintainability while preserving functionality.

Playwright

Browser automation and end-to-end testing MCP server by Microsoft. Lets Claude interact with web pages, take screenshots, fill forms, click elements, and run automated browser tests.