Supabase

Manage databases, authentication, and storage

Manage Supabase projects directly through Claude. Execute SQL queries on PostgreSQL databases, design and modify table schemas, deploy serverless edge functions, and configure user authentication. Access real-time logs for debugging, generate TypeScript types for your schema, create and apply database migrations, and manage development branches through natural language commands.

Tools

  • list_organizations
  • get_organization
  • list_projects
  • get_project
  • get_cost
  • confirm_cost
  • create_project
  • pause_project
  • restore_project
  • create_branch
  • list_branches
  • delete_branch
  • merge_branch
  • reset_branch
  • rebase_branch
  • list_tables
  • list_extensions
  • list_migrations
  • apply_migration
  • execute_sql
  • query_logs
  • get_issues
  • get_advisors
  • get_project_url
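The tools above mix lookups with operations that can change a project. One way to tell them apart is by name prefix. This is a minimal sketch that assumes tools starting with list_, get_, or query_ only read state. The listing does not state that, and the needs_approval helper is hypothetical.

```python
TOOLS = [
    "list_organizations", "get_organization", "list_projects", "get_project",
    "get_cost", "confirm_cost", "create_project", "pause_project",
    "restore_project", "create_branch", "list_branches", "delete_branch",
    "merge_branch", "reset_branch", "rebase_branch", "list_tables",
    "list_extensions", "list_migrations", "apply_migration", "execute_sql",
    "query_logs", "get_issues", "get_advisors", "get_project_url",
]

# Assumption: these prefixes mark tools that only read state.
READ_ONLY_PREFIXES = ("list_", "get_", "query_")


def needs_approval(tool_name: str) -> bool:
    """Hypothetical helper: flag any tool whose name lacks a read-only prefix."""
    return not tool_name.startswith(READ_ONLY_PREFIXES)


# Split the listing into the two groups, preserving the original order.
read_only = [t for t in TOOLS if not needs_approval(t)]
gated = [t for t in TOOLS if needs_approval(t)]

print(len(read_only), len(gated))  # prints "13 11"
```

Any name without a read-only prefix requires approval by default. That default places execute_sql in the gated group, since arbitrary SQL can write as well as read.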

Only use plugins from developers you trust. Anthropic does not control which tools developers make available and cannot verify that they will work as intended or that they won’t change.
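Because a plugin's tools can change after you review them, it may help to compare the current tool set against a saved snapshot. This is a minimal sketch that assumes you can obtain each tool's name and description as a mapping. The diff_tools helper and the sample descriptions are hypothetical placeholders, not the plugin's actual text.

```python
def diff_tools(reviewed: dict, current: dict) -> dict:
    """Hypothetical helper: report tools added, removed, or redefined since review."""
    shared = reviewed.keys() & current.keys()
    return {
        "added": sorted(current.keys() - reviewed.keys()),
        "removed": sorted(reviewed.keys() - current.keys()),
        "changed": sorted(n for n in shared if reviewed[n] != current[n]),
    }


# Placeholder snapshots mapping tool name to description.
reviewed = {"list_tables": "description v1", "execute_sql": "description v1"}
current = {"execute_sql": "description v2", "query_logs": "description v1"}

report = diff_tools(reviewed, current)
print(report)
```

A non-empty result would be a prompt to review the plugin again. A comparison like this only catches changes to what a tool advertises, not changes to how it behaves.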

Other plugins

Vercel

Auto-connect

Analyze, debug, and manage projects and deployments

By Vercel

Cloudflare

Build websites and applications, and manage your Cloudflare account

By Cloudflare

Datadog

Auto-connect

Debug and resolve issues using Datadog telemetry

By Datadog

Netlify

Create, deploy, manage, and secure websites on Netlify

By Netlify

Lovable

Auto-connect

Build, iterate, inspect, and deploy Lovable apps

By Lovable

Sentry

Search, query, and debug errors intelligently

By Sentry.io
