Super.com

Compare hotels and find the lowest rate

Find hotel deals on Super.com, right inside Claude. Ask for the cheapest room at a specific hotel, or compare prices across an entire city to find the best value. Results include hotel ratings, amenities, photos, and a direct booking link, so you can compare options and book with confidence on Super.com.

Tools

  • get_rates_for_hotel
  • get_lowest_price_for_hotel
  • get_rates_for_city
  • get_experiences_for_city

Only use plugins from developers you trust. Anthropic does not control which tools developers make available and cannot verify that they will work as intended or that they won’t change.

Other plugins

Booking.com

Find hotels, homes and more

Expedia

Plan travel: search flights and hotels with real-time prices and maps

Kiwi.com

Search flights in Claude

AccuWeather®

Hyper-local forecasts & alerts

lastminute.com

Search, compare and book flights, dynamic packages (flight + hotel) and hotels across global airlines and hotel suppliers.

SlickTrip

Search flights, hotels and seats, then get alerted the moment a price drops.
