SuperBooks

Financial OS for small businesses

SuperBooks is bookkeeping for freelancers and small teams: bank transactions with AI categorisation, invoices, customers, a receipt inbox and document vault, a time tracker, and financial reports. The SuperBooks connector lets Claude work on your books from your own account:

  • List and inspect transactions, and fix a category or status
  • Find unpaid or overdue invoices, and draft a new invoice (never sent until you say so)
  • Look up or add customers
  • Search receipts and documents, and match a receipt to a transaction
  • Track time
  • Pull profit & loss, burn rate, runway, spending, revenue, balances, top customers and recurring expenses

The connector gives Claude two tools, search_tools and execute_typescript, and Claude reaches all of these operations through them.

Safety is built in. Every connection goes through OAuth with per-scope consent, and a tool whose scope you did not grant is never offered. Destructive operations (deletes and voiding invoices) require both the credential's scope and a team-level "Destructive AI tools" switch, which is OFF by default. Credentials are rate-limited to 120 calls a minute and can be revoked instantly from Settings > Developer.
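
These rules can be sketched as a single check per call. The scope requirement, the team switch and revocation come from the description above. The scope names, tool names and result labels are placeholders for illustration.

```typescript
// Hypothetical types; not the real SuperBooks data model.
interface ToolDef {
  name: string;
  scope: string;
  destructive: boolean;
}

interface ApiCredential {
  scopes: Set<string>;
  revoked: boolean;
}

type Decision =
  | "ok"
  | "revoked"
  | "missing_scope"
  | "destructive_disabled";

// A tool is offered only when the credential is live and holds its scope.
function offeredTools(tools: ToolDef[], cred: ApiCredential): ToolDef[] {
  return cred.revoked ? [] : tools.filter((t) => cred.scopes.has(t.scope));
}

function authorize(
  tool: ToolDef,
  cred: ApiCredential,
  destructiveSwitchOn: boolean,
): Decision {
  if (cred.revoked) return "revoked";
  if (!cred.scopes.has(tool.scope)) return "missing_scope";
  // The team switch is required in addition to the scope, not instead of it.
  if (tool.destructive && !destructiveSwitchOn) return "destructive_disabled";
  return "ok";
}

// Hypothetical tool and scope names.
const voidInvoice: ToolDef = {
  name: "voidInvoice",
  scope: "invoices:write",
  destructive: true,
};
const writer: ApiCredential = {
  scopes: new Set(["invoices:write"]),
  revoked: false,
};

console.log(authorize(voidInvoice, writer, false)); // destructive_disabled
console.log(authorize(voidInvoice, writer, true)); // ok
```

Granting the scope alone is not enough to void an invoice: the first call is refused because the team switch is off.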

The connector never moves money: bank connections, payments and billing exist only in the app. Sending an invoice emails it to your customer; nothing else leaves your account. No purchases are made in-chat; no images, video or audio are generated; and no ads are served. The connector works on every SuperBooks plan.

Tools

  • search_tools
  • execute_typescript

Only use plugins from developers you trust. Anthropic does not control which tools developers make available and cannot verify that they will work as intended or that they won’t change.

Notion

Auto-connect

Connect your Notion workspace to search, update, and power workflows across tools

By Notion

Wispr Flow

Auto-connect

Your meetings, notes, and tasks from Wispr Flow — now native context for Claude.

By Wispr Flow

Google Cloud BigQuery

BigQuery: Advanced analytical insights for agents

By Google

Atlassian

Auto-connect

Search, read and update Jira, Confluence, Bitbucket, Loom and other Atlassian apps with your existing Atlassian permissions.

By Atlassian

Supabase

Auto-connect

Manage databases, authentication, and storage

By Supabase

HubSpot

Auto-connect

CRM context for every answer, insight, and action

By HubSpot
