Superclock

Real alarms on your iPhone, set from a conversation.

What’s included

  • Superclock: Connects to mcp.superclock.app

  • superclock-alarms: Set, change and remove real alarms on the person's iPhone with Superclock, start and stop timers, set limits on time in apps, see and undo changes, and send feedback. Use when the person asks for an a…
  • superclock-cannot-do: What Superclock cannot do, so an assistant says so instead of pretending. Use when the person asks Superclock to pick the apps a limit counts, read their texts, calendar, Health or contacts, ring for…
  • superclock-onboarding: Set up Superclock by connecting it, then checking that an iPhone (or, for timers, a Mac) is signed in. Use when the person first connects Superclock, asks what it can do, or a tool answers that no iPhone or Mac is…

Strava

Analyze, summarize, and explore your Strava data

Movena

Connect Claude to Movena. Gym owners and staff can ask about leads, member check-ins, bookings and their gym; members can ask about their own training. Access is read-only, and only with your approval in Movena.

athletedata

Connect Garmin, WHOOP, Oura, Apple Health and 40+ apps so Claude can analyse your training, sleep and HRV and send workouts straight to your watch.

Hevy

Hevy is a mobile app for tracking gym workouts. Analyse your workouts, build programs and save them to Hevy.

AllTrails

Find your next hike

Function Health

Lab test insights, health answers, nutrition plans
