Superdesign

Design or redesign frontend UI, presentations, and marketing graphics on the Superdesign infinite canvas. It works from approved slide outlines, project context, and branchable drafts that you refine.

What’s included

superdesign

Skill

Design or redesign frontend UI, presentations, and graphics on the Superdesign canvas with a choice of leading AI models. Use whenever the user wants to design a page, feature, flow, slide deck, or br…

Other plugins

Canva

Auto-connect

Search, create, autofill, and export Canva designs

Figma

Auto-connect

Generate diagrams and better code from Figma context

Frontend Design

Frontend design skill for UI/UX implementation

Adobe

Design, combine, and edit with Adobe pro tools

Design

Accelerate design workflows: critique, design system management, UX writing, accessibility audits, research synthesis, and dev handoff. From exploration to pixel-perfect specs.

Shopify

Build, manage, and analyze your Shopify store
