Superhuman Docs

Create, search, and update docs and tables

Connect Claude with Superhuman Docs to bring your docs, tables, and data into your AI workflow. Create new docs and tables from simple descriptions; turn rough notes into polished, shareable write-ups; update existing tables and charts without leaving the conversation; and search your content directly from Claude without digging through your workspace.

Tools

  • tool_guide
  • name_match
  • url_convert
  • document_create
  • document_delete
  • document_outline
  • page_create
  • page_update
  • page_delete
  • page_describe
  • content_read
  • content_modify
  • content_duplicate
  • content_image_upload
  • table_create
  • table_delete
  • table_columns_read
  • table_columns_manage
  • table_columns_delete
  • table_rows_read
  • table_rows_manage
  • table_rows_delete
  • table_view_manage
  • table_view_delete

Only use plugins from developers you trust. Anthropic does not control which tools developers make available and cannot verify that they will work as intended or that they won’t change.

Other plugins

Google Drive

Search, read, and upload files instantly

Microsoft 365

Access SharePoint, OneDrive, Outlook, and Teams directly in Claude

Slack

Auto-connect

Send messages, create canvases, and fetch Slack data

Notion

Auto-connect

Connect your Notion workspace to search, update, and power workflows across tools

Atlassian

Auto-connect

Search, read, and update Jira, Confluence, Bitbucket, Loom, and other Atlassian apps with your existing Atlassian permissions

Linear

Auto-connect

Manage issues, projects, and team workflows in Linear
