Superhuman Mail

The best email & calendar assistant for Gmail & Outlook

Superhuman Mail helps you stay on top of email:

* **Auto Labels.** Separates what needs a reply from what is FYI.

* **Auto Drafts.** Drafts replies in your own voice, so you can respond faster.

* **Auto Archive.** Moves low-priority emails out of your inbox without deleting them.

You can also use Superhuman Mail to build workflows across Gmail, Outlook, and Google Calendar. From Claude, you can search your inboxes and calendars, draft replies, check Read Statuses, send email, schedule events, get reminders to follow up, add reusable Snippets, comment on emails with your team, and manage multiple Gmail and Outlook accounts.

For example:

* Summarize your emails: "every morning, summarize all tech newsletters I received this week"

* Draft emails in your voice and tone: "draft an email introducing myself to the new team"

* Send emails from Claude: "forward the last invoice to finance@acme.co and say it’s approved"

* Check Read Statuses: "who hasn’t opened the exec dinner invite yet?"

* Prepare for your day: "what do I need to prepare for tomorrow's meetings?"

* Manage multiple accounts: "add maya@acme.xyz to Superhuman Mail"

Tools

* `get_attachment`
* `mark_spam`
* `list_splits`
* `create_or_update_draft`
* `create_or_update_event`
* `discard_draft`
* `get_availability`
* `get_labels`
* `get_message`
* `get_read_statuses`
* `get_thread`
* `list_threads`
* `query_email_and_calendar`
* `send_draft`
* `trash_thread`
* `undo_send`
* `unsubscribe`
* `update_personalization`
* `update_thread`
* `get_draft_send_status`
* `list_accounts`
* `list_drafts`
* `get_draft`
* `get_read_status_feed`

Only use plugins from developers you trust. Anthropic does not control which tools developers make available and cannot verify that they will work as intended or that they won’t change.
