SuperLawyer

Answer Korean law questions, analyze case documents, and browse your cases

Put SuperLawyer’s expertise in Korean law to work in your Claude conversations. The SuperLawyer MCP server answers questions on Korean statutes and case law with cited sources. Its answers cover the provisions that apply to the issue and how they are interpreted, Supreme Court and lower court precedents similar to your matter, and counterarguments to the opposing party’s claims. It also analyzes documents stored in your per-case knowledge bases, such as case records, documentary evidence, and briefs, and it lists the cases in your workspace so you can pick the one to ask about. Built by Law&Company; a SuperLawyer account is required.

Tools

  • ask_superlawyer
  • ask_with_matter
  • list_matters

Only use plugins from developers you trust. Anthropic does not control which tools developers make available and cannot verify that they will work as intended or that they won’t change.

Other plugins

Brightflag

Connect to Brightflag to work with matter, vendor, and spend data within Claude.

By Brightflag

Legal Data Hunter

Search 23M+ legal docs in 160+ jurisdictions.

By GoodLegal

CourtListener

Legal research across millions of court records

By Free Law Project

iManage Work

Governed knowledge. AI ready.

By iManage LLC

CoCounsel Legal

Thomson Reuters CoCounsel Legal, in Claude

By Thomson Reuters

Arca FDA, Trials & PubMed

Free biomedical research and regulatory intelligence: FDA guidance, warning letters, drug labels, device approvals & scientific literature, with original-source citations. No account needed.

By Arca
