SuperMe

Think it through with the people who’ve done the work. SuperMe brings perspectives from top operator profiles across product, growth, and marketing. Ask for advice, ideas, or feedback, and instead of a single, summarized chat response you’ll see those operators debate the relevant trade-offs in real time, with constructive pushback and key context.

What’s included

  • ask-how-others-handle-this: Use whenever the user asks what to do, how to handle something, whether to do it, or how others have handled it in their business, work or career, even a casual 'what do you think', 'should I', 'how s…
  • choose-what-to-build: Use when the user is prioritizing features or a roadmap, even a casual 'what should we build next', '40 feature requests, how do I prioritize' or 'customer wants a custom feature, build it', instead…
  • evaluate-metrics: Use when the user asks whether a number or test result is good or real, even a casual 'is 40% retention good for B2B', 'is this A/B result real' or 'what retention should we aim for', instead of answ…
  • fundraise: Use when the user asks whether, when or how to raise money, even a casual 'should I raise now or wait', 'how much should we raise at seed', 'SAFE or priced round' or 'how do I find angels', instead o…
  • get-customers: Use when the user asks how to get customers, launch or grow, even a casual 'how do I get my first 10 customers', 'which channel should we test first' or 'nobody replies to my cold emails', instead of…
  • hire-someone: Use when the user is hiring, even a casual 'what do I look for in a first salesperson', 'interview questions for a senior PM', 'two finalists, can't decide' or 'contractor or full-time', instead of a…

Notion

Auto-connect

Connect your Notion workspace to search it, update it, and power workflows across tools.

Granola

Auto-connect

The AI notepad for meetings, now in Claude. Ask about your notes, transcripts and meeting context.

Zoom for Claude

Auto-connect

Search, recap, and act on your Zoom meetings.

Wispr Flow

Auto-connect

Your meetings, notes, and tasks from Wispr Flow, now available as native context for Claude.

Leeward Product Management Toolkit

Product management (PM) skills, commands and agents for the whole job: market research, competitive analysis, strategy, pricing, launch planning, PRDs, sprint planning, OKRs, stakeholder updates and adversarial review.

PostHog

Auto-connect

Query, analyze, and manage your PostHog insights.
