SuperMe

Ask people who've been there, get multiple perspectives, and make better decisions about your work.

SuperMe is for builders who need to think a problem through with people who’ve done it before. For the people with that experience, it’s a way to let their work speak for itself, turning what they know into reputation without self-promotion.

With SuperMe in Claude, ask a business question to find the people with the most experience with your problem and get instant perspectives grounded in their work. Then compare their answers and go deeper with the whole group or with individual profiles. You can also search profiles and work groups, put questions to individual SuperMe profiles, or talk to your own profile.

SuperMe brings the people and knowledge you trust into the tools where you already work.

Tools

  • ask
  • ask_read
  • people_search
  • people_profile_read
  • file_upload
  • file_read
  • work_group_list
  • work_group_create
  • work_group_update
  • work_group_delete

Only use plugins from developers you trust. Anthropic does not control which tools developers make available and cannot verify that they will work as intended or that they won’t change.

Other plugins

Small Business

Pre-built workflows to help you run and grow your small business. Supports most of the tools you already use. You approve every step that touches money or customers. Install it, then ask Claude to help you get onboarded.

Notion

Auto-connect

Connect your Notion workspace to search it, update it, and power workflows across tools.

Atlassian

Auto-connect

Search, read, and update Jira, Confluence, Bitbucket, Loom, and other Atlassian apps with your existing Atlassian permissions.

Supabase

Auto-connect

Manage databases, authentication, and storage.

HubSpot

Auto-connect

CRM context for every answer, insight, and action.

Linear

Auto-connect

Manage issues, projects, and team workflows in Linear.
