Supermetrics Ads & Marketing Analytics

Advertising analytics and marketing reporting for PPC, paid social, SEO, and organic social across Google Ads, Meta Ads (Facebook, Instagram), GA4, TikTok Ads, LinkedIn Ads, Search Console, Shopify, HubSpot, and 150+ more. Schedule and publish social posts, and reply to comments. Get weekly reports, daily checks, audits, and alerts on ROAS, search terms, wasted spend, budget pacing, and ad fatigue. Also covers agency client reports, dashboards, and campaign management. Analysis is read-only; changes need your OK.

What’s included

  • ad-account-audit: Ad account audits through Supermetrics: a one-off review of one Google Ads, Meta Ads, Microsoft Advertising, LinkedIn Ads, TikTok Ads or Snapchat account, with findings ranked by severity on tracking,…
  • ad-fatigue: Creative fatigue check across Meta, TikTok, LinkedIn and other connected ad platforms: ads with rising frequency and falling CTR that need a creative refresh. Analysis only. Use for "ad fatigue", "whi…
  • amazon-ads: Amazon Ads reporting through Supermetrics: Sponsored Products, Sponsored Brands and Sponsored Display spend, sales, ACoS and ROAS by campaign, keyword, search term and ASIN, plus Seller Central sales…
  • briefing: Weekly cross-channel marketing briefing: the one priority to fix this week, what is working and what to ignore, across ads, GA4, Search Console and store or CRM. Use for "weekly briefing", "what shoul…
  • budget-pacing: Budget pacing across ad platforms: month-to-date spend against budget, with a month-end forecast per channel. Analysis only. Use for "budget pacing", "are we on track with spend", "will we overspend t…
  • business-profile: Save and reuse the team's marketing targets and context: target CPA/ROAS/CPL, monthly budgets, business type, KPIs, fiscal calendar, naming conventions, brand rules, and "known context" like intentio…
  • portfolio-analyst: Read-only health sweep across many ad accounts or agency clients in one pass. Use when the user manages several clients or accounts and asks "how are all my accounts doing", "which clients need attent…
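
The arithmetic behind a few of these checks (budget pacing, ad fatigue, ROAS and ACoS) can be illustrated with a minimal sketch. It is not the plugin's own logic: the function names, the AdPeriod fields and the sample numbers are hypothetical, the month-end forecast assumes a simple linear run rate over a calendar month, and the fatigue rule assumes a plain comparison of two periods.

```python
import calendar
from dataclasses import dataclass
from datetime import date


def month_end_forecast(spend_to_date: float, through: date) -> float:
    """Hypothetical helper: project month-to-date spend to month end."""
    days_in_month = calendar.monthrange(through.year, through.month)[1]
    # Assumption: spend continues at the average daily rate seen so far.
    return spend_to_date / through.day * days_in_month


@dataclass
class AdPeriod:
    """Hypothetical totals for one ad over one reporting period."""
    impressions: int
    reach: int  # unique people who saw the ad
    clicks: int

    @property
    def frequency(self) -> float:
        return self.impressions / self.reach

    @property
    def ctr(self) -> float:
        return self.clicks / self.impressions


def looks_fatigued(previous: AdPeriod, current: AdPeriod) -> bool:
    """Hypothetical rule: frequency rose and CTR fell between periods."""
    return current.frequency > previous.frequency and current.ctr < previous.ctr


def roas(spend: float, sales: float) -> float:
    """Return on ad spend: attributed sales per unit of spend."""
    return sales / spend


def acos(spend: float, sales: float) -> float:
    """Advertising cost of sales: spend as a share of attributed sales."""
    return spend / sales


# Hypothetical sample figures, for illustration only.
budget = 10_000
forecast = month_end_forecast(4_000, date(2025, 4, 10))
print(forecast, forecast - budget)  # 12000.0 2000.0 (on pace to overspend)

last_week = AdPeriod(impressions=10_000, reach=5_000, clicks=200)
this_week = AdPeriod(impressions=12_000, reach=4_000, clicks=120)
print(looks_fatigued(last_week, this_week))  # True

print(roas(500, 2_000), acos(500, 2_000))  # 4.0 0.25
```

A linear forecast ignores weekday and seasonal swings, and a strict two-period comparison reacts to small fluctuations, so a real check would likely add minimum volumes and thresholds.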

Small Business

Pre-built workflows to help you run and grow your small business. Supports most of the tools you already use. You approve every step that touches money or customers. Install it, then ask Claude to help you get onboarded.

Shopify

Build, manage, and analyze your Shopify store

HubSpot

Auto-connect

CRM context for every answer, insight, and action

Gmail

Draft replies, summarize threads, and search your inbox

Microsoft 365

Access SharePoint, OneDrive, Outlook, and Teams directly in Claude

Canva

Auto-connect

Search, create, autofill, and export Canva designs
