Supermetrics Marketing Analytics

Analyze & manage ad campaigns and social media. PPC, SEO, ecommerce & social media analytics for Google Ads, Meta Ads, Facebook Ads, TikTok Ads, LinkedIn Ads, Instagram, Google Analytics, Search Console & more.

Query data, analyze performance & manage ad campaigns across 200+ platforms, and share Claude-generated live dashboards. No existing Supermetrics account needed. Supported platforms include Google Ads, Facebook Ads (Meta Ads), Google Analytics, Instagram, TikTok, YouTube, LinkedIn, Shopify, Google Business Profile, Google Search Console, Amazon Ads, Microsoft Advertising (Bing), Pinterest, Snapchat, Klaviyo, HubSpot & Salesforce. Covers advertising, analytics, social media, CRM, ecommerce & email marketing.

Tools

  • data_query
  • manage_campaign
  • manage_social_media
  • manage_dashboards
  • manage_business_context
  • manage_audits_and_monitors
  • campaign_and_resource_get
  • marketing_utilities
  • creative_picker
  • supermetrics_guide
  • data_source_discovery
  • accounts_discovery
  • field_discovery
  • get_async_query_results
  • get_today
  • get_user_and_team
  • manage_user_and_team
  • get_support_tickets
  • contact_supermetrics
  • get_business_context
  • get_dashboards
  • read_audits_and_monitors
  • instagram_insights

Only use plugins from developers you trust. Anthropic does not control which tools developers make available and cannot verify that they will work as intended or that they won’t change.

Other plugins

Metricool Social Media Management

Schedule posts, analyze, and manage social media with AI

By Metricool

Windsor.ai

Report on Instagram, Meta Ads, Google Ads, Google Analytics, Google Search Console, Google Business Profile, YouTube, TikTok, LinkedIn & 350+ sources, and manage ads and posts.

By Windsor.ai

Windsor.ai for Social Media

Analyze and post organic social content across Instagram, Facebook, TikTok, YouTube, LinkedIn, Threads and Google Business Profile. Reply to comments and reviews, and update videos and listings.

By Windsor.ai

Buffer

Plan, schedule and analyze your social media posts

By Buffer

Klaviyo

Report, strategize & create with real-time Klaviyo data

By Klaviyo

Semrush

Auto-connect

SEO, keyword research, competitor analysis, traffic and market analytics, backlink analysis, domain analysis, and PPC

By Semrush Holdings, Inc.
