Superpass

Where the chip is in your passport or ID card, and how to read it with your iPhone.

  • Developer tier: Verified. Verified plugins come from developers whose identity Anthropic has verified.
  • Made by system operator

What’s included

  • Superpass: Connects to mcp.superpass.me

  • superpass-passport: Answer where the chip is in a passport or ID card, and how to hold an iPhone to read it, from Superpass's research. Use when the person asks where the chip is in their passport or ID card, why their i…

Vercel

Auto-connect

Analyze, debug, and manage projects and deployments

Context7

Up-to-date docs for LLMs and AI code editors

Stripe

Payment processing and financial infrastructure tools

Microsoft Learn

Search trusted Microsoft docs to power your development

Marketing

Create content, plan campaigns, and analyze performance across marketing channels. Maintain brand voice consistency, track competitors, and report on what's working.

Booking.com

Find hotels, homes and more
