Superpowers

Core skills library for Claude Code: TDD, debugging, collaboration patterns, and proven techniques

  • Installs: 1,009,371

Superpowers is a skills framework that teaches Claude structured software development methodologies. It provides composable skills for test-driven development (TDD), systematic debugging, brainstorming, subagent-driven development with built-in code review, and authoring new skills.

The plugin enforces disciplined practices: "red-green-refactor" TDD cycles, in which a test must fail before its implementation is written; a four-phase debugging methodology that requires root cause investigation before any fix; and Socratic brainstorming sessions that refine requirements before coding begins.
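
To make the red-green-refactor cycle concrete, here is a minimal sketch that runs one test suite against three stages of the same function. The slugify functions, the test cases, and the tests_pass helper are all hypothetical and are not part of the plugin.

```python
from typing import Callable

# Hypothetical test cases, written before any implementation exists.
CASES = {"Hello World": "hello-world", "  Trim  me ": "trim-me"}


def tests_pass(slugify: Callable[[str], str]) -> bool:
    """Hypothetical helper: True only if every case produces the expected slug."""
    try:
        return all(slugify(title) == slug for title, slug in CASES.items())
    except NotImplementedError:
        return False


def slugify_red(title: str) -> str:
    # Red: nothing is implemented yet, so the tests must fail.
    raise NotImplementedError


def slugify_green(title: str) -> str:
    # Green: straightforward code that makes the tests pass.
    words = []
    for word in title.split():
        words.append(word.lower())
    return "-".join(words)


def slugify_refactored(title: str) -> str:
    # Refactor: same behavior as the green version, written more compactly.
    return "-".join(word.lower() for word in title.split())


print("red:", tests_pass(slugify_red))              # red: False
print("green:", tests_pass(slugify_green))          # green: True
print("refactor:", tests_pass(slugify_refactored))  # refactor: True
```

The red step matters because a test that has never been seen to fail may pass no matter what the code does. In a real project the three stages would be successive versions of one function rather than three separate functions.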

How to use: Invoke skills with slash commands. For example, use /brainstorming to explore requirements and design before implementation, or /execute-plan to run an implementation plan in batches with review checkpoints. The framework also includes a code-reviewer agent that evaluates implementations against plans, coding standards, and architectural principles.
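
The batch-and-checkpoint pattern can be sketched as a short loop. This only illustrates the control flow and is not how /execute-plan is implemented: run_plan, the batch size, the sample tasks, and the rule that a rejected review halts the plan are all assumptions.

```python
from typing import Callable


def run_plan(
    tasks: list[Callable[[], str]],
    batch_size: int,
    review: Callable[[list[str]], bool],
) -> list[str]:
    """Hypothetical runner: execute tasks in batches, reviewing after each batch."""
    approved: list[str] = []
    for start in range(0, len(tasks), batch_size):
        results = [task() for task in tasks[start:start + batch_size]]
        # Checkpoint (assumed rule): a rejected batch stops the plan,
        # so later tasks never build on unreviewed work.
        if not review(results):
            break
        approved.extend(results)
    return approved


# Hypothetical tasks; each one reports its own outcome as a string.
plan = [
    lambda: "schema: ok",
    lambda: "api: ok",
    lambda: "ui: failed",
    lambda: "docs: ok",
    lambda: "release: ok",
]


def reviewer(results: list[str]) -> bool:
    # Hypothetical stand-in for a reviewer: approve only if every task succeeded.
    return all(result.endswith("ok") for result in results)


print(run_plan(plan, batch_size=2, review=reviewer))  # ['schema: ok', 'api: ok']
```

Here the second batch is rejected, so the release task never runs. Smaller batches catch problems sooner at the cost of more review pauses.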

For debugging, the methodology guides you through four phases: root cause investigation, pattern analysis, hypothesis testing, and implementation. As a safeguard, three failed fix attempts trigger an architectural review. The writing-skills module teaches you to author and test new skills by applying TDD principles to documentation.
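
The debugging phases and the three-attempt safeguard can be modeled as follows. The phase order and the limit of three come from the description above; the Phases class, the debug function, and the return strings are made for this sketch, not the plugin's own code.

```python
from dataclasses import dataclass
from typing import Callable

MAX_FAILED_FIXES = 3  # Failed fixes allowed before architectural review.


@dataclass
class Phases:
    """Hypothetical container with one callable per debugging phase."""
    investigate: Callable[[], str]          # 1. Root cause investigation
    analyze: Callable[[str], list[str]]     # 2. Pattern analysis -> hypotheses
    test_hypothesis: Callable[[str], bool]  # 3. Hypothesis testing
    implement: Callable[[str], bool]        # 4. Implementation; True if fixed


def debug(phases: Phases) -> str:
    evidence = phases.investigate()  # Always runs before any fix is attempted.
    failed_fixes = 0
    for hypothesis in phases.analyze(evidence):
        if not phases.test_hypothesis(hypothesis):
            continue
        if phases.implement(hypothesis):
            return f"fixed: {hypothesis}"
        failed_fixes += 1
        if failed_fixes >= MAX_FAILED_FIXES:
            return "escalate: architectural review"
    return "unresolved: investigate again"


# Hypothetical stubborn bug: every hypothesis looks plausible, every fix fails.
stubborn_bug = Phases(
    investigate=lambda: "intermittent timeout",
    analyze=lambda evidence: ["pool size", "retry logic", "lock order", "cache"],
    test_hypothesis=lambda hypothesis: True,
    implement=lambda hypothesis: False,
)

print(debug(stubborn_bug))  # escalate: architectural review
```

The fourth hypothesis is never tried.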

Other plugins

Frontend Design

Frontend design skill for UI/UX implementation

Code Review

Automated code review for pull requests using multiple specialized agents with confidence-based scoring

Context7

Upstash Context7 MCP server for up-to-date documentation lookup. Connects to Context7's hosted remote MCP server (https://mcp.context7.com/mcp) to pull version-specific documentation and code examples directly from source repositories into your LLM context. No local Node.js or npx is required. Authenticate with Context7 when prompted.

Code Simplifier

Agent that simplifies and refines code for clarity, consistency, and maintainability while preserving functionality

Playwright

Browser automation and end-to-end testing MCP server by Microsoft. Enables Claude to interact with web pages, take screenshots, fill in forms, click elements, and run automated browser testing workflows.

GitHub

Official GitHub MCP server for repository management. Create issues, manage pull requests, review code, search repositories, and interact with GitHub's full API directly from Claude Code.