Supersei CRM

Run your Supersei sales CRM from a conversation: leads, calls, WhatsApp, meetings, campaigns, reports and workspace setup, with exactly your permissions.

Supersei is a sales CRM for teams that live on WhatsApp and the phone. This connector lets Claude read and run your Supersei workspace on your behalf, acting as you and limited to exactly your permissions.

Ask in plain language and Claude does the work:

  • find leads that have gone quiet
  • open a lead's full timeline
  • create or update leads with your custom fields
  • move pipeline stages, assign owners and add notes
  • schedule follow-up tasks
  • book or move meetings
  • place a call from your CRM number and log the outcome
  • send a WhatsApp message or email to a lead
  • reply in the shared inbox
  • read reports, forecasts and your own numbers for the day

Managers get ready-made standup, end-of-day and weekly reviews. Marketing can preview an audience, prepare a WhatsApp or email campaign as a draft and launch it only after confirming the exact count. Admins can manage pipeline stages, custom fields, scoring rules, roles, users and workspace settings.
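
The campaign flow (preview the audience, save a draft, launch only on a confirmed count) can be pictured with a minimal sketch. This is an illustration of the pattern, not Supersei's code or API: CampaignDraft, prepare_draft, launch and the lead fields are all hypothetical names.

```python
from dataclasses import dataclass


@dataclass
class CampaignDraft:
    """Hypothetical draft record; the field names are assumptions."""
    channel: str          # e.g. "whatsapp" or "email"
    message: str
    audience: list        # lead ids captured when the draft was prepared
    launched: bool = False


def prepare_draft(channel, message, leads, matches):
    """Build the audience preview and store it as an unsent draft."""
    audience = [lead["id"] for lead in leads if matches(lead)]
    return CampaignDraft(channel, message, audience)


def launch(draft, confirmed_count):
    """Mark the draft as launched only if the confirmed count is exact."""
    if draft.launched:
        raise RuntimeError("campaign already launched")
    if confirmed_count != len(draft.audience):
        raise ValueError(
            f"confirmed {confirmed_count}, draft has {len(draft.audience)}"
        )
    draft.launched = True  # a real system would queue the sends here
    return len(draft.audience)


# Made-up sample leads, for illustration only.
leads = [
    {"id": "L1", "days_quiet": 21},
    {"id": "L2", "days_quiet": 3},
    {"id": "L3", "days_quiet": 40},
]
draft = prepare_draft(
    "whatsapp", "Still interested?", leads, lambda lead: lead["days_quiet"] >= 14
)
sent = launch(draft, confirmed_count=2)  # matches the two quiet leads
```

Requiring the exact number, rather than a plain yes, means a filter that catches more leads than expected fails before anything is sent.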

Safety is built in. Claude signs in with your Supersei email and inherits your role: an agent sees their own leads, a manager their team's leads, and an admin the whole organisation. Single sends and bookings show you the exact text or time slot before they go through. Bulk actions are prepared as drafts and run only once you confirm the count. Deletes take two steps, and deleted leads go to a recycle bin. Every change appears on the lead timeline under your name. Disconnect at any time from Claude or from Settings > API keys.

Works with any Supersei plan, including trials.

Tools

  • add_knowledge
  • add_lead_flags
  • add_note
  • add_product_feature
  • add_ticket_comment
  • assign_lead
  • bulk_delete_leads
  • bulk_enroll_in_sequence
  • cancel_campaign
  • cancel_meeting
  • cancel_subscription
  • cancel_task
  • change_lead_stage
  • change_organisation_admin_email
  • change_organisation_plan
  • complete_task
  • create_billing_checkout
  • create_company
  • create_coupon
  • create_custom_field
  • create_email_campaign
  • create_lead
  • create_order
  • create_organisation

Only use plugins from developers you trust. Anthropic does not control which tools developers make available and cannot verify that they will work as intended or that they won’t change.
