Supersql

SQL and database client for Postgres and for SQLite files on your Mac. In Claude, you can check, fix, convert and explain SQL for Postgres, MySQL and SQLite, and ask questions of a CSV, Excel, Parquet or SQLite file, free and with no account. Working with your own databases needs the Supersql app on your Mac: Claude cannot reach them without it. It never asks for a password. Skills cover connecting, a database health check, indexes, schema design, slow queries and moving to Postgres.
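
To show what asking a file a question in SQL can look like, here is a minimal sketch that loads a CSV as a table and queries it. It uses Python's built-in sqlite3 module as a stand-in and is not how Supersql itself reads files. The load_csv helper, the sales table and the sample rows are all hypothetical.

```python
import csv
import io
import sqlite3


def load_csv(conn, table, text):
    """Hypothetical helper: load CSV text into a table, every column as TEXT."""
    rows = list(csv.reader(io.StringIO(text)))
    header, data = rows[0], rows[1:]
    # Assumes trusted table and column names that contain no double quotes.
    columns = ", ".join(f'"{name}" TEXT' for name in header)
    conn.execute(f'CREATE TABLE "{table}" ({columns})')
    placeholders = ", ".join("?" for _ in header)
    conn.executemany(f'INSERT INTO "{table}" VALUES ({placeholders})', data)


# Hypothetical sample file.
sales_csv = "region,amount\nnorth,10\nsouth,5\nnorth,7\n"

conn = sqlite3.connect(":memory:")
load_csv(conn, "sales", sales_csv)

# The question "what is the total per region?" asked in SQL.
totals = conn.execute(
    "SELECT region, SUM(CAST(amount AS INTEGER)) "
    "FROM sales GROUP BY region ORDER BY region"
).fetchall()
print(totals)  # [('north', 17), ('south', 5)]
```

Loading every column as text keeps the file's values exactly as written, and the query casts only the column it needs to add up.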

What’s included

  • Supersql: Connects to mcp.supersql.app

  • supersql-agents: Agents on the person's own Postgres and SQLite databases, through the Supersql app on a Mac. Claude Code, Claude Desktop and Cursor connect through the app's local MCP server, read only, with every change wai…
  • supersql-app: The Supersql app, a SQL and database client for Mac, iPhone and iPad, for Postgres, SQLite, DuckDB and data files. A folder opens as a project with its data files as tables and its .sql files as…
  • supersql-check-numbers: Wrong numbers in SQL: totals too high, rows missing, two reports that disagree, a dashboard that does not match Stripe or the spreadsheet. How to find the cause in a few queries: joins that repeat row…
  • supersql-cleaning-files: Messy CSV, Excel and Parquet files cleaned with DuckDB SQL: read the file as text, find the bad values, cast, trim, remove duplicates, save it. Use when the person has a messy CSV, Excel sheet or Parq…
  • supersql-connect-database: Database connection strings that work: Postgres on PlanetScale, Supabase, Neon, AWS RDS or your own server, the direct address or the pooler, TLS, a role that can only read, and each connection error…
  • supersql-data-files: CSV, Excel, Parquet and JSON files queried in SQL: add a file, see its columns, answer a question from it, join two files, and get the result as another kind of file. Use when the person gives a spreads…
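
The supersql-check-numbers entry names joins that repeat rows among the causes of wrong numbers. A minimal sketch of that case, run with Python's built-in sqlite3 module rather than the skill's own queries; the orders and items tables and their values are hypothetical.

```python
import sqlite3

conn = sqlite3.connect(":memory:")
# Hypothetical tables: order 1 has two items, order 2 has one.
conn.executescript("""
    CREATE TABLE orders (id INTEGER PRIMARY KEY, total INTEGER);
    CREATE TABLE items (order_id INTEGER, sku TEXT);
    INSERT INTO orders VALUES (1, 100), (2, 50);
    INSERT INTO items VALUES (1, 'a'), (1, 'b'), (2, 'c');
""")

# The join emits one row per item, so order 1's total is counted twice.
inflated_total = conn.execute(
    "SELECT SUM(o.total) FROM orders o JOIN items i ON i.order_id = o.id"
).fetchone()[0]

# The check: more joined rows than distinct orders means orders were repeated.
joined_rows, distinct_orders = conn.execute(
    "SELECT COUNT(*), COUNT(DISTINCT o.id) "
    "FROM orders o JOIN items i ON i.order_id = o.id"
).fetchone()

# One fix: collapse items to one row per order before joining.
fixed_total = conn.execute("""
    SELECT SUM(o.total)
    FROM orders o
    JOIN (SELECT order_id, COUNT(*) AS item_count
          FROM items GROUP BY order_id) i ON i.order_id = o.id
""").fetchone()[0]

print(inflated_total, fixed_total)   # 250 150
print(joined_rows, distinct_orders)  # 3 2
```

Grouping before the join is safer than SUM(DISTINCT o.total), which would also drop two different orders that happen to have the same total.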