Supersurf

Where and when to surf: forecasts, tides, spots and surf schools.

  • Developer tier: Verified (verified plugins come from developers whose identity Anthropic has verified)
  • Made by: system operator
  • Categories: Travel, Trips

What’s included

  • Supersurf: Connects to mcp.supersurf.app

  • supersurf-forecastAnswer where and when to surf, a spot's forecast and tides, and the surf schools near it, from Supersurf's forecasts. Use when the person asks where or when to surf, how the waves or wind look at a sp…
View all plugins

Booking.com

Find hotels, homes and more

Expedia

Plan travel: search flights and hotels with real-time prices and maps

Kiwi.com

Search flights in Claude

AccuWeather®

Hyper-local forecasts & alerts

lastminute.com

Search, compare and book flights, dynamic packages (flight + hotel) and hotels across global airlines and hotel suppliers.

SlickTrip

Search flights, hotels and seats, then get alerted the moment a price drops.
