Survey Builder

Create, edit and share Jotform surveys, manage response collection and explore the replies you are permitted to view. Connect your Jotform account to work with the forms you can access.

  • Developer tier: Verified. Verified plugins come from developers whose identity Anthropic has verified.
  • Made by Jotform Inc.

What’s included

  • Survey Builder: Connects to mcp.jotform.com

  • create-survey: Create a new styled survey from an idea. Use edit-survey for an existing survey.
  • edit-survey: Change survey questions, order or design. Use share-survey for publishing or closing.
  • find-surveys: Browse or find survey forms. Use show-survey to preview a selected form.
  • share-survey: Share the checked respondent link or manage survey collection, including publication.
  • show-survey: Preview one survey without changing it. Use share-survey for its live link.
  • survey-results: Explore survey responses, ratings, recommendation scores, themes and individual replies.

Atlassian

Auto-connect

Search, read and update Jira, Confluence, Bitbucket, Loom and other Atlassian apps with your existing Atlassian permissions.

HubSpot

Auto-connect

CRM context for every answer, insight, and action

Linear

Auto-connect

Manage issues, projects & team workflows in Linear

Asana

Auto-connect

Connect to Asana to coordinate tasks, projects, and goals

ClickUp

Auto-connect

Project management & collaboration for teams & agents

monday.com

Auto-connect

Project management & CRM in monday.com, covering projects, tasks, portfolios, boards, workflows, milestones, dependencies, forms, dashboards, cross-project portfolio status, and critical paths.
