SurveyMonkey

Design surveys, collect responses, and analyze results

Build surveys, analyze responses, and uncover trends in SurveyMonkey, right from Claude. Turn feedback into clear next steps without leaving your workflow.

Tools

  • add_page
  • add_question
  • create_survey
  • create_weblink_collector
  • delete_question
  • edit_question
  • generate_survey_plan
  • get_page
  • get_pages
  • get_question
  • get_question_types
  • get_questions
  • get_response_count
  • get_responses
  • get_server_info
  • get_survey
  • reorder_questions
  • search_surveys
  • update_survey
  • get_response_summary

Only use plugins from developers you trust. Anthropic does not control which tools developers make available and cannot verify that those tools will work as intended or that they won’t change.

Other plugins

Wispr Flow

Auto-connect

Your meetings, notes, and tasks from Wispr Flow, now native context for Claude.

By Wispr Flow

Notion

Auto-connect

Connect your Notion workspace to search it, update it, and power workflows across tools.

By Notion

Atlassian

Auto-connect

Search, read, and update Jira, Confluence, Bitbucket, Loom, and other Atlassian apps with your existing Atlassian permissions.

By Atlassian

HubSpot

Auto-connect

CRM context for every answer, insight, and action.

By HubSpot

Linear

Auto-connect

Manage issues, projects, and team workflows in Linear.

By Linear (Linear Orbit, Inc.)

Granola

Auto-connect

The AI notepad for meetings, now in Claude. Ask about your notes, transcripts, and meeting context.

By Granola
