SVG Logo & Icon Maker

Get a logo, icon, badge or label as a PNG, PDF or EPS file. Claude draws it as an SVG (or takes an SVG you already have), exports it at the size you need and gives you the SVG code so you can edit it later.
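
As a rough picture of that draw-then-export flow, here is a minimal sketch, assuming a local Inkscape 1.x install on the PATH stands in for the export step. It is not the plugin's code and does not call its service. The helper names (make_badge, export_command, export_svg), the colors and the sizes are hypothetical choices for illustration.

```python
import subprocess
from pathlib import Path
from typing import List, Optional
from xml.sax.saxutils import escape


def make_badge(text: str, size: int = 256) -> str:
    """Hypothetical helper: return SVG code for a round badge with a label."""
    half = size // 2
    font_size = size // 4
    # Nudge the baseline down so the text looks roughly centered vertically.
    baseline = half + font_size // 3
    return (
        f'<svg xmlns="http://www.w3.org/2000/svg" width="{size}" height="{size}" '
        f'viewBox="0 0 {size} {size}">'
        # Colors are set as explicit fill attributes (assumed values).
        f'<circle cx="{half}" cy="{half}" r="{half}" fill="#1d4ed8"/>'
        f'<text x="{half}" y="{baseline}" text-anchor="middle" '
        f'font-family="sans-serif" font-size="{font_size}" fill="#ffffff">'
        f"{escape(text)}</text></svg>"
    )


def export_command(svg_path: Path, fmt: str, width: Optional[int] = None) -> List[str]:
    """Hypothetical helper: build an Inkscape 1.x command line for one export."""
    if fmt not in ("png", "pdf", "eps"):
        raise ValueError(f"unsupported format: {fmt}")
    out_path = svg_path.with_suffix("." + fmt)
    cmd = [
        "inkscape",  # assumption: Inkscape 1.x is installed and on the PATH
        str(svg_path),
        f"--export-type={fmt}",
        f"--export-filename={out_path}",
    ]
    # A pixel width is only passed for the raster format.
    if fmt == "png" and width is not None:
        cmd.append(f"--export-width={width}")
    return cmd


def export_svg(svg_code: str, svg_path: Path, fmt: str, width: Optional[int] = None) -> Path:
    """Hypothetical helper: save the editable SVG, then export it with Inkscape."""
    svg_path.write_text(svg_code, encoding="utf-8")
    subprocess.run(export_command(svg_path, fmt, width), check=True)
    return svg_path.with_suffix("." + fmt)
```

For example, export_svg(make_badge("OK"), Path("badge.svg"), "png", 512) should leave badge.svg on disk for later edits next to a badge.png that is 512 pixels wide.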

What’s included

  • Pagespool for Inkscape: Connects to api.pagespool.com

  • svg-export: Use before drawing or converting an SVG that has to become a PNG, PDF or EPS file (for example a logo, icon, badge, sticker, label, sign or diagram), or when an exported SVG came out black, without its…

Other plugins

Adobe

Design, combine, and edit with Adobe pro tools

Small Business

Pre-built small business workflows to help you run and grow your business. Supports most of the tools you already use. You approve every step that touches money or customers. Install it, then ask Claude to help you get onboarded.

Miro

Access and create new content on Miro boards

Google Drive

Search, read, and upload files instantly

Microsoft 365

Access SharePoint, OneDrive, Outlook, and Teams directly in Claude

Canva

Search, create, autofill, and export Canva designs
