Swagger

Build, govern, and document APIs

Use Swagger to work with your APIs and documentation conversationally. Generate APIs from natural-language prompts, explore and search your API library with full context, and validate specifications against your organization's governance policies. Automatically standardize and fix non-compliant APIs, then create, manage, and publish documentation portals and API definitions.
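To make "validate" and "fix" concrete, here is a minimal local sketch of a governance check on an OpenAPI definition. It is not how Swagger implements these features. The single rule (every operation needs an operationId), the naming scheme, the sample definition, and the functions find_violations and fix_violations are all hypothetical.

```python
import copy

# Keys of an OpenAPI 3.0 path item that hold operations.
HTTP_METHODS = {"get", "put", "post", "delete", "options", "head", "patch", "trace"}


def find_violations(spec: dict) -> list:
    """Hypothetical rule: list (path, method) pairs that lack an operationId."""
    violations = []
    for path, item in spec.get("paths", {}).items():
        for method, operation in item.items():
            # Skip non-operation keys such as "parameters" or "summary".
            if method in HTTP_METHODS and "operationId" not in operation:
                violations.append((path, method))
    return violations


def fix_violations(spec: dict) -> dict:
    """Hypothetical fix: return a copy with the missing operationIds filled in."""
    fixed = copy.deepcopy(spec)  # leave the input definition unchanged
    for path, method in find_violations(fixed):
        # Assumed naming scheme: method plus path segments, braces removed.
        slug = "_".join(seg.strip("{}") for seg in path.split("/") if seg)
        fixed["paths"][path][method]["operationId"] = f"{method}_{slug}"
    return fixed


# Hypothetical, abbreviated definition: one compliant and one non-compliant operation.
spec = {
    "openapi": "3.0.3",
    "info": {"title": "Pets", "version": "1.0.0"},
    "paths": {
        "/pets": {"get": {"operationId": "listPets"}},
        "/pets/{id}": {"get": {}},
    },
}

before = find_violations(spec)  # [("/pets/{id}", "get")]
fixed = fix_violations(spec)
after = find_violations(fixed)  # []
```

Re-running the check on the fixed copy confirms that the rule now passes. A real policy would also need to keep generated operationId values unique, which this sketch does not enforce.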

Tools

  • list_portals
  • get_portal
  • create_portal
  • update_portal
  • list_portal_products
  • get_portal_product
  • create_portal_product
  • update_portal_product
  • delete_portal_product
  • publish_portal_product
  • list_portal_product_sections
  • create_table_of_contents
  • list_table_of_contents
  • delete_table_of_contents
  • get_document
  • update_document
  • search_apis_and_domains
  • get_api_definition
  • create_or_update_api
  • scan_api_standardization
  • create_api_from_prompt
  • standardize_api

Only use plugins from developers you trust. Anthropic does not control which tools developers make available and cannot verify that they will work as intended or that they won’t change.

Other plugins

Vercel

Auto-connect

Analyze, debug, and manage projects and deployments

Context7

Up-to-date docs for LLMs and AI code editors

Atlassian

Auto-connect

Search, read, and update Jira, Confluence, Bitbucket, Loom, and other Atlassian apps with your existing Atlassian permissions

Superpowers

Core skills library for Claude Code: TDD, debugging, collaboration patterns, and proven techniques

Supabase

Auto-connect

Manage databases, authentication, and storage

Linear

Auto-connect

Manage issues, projects, and team workflows in Linear
