Swagger Contract Testing

Expert assistant for PactFlow and Pact contract testing: consumer-driven contracts, provider verification, can-i-deploy, Bi-Directional Contract Testing (BDCT), the Drift CLI, and OpenAPI spec parsing. Includes specialized agents for reviewing and generating Pact tests.
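
To give a feel for how consumer contracts, provider verification, and can-i-deploy fit together, here is a minimal sketch of the deployment gate. It assumes verification results are recorded per consumer/provider version pair. The tables, application names, versions, and the `can_i_deploy` function are all hypothetical stand-ins, not the PactFlow API or CLI.

```python
# Hypothetical data: (consumer, provider) pairs that share a contract.
INTEGRATIONS = [("web", "orders")]

# Hypothetical data: verification outcome for each
# (consumer, consumer_version, provider, provider_version).
RESULTS = {
    ("web", "1.2", "orders", "3.0"): True,
    ("web", "1.3", "orders", "3.0"): False,
}

# Hypothetical data: versions currently running in each environment.
DEPLOYED = {"production": {"web": "1.2", "orders": "3.0"}}


def can_i_deploy(app: str, version: str, environment: str) -> bool:
    """Hypothetical gate: every relevant contract must have passed verification."""
    deployed = DEPLOYED[environment]
    for consumer, provider in INTEGRATIONS:
        if app == consumer:
            # A consumer needs a passing result against the deployed provider.
            key = (app, version, provider, deployed.get(provider))
        elif app == provider and consumer in deployed:
            # A provider must satisfy each consumer that is already deployed.
            key = (consumer, deployed[consumer], app, version)
        else:
            continue
        # A missing result counts as a failure.
        if not RESULTS.get(key, False):
            return False
    return True


print(can_i_deploy("web", "1.2", "production"))     # True
print(can_i_deploy("orders", "3.1", "production"))  # False (never verified)
```

Treating an unverified pair as a failure keeps the gate conservative: a release goes ahead only on positive evidence of compatibility.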

  • Developer tier: Verified (verified plugins come from developers whose identity Anthropic has verified)
  • Categories: Engineering, APIs, Code

What’s included

  • Smartbear: Runs on your computer

  • asyncapi-generator: Generates an AsyncAPI 3.x YAML spec from a service codebase using ripwire when no spec exists. Invoke this skill whenever the user needs an AsyncAPI spec for an event-driven service that doesn't have…
  • asyncapi-parser: Parses AsyncAPI 3.x specs and generates Drift test cases from them. Use whenever the user wants to generate, write, or scaffold Drift tests from an AsyncAPI spec, especially when the spec contains co…
  • drift-testing: Verifies API implementations against OpenAPI specifications using the Drift CLI, catching spec drift and supporting Bi-Directional Contract Testing (BDCT). Use when the user mentions Drift, API contra…
  • oas-generator: Generates an OpenAPI 3.x YAML spec from a provider codebase using ripwire when no spec exists. Invoke this skill whenever the user needs an OpenAPI spec for a service that doesn't have one published…
  • openapi-parser: Parses complex OpenAPI specs and generates Drift test cases from them. Use whenever the user wants to generate, write, or scaffold Drift tests from an OpenAPI spec, especially when the spec contains…
  • pact-coverage: Runs a coverage check to find which API operations, status codes, request body required fields, and response body required fields are NOT exercised by existing Pact consumer tests. Invoke this skill w…
  • pactflow: Expert assistant for PactFlow and Pact contract testing. Use this skill whenever the user mentions PactFlow, Pact, contract testing, consumer-driven contracts, provider verification, can-i-deploy, pac…
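
The kind of check pact-coverage describes can be sketched as a comparison between what the OpenAPI spec declares and what the Pact interactions exercise. This sketch covers only operations and status codes, and assumes the spec and pact file are already loaded as dictionaries with literal status keys (no `default` or `4XX`). The function names and sample data are hypothetical and are not the skill's implementation.

```python
import re

HTTP_METHODS = {"get", "put", "post", "delete", "options", "head", "patch", "trace"}


def template_matches(template: str, path: str) -> bool:
    """Hypothetical helper: match /orders/42 against /orders/{id}."""
    literals = re.split(r"\{[^/}]+\}", template)
    pattern = "[^/]+".join(re.escape(part) for part in literals)
    return re.fullmatch(pattern, path) is not None


def uncovered(spec: dict, pact: dict) -> list:
    """Hypothetical check: list (method, path, status) that no interaction exercises."""
    gaps = []
    for template, path_item in spec["paths"].items():
        for method, operation in path_item.items():
            if method not in HTTP_METHODS:
                continue  # Skip non-operation keys such as "parameters".
            seen = {
                str(i["response"]["status"])
                for i in pact["interactions"]
                if i["request"]["method"].lower() == method
                and template_matches(template, i["request"]["path"])
            }
            for status in operation["responses"]:
                if status not in seen:
                    gaps.append((method.upper(), template, status))
    return gaps


# Hypothetical sample inputs.
spec = {"paths": {
    "/orders/{id}": {"get": {"responses": {"200": {}, "404": {}}}},
    "/orders": {"post": {"responses": {"201": {}}}},
}}
pact = {"interactions": [
    {"request": {"method": "GET", "path": "/orders/42"}, "response": {"status": 200}},
]}

print(uncovered(spec, pact))
# [('GET', '/orders/{id}', '404'), ('POST', '/orders', '201')]
```

Required request and response fields could be checked the same way, by subtracting the keys seen in interaction bodies from each schema's `required` list.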

  • bdct-tester: Agentic BDCT (Bi-Directional Contract Testing) driver. Invoke this agent when the user wants to implement a full BDCT flow end-to-end: it generates high-coverage consumer Pact tests and a provider Ope…
  • pact-coverage: Runs a Pact consumer coverage check. Uses any available code-intelligence or knowledge-graph tool (ripwire, codebase-memory-mcp, repowise, graphify, Aider repo-map, ...) or plain Read/Grep/Glob on the consumer…
  • pact-generator: Specialized agent for generating new Pact consumer tests and provider state handlers from existing code, OpenAPI specs, or example request/response pairs. Invoke this agent when the user wants to writ…
  • pact-implementor: Specialized agent for building a new Pact client library from scratch in any language. Invoke this agent when the user wants to create a Pact implementation for a language that doesn't have one yet…
  • pact-maintainer: Pact ecosystem maintenance agent. Invoke when the user wants to audit the health of their PactFlow workspace, fix failing verifications, clean up stale branches or old versions, update consumer tests…
  • pact-reviewer: Specialized agent for reviewing Pact consumer tests and provider verification code. Invoke this agent when the user wants to audit existing Pact tests for best-practice violations, identify false posi…
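
In a BDCT flow like the one bdct-tester drives, the consumer's pact is compared statically against the provider's OpenAPI spec rather than replayed against a running provider. A minimal sketch of that comparison follows, assuming literal paths, JSON object bodies, inline schemas (no `$ref`), and top-level fields only. The `bdct_mismatches` function and sample data are hypothetical, not PactFlow's comparison logic.

```python
def bdct_mismatches(spec: dict, pact: dict) -> list:
    """Hypothetical check: report consumer expectations the spec does not declare."""
    problems = []
    for interaction in pact["interactions"]:
        name = interaction["description"]
        request, response = interaction["request"], interaction["response"]

        # The operation the consumer calls must exist in the spec.
        operation = spec["paths"].get(request["path"], {}).get(request["method"].lower())
        if operation is None:
            problems.append(f"{name}: operation not in spec")
            continue

        # The status the consumer expects must be declared for that operation.
        declared = operation["responses"].get(str(response["status"]))
        if declared is None:
            problems.append(f"{name}: status {response['status']} not in spec")
            continue

        # Every field the consumer expects must appear in the response schema.
        schema = declared.get("content", {}).get("application/json", {}).get("schema", {})
        missing = set(response.get("body", {})) - set(schema.get("properties", {}))
        for field in sorted(missing):
            problems.append(f"{name}: field '{field}' not in response schema")
    return problems


# Hypothetical sample inputs.
provider_spec = {"paths": {"/status": {"get": {"responses": {"200": {"content": {
    "application/json": {"schema": {"properties": {"state": {"type": "string"}}}},
}}}}}}}
consumer_pact = {"interactions": [{
    "description": "get status",
    "request": {"method": "GET", "path": "/status"},
    "response": {"status": 200, "body": {"state": "ok", "region": "eu"}},
}]}

print(bdct_mismatches(provider_spec, consumer_pact))
# ["get status: field 'region' not in response schema"]
```

The comparison is only as trustworthy as the spec, which is why the provider is also checked against its own spec (the role drift-testing describes).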

  • PostToolUse: Runs after a tool call
  • SessionStart: Runs when a session starts
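
The listing names these two events but not what the plugin does on them. As an illustration only, a handler might dispatch on the event name as below, assuming the event arrives as JSON with `hook_event_name` and `tool_input.file_path` fields. The `handle` function, its messages, and the file-name check are hypothetical.

```python
import json


def handle(payload: str) -> str:
    """Hypothetical handler: return a message for the event, or an empty string."""
    event = json.loads(payload)
    name = event.get("hook_event_name")  # Assumed field name.
    if name == "SessionStart":
        return "Contract testing tools are available."
    if name == "PostToolUse":
        # Assumed payload shape for a tool call that touched a file.
        path = event.get("tool_input", {}).get("file_path", "")
        if path.endswith(("openapi.yaml", "openapi.yml")):
            return f"{path} changed; consider re-running contract tests."
    return ""


sample = json.dumps({
    "hook_event_name": "PostToolUse",
    "tool_input": {"file_path": "api/openapi.yaml"},
})
print(handle(sample))
# api/openapi.yaml changed; consider re-running contract tests.
```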

Other plugins

Superpowers

Core skills library for Claude Code: TDD, debugging, collaboration patterns, and proven techniques

Supabase

Auto-connect

Manage databases, authentication, and storage

Cloudflare

Build websites and applications, and manage your Cloudflare account

Playwright

Browser automation and end-to-end testing MCP server by Microsoft. Enables Claude to interact with web pages, take screenshots, fill forms, click elements, and perform automated browser testing workflows.

Atlassian

Auto-connect

Search, read and update Jira, Confluence, Bitbucket, Loom and other Atlassian apps with your existing Atlassian permissions.

Figma

Auto-connect

Generate diagrams and better code from Figma context
