Swift LSP

Swift language server (SourceKit-LSP) for Claude Code, providing code intelligence for Swift projects.

  • Installs: 23,378

Swift LSP connects Claude Code to SourceKit-LSP, Apple's Language Server Protocol (LSP) implementation for Swift. It enables code completion, jump-to-definition, find references, and real-time diagnostics for .swift files.
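
To show what a feature like jump-to-definition looks like on the wire, here is a minimal sketch of the JSON-RPC message an LSP client sends to a language server. The method name and the Content-Length framing come from the LSP specification. The helper names, file URI, and cursor position are hypothetical, and this is not the plugin's own code.

```python
import json


def frame(message: dict) -> bytes:
    """Hypothetical helper: prefix a JSON-RPC message with its LSP header."""
    body = json.dumps(message).encode("utf-8")
    # Content-Length counts bytes of the encoded body, not characters.
    header = f"Content-Length: {len(body)}\r\n\r\n".encode("ascii")
    return header + body


def definition_request(request_id: int, uri: str, line: int, character: int) -> dict:
    """Hypothetical helper: build a jump-to-definition request."""
    return {
        "jsonrpc": "2.0",
        "id": request_id,
        "method": "textDocument/definition",
        "params": {
            "textDocument": {"uri": uri},
            # LSP positions are zero-based.
            "position": {"line": line, "character": character},
        },
    }


# Assumed example file and cursor position.
request = definition_request(1, "file:///tmp/Demo/Sources/App/main.swift", 4, 10)
packet = frame(request)
print(packet.decode("utf-8"))
```

In a real session the client first completes the initialize handshake and typically opens the file with textDocument/didOpen before sending a request like this one.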

The plugin works with Swift Package Manager projects and provides cross-language support for Swift and C-based languages (C, C++, and Objective-C). SourceKit-LSP ships with the Swift toolchain, so it needs no separate installation once Swift is on your system.
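
As a rough sketch of what a mixed Swift and C package means for a client, the code below finds the nearest Package.swift manifest above a source file and picks the standard LSP language identifier for that file. The helper names, the extension table, and the directory layout are assumptions for illustration; the plugin and SourceKit-LSP may locate projects differently.

```python
import tempfile
from pathlib import Path
from typing import Optional

# Assumed extension table, mapped to standard LSP language identifiers.
LANGUAGE_IDS = {
    ".swift": "swift",
    ".c": "c",
    ".cpp": "cpp",
    ".m": "objective-c",
    ".mm": "objective-cpp",
}


def language_id(source: Path) -> Optional[str]:
    """Hypothetical helper: return the LSP language ID, or None if unknown."""
    return LANGUAGE_IDS.get(source.suffix)


def find_package_root(source: Path) -> Optional[Path]:
    """Hypothetical helper: walk upward to the nearest Package.swift."""
    for directory in source.resolve().parents:
        if (directory / "Package.swift").is_file():
            return directory
    return None


# Build a throwaway package layout containing a C source file (assumed names).
with tempfile.TemporaryDirectory() as tmp:
    root = Path(tmp).resolve()
    (root / "Package.swift").touch()
    source = root / "Sources" / "CMath" / "add.c"
    source.parent.mkdir(parents=True)
    source.touch()
    found = find_package_root(source)
    print(found == root, language_id(source))  # True c
```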

How to use: Install Swift (via Xcode on macOS or from swift.org on Linux), then open a Swift project. The language server starts automatically when you work with .swift files.
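
To confirm the toolchain install worked, one option is to check that the server executable, sourcekit-lsp, can be found. This is a minimal sketch, assuming the binary is either on the PATH or reachable through xcrun on macOS; the helper name is hypothetical, and the plugin may use its own lookup.

```python
import shutil
import subprocess
import sys
from typing import Optional


def find_sourcekit_lsp(search_path: Optional[str] = None) -> Optional[str]:
    """Hypothetical helper: return the path to sourcekit-lsp, or None."""
    # Assumption: the toolchain's bin directory is on the PATH.
    # search_path=None makes shutil.which use the PATH environment variable.
    path = shutil.which("sourcekit-lsp", path=search_path)
    if path:
        return path
    # On macOS, ask xcrun to search the active developer toolchain.
    if sys.platform == "darwin" and shutil.which("xcrun"):
        result = subprocess.run(
            ["xcrun", "--find", "sourcekit-lsp"],
            capture_output=True,
            text=True,
        )
        if result.returncode == 0:
            return result.stdout.strip()
    return None


location = find_sourcekit_lsp()
print(location or "sourcekit-lsp not found; check your Swift installation")
```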

Other plugins

Frontend Design

Frontend design skill for UI/UX implementation

Superpowers

Core skills library for Claude Code: TDD, debugging, collaboration patterns, and proven techniques

Code Review

Automated code review for pull requests using multiple specialized agents with confidence-based scoring

Context7

Upstash Context7 MCP server for up-to-date documentation lookup. Connects to Context7's hosted remote MCP server (https://mcp.context7.com/mcp) to pull version-specific documentation and code examples directly from source repositories into your LLM context. No local Node.js or npx is required. Authenticate with Context7 when prompted.

Code Simplifier

Agent that simplifies and refines code for clarity, consistency, and maintainability while preserving functionality

Playwright

Browser automation and end-to-end testing MCP server by Microsoft. Enables Claude to interact with web pages, take screenshots, fill forms, click elements, and perform automated browser testing workflows.