Swift LSP

Real-time Swift code intelligence for Claude: instant diagnostics, go-to-definition, find-references, and type info via SourceKit-LSP.

  • Developer tier: Verified (verified plugins come from developers whose identity Anthropic has verified)
  • Categories: Engineering, Code

What’s included

swift-lsp (Skill): Real-time Swift code intelligence via SourceKit-LSP. Gives Claude instant error detection, go-to-definition, find-references, and type info for .swift files. Trigger on: "swift lsp", "enable swift dia…"
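
These features line up with standard Language Server Protocol (LSP) requests, which are JSON-RPC messages preceded by a Content-Length header. Here is a minimal sketch of how a client might build the go-to-definition, find-references, and type-info (hover) requests. It assumes the generic LSP message format and is not the plugin's own code; the helper names, file URI, and cursor position are hypothetical.

```python
import json


def frame(message: dict) -> bytes:
    """Hypothetical helper: prefix a JSON-RPC message with the LSP header."""
    body = json.dumps(message).encode("utf-8")
    # Content-Length counts bytes of the encoded body, not characters.
    header = f"Content-Length: {len(body)}\r\n\r\n".encode("ascii")
    return header + body


def position_request(request_id: int, method: str, uri: str,
                     line: int, character: int, **extra) -> dict:
    """Hypothetical helper: build a request about one cursor position."""
    params = {
        "textDocument": {"uri": uri},
        # LSP lines and character offsets are zero-based.
        "position": {"line": line, "character": character},
        **extra,
    }
    return {"jsonrpc": "2.0", "id": request_id, "method": method, "params": params}


# Assumption: a made-up Swift file and cursor position, for illustration only.
URI = "file:///example/Sources/App/main.swift"
LINE, CHARACTER = 9, 4

requests = [
    # Go-to-definition.
    position_request(1, "textDocument/definition", URI, LINE, CHARACTER),
    # Find-references, asking for the declaration to be included too.
    position_request(2, "textDocument/references", URI, LINE, CHARACTER,
                     context={"includeDeclaration": True}),
    # Type info, via the hover request.
    position_request(3, "textDocument/hover", URI, LINE, CHARACTER),
]

# The byte strings a client would write to the language server.
framed = [frame(request) for request in requests]

for message in framed:
    print(message.decode("utf-8"))
```

A real client would first complete the initialize handshake and send textDocument/didOpen for the file. Diagnostics can also flow the other way, with the server pushing textDocument/publishDiagnostics notifications to the client.
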

Other plugins

Superpowers

Core skills library for Claude Code: TDD, debugging, collaboration patterns, and proven techniques.

Supabase

Auto-connect

Manage databases, authentication, and storage.

Playwright

Microsoft's MCP server for browser automation and end-to-end testing. Enables Claude to interact with web pages, take screenshots, fill forms, click elements, and run automated browser testing workflows.

Cloudflare

Build websites and applications, and manage your Cloudflare account.

Atlassian

Auto-connect

Search, read, and update Jira, Confluence, Bitbucket, Loom, and other Atlassian apps with your existing Atlassian permissions.

Figma

Auto-connect

Generate diagrams and better code from Figma context.
