Sybill

Ask AI about your sales calls, deals & pipeline

Sybill is the context layer for your revenue org. Connect it to Claude and ask anything about your sales conversations, deals, and pipeline, with answers grounded in real call transcripts, AI-generated summaries, MEDDIC scores, and CRM data. Surface action items from calls, identify at-risk deals, prep for meetings with full conversation history, and spot patterns across your team's interactions. Sybill unifies fragmented signals from calls, emails, and your CRM into a single coherent picture that Claude can reason over.

Tools

  • ask_sybill
  • list_conversations
  • get_conversation
  • list_deals
  • get_deal

Only use plugins from developers you trust. Anthropic does not control which tools developers make available and cannot verify that they will work as intended or that they won’t change.

Other plugins

HubSpot

Auto-connect

CRM context for every answer, insight, and action

By HubSpot

Apollo.io

Auto-connect

Find leads by hiring and funding signals, enrich contacts, and manage outreach sequences

By Apollo.io

Salesforce - Beta

Sell, serve, and operate at scale with Salesforce.

By Salesforce

Pipedrive

Find deals, update records, manage activities, and work with your live CRM data using natural language.

By Pipedrive

Jotform

Create forms, surveys, and quizzes, and analyze submissions

By Jotform

Tally

Create beautiful forms

By Tally Forms
