Synapse

Synapse.org Model Context Protocol (MCP) server by Sage Bionetworks for collaborative research data management.

What’s included

Notion

Auto-connect

Connect your Notion workspace to search and update its content and to power workflows across tools.

Small Business

Pre-built workflows to help you run and grow your small business. Supports most of the tools you already use. You approve every step that touches money or customers. Install it, then ask Claude to help you get onboarded.

Google Drive

Search, read, and upload files instantly.

Microsoft 365

Access SharePoint, OneDrive, Outlook, and Teams directly in Claude.

Slack

Auto-connect

Send messages, create canvases, and fetch Slack data.

Atlassian

Auto-connect

Search, read, and update Jira, Confluence, Bitbucket, Loom, and other Atlassian apps with your existing Atlassian permissions.
