Synapse.org

Search and metadata tools for Synapse scientific data

Discover and explore scientific datasets from collaborative research projects. Search Synapse for genomics, imaging, and clinical data on cancer, neurodegenerative diseases, rare diseases, and more. Navigate project hierarchies and retrieve detailed metadata and provenance to understand what a dataset contains before you download it.

When using an MCP server with Claude, please review Anthropic's data handling policies to understand how your data is processed:

• [Consumer accounts](https://privacy.claude.com/en/collections/10672565-data-handling-retention)

• [Commercial accounts](https://privacy.claude.com/en/collections/10672411-data-handling-retention)

You remain responsible for complying with any data use restrictions and the Synapse [Terms of Service](https://www.synapse.org/TrustCenter:TermsOfService).

Tools

  • get_entity
  • get_entity_annotations
  • get_entity_provenance
  • get_entity_children
  • search_synapse

Only use plugins from developers you trust. Anthropic does not control which tools developers make available and cannot verify that they will work as intended or that they won’t change.

Other plugins

Consensus

Explore scientific research

By Consensus

SciSpace

Search 280M+ research papers for literature reviews, then build evidence tables with AI columns for methods, results, limitations and datasets

By SciSpace

Scite

Evidence-based answers grounded in research

By Scite

bioRxiv

Access bioRxiv and medRxiv preprint data

By Anthropic

Elicit

Search and analyze scientific papers

By Elicit, Inc.

alphaXiv

Fast search and full-text access to arXiv preprints

By alphaXiv
