Synthesize Bio

Generate gene expression from a virtual human

Synthesize Bio lets Claude turn a natural language prompt into gene expression data from a virtual human and then analyze that data. Describe an experiment, such as "tumor vs normal lung tissue" or "KRAS knockout vs control", and the platform generates realistic human expression profiles with its Gene Expression Model (GEM). You can use the resulting data just as you would data from a laboratory experiment on human samples. The platform supports both bulk and single-cell RNA-seq. See https://www.synthesize.bio/ to learn more about virtual humans and GEM, and to register for an account.
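
As a rough picture of what a two-group comparison such as "tumor vs normal lung tissue" involves, here is a minimal sketch that normalizes bulk counts to counts per million (CPM) and computes a log2 fold change per gene. It assumes each sample is a mapping from gene name to raw read count. The gene names, the counts, the pseudocount, and both function names are hypothetical, and this is a generic technique rather than Synthesize Bio's own analysis method.

```python
import math


def cpm(sample):
    """Scale one sample's raw counts to counts per million."""
    total = sum(sample.values())
    return {gene: count * 1e6 / total for gene, count in sample.items()}


def log2_fold_change(group_a, group_b, pseudocount=1.0):
    """Return log2(mean CPM in group_a / mean CPM in group_b) for each gene."""
    norm_a = [cpm(sample) for sample in group_a]
    norm_b = [cpm(sample) for sample in group_b]
    result = {}
    # Assumption: every sample reports the same set of genes.
    for gene in norm_a[0]:
        mean_a = sum(sample[gene] for sample in norm_a) / len(norm_a)
        mean_b = sum(sample[gene] for sample in norm_b) / len(norm_b)
        # The pseudocount (an assumed value) avoids division by zero and log(0).
        result[gene] = math.log2((mean_a + pseudocount) / (mean_b + pseudocount))
    return result


# Hypothetical toy counts, not GEM output. Library sizes differ on purpose.
tumor = [
    {"GENE_A": 600, "GENE_B": 200, "GENE_C": 200},
    {"GENE_A": 1200, "GENE_B": 400, "GENE_C": 400},
]
normal = [
    {"GENE_A": 300, "GENE_B": 500, "GENE_C": 200},
    {"GENE_A": 150, "GENE_B": 250, "GENE_C": 100},
]

lfc = log2_fold_change(tumor, normal)
for gene, value in lfc.items():
    print(f"{gene}: {value:+.2f}")
# GENE_A: +1.00
# GENE_B: -1.32
# GENE_C: +0.00
```

CPM normalization removes the difference in sequencing depth between samples, so GENE_C shows no change even though its raw counts vary. A full differential expression analysis would also model the variance between replicates and correct for multiple testing, which this sketch leaves out.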

Tools

  • resolve_sample_metadata
  • analyze_gene_expression
  • get_analysis_results
  • get_saved_analysis_report
  • annotate_genes
  • get_counts_data_url

Only use plugins from developers you trust. Anthropic does not control which tools developers make available and cannot verify that they will work as intended or that they won’t change.

PubMed

Search biomedical literature from PubMed

By Anthropic

athletedata

Connect Garmin, WHOOP, Oura, Apple Health and 40+ apps so Claude can analyse your training, sleep and HRV and send workouts straight to your watch.

By HealthspanOS AG

Clinical Trials

Access ClinicalTrials.gov data

By Anthropic

OpenAlex

Search 250M+ research papers, citations and authors

By OurResearch

Hevy

Hevy is a mobile app for tracking gym workouts. Analyse your workouts, build programs and save them to Hevy.

By Hevy Studios S.L.

bioRxiv

Access bioRxiv and medRxiv preprint data

By Anthropic
