Synthflow

Connects Claude Code to the Synthflow AI voice-agent platform through its hosted MCP server, with skills for reviewing calls and auditing agent prompts, plus a docs-search connector.

Through Synthflow's hosted MCP server, Claude can create and configure voice assistants; manage phone numbers, calls, knowledge bases, and actions; and run agent simulations.

The plugin ships two skills. call-review audits an agent's recent calls for unresolved outcomes, repetition, dropout, and compliance risks. prompt-review checks a voice-agent prompt before deployment for contradictions, missing context, tool/action misalignment, and escalation gaps. A docs-search connector lets Claude look up Synthflow setup steps and features without signing in.
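
To make the two skills concrete, here is a minimal sketch of the more mechanical checks they describe: flagging unresolved, repetitive, or dropped calls, and comparing the actions a prompt mentions with the actions an agent has configured. It is an illustration using simple rule-based heuristics, not the skills' actual logic. The Call fields, the thresholds, the [action:name] marker, the action names, and both function names are hypothetical.

```python
import re
from collections import Counter
from dataclasses import dataclass


@dataclass
class Call:
    # Hypothetical record shape; not Synthflow's actual call schema.
    resolved: bool
    agent_turns: list[str]
    ended_by: str  # assumed values: "caller" or "agent"


def flag_call(call: Call, min_turns: int = 3, max_repeats: int = 2) -> list[str]:
    """Return heuristic issue flags for one call (thresholds are assumptions)."""
    flags = []
    if not call.resolved:
        flags.append("unresolved")
    # Repetition: the agent says the same line more than max_repeats times.
    counts = Counter(turn.strip().lower() for turn in call.agent_turns)
    if any(n > max_repeats for n in counts.values()):
        flags.append("repetition")
    # Dropout: the caller hangs up before the agent reaches min_turns turns.
    if call.ended_by == "caller" and len(call.agent_turns) < min_turns:
        flags.append("dropout")
    return flags


def check_alignment(prompt: str, configured: set[str]) -> tuple[set[str], set[str]]:
    """Return (mentioned but not configured, configured but never mentioned)."""
    # Assumed convention: the prompt references actions as [action:name].
    mentioned = set(re.findall(r"\[action:(\w+)\]", prompt))
    return mentioned - configured, configured - mentioned


looping = Call(False, ["Sorry, could you repeat that?"] * 3, "caller")
print(flag_call(looping))  # ['unresolved', 'repetition']

prompt = "Use [action:book_slot], then [action:transfer_to_human] for billing."
missing, unused = check_alignment(prompt, {"book_slot", "send_sms"})
print(missing, unused)  # {'transfer_to_human'} {'send_sms'}
```

Contradictions, missing context, and compliance risks depend on reading the transcript or prompt for meaning, so the sketch leaves them out.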

Example prompts

  • Create a new inbound support assistant with a friendly tone that greets callers and routes billing questions to a human.
  • Pull the transcript and outcome of my last 10 calls and summarize the most common reasons people called.
  • Review the last 100 calls for my Appointment Booking agent and flag anything that went wrong.
  • Audit my workspace: which assistants have no phone number assigned, and which numbers are unused?
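
The workspace audit in the last prompt comes down to comparing two sets. A minimal sketch, assuming the assistants and number assignments have already been fetched; the data shapes, the function name, and the sample values are hypothetical, not Synthflow's API.

```python
from typing import Optional


def audit_workspace(
    assistants: set[str], numbers: dict[str, Optional[str]]
) -> tuple[list[str], list[str]]:
    """Hypothetical helper: numbers maps a phone number to an assistant or None."""
    assigned = {owner for owner in numbers.values() if owner is not None}
    # Assistants that no phone number points to.
    without_number = sorted(assistants - assigned)
    # Numbers with no owner, or whose owner is not a current assistant.
    unused_numbers = sorted(
        number for number, owner in numbers.items() if owner not in assistants
    )
    return without_number, unused_numbers


# Made-up sample data.
assistants = {"Support", "Appointment Booking"}
numbers = {"555-0100": "Support", "555-0101": None, "555-0102": "Old Sales"}
print(audit_workspace(assistants, numbers))
# (['Appointment Booking'], ['555-0101', '555-0102'])
```

Counting a number that points to a missing assistant as unused is a choice made in this sketch; such a number could also be reported as a separate category.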

Other plugins

Frontend Design

Frontend design skill for implementing UI/UX.

Superpowers

Core skills library for Claude Code: test-driven development (TDD), debugging, collaboration patterns, and proven techniques.

Code Review

Automated code review for pull requests, using multiple specialized agents and confidence-based scoring.

Context7

Upstash Context7 MCP server for up-to-date documentation lookup. Connects to Context7's hosted remote MCP server (https://mcp.context7.com/mcp) to pull version-specific documentation and code examples directly from source repositories into your LLM context. No local Node.js or npx is required. Authenticate with Context7 when prompted.
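
A remote server needs only a URL rather than a local command to launch, which is why Node.js and npx are unnecessary. The sketch below builds such an entry, assuming the mcpServers layout with type and url fields used by Claude Code's .mcp.json file. The URL comes from the description; the key name "context7" is an assumption, and the plugin's own configuration may differ.

```python
import json

# Assumed .mcp.json layout; the "context7" key name is illustrative.
config = {
    "mcpServers": {
        "context7": {
            "type": "http",  # remote transport: no local process is started
            "url": "https://mcp.context7.com/mcp",
        }
    }
}

# Serialize the entry; no credentials are included because sign-in is prompted.
config_json = json.dumps(config, indent=2)
print(config_json)
```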

Code Simplifier

Agent that simplifies and refines code for clarity, consistency, and maintainability while preserving functionality.

Playwright

Browser automation and end-to-end testing MCP server by Microsoft. Lets Claude interact with web pages, take screenshots, fill forms, click elements, and run automated browser tests.