Synthflow

Build and manage AI voice agents from chat

Synthflow lets you build and operate AI voice agents that make and take phone calls. This connector brings your Synthflow workspace into your assistant, so you can create and configure voice agents; manage their actions (SMS, call transfers, bookings, custom API calls, and data extraction); organize knowledge bases, phone numbers, and contacts; review calls and analytics; and run agent simulations, all from your favourite AI tool. The connector reads your workspace data and can make changes on your behalf; destructive actions, such as deletions, are clearly marked and require your confirmation.
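One way to picture the confirmation step is a gate placed in front of every tool call. This is a minimal sketch, not the connector's own logic: it asks for approval before the deletion tools, whose names start with delete_, and the helpers (is_destructive, run_tool, fake_call) and the return values are all hypothetical.

```python
from typing import Any, Callable

# The deletion tools have names that start with "delete_".
DESTRUCTIVE_PREFIXES = ("delete_",)


def is_destructive(tool_name: str) -> bool:
    """Hypothetical helper: flag tools that need the user's approval."""
    return tool_name.startswith(DESTRUCTIVE_PREFIXES)


def run_tool(
    tool_name: str,
    arguments: dict[str, Any],
    call: Callable[[str, dict[str, Any]], dict[str, Any]],
    confirm: Callable[[str], bool],
) -> dict[str, Any]:
    """Hypothetical gate: ask before destructive tools, run the rest directly."""
    if is_destructive(tool_name) and not confirm(f"Run {tool_name} with {arguments}?"):
        # The user declined, so the tool is never called.
        return {"status": "cancelled", "tool": tool_name}
    return call(tool_name, arguments)


def fake_call(tool_name: str, arguments: dict[str, Any]) -> dict[str, Any]:
    """Hypothetical stand-in for the real connector; it changes nothing."""
    return {"status": "done", "tool": tool_name}


# The arguments below are left empty; this user declines every prompt.
created = run_tool("create_agent", {}, fake_call, lambda prompt: False)
deleted = run_tool("delete_agent", {}, fake_call, lambda prompt: False)
print(created["status"], deleted["status"])  # prints "done cancelled"
```

Passing confirm in as a function keeps the gate independent of how approval is collected, whether through a chat prompt or a dialog.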

Tools

  • add_knowledge_base_files
  • add_knowledge_base_item
  • attach_action_to_agent
  • attach_knowledge_base_to_agent
  • attach_phone_numbers_to_agent_pooling
  • batch_update_agents_by_filter
  • create_action
  • create_agent
  • create_contact
  • create_knowledge_base
  • create_phone_book
  • create_simulation_case
  • create_simulation_suite
  • delete_action
  • delete_agent
  • delete_knowledge_base
  • delete_knowledge_base_items
  • delete_phone_book
  • delete_simulation_case
  • delete_simulation_suite
  • detach_action_from_agent
  • detach_knowledge_base_from_agent
  • detach_phone_number_from_agent_pooling
  • execute_simulation_suite

Only use plugins from developers you trust. Anthropic does not control which tools developers make available and cannot verify that they will work as intended or that they won’t change.

monday.com

Auto-connect

Project management and CRM from monday.com, covering projects, tasks, portfolios, boards, workflows, milestones, dependencies, forms, dashboards, cross-project portfolio status, and critical paths.

By monday.com

Superpowers

Core skills library for Claude Code: TDD, debugging, collaboration patterns, and proven techniques

Skills and hooks · obra/superpowers

Shopify

Build, manage, and analyze your Shopify store

By Shopify

ElevenLabs

Manage your ElevenAgents voice agents in your chat

By ElevenLabs

HubSpot

Auto-connect

CRM context for every answer, insight, and action

By HubSpot

Small Business

Pre-built workflows to help you run and grow your small business. Supports most of the tools you already use. You approve every step that touches money or customers. Install it, then ask Claude to help you get onboarded.

Skills · anthropics/knowledge-work-plugins
