Tableau
Anthropic verified
Explore Tableau content and generate or modify Tableau workbooks through the hosted Tableau MCP server.
- Made by Salesforce, Inc.
Other plugins
Frontend Design
Anthropic verified
Frontend design skill for UI/UX implementation.
Superpowers
Anthropic verified
Core skills library for Claude Code: test-driven development (TDD), debugging, collaboration patterns, and proven techniques.
Code Review
Anthropic verified
Automated code review for pull requests using multiple specialized agents with confidence-based scoring.
Context7
Anthropic verified
Upstash Context7 MCP server for up-to-date documentation lookup. Connects to Context7's hosted remote MCP server (https://mcp.context7.com/mcp) to pull version-specific documentation and code examples directly from source repositories into your LLM context. No local Node.js or npx is required. Authenticate with Context7 when prompted.
Code Simplifier
Anthropic verified
Agent that simplifies and refines code for clarity, consistency, and maintainability while preserving functionality.
Playwright
Anthropic verified
Browser automation and end-to-end testing MCP server by Microsoft. Enables Claude to interact with web pages, take screenshots, fill forms, click elements, and perform automated browser testing workflows.
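
To illustrate why a hosted server such as Context7's needs no local Node.js or npx, here is a minimal sketch of what a client entry for a remote MCP server might look like. Only the URL comes from the Context7 listing. The "mcpServers", "type", and "url" keys, the "http" value, the "context7" entry name, and the remote_mcp_entry helper are assumptions for illustration, not the plugin's actual configuration.

```python
import json


def remote_mcp_entry(name: str, url: str) -> dict:
    """Hypothetical helper: describe a remote MCP server by its URL alone."""
    # Assumption: the "mcpServers" / "type" / "url" layout is illustrative;
    # check your MCP client's documentation for the exact schema.
    return {"mcpServers": {name: {"type": "http", "url": url}}}


# The URL is from the Context7 listing; the entry name is an assumption.
config = remote_mcp_entry("context7", "https://mcp.context7.com/mcp")

# Print the entry as indented JSON.
print(json.dumps(config, indent=2))
```

The entry names an endpoint rather than a command to launch, so the client has no server process to start locally. No credentials appear in the sketch, since the listing says to authenticate with Context7 when prompted.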