Tableau

Helping agents see and understand data.

  • Developer tier: Verified (verified plugins come from developers whose identity Anthropic has verified)
  • Made by Tableau

Tools

  • list-datasources
  • delete-datasource
  • list-extract-refresh-tasks
  • delete-extract-refresh-task
  • update-cloud-extract-refresh-task
  • list-jobs
  • list-users
  • list-workbooks
  • delete-workbook
  • list-projects
  • list-views
  • list-custom-views
  • query-datasource
  • get-datasource-metadata
  • get-oauth-token
  • get-workbook
  • get-view
  • get-view-data
  • get-view-image
  • get-custom-view-data
  • get-custom-view-image
  • list-all-pulse-metric-definitions
  • list-pulse-metric-definitions-from-definition-ids
  • list-pulse-metrics-from-metric-definition-id

Only use plugins from developers you trust. Anthropic does not control which tools developers make available and cannot verify that they will work as intended or that they won’t change.

Other plugins

Google Drive

Search, read, and upload files instantly

By Google

Gmail

Draft replies, summarize threads, and search your inbox

By Google

Google Calendar

Manage your schedule and coordinate meetings effortlessly

By Google

Microsoft 365

Access SharePoint, OneDrive, Outlook, and Teams directly in Claude

By Anthropic

Canva

Auto-connect

Search, create, autofill, and export Canva designs

By Canva

Slack

Auto-connect

Send messages, create canvases, and fetch Slack data

By Slack
