Tabs

Make complex revenue simple at scale.

The Tabs MCP connector lets AI assistants such as Claude query your billing, revenue, and contract data through the Model Context Protocol (MCP). Connect your AI tools to Tabs and ask questions in natural language, with no custom integration code required.
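
You do not write this yourself, but it can help to see roughly what the assistant sends on your behalf. MCP messages are JSON-RPC 2.0: a client discovers tools with tools/list and invokes one with tools/call. Here is a minimal sketch that only builds those two messages. The mcp_request helper is hypothetical, and the empty arguments object is a placeholder, since this page does not give the parameters of invoices_list. The initialization handshake, transport, and authentication are left out.

```python
import itertools
import json

# JSON-RPC requests carry an id so each response can be matched to its request.
_ids = itertools.count(1)


def mcp_request(method, params=None):
    """Hypothetical helper: serialize one JSON-RPC 2.0 request."""
    message = {"jsonrpc": "2.0", "id": next(_ids), "method": method}
    if params is not None:
        message["params"] = params
    return json.dumps(message)


# Step 1: ask the server which tools it offers.
discover = mcp_request("tools/list")

# Step 2: call one tool by name.
# Placeholder: empty arguments; the parameters are not listed on this page.
call = mcp_request("tools/call", {"name": "invoices_list", "arguments": {}})

print(discover)
# {"jsonrpc": "2.0", "id": 1, "method": "tools/list"}
print(call)
```

The tools/list response describes each tool's input schema, which is how an assistant can turn a natural-language question into valid arguments without custom integration code.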

Tools

  • commitments_get
  • commitments_list
  • contracts_billing_term_groups_get
  • contracts_get
  • contracts_list
  • contracts_performance_obligations_get
  • contracts_usage_get
  • credit_memos_by_invoice
  • credit_memos_get
  • credit_memos_list
  • customers_contacts_list
  • customers_get
  • customers_list
  • invoices_get
  • invoices_list
  • items_get
  • items_list
  • list_merchants
  • merchants_info_get
  • payments_get
  • payments_list
  • products_get
  • products_list
  • renewals_list
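
Most of these names appear to follow a resource_list / resource_get pattern. The sketch below works only from the names above and finds the resources that expose both forms. The variable names are illustrative.

```python
# Tool names copied from the listing.
TOOLS = [
    "commitments_get", "commitments_list",
    "contracts_billing_term_groups_get", "contracts_get", "contracts_list",
    "contracts_performance_obligations_get", "contracts_usage_get",
    "credit_memos_by_invoice", "credit_memos_get", "credit_memos_list",
    "customers_contacts_list", "customers_get", "customers_list",
    "invoices_get", "invoices_list", "items_get", "items_list",
    "list_merchants", "merchants_info_get",
    "payments_get", "payments_list", "products_get", "products_list",
    "renewals_list",
]
names = set(TOOLS)

# Strip the "_list" suffix to get candidate resource names.
listable = {n[: -len("_list")] for n in names if n.endswith("_list")}

# Keep the names that also have a matching "_get" tool.
paired = sorted(r for r in listable if f"{r}_get" in names)

# Tools that are not part of any list/get pair.
in_pairs = {f"{r}_{verb}" for r in paired for verb in ("list", "get")}
unpaired = sorted(names - in_pairs)

print(paired)
# ['commitments', 'contracts', 'credit_memos', 'customers', 'invoices', 'items', 'payments', 'products']
print(len(unpaired))
# 8
```

The eight unpaired tools include names that break the pattern, such as credit_memos_by_invoice and list_merchants, so treat the convention as a guide and rely on each tool's own description.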

Only use plugins from developers you trust. Anthropic does not control which tools developers make available and cannot verify that they will work as intended or that they won’t change.

Other plugins

Stripe

Payment processing and financial infrastructure tools

By Stripe

[Retiring] Intuit QuickBooks

Retiring January 2027. Send QuickBooks invoices, estimates, and payment links; get reports, bills, customers, leads, payroll, benchmarks, and loans. Move to Intuit QuickBooks to keep working in Claude.

By Intuit QuickBooks

Xero

Access your Xero financials from any conversation

By Xero Limited

NetSuite

Connect Claude to NetSuite data for analysis and insights

By Oracle NetSuite

freee

Draft data, register it automatically, and analyze registered data across freee products

By freee K.K.

Ramp

Analyze spend and handle expenses, bills, and approvals in Ramp

By Ramp
