Tactiq

Your meetings in Claude: transcripts, summaries, quotes and decisions, with sources.

Search, read, and summarise your meetings from Google Meet, Zoom, and Microsoft Teams directly in Claude, drawing on their transcripts and summaries. Use meetings as context: ask what was decided, who you spoke with, or what has come up across any call. Your entire meeting history, ready to answer your questions.

Tools

  • expand_transcript_excerpt
  • get_generation_status
  • get_meeting
  • get_meeting_artifact
  • get_transcript
  • get_transcript_excerpts
  • list_meeting_artifacts
  • list_recent_meetings
  • search_meetings

Only use plugins from developers you trust. Anthropic does not control which tools developers make available and cannot verify that they will work as intended or that they won’t change.

Other plugins

Notion

Auto-connect

Connect your Notion workspace to search it, update it, and power workflows across tools.

Granola

Auto-connect

The AI notepad for meetings, now in Claude. Ask about your notes, transcripts and meeting context.

Zoom for Claude

Auto-connect

Search, recap, and act on your Zoom meetings.

Wispr Flow

Auto-connect

Your meetings, notes, and tasks from Wispr Flow, now native context for Claude.

Fathom – Your Meeting Intelligence Layer

Your meeting notes, transcripts, and context, now part of every Claude conversation.

Plaud

Search and extract insights from your Plaud recordings.
