Taktile

Build, test, and explain automated decisions in Taktile

Taktile is the AI decision platform for financial services. Credit, fraud, onboarding, and compliance teams use it to build, run, and monitor automated decisions, with AI models and Taktile Agents as part of the logic. This connector brings your Taktile workspace into Claude.

What you can do

- Build and edit draft decision logic, including AI steps, plus schemas and test data.

- Find any decision, read its inputs and outcome, and compare versions.

- Look up and update cases in Case Management.

- Inspect and update your Taktile Agents.

Tools

  • agents__create_agent
  • agents__create_agent_version
  • agents__duplicate_agent_version
  • agents__get_agent_version
  • agents__invoke_agent_playground
  • agents__list_agent_versions
  • agents__list_agent_versions_depending_on_flow
  • agents__list_agents
  • agents__list_credentials
  • agents__list_models
  • agents__read_playground_session
  • agents__test_credential
  • agents__update_agent
  • agents__update_agent_version
  • ai__get_quotas
  • ai__list_models
  • audit__list_events
  • case_management__add_case_comment
  • case_management__complete_case_task
  • case_management__create_case
  • case_management__create_queue
  • case_management__create_template
  • case_management__create_template_version
  • case_management__get_case
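
The tool names above follow an area__action pattern. A minimal sketch groups a few of them by area. The helper group_by_area is hypothetical.

```python
from collections import defaultdict

# A subset of the tool names listed above.
TOOLS = [
    "agents__get_agent_version",
    "agents__update_agent",
    "ai__list_models",
    "audit__list_events",
    "case_management__create_case",
    "case_management__get_case",
]


def group_by_area(names):
    """Hypothetical helper: map each area prefix to its list of actions."""
    groups = defaultdict(list)
    for name in names:
        # A double underscore separates the area from the action.
        area, sep, action = name.partition("__")
        if not sep:
            raise ValueError(f"no area prefix in {name!r}")
        groups[area].append(action)
    return dict(groups)


groups = group_by_area(TOOLS)

print(groups["case_management"])  # ['create_case', 'get_case']
```

Splitting on the double underscore matters because an area name such as case_management contains a single underscore of its own.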

Only use plugins from developers you trust. Anthropic does not control which tools developers make available and cannot verify that they will work as intended or that they won’t change.

Other plugins

Intuit QuickBooks

Categorize bank transactions, reconcile accounts, send invoices, and run reports with QuickBooks in Claude.

By Intuit QuickBooks

Intuit Accountant Suite (Beta)

Categorize, reconcile, close, and report on QuickBooks client books. Built for accounting and bookkeeping firms.

By Intuit QuickBooks

Pennylane

Ask Claude about your Pennylane data with read-only access: invoices, bank transactions, ledger, financial statements, and VAT.

By Pennylane

AnythingMCP

Connect Claude to SAP, weclapp, DATEV, Odoo, Etsy, Shopware, Billbee, Sendcloud, Deutsche Bahn, Telegram, Bundesbank, and 180+ business APIs, or turn any REST, SOAP, GraphQL, or SQL API into MCP tools.

By helpcode.ai

Gemini

Connect AI assistants to live crypto markets, prediction markets, and your trading accounts, all through our secure read-only plugin.

By Gemini Space Station, LLC

etoro

etoro. Where Our Collective Intelligence Meets Your Claude

By etoro
