Tally

Create beautiful forms

Create Tally forms faster with AI. Describe what you need in plain English, and the app generates clear, well-structured questions you can use right away. Perfect for surveys, feedback forms, applications, and registrations, it takes you from an idea to a ready-to-build form in seconds and keeps your workflow simple and efficient.

Tools

  • apply_logic
  • configure_blocks
  • create_blocks
  • create_new_form
  • extract_brand
  • fetch_insights
  • fetch_submissions
  • inspect_custom_css
  • list_blocks
  • list_forms
  • list_workspaces
  • load_form
  • move_blocks
  • publish_form
  • remove_blocks
  • remove_pages
  • remove_questions
  • reposition_pages
  • reposition_questions
  • search_documentation
  • set_column_layout
  • set_form_title
  • update_custom_css
  • update_settings

Only use plugins from developers you trust. Anthropic does not control which tools developers make available and cannot verify that they will work as intended or that they won’t change.

Notion

Auto-connect

Connect your Notion workspace to search, update, and power workflows across tools

By Notion

HubSpot

Auto-connect

CRM context for every answer, insight, and action

By HubSpot

Wispr Flow

Auto-connect

Your meetings, notes, and tasks from Wispr Flow, now available as native context for Claude.

By Wispr Flow

Google Cloud BigQuery

BigQuery: Advanced analytical insights for agents

By Google

Atlassian

Auto-connect

Search, read, and update Jira, Confluence, Bitbucket, Loom, and other Atlassian apps with your existing Atlassian permissions.

By Atlassian

Supabase

Auto-connect

Manage databases, authentication, and storage

By Supabase
