Tana

Your meetings, decisions, and docs as Claude context.

Tana turns meetings into shipped work and structured knowledge. Connect Tana to Claude to bring that context (meeting transcripts, decisions, typed documents, and action items) into any Claude conversation. Write new items back to your team's knowledge graph without leaving Claude. Everything stays connected, searchable, and ready for the next conversation, whether with a human or an AI.

Tools

  • approveProposals
  • contextRetrieval
  • createAgent
  • createArtifact
  • createEvent
  • createItems
  • createSkill
  • deleteItems
  • generateImageDocuments
  • getItemInfo
  • getShareLink
  • getTypes
  • listCalendars
  • listEdges
  • listEvents
  • listProposals
  • manageAccess
  • manageSpace
  • manageTypes
  • manipulateTable
  • moveDocuments
  • pinItem
  • readEvent
  • readFullTranscript

Only use plugins from developers you trust. Anthropic does not control which tools developers make available and cannot verify that they will work as intended or that they won’t change.

Other plugins

ClickUp

Auto-connect

Project management and collaboration for teams and agents

By ClickUp

Wispr Flow

Auto-connect

Your meetings, notes, and tasks from Wispr Flow, now available as native context for Claude.

By Wispr Flow

Gmail

Draft replies, summarize threads, and search your inbox

By Google

Microsoft 365

Access SharePoint, OneDrive, Outlook, and Teams directly in Claude

By Anthropic

Slack

Auto-connect

Send messages, create canvases, and fetch Slack data

By Slack

Notion

Auto-connect

Connect your Notion workspace to search, update, and power workflows across tools

By Notion
