Tango

Search for US Government Contracting Data

The Tango server gives AI agents access to reliable, LLM-friendly competitive intelligence on federal procurement, so procurement professionals can focus on delivering on their mission.

Tools

  • resolve
  • search
  • search_opportunities
  • get_details
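
As a rough illustration of how an agent might invoke one of these tools, here is a minimal sketch, assuming the server speaks the Model Context Protocol (MCP), where a tool is called through a JSON-RPC 2.0 `tools/call` request. Only the four tool names come from this listing. The helper `build_tool_call` is hypothetical, and the arguments are placeholders, since the listing does not give each tool's parameters.

```python
import json

# Tool names as listed for the Tango server.
TANGO_TOOLS = ("resolve", "search", "search_opportunities", "get_details")


def build_tool_call(request_id: int, tool: str, arguments: dict) -> str:
    """Hypothetical helper: serialize a JSON-RPC 2.0 tools/call request.

    Assumption: the server follows MCP. This only builds the message;
    it does not send anything over the network.
    """
    # Reject names that are not in the list above.
    if tool not in TANGO_TOOLS:
        raise ValueError(f"unknown tool: {tool}")
    return json.dumps({
        "jsonrpc": "2.0",
        "id": request_id,
        "method": "tools/call",
        "params": {"name": tool, "arguments": arguments},
    })


# Replace the placeholders with the tool's real argument names and values.
request = build_tool_call(1, "search_opportunities", {"<argument_name>": "<value>"})
print(request)
```

If the server does follow MCP, a client would normally read the real argument names from each tool's input schema, returned by a `tools/list` request, rather than hard-coding them.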

Only use plugins from developers you trust. Anthropic does not control which tools developers make available and cannot verify that they will work as intended or that they won’t change.

Other plugins

GovTribe

Search government procurement & spending data

By Government Executive Media Group LLC

Google Drive

Search, read, and upload files instantly

By Google

Gmail

Draft replies, summarize threads, & search your inbox

By Google

Google Calendar

Manage your schedule and coordinate meetings effortlessly

By Google

Microsoft 365

Access SharePoint, OneDrive, Outlook, and Teams directly in Claude

By Anthropic

Canva

Search, create, autofill, and export Canva designs

By Canva
