Taokeh

Accounting and payroll for Malaysian small businesses. Claude reads your live books and files drafts you approve in Taokeh. Nothing posts by itself.

Taokeh is accounting software for Malaysian small businesses, covering double-entry books, invoicing, stock, payroll and SST (Sales and Service Tax). This connector links Claude to one Taokeh company.

Reading: ask about sales, cash, who owes you money, stock, expenses, payroll, or the profit and loss for any period. The figures come straight from the ledger.

Writing: hand Claude a receipt or a supplier bill and it files a pending draft in Taokeh. Someone in your company checks the draft against the original and approves it there, and only that approval posts it. Bank statement lines land in a review queue, where a person confirms each one. The connector has no tool that posts to the ledger, changes a posted document, deletes anything or sends an email.
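
The draft-then-approve split can be pictured as two separate sets of permissions over the same books. This is a minimal sketch, not Taokeh's code: every class, method and field name is hypothetical, and storing amounts in sen is an assumption.

```python
from dataclasses import dataclass, field
from enum import Enum


# All names below are hypothetical, for illustration only.
class Status(Enum):
    PENDING = "pending"
    POSTED = "posted"


@dataclass
class Draft:
    description: str
    amount_sen: int  # assumption: whole sen, to avoid float rounding
    status: Status = Status.PENDING


@dataclass
class Books:
    drafts: list[Draft] = field(default_factory=list)
    ledger: list[Draft] = field(default_factory=list)


class ConnectorAccess:
    """What the connector can do: read the ledger and file drafts."""

    def __init__(self, books: Books) -> None:
        self._books = books

    def ledger_total_sen(self) -> int:
        return sum(entry.amount_sen for entry in self._books.ledger)

    def file_draft(self, description: str, amount_sen: int) -> int:
        # Adds a pending draft and returns its id; the ledger is untouched.
        self._books.drafts.append(Draft(description, amount_sen))
        return len(self._books.drafts) - 1


class StaffAccess:
    """What a person in the company can do: approve a pending draft."""

    def __init__(self, books: Books) -> None:
        self._books = books

    def approve(self, draft_id: int) -> None:
        draft = self._books.drafts[draft_id]
        if draft.status is not Status.PENDING:
            raise ValueError("draft is already posted")
        draft.status = Status.POSTED
        self._books.ledger.append(draft)  # the only path into the ledger


books = Books()
connector, staff = ConnectorAccess(books), StaffAccess(books)
draft_id = connector.file_draft("Supplier bill", 8525)
before = connector.ledger_total_sen()  # 0: the draft is still pending
staff.approve(draft_id)
after = connector.ledger_total_sen()  # 8525: posted by the approval
```

In this model the connector has no posting method to call, so the safeguard comes from what it is given rather than from how it behaves.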

Claude, not Taokeh, reads your documents: Taokeh's server never calls a language model on connector requests. The server checks the fields Claude sends, recomputes the arithmetic and files the draft.

Sign-in uses OAuth. Before anything is granted, the consent screen names the company and the access you are giving, and each connection is bound to that one company.
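
One common way to bind a connection to a single company is to record the company alongside the access token at consent time and look it up on every request. This sketch shows only that idea and skips the OAuth exchange itself. The function names, scope strings, company id and in-memory store are hypothetical, and Taokeh may do this differently.

```python
import secrets
from dataclasses import dataclass


@dataclass(frozen=True)
class Grant:
    company_id: str
    scopes: frozenset[str]


# Hypothetical in-memory store; a real server would persist and expire tokens.
_grants: dict[str, Grant] = {}


def issue_token(company_id: str, scopes: set[str]) -> str:
    """Record what the user consented to and return an opaque token."""
    token = secrets.token_urlsafe(32)
    _grants[token] = Grant(company_id, frozenset(scopes))
    return token


def authorize(token: str, scope: str) -> str:
    """Return the company this token is bound to, if the scope was granted."""
    grant = _grants.get(token)
    if grant is None or scope not in grant.scopes:
        raise PermissionError("access not granted")
    # The company comes from the grant, never from the request.
    return grant.company_id


# "company-a", "read" and "draft" are made-up values.
token = issue_token("company-a", {"read", "draft"})
company = authorize(token, "read")  # "company-a"
```

Because the caller never supplies a company id here, a token for one company has no way to address another.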

You need a Taokeh account (taokeh.my). The connector is an RM29/month add-on and is included in the 14-day free trial.

Tools

  • ap_aging
  • ar_aging
  • asset_register
  • balance_sheet
  • bank_reconciliation_report
  • bank_reconciliation_status
  • bank_review_queue
  • business_snapshot
  • cash_forecast
  • cash_position
  • channel_summary
  • counter_day
  • create_asset_disposal_draft
  • create_asset_draft
  • create_bank_account_draft
  • create_bank_clearing_draft
  • create_bill_draft
  • create_contact_draft
  • create_contra_draft
  • create_credit_note_draft
  • create_customer_refund_draft
  • create_debit_note_draft
  • create_delivery_order_draft
  • create_delivery_order_invoice_draft

Only use plugins from developers you trust. Anthropic does not control which tools developers make available and cannot verify that they will work as intended or that they won’t change.
