Taplio

Run your LinkedIn by talking to Claude. Schedule content, pull inspiration from 5M+ viral posts, and get your analytics as plain answers.

- "Turn my newsletter into a post and queue it for tomorrow morning."

- "Find three hooks that are working in my niche and draft each one."

- "How did my posts do this month, and what should I do next?"

Ask in plain language, and Taplio does the work for you. No tab switching, no copy and paste.

With Taplio tools, Claude **researches posts that are genuinely performing in your niche**, uses your profile and preferences to write drafts that sound like you, attaches your images or video, queues posts for your best times, and reads your analytics back as plain answers instead of another dashboard to decode.

**Four guided workflows are built in:**

- **Post now.** From idea to queued draft in one exchange.

- **Performance debrief.** What worked this month, and what to do next.

- **Build a series.** Inspiration pulled from our database of 5M+ viral posts.

- **Plan your week.** A full week of content, drafted and scheduled.

Media stays in the chat. Claude opens a panel showing the library you have already built, or a drop zone for a new file, and whatever you choose lands straight on the draft.

The plugin runs on your own Taplio account, connected to your LinkedIn. It is not a scraper driving a hidden browser. Nothing to install, nothing to host, and no cookie or password to share.

Drafts can wait for you in Taplio, or you can ask Claude to schedule them. **Nothing reaches LinkedIn until you grant Claude permission to schedule or publish.**

You will need a Taplio account on a plan that includes API access, with your LinkedIn connected.

**Tools**

- `attach_media_from_url`
- `create_draft`
- `create_media_upload_url`
- `delete_draft`
- `get_analytics_overview`
- `get_draft`
- `get_me`
- `get_post`
- `get_post_analytics`
- `list_drafts`
- `list_media`
- `list_posts`
- `pick_media`
- `publish_draft`
- `schedule_draft`
- `search_inspiration`
- `unschedule`
- `update_draft`
- `upload_media`
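
To make the permission rule concrete, here is a minimal sketch of how it could map onto these tool names. It gates `schedule_draft` and `publish_draft`, since nothing reaches LinkedIn until you grant Claude permission to schedule or publish. `GATED_TOOLS`, `split_plan`, and the example plan are hypothetical and are not part of Taplio's or Claude's actual code.

```python
# Nothing reaches LinkedIn until you grant permission to schedule or publish.
GATED_TOOLS = {"schedule_draft", "publish_draft"}


def split_plan(plan, granted):
    """Hypothetical helper: split a list of tool names into (run_now, held).

    Everything from the first gated tool without permission onward is held,
    since later steps may depend on it.
    """
    for index, tool in enumerate(plan):
        if tool in GATED_TOOLS and not granted:
            return plan[:index], plan[index:]
    # No gated tool is missing permission, so the whole plan can run.
    return list(plan), []


# Hypothetical plan for "find a hook, draft it, and queue it".
plan = ["search_inspiration", "create_draft", "schedule_draft"]

# Without permission, research and drafting run but scheduling is held.
print(split_plan(plan, granted=False))
# (['search_inspiration', 'create_draft'], ['schedule_draft'])

# Once permission is granted, nothing is held.
print(split_plan(plan, granted=True))
# (['search_inspiration', 'create_draft', 'schedule_draft'], [])
```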

Only use plugins from developers you trust. Anthropic does not control which tools developers make available and cannot verify that they will work as intended or that they won’t change.
