Task Manager for GoHighLevel

Run your GoHighLevel tasks from the chat: plan your day, see overdue and open tasks by person, create tasks from plain words, change dates, mark tasks as done, and work with your project boards when Project Management is enabled in your location. You get all MakeBox tools for GoHighLevel, not only the task tools: more than 700 actions for contacts, conversations, calendars, deals, workflows, invoices, emails, social posts and more. One MakeBox plan covers all the tools and all MakeBox plugins for GoHighLevel.

What’s included

  • Makebox Ghl: Connects to mcp.makebox.ai

  • add-tasks: Add one or several GoHighLevel tasks from plain words, meeting notes or a message, each with customer, date, time and owner, after approval. Use when someone says remind me, add a task or to-do, note…
  • complete-tasks: Mark one or several GoHighLevel tasks as done or reopen them, after showing exactly which ones and getting approval. Use when someone says done, finished, called or sent it, tick off, close or complet…
  • find-tasks: Search GoHighLevel tasks (open, overdue or done; by owner, customer, date or words) and show how much each person has to do. Use when someone asks which tasks are open or late, what a colleague is working o…
  • more-gohighlevel-tools: Read or change any part of GoHighLevel other than tasks, and show everything MakeBox can do there. Use when no other installed skill fits, always before the first tool call, also for a short complete…
  • move-tasks: Change the date, owner or text of one or many GoHighLevel tasks, for example move everything overdue to Monday or hand over a colleague's tasks, with old and new values shown first, after approv…
  • plan-my-day: Make a plan for the day or week from GoHighLevel tasks (overdue, today and later), in a sensible order and with the customer behind each one. Use when someone asks what to do today, what is on my list, fo…
  • project-boards: Work with GoHighLevel Project Management: see spaces, lists and columns, add project tasks, move them to another column or list, assign them and comment on them, after approval. Use when someone mentions a project,…

Small Business

Pre-built small business workflows to help you run and grow your business. Supports most of the tools you already use. You approve every step that touches money or customers. Install it, then ask Claude to help you get onboarded.

HubSpot

Auto-connect

CRM context for every answer, insight, and action

monday.com

Auto-connect

monday.com project management & CRM for projects, tasks, portfolios, boards, workflows, milestones, dependencies, forms, dashboards, cross-project portfolio status, and critical paths.

Atlassian

Auto-connect

Search, read and update Jira, Confluence, Bitbucket, Loom and other Atlassian apps with your existing Atlassian permissions.

Shopify

Build, manage, and analyze your Shopify store

Linear

Auto-connect

Manage issues, projects & team workflows in Linear
