Taskaid
Anthropic verified
Task management between you and your agents. Keep work, context and next steps connected across conversations and assistants.
- Made by Satria Technologies Private Limited
Other plugins
Frontend Design
Anthropic verified
Frontend design skill for UI/UX implementation
Superpowers
Anthropic verified
Core skills library for Claude Code: TDD, debugging, collaboration patterns, and proven techniques
Code Review
Anthropic verified
Automated code review for pull requests using multiple specialized agents with confidence-based scoring
Context7
Anthropic verified
Upstash Context7 MCP server for up-to-date documentation lookup. Connects to Context7's hosted remote MCP server (https://mcp.context7.com/mcp) to pull version-specific documentation and code examples directly from source repositories into your LLM context. No local Node.js or npx is required. Authenticate with Context7 when prompted.
Code Simplifier
Anthropic verified
Agent that simplifies and refines code for clarity, consistency, and maintainability while preserving functionality
Playwright
Anthropic verified
Browser automation and end-to-end testing MCP server by Microsoft. Enables Claude to interact with web pages, take screenshots, fill forms, click elements, and perform automated browser testing workflows.
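
The Context7 entry's note that no local Node.js or npx is required comes down to how a client reaches an MCP server: over a URL, or by launching a local process. This is a minimal sketch of that difference, not the plugins' actual configuration. Only the Context7 URL comes from the listing. The `mcpServers` layout, the `type`, `url`, `command` and `args` keys, the `@playwright/mcp@latest` package name, and running Playwright locally through npx are assumptions, and both helper functions are hypothetical.

```python
import json


def remote_server(url):
    """Hypothetical helper: entry for a hosted server reached over HTTP."""
    return {"type": "http", "url": url}  # assumed key names


def local_server(command, args):
    """Hypothetical helper: entry for a server launched as a local process."""
    return {"type": "stdio", "command": command, "args": list(args)}  # assumed key names


# Assumed top-level layout; check your MCP client's documentation.
config = {
    "mcpServers": {
        # URL from the listing: the client connects to it, so nothing is launched locally.
        "context7": remote_server("https://mcp.context7.com/mcp"),
        # Assumed package name: the client would run npx, which needs Node.js.
        "playwright": local_server("npx", ["@playwright/mcp@latest"]),
    }
}

# Serialize the configuration as JSON for a client config file.
config_json = json.dumps(config, indent=2)
print(config_json)
```

The remote entry in this sketch carries no credentials, since the listing says to authenticate with Context7 when prompted.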