Taskaid

A personal workspace for task management and day planning, shared between you and your agents, so work continues across conversations and assistants

Taskaid is a personal workspace for task management and day planning, shared by every assistant you connect. Claude can capture tasks as they come up in a conversation, find and update them later, and keep the plan for the day current, so work started in one chat, or in another assistant, carries on where it left off.

With Taskaid connected, Claude can:

- Search your tasks by state, list, text or day, and read one in full, including its note.

- Create tasks and update them: rename, edit the note, schedule, set a reminder, move between lists, star, or mark done.

- Add a dated comment to a task, or correct one of its own comments.

- Read your lists and their notes, and create a list, rename it or change its note.

- Read the plan for a day, and write or edit it.

No tool deletes anything, though a save can replace a note or a day's plan. Claude connects to Taskaid through OAuth: you approve the access it gets, and you can disconnect it at any time from Taskaid's Settings.

Tools

- save_comment
- save_list
- save_plan
- save_task
- search_tasks
- view_lists
- view_plan
- view_task
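
The tool names suggest a split between tools that read and tools that write, which can help when reviewing the access you approve. A minimal sketch, assuming the prefix reflects behavior (search_ and view_ read, save_ writes); that reading is inferred from the names alone, and the group_by_access helper is hypothetical.

```python
# Tool names as listed for the plugin.
TOOLS = [
    "save_comment", "save_list", "save_plan", "save_task",
    "search_tasks", "view_lists", "view_plan", "view_task",
]

# Assumption: these prefixes mark read-only tools.
READ_PREFIXES = ("search_", "view_")


def group_by_access(tools):
    """Hypothetical helper: anything not clearly read-only counts as a write."""
    groups = {"read": [], "write": []}
    for name in tools:
        key = "read" if name.startswith(READ_PREFIXES) else "write"
        groups[key].append(name)
    return groups


access = group_by_access(TOOLS)
print(access["read"])   # ['search_tasks', 'view_lists', 'view_plan', 'view_task']
print(access["write"])  # ['save_comment', 'save_list', 'save_plan', 'save_task']
```

Treating unrecognized names as writes is the cautious default, since the set of tools can change.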

Only use plugins from developers you trust. Anthropic does not control which tools developers make available and cannot verify that they will work as intended or that they won’t change.

Other plugins

Wispr Flow

Auto-connect

Your meetings, notes, and tasks from Wispr Flow, now native context for Claude.

By Wispr Flow

Notion

Auto-connect

Connect your Notion workspace to search, update, and power workflows across tools

By Notion

Atlassian

Auto-connect

Search, read and update Jira, Confluence, Bitbucket, Loom and other Atlassian apps with your existing Atlassian permissions.

By Atlassian

HubSpot

Auto-connect

CRM context for every answer, insight, and action

By HubSpot

Linear

Auto-connect

Manage issues, projects & team workflows in Linear

By Linear (Linear Orbit, Inc.)

Granola

Auto-connect

The AI notepad for meetings, now in Claude. Ask about your notes, transcripts and meeting context.

By Granola
