Taskrabbit Booking Assistance

Find & book local Taskrabbit services near you

The Taskrabbit MCP (Model Context Protocol) connector lets Claude check service availability and pricing for the user's location. When a service is available, Claude asks scoping questions to understand the job, such as room count, space type, and other relevant details. It then surfaces accurate local pricing and gives the user a booking link. The connector currently supports availability checks, location-based pricing, and scoping conversations across Taskrabbit's range of home services.
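
To make the order of steps concrete, here is a minimal sketch of that flow: check availability, ask scoping questions, then return a price and a booking link. It is an illustration, not Taskrabbit's code. Every name in it (assist_booking, Offer, the four callbacks, the question keys and wording) is hypothetical, and the service, location, price, and URL in the usage example are placeholders.

```python
from dataclasses import dataclass
from typing import Callable, Dict, Optional

# Hypothetical keys and wording.
SCOPING_QUESTIONS = {
    "room_count": "How many rooms need work?",
    "space_type": "What type of space is it?",
}


@dataclass
class Offer:
    """Hypothetical result shown to the user at the end of the flow."""
    price: float
    booking_link: str


def assist_booking(
    service: str,
    location: str,
    is_available: Callable[[str, str], bool],
    ask_user: Callable[[str], str],
    get_price: Callable[[str, str, Dict[str, str]], float],
    make_link: Callable[[str, str, Dict[str, str]], str],
) -> Optional[Offer]:
    """Hypothetical flow; the callbacks stand in for tool calls and chat turns."""
    # Stop early if the service is not available.
    if not is_available(service, location):
        return None
    # Collect one answer per scoping question.
    scope = {key: ask_user(text) for key, text in SCOPING_QUESTIONS.items()}
    # After scoping, return the price and the booking link.
    return Offer(
        price=get_price(service, location, scope),
        booking_link=make_link(service, location, scope),
    )


# Usage with stub callbacks and placeholder values (not real pricing or links).
answers = iter(["3", "apartment"])
offer = assist_booking(
    "cleaning",
    "Example City",
    is_available=lambda service, location: True,
    ask_user=lambda question: next(answers),
    get_price=lambda service, location, scope: 10.0 * int(scope["room_count"]),
    make_link=lambda service, location, scope: f"https://example.com/{service}",
)
print(offer)
```

Availability is checked first, and the scoping questions follow when the service is available.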

Tools

  • check_service_availability
  • generate_deep_link
  • list_supported_services
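
MCP clients invoke tools like these with a JSON-RPC 2.0 request whose method is tools/call. The minimal sketch here only builds that message and does not send it. The three tool names come from this listing. The helper build_tool_call is hypothetical, and the argument name and value are placeholders, since the listing does not give each tool's input schema.

```python
import itertools
import json
from typing import Any, Dict, Optional

# Tool names as published in the listing.
TASKRABBIT_TOOLS = {
    "check_service_availability",
    "generate_deep_link",
    "list_supported_services",
}

# Each JSON-RPC request gets its own id so the response can be matched to it.
_request_ids = itertools.count(1)


def build_tool_call(name: str, arguments: Optional[Dict[str, Any]] = None) -> str:
    """Hypothetical helper: serialize an MCP tools/call request as JSON."""
    if name not in TASKRABBIT_TOOLS:
        raise ValueError(f"unknown tool: {name}")
    return json.dumps({
        "jsonrpc": "2.0",
        "id": next(_request_ids),
        "method": "tools/call",
        "params": {"name": name, "arguments": arguments or {}},
    })


# Placeholder argument name and value.
request = build_tool_call(
    "check_service_availability",
    {"<argument_name>": "<value>"},
)
print(request)
```

In practice, a client would read the actual argument names from the input schema the server returns for each tool in its tools/list response.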

Only use plugins from developers you trust. Anthropic does not control which tools developers make available and cannot verify that they will work as intended or that they won’t change.

Other plugins

idealista

Find properties to buy or rent

By idealista S.A.U.

Thumbtack

Find and hire local pros in Claude

By Thumbtack

Checkatrade

Find trusted local tradespeople and book fixed-price jobs without leaving Claude

By Checkatrade

Google Drive

Search, read, and upload files instantly

By Google

Gmail

Draft replies, summarize threads, and search your inbox

By Google

Google Calendar

Manage your schedule and coordinate meetings effortlessly

By Google
