Tavily

Build AI applications with real-time web data using Tavily's search, extract, crawl, and research APIs.

  • Installs: 403

Tavily brings real-time web intelligence into Claude Code through a suite of search, extraction, crawling, and research skills powered by the Tavily CLI. Search the web with LLM-optimized results, extract clean content from URLs (including JavaScript-rendered pages), crawl entire websites into local markdown files, discover all URLs on a site with the map skill, and run comprehensive AI-powered research that synthesizes multiple sources into cited reports.

Key features include domain and time-range filtering, multiple search depths (ultra-fast to advanced), topic-specialized queries (general, news, finance), semantic content filtering for crawls, and research reports with configurable citation formats (numbered, MLA, APA, Chicago). Results are structured as JSON for easy downstream processing.

How to use: Ask Claude to search the web and it will use Tavily automatically. Try prompts like:

  • "search for the latest developments in quantum computing"
  • "extract the content from this URL"
  • "crawl the docs at docs.example.com and save them locally"
  • "map all the URLs on example.com"
  • "research the competitive landscape for AI code editors and cite your sources"

You can also invoke the skills directly: /tavily-search, /tavily-extract, /tavily-crawl, /tavily-map, and /tavily-research.

Requires a Tavily API key from tavily.com. After installing, authenticate with the Tavily CLI to get started.

Other plugins

Frontend Design

Frontend design skill for UI/UX implementation

Superpowers

Core skills library for Claude Code: TDD, debugging, collaboration patterns, and proven techniques

Code Review

Automated code review for pull requests using multiple specialized agents with confidence-based scoring

Context7

Upstash Context7 MCP server for up-to-date documentation lookup. Connects to Context7's hosted remote MCP server (https://mcp.context7.com/mcp) to pull version-specific documentation and code examples directly from source repositories into your LLM context. No local Node.js or npx is required. Authenticate with Context7 when prompted.

Code Simplifier

Agent that simplifies and refines code for clarity, consistency, and maintainability while preserving functionality

Playwright

Browser automation and end-to-end testing MCP server by Microsoft. Enables Claude to interact with web pages, take screenshots, fill forms, click elements, and perform automated browser testing workflows.