Tavily

Connect your AI agents to the web

Give Claude real-time web access with Tavily: one API for search, extraction, and research, built for the accuracy, speed, and security that production agents require. Use Tavily to ground answers in live data, reduce token usage by extracting only the relevant content, and ship with built-in security, including PII redaction and prompt injection protection.

Tools

  • tavily_search
  • tavily_extract
  • tavily_crawl
  • tavily_map
  • tavily_research

Only use plugins from developers you trust. Anthropic does not control which tools developers make available and cannot verify that they will work as intended or that they won’t change.

Shopify

Build, manage, and analyze your Shopify store

By Shopify

HubSpot

Auto-connect

CRM context for every answer, insight, and action

By HubSpot

Firecrawl

Search and extract web data

By Firecrawl

Playwright

Microsoft's MCP server for browser automation and end-to-end testing. Enables Claude to interact with web pages, take screenshots, fill forms, click elements, and run automated browser testing workflows.

anthropics/claude-plugins-official

Netlify

Create, deploy, manage, and secure websites on Netlify.

By Netlify

Lovable

Auto-connect

Build, iterate, inspect, and deploy Lovable apps

By Lovable
