TaxAct

Estimate your refund and check what documents you need

Compare filing costs, estimate your refund, and check what documents you need.

Tools

  • compare_filing_costs
  • estimate_taxes
  • connect_with_expert
  • tax_document_checklist
  • ask_tax_question
  • find_interview_topic
  • tax_deadlines
  • explain_tax_document

Only use plugins from developers you trust. Anthropic does not control which tools developers make available and cannot verify that they will work as intended or that they won’t change.

Stripe

Payment processing and financial infrastructure tools

By Stripe

[Retiring] Intuit QuickBooks

Retiring January 2027. Send QuickBooks invoices, estimates, and payment links; get reports, bills, customers, leads, payroll, benchmarks, and loans. Move to Intuit QuickBooks to keep working in Claude.

By Intuit QuickBooks

Interactive Brokers (IBKR)

Trade, invest, analyze, and manage global markets

By Interactive Brokers

Era Context

Manage your personal finances using Claude

By Tinwell Labs Inc, DBA Era

PocketSmith Complete Access

Search and categorise transactions, track your budgets, analyse spending trends, forecast your net worth and monitor your cash flow! Work with your live PocketSmith data in plain language.

By PocketSmith Ltd

Intuit Credit Karma

Credit score factors & insights

By Intuit Credit Karma
