Teable

Work with your Teable projects from Claude: browse tables and fields; query, create, update and delete records; run read-only SQL; reach the rest of the Teable API; and build Teable apps locally with the `teable` CLI. AI fields, routines, App Builder and the AI steps in apps and automations run on AI models that Teable operates, so Teable's models, not Claude, write those results.

  • Developer tier: Verified (verified plugins come from developers whose identity Anthropic has verified)
  • Made by: Teable
  • Categories: Code, Databases

What’s included

  • Teable: Connects to mcp.teable.ai

  • teable-app-builder: Build, change, run and publish a Teable app (an App Builder app, Next.js on Teable data) from this machine with the `teable` CLI instead of the in-app chat. Use when the user wants to create a Teable…
  • teable-assistant-ops: Operate Teable projects (tables, fields, views, records, SQL queries, automations, headless routines, and apps) through the `teable` CLI. Requires an environment that can run shell commands. Trigger…

Other plugins

Supabase

Auto-connect

Manage databases, authentication, and storage

Cloudflare

Build websites and applications, and manage your Cloudflare account

Lovable

Auto-connect

Build, iterate, inspect, and deploy Lovable apps

Notion

Auto-connect

Connect your Notion workspace to search, update, and power workflows across tools

Figma

Auto-connect

Generate diagrams and better code from Figma context

Superpowers

Core skills library for Claude Code: TDD, debugging, collaboration patterns, and proven techniques
