TeamCity CLI

Agent skill for interacting with TeamCity CI/CD through the teamcity CLI. Enables Claude to explore builds, view logs, start jobs, manage queues and agents, and more.

  • Installs: 531

Other plugins

Frontend Design

Frontend design skill for UI/UX implementation

Superpowers

Core skills library for Claude Code: TDD, debugging, collaboration patterns, and proven techniques

Code Review

Automated code review for pull requests using multiple specialized agents with confidence-based scoring
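
A minimal sketch of one way confidence-based scoring could filter findings from several agents. The 0 to 100 scale and the default threshold of 80 are the plugin's documented behavior; the Finding type and the sort order are this example's own.

```python
from dataclasses import dataclass


@dataclass(frozen=True)
class Finding:
    """Hypothetical record of one issue reported by one agent."""
    agent: str
    path: str
    line: int
    message: str
    confidence: int  # Scored from 0 to 100.


def select_findings(findings, threshold=80):
    """Drop low-confidence findings."""
    # The plugin's default threshold is 80.
    kept = []
    for finding in findings:
        if finding.confidence < threshold:
            continue
        kept.append(finding)
    # Report the most confident findings first.
    return sorted(kept, key=lambda f: f.confidence, reverse=True)


# Hypothetical sample input.
sample = [
    Finding("bugs", "app.py", 10, "possible None dereference", 92),
    Finding("style", "app.py", 10, "unclear variable name", 85),
    Finding("style", "util.py", 3, "long line", 40),
]
selected = select_findings(sample)
```

A higher threshold trades missed issues for fewer false positives in the review.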

Context7

Upstash Context7 MCP server for up-to-date documentation lookup. Connects to Context7's hosted remote MCP server (https://mcp.context7.com/mcp) to pull version-specific documentation and code examples directly from source repositories into your LLM context. No local Node.js or npx is required. Authenticate with Context7 when prompted.
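
A minimal sketch of what a client entry for a hosted MCP server might look like. Only the URL comes from the listing; the mcpServers layout, the type field, the server name, and the helper function are assumptions that may differ by client.

```python
import json


def remote_server_config(name, url):
    """Hypothetical helper: describe a remote MCP server reached over HTTP."""
    # Assumption: the "mcpServers" / "type" / "url" keys follow a common
    # client layout; verify them against your client's documentation.
    return {"mcpServers": {name: {"type": "http", "url": url}}}


# The entry has a URL and no local command to launch, which is why
# Node.js and npx are not needed on the client machine.
config = remote_server_config("context7", "https://mcp.context7.com/mcp")
print(json.dumps(config, indent=2))
```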

Code Simplifier

Agent that simplifies and refines code for clarity, consistency, and maintainability while preserving functionality

Playwright

Browser automation and end-to-end testing MCP server by Microsoft. Enables Claude to interact with web pages, take screenshots, fill forms, click elements, and run automated browser testing workflows.