Teamtailor

Chat with your recruitment data: jobs, candidates, pipelines, and todos from Teamtailor.

Teamtailor brings your hiring work into the conversation. Ask about your open jobs, see how candidates move through each recruitment pipeline stage, and get quick summaries of a candidate's profile, application, and activity history.

You can also act on what you find: move applications between stages, add tags, set custom fields, and manage todos, so the data is ready for your next hiring decision. On the job side, update postings with screening questions, required skills and traits, and interview kits to keep candidates moving toward an offer.

Typical things to ask:

  • "Which jobs are actively hiring right now?"
  • "Show the hiring pipeline for the Backend Engineer role"
  • "Summarize the candidates in the interview stage"
  • "Who applied this week?"
  • "Move Anna to the next stage and tag her as top-candidate"

Works with your existing Teamtailor account and respects your user permissions.

Tools

  • add_candidate_comment
  • add_candidate_to_job
  • add_job_interview_kit
  • add_job_question
  • add_job_skill_or_trait
  • add_tag
  • archive_question
  • complete_todo
  • create_candidate
  • create_question
  • create_todo
  • delete_todo
  • get_application
  • get_candidate
  • get_job
  • get_job_pipeline
  • get_meeting_event
  • get_meeting_event_transcript
  • get_question
  • list_applications
  • list_candidates
  • list_comments
  • list_custom_fields
  • list_departments
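
The tool names above follow a verb_noun pattern, which gives a rough way to tell lookups from actions that change data. The following is a minimal sketch, assuming that tools starting with "get" or "list" only read data and that every other verb modifies it; that rule is inferred from the names alone and is not confirmed by the listing. The split_tools helper and the READ_VERBS set are hypothetical names used for illustration.

```python
# Tool names copied from the list above.
TOOLS = [
    "add_candidate_comment", "add_candidate_to_job", "add_job_interview_kit",
    "add_job_question", "add_job_skill_or_trait", "add_tag",
    "archive_question", "complete_todo", "create_candidate",
    "create_question", "create_todo", "delete_todo",
    "get_application", "get_candidate", "get_job", "get_job_pipeline",
    "get_meeting_event", "get_meeting_event_transcript", "get_question",
    "list_applications", "list_candidates", "list_comments",
    "list_custom_fields", "list_departments",
]

# Assumption: these verbs mark read-only tools (inferred from naming only).
READ_VERBS = {"get", "list"}


def split_tools(tools):
    """Hypothetical helper: split tool names into (read, write) lists by leading verb."""
    read, write = [], []
    for name in tools:
        verb = name.split("_", 1)[0]  # text before the first underscore
        # Any verb not in READ_VERBS is treated as modifying data.
        (read if verb in READ_VERBS else write).append(name)
    return read, write


read_tools, write_tools = split_tools(TOOLS)
print(f"{len(read_tools)} read, {len(write_tools)} write")  # prints "12 read, 12 write"
```

Treating unknown verbs as writes is the cautious default: a newly added tool lands in the group that deserves a closer look until its behavior is checked.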

Only use plugins from developers you trust. Anthropic does not control which tools developers make available and cannot verify that they will work as intended or that they won’t change.
