Techpool

Techpool field service operations in Claude: missions, schedules, field work reports, timesheets, expenses, invoices and clients, all through the Techpool MCP connector. Your admin installs it once, and every technician has it.

What’s included

  • Techpool: Connects to mcp.techpool.tech

  • techpool: Work in a company's Techpool account (field service operations) through the Techpool MCP server. Use when the user asks about field work reports or service reports, timesheets and hours, technicians,…

Small Business

Pre-built small business workflows to help you run and grow your business. Supports most of the tools you already use. You approve every step that touches money or customers. Install it, then ask Claude to help you get onboarded.

monday.com

Auto-connect

monday.com project management & CRM for projects, tasks, portfolios, boards, workflows, milestones, dependencies, forms, dashboards, cross-project portfolio status, and critical paths.

Atlassian

Auto-connect

Search, read and update Jira, Confluence, Bitbucket, Loom and other Atlassian apps with your existing Atlassian permissions.

HubSpot

Auto-connect

CRM context for every answer, insight, and action.

Linear

Auto-connect

Manage issues, projects & team workflows in Linear.

ClickUp

Auto-connect

Project management & collaboration for teams & agents.
