Telegram

Telegram channel for Claude Code: a messaging bridge with built-in access control. Manage pairing, allowlists, and policy with the /telegram:access command.

  • Installs: 100,332
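
To show how pairing, allowlists, and policy might fit together in a messaging bridge, here is a minimal sketch. It is not the plugin's source: the AccessGate class, its methods, the policy names ("pairing", "allowlist", "disabled"), and the pairing-code format are all assumptions made for illustration.

```python
import secrets
from dataclasses import dataclass, field


@dataclass
class AccessGate:
    """Hypothetical access gate; not the plugin's actual implementation."""

    policy: str = "pairing"  # assumed values: "pairing", "allowlist", "disabled"
    allowed: set = field(default_factory=set)    # approved sender IDs
    pending: dict = field(default_factory=dict)  # pairing code -> sender ID

    def check(self, sender_id):
        """Return (action, code) for an incoming message."""
        if self.policy == "disabled":
            return ("drop", None)
        if sender_id in self.allowed:
            return ("deliver", None)
        if self.policy == "pairing":
            # Unknown sender: issue a code (assumed format: 6 hex characters).
            code = secrets.token_hex(3)
            self.pending[code] = sender_id
            return ("pair", code)
        # Allowlist-only policy: unknown senders are dropped.
        return ("drop", None)

    def approve(self, code):
        """Move the sender behind a pending code onto the allowlist."""
        sender_id = self.pending.pop(code, None)
        if sender_id is None:
            return False
        self.allowed.add(sender_id)
        return True


gate = AccessGate()
action, code = gate.check("user-1")  # hypothetical sender ID; must pair first
gate.approve(code)                   # the operator confirms the code
print(action, gate.check("user-1")[0])  # prints: pair deliver
```

Because approve() removes the code from the pending table, each code in this sketch can be used only once.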

Other plugins

Frontend Design

Frontend design skill for UI/UX implementation

Superpowers

Core skills library for Claude Code: TDD, debugging, collaboration patterns, and proven techniques

Code Review

Automated code review for pull requests using multiple specialized agents with confidence-based scoring
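
One plausible reading of confidence-based scoring is to merge the findings from several agents and report only those that clear a threshold. The sketch below assumes a 0 to 100 scale, a cutoff of 80, and a simple finding format; merge_findings and the sample data are hypothetical, not the plugin's internals.

```python
def merge_findings(agent_reports, threshold=80):
    """Hypothetical helper; the 0-100 scale and cutoff of 80 are assumptions."""
    best = {}
    for report in agent_reports:
        for finding in report:
            # Treat same file, line, and kind as one issue; keep the top score.
            key = (finding["file"], finding["line"], finding["kind"])
            if key not in best or finding["score"] > best[key]["score"]:
                best[key] = finding
    kept = [f for f in best.values() if f["score"] >= threshold]
    # Highest-confidence findings come first.
    return sorted(kept, key=lambda f: f["score"], reverse=True)


# Illustrative reports from two hypothetical agents.
bug_agent = [
    {"file": "app.py", "line": 10, "kind": "bug", "score": 70},
    {"file": "app.py", "line": 22, "kind": "bug", "score": 95},
]
style_agent = [
    {"file": "app.py", "line": 10, "kind": "bug", "score": 85},
    {"file": "util.py", "line": 3, "kind": "style", "score": 40},
]
findings = merge_findings([bug_agent, style_agent])
print([(f["line"], f["score"]) for f in findings])  # prints: [(22, 95), (10, 85)]
```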

Context7

Upstash Context7 MCP server for up-to-date documentation lookup. Connects to Context7's hosted remote MCP server (https://mcp.context7.com/mcp) to pull version-specific documentation and code examples directly from source repositories into your LLM context. No local Node.js or npx is required. Authenticate with Context7 when prompted.
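
To illustrate why no local runtime is needed, the sketch below builds a client config entry that points at the hosted URL instead of launching a local command. Only the URL comes from the listing; the "mcpServers" layout, the "type" and "url" keys, and the server name "context7" are assumptions, so check your MCP client's documentation for the exact schema.

```python
import json

# Assumed schema: "mcpServers" maps a server name to its connection settings.
config = {
    "mcpServers": {
        "context7": {  # hypothetical server name
            "type": "http",  # assumed key and value for a remote transport
            "url": "https://mcp.context7.com/mcp",
        }
    }
}

# Serialize the entry; there is no local command or argument list to run.
config_text = json.dumps(config, indent=2)
print(config_text)
```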

Code Simplifier

Agent that simplifies and refines code for clarity, consistency, and maintainability while preserving functionality

Playwright

Microsoft's MCP server for browser automation and end-to-end testing. Lets Claude interact with web pages, take screenshots, fill forms, click elements, and run automated browser tests.
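
As a rough picture of how a client could ask an MCP server to drive the browser, the sketch below builds JSON-RPC "tools/call" requests without sending them. The tool names (browser_navigate, browser_take_screenshot), their arguments, the example URL, and the tool_call helper are assumptions; a real client would discover the available tools from the server first.

```python
import itertools
import json

_ids = itertools.count(1)  # each JSON-RPC request needs its own ID


def tool_call(name, arguments):
    """Hypothetical helper: serialize one MCP tools/call request."""
    return json.dumps({
        "jsonrpc": "2.0",
        "id": next(_ids),
        "method": "tools/call",
        "params": {"name": name, "arguments": arguments},
    })


# Assumed tool names and arguments: open a page, then capture it.
requests = [
    tool_call("browser_navigate", {"url": "https://example.com"}),
    tool_call("browser_take_screenshot", {}),
]
for request in requests:
    print(request)
```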