Telegram Posts Skills - Automations.app

12 practical Telegram Posts Agent Skills for channel and group briefs, announcements, message formatting, media posts, link digests, discussion prompts, polls, pinned guides, offers, moderation notices, corrections, and approval-ready handoffs.

What’s included

  • telegram-channel-announcement: Draft or improve a Telegram channel announcement, product update, event reminder, service launch, or breaking operational notice using dated, verified facts.
  • telegram-channel-group-post-brief: Plan or revise a Telegram message brief; choose between a channel broadcast and a group discussion, and settle on one audience, a purpose, a message format, and an appropriate participation or reading action.
  • telegram-correction-status-update: Prepare correction, delay, cancellation, incident update, or clarification posts for a Telegram channel or group, with an accurate chronology, stated uncertainty, a clear action, and supporting evidence.
  • telegram-editorial-link-digest: Create a useful Telegram channel digest, weekly roundup, resource bundle, or news post with accurate summaries, dates, clear sources, and verified links.
  • telegram-group-discussion-prompt: Draft Telegram group discussion starters, community questions, member Q&A openings, or linked-channel discussion prompts that invite relevant, voluntary participation.
  • telegram-media-post-brief: Prepare briefs for Telegram image, document, media-album, or attachment posts, covering clear captions, asset order, accessible context, usage rights, and safe attachment handling.

Gmail

Draft replies, summarize threads, & search your inbox

Microsoft 365

Access SharePoint, OneDrive, Outlook, and Teams directly in Claude

Slack

Auto-connect

Send messages, create canvases, and fetch Slack data

Metricool Social Media Management

Schedule posts, and analyze and manage social media with AI

ClickUp

Auto-connect

Project management & collaboration for teams & agents

Windsor.ai

Report on Instagram, Meta Ads, Google Ads, Google Analytics, Google Search Console, Google Business Profile, YouTube, TikTok, LinkedIn & 350+ sources, and manage ads and posts
