Tella

Edit your Tella videos with Claude. This plugin connects the Tella MCP server and adds skills for removing mistakes, making automatic cuts, choosing layouts, creating Shorts, planning videos, producing launch and changelog videos, and adding titles, callouts, transitions, and camera moves.

Other plugins

Frontend Design

Frontend design skill for UI/UX implementation

Superpowers

Core skills library for Claude Code: TDD, debugging, collaboration patterns, and proven techniques

Code Review

Automated code review for pull requests using multiple specialized agents with confidence-based scoring
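
With confidence-based scoring, each finding is scored on a 0 to 100 scale and only high-confidence findings (default threshold: 80) are reported. A minimal sketch; the Finding type, filter_findings, the agent names, and the sample findings are all hypothetical and are not the plugin's actual code.

```python
from dataclasses import dataclass


@dataclass(frozen=True)
class Finding:  # hypothetical type, for illustration only
    agent: str       # which specialized reviewer raised the issue
    message: str
    confidence: int  # scale: 0 (false positive) to 100 (certain)


def filter_findings(findings, threshold=80):  # 80 is the plugin's default threshold
    """Drop findings below the cutoff and list the rest, most confident first."""
    kept = [f for f in findings if f.confidence >= threshold]
    return sorted(kept, key=lambda f: f.confidence, reverse=True)


# Made-up findings from three hypothetical agents.
findings = [
    Finding("style", "variable name is vague", 40),
    Finding("bugs", "off-by-one in loop bound", 85),
    Finding("security", "SQL built by string concatenation", 95),
]

report = filter_findings(findings)
print([f.agent for f in report])  # ['security', 'bugs']
```

Raising the cutoff trades coverage for fewer false positives in the pull request comments.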

Context7

Upstash Context7 MCP server for up-to-date documentation lookup. Connects to Context7's hosted remote MCP server (https://mcp.context7.com/mcp) to pull version-specific documentation and code examples directly from source repositories into your LLM context. No local Node.js or npx is required. Authenticate with Context7 when prompted.
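
Because the server is hosted, a client entry needs a URL rather than a local command to launch. A minimal sketch that builds such an entry as JSON: only the URL comes from the description, while the mcpServers, type, and url keys and the remote_server_entry helper are assumptions, so check your MCP client's documentation for the exact schema.

```python
import json


def remote_server_entry(name, url):  # hypothetical helper
    """Describe a hosted MCP server by URL, with no local process to start."""
    # Assumed key names; MCP clients may differ.
    return {"mcpServers": {name: {"type": "http", "url": url}}}


config = remote_server_entry("context7", "https://mcp.context7.com/mcp")

# No credentials are stored here; authentication happens when prompted.
print(json.dumps(config, indent=2))
```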

Code Simplifier

Agent that simplifies and refines code for clarity, consistency, and maintainability while preserving functionality

Playwright

Browser automation and end-to-end testing MCP server by Microsoft. Lets Claude interact with web pages, take screenshots, fill forms, click elements, and run automated browser testing workflows.
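
In MCP, a client invokes each server action through a JSON-RPC 2.0 tools/call request, so a browser test can be pictured as a sequence of such requests. A minimal sketch that only builds the messages and sends nothing; the tool names, their arguments, the selectors, the URL, and the tool_call helper are hypothetical, and the real names come from the server's tools/list response.

```python
import json


def tool_call(request_id, name, arguments):  # hypothetical helper
    """Build one JSON-RPC 2.0 request for the MCP tools/call method."""
    return {
        "jsonrpc": "2.0",
        "id": request_id,
        "method": "tools/call",
        "params": {"name": name, "arguments": arguments},
    }


# Hypothetical tool names and arguments, not the Playwright server's actual API.
steps = [
    ("navigate", {"url": "https://example.com/login"}),
    ("fill", {"selector": "#email", "value": "user@example.com"}),
    ("click", {"selector": "#submit"}),
    ("screenshot", {}),
]

# Each request gets a distinct id so responses can be matched to requests.
requests = [tool_call(i, name, args) for i, (name, args) in enumerate(steps, start=1)]

for request in requests:
    print(json.dumps(request))
```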