Tella

Edit, polish, and publish your Tella videos by chatting with Claude.

Tella is the easiest way to record and share great-looking videos: screen recordings, demos, tutorials, and talking-head videos.

This connector brings your entire Tella library into Claude, so you can edit and manage videos in plain language.

Ask Claude to trim a clip, cut a section by quoting the transcript, remove silences and filler words, or tighten a 10-minute recording into a 2-minute cut.
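To give a feel for how cutting by transcript can work, here is a minimal sketch, assuming a transcript with a start and end time for each word. It matches the quoted words, turns the match into a time range, and returns the footage to keep. The names (Word, find_quote, keep_ranges) and the sample timings are hypothetical and are not Tella's API or implementation.

```python
import re
from dataclasses import dataclass
from typing import List, Optional, Tuple


@dataclass(frozen=True)
class Word:
    """Hypothetical transcript entry; times are in seconds (assumption)."""
    text: str
    start: float
    end: float


def normalize(token: str) -> str:
    # Ignore case and punctuation so "plans." matches "plans".
    return re.sub(r"[^\w']", "", token.lower())


def find_quote(words: List[Word], quote: str) -> Optional[Tuple[float, float]]:
    """Return the time range of the first exact word-sequence match, if any."""
    target = [normalize(t) for t in quote.split()]
    if not target:
        return None
    tokens = [normalize(w.text) for w in words]
    n = len(target)
    for i in range(len(tokens) - n + 1):
        if tokens[i:i + n] == target:
            return words[i].start, words[i + n - 1].end
    return None


def keep_ranges(duration: float, cut: Tuple[float, float]) -> List[Tuple[float, float]]:
    """Return the non-empty ranges before and after the cut."""
    start, end = cut
    return [(a, b) for a, b in [(0.0, start), (end, duration)] if b > a]


# Hypothetical sample transcript for illustration only.
transcript = [
    Word("Next,", 0.0, 0.5),
    Word("our", 0.5, 1.0),
    Word("pricing", 1.0, 1.5),
    Word("plans.", 1.5, 2.0),
    Word("Thanks!", 2.5, 3.0),
]

cut = find_quote(transcript, "our pricing plans")
print(cut)  # (0.5, 2.0)
if cut is not None:
    print(keep_ranges(3.0, cut))  # [(0.0, 0.5), (2.0, 3.0)]
```

Exact matching only handles direct quotes; a request that describes a topic instead of quoting it needs the relevant passage to be identified first.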

Claude can apply Tella's signature polish for you: automatic zooms, camera and screen layouts, backgrounds, blurs, highlights, overlays, and background music.

Key features:

- Edit by transcript: say "cut the part where I talk about pricing" and Claude finds and removes it

- Clean up recordings: remove silences, filler words, and mistakes in one request

- Auto-polish: generate zooms and layouts, and add music, sound effects, and overlays

- Organize your library: search videos and manage playlists, tags, chapters, and thumbnails

- Share and ship: set thumbnails, add collaborators, and export finished videos without leaving Claude
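The clean-up step in the list above can be sketched with a simple rule: cut every filler word and every long gap between words, then merge cuts that touch. This is only an illustration, assuming word-level timestamps; the function name cleanup_cuts, the filler list, and the one-second threshold are hypothetical, and Tella may detect silences and fillers differently.

```python
from typing import List, Tuple

# Assumptions for illustration, not Tella's settings.
FILLERS = {"um", "uh"}
MIN_SILENCE = 1.0  # seconds


def cleanup_cuts(words: List[Tuple[str, float, float]]) -> List[Tuple[float, float]]:
    """Return merged (start, end) ranges to remove.

    `words` is a hypothetical list of (text, start, end) sorted by time.
    """
    cuts = []
    prev_end = 0.0
    for text, start, end in words:
        # A long gap before this word counts as silence.
        if start - prev_end >= MIN_SILENCE:
            cuts.append((prev_end, start))
        # The word itself is cut when it is a filler.
        if text.lower().strip(".,!?") in FILLERS:
            cuts.append((start, end))
        prev_end = end

    # Cuts are already in time order, so one pass merges touching ranges.
    merged: List[Tuple[float, float]] = []
    for start, end in cuts:
        if merged and start <= merged[-1][1]:
            merged[-1] = (merged[-1][0], max(merged[-1][1], end))
        else:
            merged.append((start, end))
    return merged


# Hypothetical sample: a filler word followed by a 1.5-second pause.
sample = [("Hi", 0.0, 0.5), ("um,", 0.5, 1.0), ("welcome", 2.5, 3.0), ("back", 3.0, 3.5)]
print(cleanup_cuts(sample))  # [(0.5, 2.5)]
```

Merging matters because a filler word next to a pause should become one cut rather than two back-to-back edits.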

Perfect for founders, educators, and teams who record often and want editing to take minutes, not hours.

Tools

  • add_blur
  • add_collaborator_to_video
  • add_highlight
  • add_layout
  • add_library_item
  • add_overlay
  • add_sound_effect
  • add_text_overlay
  • add_video_tag
  • add_video_to_playlist
  • add_zoom
  • apply_video_edits
  • auto_crop
  • create_playlist
  • create_playlist_group
  • create_source
  • create_tag
  • create_video
  • cut_clip
  • cut_clip_by_transcript
  • delete_clip
  • delete_playlist
  • delete_playlist_group
  • delete_tag

Only use plugins from developers you trust. Anthropic does not control which tools developers make available and cannot verify that they will work as intended or that they won’t change.
