Telnyx AI

Troubleshoot Telnyx messaging, numbers, voice events and AI Assistants with ten offline guides. Compare sample configurations and interpret delivery, routing and indexing results.

What’s included

  • assistant-diff: Compare two synthetic Telnyx AI assistant configuration snapshots for changes to the model, tags and webhook timeout. Use it for configuration review, not conversation performance.
  • conversation-quality: Interpret synthetic Telnyx conversation quality records to count reported errors and compare measured p95 response latencies against a chosen threshold.
  • embedding-status: Explain the status of an existing Telnyx knowledge base embedding task, including partial success, and recommend the next diagnostic check without starting another task.
  • telnyx-messaging: Offline Telnyx diagnostic for SMS and MMS delivery evidence. Covers the case where the application counted an accepted message as delivered.
  • telnyx-numbers: Offline Telnyx diagnostic for number availability and account ownership. Covers whether a phone number returned by an availability search belongs to your account.
  • telnyx-porting-in: Offline Telnyx diagnostic for inbound number porting. Covers the case where a portable number has not moved to the new carrier.
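
A minimal sketch of the kind of offline checks that assistant-diff, conversation-quality and telnyx-messaging describe, run on synthetic data. The function names, field names (model, tags, webhook_timeout_ms, id, errors, p95_ms) and status strings are hypothetical; they are not the Telnyx schema or the plugin's own code.

```python
from typing import Any

# Hypothetical field names, not the Telnyx schema.
TRACKED_FIELDS = ("model", "tags", "webhook_timeout_ms")


def diff_snapshots(before: dict[str, Any], after: dict[str, Any]) -> dict[str, tuple]:
    """Hypothetical helper: return {field: (old, new)} for each tracked field that changed."""
    changes = {}
    for field in TRACKED_FIELDS:
        old, new = before.get(field), after.get(field)
        if field == "tags":
            # Assumption: tag order carries no meaning, so compare sorted lists.
            old, new = sorted(old or []), sorted(new or [])
        if old != new:
            changes[field] = (old, new)
    return changes


def summarize_quality(records: list[dict[str, Any]], p95_threshold_ms: float) -> dict[str, Any]:
    """Hypothetical helper: total the reported errors and list records above the threshold."""
    return {
        "total_errors": sum(r["errors"] for r in records),
        # Each record's measured p95 is compared on its own, never averaged.
        "over_threshold": [r["id"] for r in records if r["p95_ms"] > p95_threshold_ms],
    }


def count_delivered(statuses: list[str]) -> int:
    """Hypothetical helper: count only explicit delivery evidence."""
    # Assumption: "accepted" and "delivered" stand in for the real status values.
    return sum(1 for status in statuses if status == "delivered")


if __name__ == "__main__":
    # Synthetic snapshots: tags are only reordered, the timeout changes.
    before = {"model": "m1", "tags": ["sales", "en"], "webhook_timeout_ms": 3000}
    after = {"model": "m1", "tags": ["en", "sales"], "webhook_timeout_ms": 5000}
    print(diff_snapshots(before, after))  # {'webhook_timeout_ms': (3000, 5000)}

    records = [
        {"id": "a", "errors": 1, "p95_ms": 800},
        {"id": "b", "errors": 2, "p95_ms": 1400},
    ]
    print(summarize_quality(records, 1000))  # {'total_errors': 3, 'over_threshold': ['b']}

    print(count_delivered(["accepted", "delivered", "accepted"]))  # 1
```

The p95 values are checked per record because the average of several percentiles is generally not the percentile of the combined data.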

Supabase

Auto-connect

Manage databases, authentication, and storage

Vercel

Auto-connect

Analyze, debug, and manage projects and deployments

Datadog

Auto-connect

Debug and resolve issues using Datadog telemetry

Atlassian

Auto-connect

Search, read and update Jira, Confluence, Bitbucket, Loom and other Atlassian apps with your existing Atlassian permissions.

Superpowers

Core skills library for Claude Code: TDD, debugging, collaboration patterns, and proven techniques

Linear

Auto-connect

Manage issues, projects, and team workflows in Linear
