Temporal

A skill covering the entire Temporal lifecycle: developing applications, using the Temporal CLI, running and managing Temporal Server, and working with Temporal Cloud.

What’s included

  • temporal-cloud-setup: Set up Temporal Cloud and run a sample Workflow on it for the user, doing the work end to end. Use when the user wants to set up Temporal Cloud, get started on Temporal Cloud, install the unified Temp…
  • temporal-developer: Develop, debug, and manage Temporal applications across Python, TypeScript, Go, Java, .NET, Ruby, and Rust. Use when the user is building workflows, activities, or workers with a Temporal SDK, debuggi…
  • temporal-ops: Administer and diagnose running Temporal Cloud or self-hosted Temporal Server environments via CLI (temporal, tcld), not SDK code. Operations: namespace CRUD, Cloud capacity/APS, API-key rotation, mT…
  • temporal-serverless: Deploy and operate Temporal Workers on serverless compute (AWS Lambda) driven by the Worker Controller Instance (WCI). Use when the user mentions: "serverless worker", "Temporal serverless", "Worker C…

Supabase

Auto-connect

Manage databases, authentication, and storage.

Vercel

Auto-connect

Analyze, debug, and manage projects and deployments.

Cloudflare

Build websites and applications, and manage your Cloudflare account.

Netlify

Create, deploy, manage, and secure websites on Netlify.

Superpowers

Core skills library for Claude Code: TDD, debugging, collaboration patterns, and proven techniques.

Playwright

Browser automation and end-to-end testing MCP server by Microsoft. Enables Claude to interact with web pages, take screenshots, fill forms, click elements, and perform automated browser testing workflows.
