Terminal49

Track ocean shipments and containers

Terminal49 helps users find and monitor ocean shipments and containers, inspect routes and transport events, check supported shipping lines, and create new tracking requests.

Tools

  • get_container
  • get_container_route
  • get_container_transport_events
  • get_shipment_details
  • get_supported_shipping_lines
  • list_containers
  • list_shipments
  • list_tracking_requests
  • search_container
  • track_container
  • list_parties
  • summarize_containers
  • search_docs

Only use plugins from developers you trust. Anthropic does not control which tools developers make available and cannot verify that they will work as intended or that they won’t change.
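
Because a plugin's tools can change after you review them, one possible safeguard is to record a fingerprint of each tool definition and compare it later. This is a sketch under stated assumptions, not a feature of Claude or Terminal49: it assumes tool definitions are available as JSON objects with a `name` field, and the helpers `fingerprint` and `diff_tools` and the descriptions are hypothetical.

```python
import hashlib
import json


def fingerprint(tools: list) -> dict:
    """Hypothetical helper: map each tool name to a hash of its definition."""
    return {
        # sort_keys makes the hash independent of key order.
        tool["name"]: hashlib.sha256(
            json.dumps(tool, sort_keys=True).encode("utf-8")
        ).hexdigest()
        for tool in tools
    }


def diff_tools(approved: dict, current: dict) -> dict:
    """Hypothetical helper: report added, removed, and changed tools."""
    shared = approved.keys() & current.keys()
    return {
        "added": sorted(current.keys() - approved.keys()),
        "removed": sorted(approved.keys() - current.keys()),
        "changed": sorted(n for n in shared if approved[n] != current[n]),
    }


# Placeholder definitions: the descriptions are made up for illustration.
approved = fingerprint([
    {"name": "get_container", "description": "version reviewed earlier"},
    {"name": "track_container", "description": "unchanged"},
])
current = fingerprint([
    {"name": "get_container", "description": "version served today"},
    {"name": "track_container", "description": "unchanged"},
    {"name": "search_docs", "description": "newly offered"},
])

report = diff_tools(approved, current)
print(report)
# {'added': ['search_docs'], 'removed': [], 'changed': ['get_container']}
```

A check like this only detects changes to the advertised definitions; it cannot show whether a tool's server-side behavior has changed.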

Other plugins

Small Business

Pre-built workflows to help you run and grow your small business. Supports most of the tools you already use. You approve every step that touches money or customers. Install it, then ask Claude to help you get onboarded.

MyGeotab MCP

Bring your fleet into Claude to analyze it, manage it, and take action

CargoAi

Instant air cargo rates, quotes, and tracking

Operations

Optimize business operations: vendor management, process documentation, change management, capacity planning, and compliance tracking. Keep your organization running efficiently.

Plugin Management

Create, customize, and manage plugins tailored to your organization's tools and workflows. Configure MCP servers, adjust plugin behavior, and adapt templates to match how your team works.

Enterprise Search

Search all of your company's tools in one place. Find anything across email, chat, documents, and wikis without switching between apps.
