Terraform

The Terraform MCP Server provides seamless integration with the Terraform ecosystem, enabling advanced automation and interaction capabilities for Infrastructure as Code (IaC) development.

  • Installs: 10,280

Other plugins

Frontend Design

Frontend design skill for UI/UX implementation

Superpowers

Core skills library for Claude Code: TDD, debugging, collaboration patterns, and proven techniques

Code Review

Automated code review for pull requests using multiple specialized agents with confidence-based scoring

Context7

Upstash Context7 MCP server for up-to-date documentation lookup. Connects to Context7's hosted remote MCP server (https://mcp.context7.com/mcp) to pull version-specific documentation and code examples directly from source repositories into your LLM context. No local Node.js or npx is required. Authenticate with Context7 when prompted.
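
A minimal sketch of why a hosted server needs no local runtime: the client entry only has to carry a URL, not a command to launch. The URL is the one listed for Context7. The key names (mcpServers, type, url), the "http" transport value, the server label, and the helper remote_mcp_entry are assumptions for illustration and may differ from what the plugin or your client uses.

```python
import json


def remote_mcp_entry(url):
    """Hypothetical helper: describe a hosted MCP server by its URL alone."""
    # Assumed schema: "type" names the transport and "url" is the endpoint.
    # There is no "command" key because no local process is started.
    return {"type": "http", "url": url}


# Assumed layout: a top-level "mcpServers" map keyed by a server label.
config = {
    "mcpServers": {
        "context7": remote_mcp_entry("https://mcp.context7.com/mcp"),
    }
}

# Serialize the entry as JSON for a client configuration file.
config_json = json.dumps(config, indent=2)
print(config_json)
```

The sketch stores no credentials, since authentication with Context7 happens when prompted.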

Code Simplifier

Agent that simplifies and refines code for clarity, consistency, and maintainability while preserving functionality

Playwright

Browser automation and end-to-end testing MCP server by Microsoft. Enables Claude to interact with web pages, take screenshots, fill forms, click elements, and perform automated browser testing workflows.