Testing

Connect to the Kobiton mobile testing platform: manage devices, run automation suites, and view test results

What’s included

  • Kobiton: Connects to api.kobiton.com

  • create-test-run: Create a Kobiton test run from a test case or suite, then offer to monitor it. When the user gives only partial details (or just a test case ID), fill the rest with sensible defaults that match the cr…
  • drive-automation-session: Drive an already-reserved Kobiton device from a natural-language intent. Opens an automation Appium session directly against the Kobiton WebDriver hub, runs an observe-decide-act loop with one action…
  • monitor-test-run: Watch a running Kobiton test run and narrate it to the user: read the org's live-remediation flag up front, poll the run until every execution is terminal, surface the live-remediation URL the moment…
  • run-automation-suite: Run local Appium test scripts against Kobiton devices. Guides the user through app upload, device selection, capability parsing, and local execution. Use when the user asks to run mobile tests, validate an APK…
  • run-interactive-session: Perform interactive testing on Kobiton devices using natural language. Translates user intents into CLI commands: WebDriver actions (find elements, type, click, swipe), device operations (adb shell,…

  • /doctor: Run read-only health checks on the Kobiton automate plugin (CLI, credentials, profile).
  • /setup: Fetch Kobiton credentials from the authenticated MCP server and write them to ~/.kobiton/.credentials.

  • SessionStart: Runs when a session starts

Supabase

Auto-connect

Manage databases, authentication, and storage

Vercel

Auto-connect

Analyze, debug, and manage projects and deployments

Cloudflare

Build websites and applications, and manage your Cloudflare account

Netlify

Create, deploy, manage, and secure websites on Netlify

Datadog

Auto-connect

Debug and resolve issues using Datadog telemetry

Superpowers

Core skills library for Claude Code: TDD, debugging, collaboration patterns, and proven techniques
