TEXT TO QUANT

Backtest trading strategies written in plain English on real market data, with graded, honesty-flagged reports.

TextToQuant turns a plain-English trading idea into a real backtest on real market data. Describe a strategy in words (asset, timeframe, entry and exit rules, stops and targets) and TextToQuant parses it into exact rules, runs the backtest, and returns a graded report with honesty flags (zero fees, missing stops, thin sample) so a result is never over-trusted.
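As a rough picture of how parsed rules can be checked for those three flags, here is a minimal sketch. The Strategy fields, the honesty_flags function, the 30-trade threshold and the sample strategy are all hypothetical; TextToQuant's own rule format and cutoffs may differ.

```python
from dataclasses import dataclass
from typing import List, Optional

MIN_TRADES = 30  # assumption: illustrative cutoff for a "thin sample"


@dataclass
class Strategy:
    """Hypothetical shape of a strategy after parsing from plain English."""
    asset: str
    timeframe: str
    entry: str
    exit: str
    stop_pct: Optional[float]    # None means no stop was described
    target_pct: Optional[float]  # None means no target was described
    fee_bps: float               # trading fee in basis points


def honesty_flags(strategy: Strategy, trade_count: int,
                  min_trades: int = MIN_TRADES) -> List[str]:
    """Hypothetical check: list reasons to trust a backtest result less."""
    flags = []
    if strategy.fee_bps == 0:
        flags.append("zero fees")      # costless trading inflates returns
    if strategy.stop_pct is None:
        flags.append("missing stops")  # no stop limits a losing trade
    if trade_count < min_trades:
        flags.append("thin sample")    # too few trades to draw conclusions
    return flags


# Hypothetical idea: "Buy BTC on the 4h chart when RSI drops below 30,
# sell when it rises above 70."
idea = Strategy("BTC", "4h", "rsi < 30", "rsi > 70",
                stop_pct=None, target_pct=None, fee_bps=0.0)
print(honesty_flags(idea, trade_count=12))
# ['zero fees', 'missing stops', 'thin sample']
```

In this sketch the first two flags come from the parsed rules alone, while the thin-sample flag needs the trade count from the finished run.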

What you can do from Claude:

• Run and rerun backtests across crypto, forex and equities, then see the full report: price chart with trade markers, equity and drawdown curves, trade ledger, Monte Carlo simulation and the metrics board.

• Stress-test a strategy: parameter sweeps, walk-forward tests, multi-asset checks and an overfitting verdict (Deflated Sharpe ratio and probability of backtest overfitting, or PBO).

• See where the edge lives: performance broken down by market regime and by indicator context.

• Compare strategy variants side by side and build shared-capital multi-asset portfolios.

• Author custom indicators in Pine Script, JavaScript or Python and use them in strategies.

• Scan the crypto market, set alerts, export a strategy to Pine Script, and share any run as a public interactive report.
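The Deflated Sharpe figure in the overfitting verdict discounts a sweep's best result by the Sharpe ratio that luck alone would be expected to produce after that many tries. Here is a minimal sketch of the published Bailey and López de Prado formula, assuming independent trials and per-period (not annualized) Sharpe ratios. The function name, its parameters and the sample numbers are hypothetical, and TextToQuant's calculation may differ in detail.

```python
from math import e, sqrt
from statistics import NormalDist, variance
from typing import Sequence

EULER_GAMMA = 0.5772156649015329  # Euler-Mascheroni constant
PHI = NormalDist()                # standard normal distribution


def deflated_sharpe(trial_sharpes: Sequence[float], n_obs: int,
                    skew: float = 0.0, kurtosis: float = 3.0) -> float:
    """Hypothetical helper: probability that the best trial's true Sharpe
    exceeds the level expected from luck.

    Assumptions: trials are independent, Sharpe ratios are per period, and
    skew/kurtosis describe the best trial's returns (kurtosis 3 = normal).
    """
    n_trials = len(trial_sharpes)
    if n_trials < 2 or n_obs < 2:
        raise ValueError("need at least two trials and two observations")
    best = max(trial_sharpes)

    # Expected maximum Sharpe across n_trials strategies with no real edge.
    luck = sqrt(variance(trial_sharpes)) * (
        (1 - EULER_GAMMA) * PHI.inv_cdf(1 - 1 / n_trials)
        + EULER_GAMMA * PHI.inv_cdf(1 - 1 / (n_trials * e))
    )

    # Standard error of the Sharpe estimate, adjusted for skew and fat tails.
    std_err = sqrt((1 - skew * best + (kurtosis - 1) / 4 * best ** 2)
                   / (n_obs - 1))
    return PHI.cdf((best - luck) / std_err)


# Made-up Sharpe ratios from a four-point parameter sweep over 101 periods.
sweep = [0.10, 0.05, 0.00, -0.05]
print(round(deflated_sharpe(sweep, n_obs=101), 3))
```

A value near 1 suggests the best variant clears the luck benchmark. More trials or a wider spread of Sharpe ratios raises that benchmark, so the same headline Sharpe earns a lower score.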

Research and education only: nothing is traded and nothing is sold inside Claude. Runs are billed to the same plan and credits as your TextToQuant account.

Tools

  • analyze_conditions
  • cancel_backtest
  • cancel_portfolio_sweep
  • compare_backtests
  • create_scan_alert
  • custom_benchmark
  • delete_indicator
  • delete_scan_alert
  • describe_capabilities
  • diff_iterations
  • edit_backtest
  • explain_grade
  • explain_parse
  • export_pine
  • filter_by_context
  • get_analysis
  • get_backtest
  • get_backtest_data
  • get_candles
  • get_context_trades
  • get_indicator
  • get_indicator_preview
  • get_iterations
  • get_notification_channels

Only use plugins from developers you trust. Anthropic does not control which tools developers make available and cannot verify that they will work as intended or that they won’t change.
