The Economist - Graphs

Polls, charts & insights

Retrieves and visualises data from The Economist’s Trump tracker. The data cover the president’s popularity at national and state level, as well as on individual issues, including the economy, health care and immigration. Results can be broken down by age, education, race and sex. The tool returns the latest figures and analyses trends where time-series data are available.

Tools

  • economist_trump_approval_tracker

Only use plugins from developers you trust. Anthropic does not control which tools developers make available and cannot verify that they will work as intended or that they won’t change.

Notion

Auto-connect

Connect your Notion workspace to search, update, and power workflows across tools

Supabase

Auto-connect

Manage databases, authentication, and storage

vidIQ

Research and create for YouTube, Instagram & TikTok

Small Business

Pre-built workflows to help you run and grow your small business. Supports most of the tools you already use. You approve every step that touches money or customers. Install it, then ask Claude to help you get set up.

Airtable

Bring your structured data to Claude

Cloudflare

Build websites and applications, and manage your Cloudflare account
