The Machine
Anthropic verified
Connects Claude to your own Machine (your to-dos, promises, people, and how you write), with skills that say when and how to use it.
- Made by The Machine
Other plugins
Frontend Design
Anthropic verified
Frontend design skill for UI/UX implementation
Superpowers
Anthropic verified
Core skills library for Claude Code: TDD, debugging, collaboration patterns, and proven techniques
Code Review
Anthropic verified
Automated code review for pull requests using multiple specialized agents with confidence-based scoring
Context7
Anthropic verified
Upstash Context7 MCP server for up-to-date documentation lookup. Connects to Context7's hosted remote MCP server (https://mcp.context7.com/mcp) to pull version-specific documentation and code examples directly from source repositories into your LLM context. No local Node.js or npx is required. Authenticate with Context7 when prompted.
Code Simplifier
Anthropic verified
Agent that simplifies and refines code for clarity, consistency, and maintainability while preserving functionality
Playwright
Anthropic verified
Browser automation and end-to-end testing MCP server by Microsoft. Enables Claude to interact with web pages, take screenshots, fill forms, click elements, and perform automated browser testing workflows.