Theme Examples

An example plugin to read, copy and change. It puts thirty-eight animated backdrops with frosted-glass panels behind the chat in the desktop app, one per project or per session. /custom-theme list names them. Fireworks go off over the theme when Claude says "merged"; /fireworks sets them off by hand.

  • Developer tier: Verified (verified plugins come from developers whose identity Anthropic has verified)
  • Categories: Claude settings

What’s included

register.tsx (hook)

Other plugins

Desktop Commander

MCP server for terminal commands, process management, and file operations across text, code, PDF, DOCX, Excel, images, and structured data.

Plugin Management

Create, customize, and manage plugins tailored to your organization's tools and workflows. Configure MCP servers, adjust plugin behavior, and adapt templates to match how your team works.

Hookify

Easily create hooks that prevent unwanted behaviors, based on analysis of conversation patterns.

Lawve AI

Discover expert-written skills for legal work.

Claude for Microsoft 365 Install

Provision direct cloud access (Vertex AI, Bedrock, Azure AI Foundry, or LLM gateway) for the Claude Office add-in. Generates the customized add-in manifest, walks through Azure admin consent, and writes per-user config via Microsoft Graph extension attributes.

pg-aiguide

Search pg and Tiger docs and learn database skills.
