TheySaid

Run AI-powered usability tests on any live app, prototype, or design and get actionable insights, all from your chat

TheySaid lets you launch AI usability tests against live URLs, Figma prototypes, or designs built in tools like v0, Bolt, and Lovable. AI testers navigate your product, surface friction points, and deliver plain-language findings you can act on immediately. Check test status, explore results and themes, compare results across projects, and dig into individual responses without leaving the conversation. You don't need an existing account: the OAuth flow handles sign-up and workspace creation inline.

Tools

  • channel_breakdown
  • check_design_snapshot
  • company_data
  • contact_detail
  • contact_list
  • cross_project_comparison
  • flag_result
  • generate_chart
  • get_question
  • get_test_results
  • get_test_status
  • insight_video_metadata
  • launch_usability_test
  • list_projects
  • org_documents
  • ping
  • prepare_design_snapshot
  • project_estimated_duration
  • project_overview
  • project_stats
  • propose_usability_test
  • question_breakdown
  • recent_responses
  • relaunch_usability_test

Only use plugins from developers you trust. Anthropic does not control which tools developers make available and cannot verify that they will work as intended or that they won’t change.

Other plugins

Notion

Auto-connect

Connect your Notion workspace to search, update, and power workflows across tools

Small Business

Pre-built small business workflows to help you run and grow your business. Supports most of the tools you already use. You approve every step that touches money or customers. Install it, then ask Claude to help you get onboarded.

Wispr Flow

Auto-connect

Your meetings, notes, and tasks from Wispr Flow, now available to Claude as native context.

Atlassian

Auto-connect

Search, read, and update Jira, Confluence, Bitbucket, Loom, and other Atlassian apps with your existing Atlassian permissions.

Supabase

Auto-connect

Manage databases, authentication, and storage

HubSpot

Auto-connect

CRM context for every answer, insight, and action
