Things (AppleScript)

Claude Desktop Extension for Things, the award-winning personal task manager

This extension connects Claude Desktop to the Things task manager through AppleScript automation, so you can create, manage, and organize your tasks directly from Claude conversations. Features include creating to-dos, projects, areas, and tags, as well as managing your task workflow.
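
To make the AppleScript approach concrete, here is a minimal sketch of how a to-do might be created from a host program on macOS. It is not the extension's actual code. The application name "Things3", the `make new to do` command, and the `name` and `notes` properties are assumptions about the Things scripting dictionary, and all three helper functions are hypothetical.

```python
import subprocess


def applescript_quote(text: str) -> str:
    """Hypothetical helper: return text as an AppleScript string literal."""
    # Escape backslashes first so the ones added for quotes are not doubled.
    escaped = text.replace("\\", "\\\\").replace('"', '\\"')
    return f'"{escaped}"'


def build_add_todo_script(title: str, notes: str = "") -> str:
    """Hypothetical helper: build a script that creates one to-do."""
    # Assumption: Things exposes "name" and "notes" properties on to-dos.
    props = f"{{name:{applescript_quote(title)}, notes:{applescript_quote(notes)}}}"
    # Assumption: the scriptable application is named "Things3".
    return (
        'tell application "Things3"\n'
        f"    make new to do with properties {props}\n"
        "end tell"
    )


def run_applescript(script: str) -> str:
    """Hypothetical helper: run a script with osascript (macOS only)."""
    # Passing an argument list avoids the shell, so no shell quoting is needed.
    result = subprocess.run(
        ["osascript", "-e", script],
        capture_output=True,
        text=True,
        check=True,
    )
    return result.stdout.strip()
```

On a Mac with Things installed, `run_applescript(build_add_todo_script("Buy milk"))` would attempt to create the item. Escaping matters here because titles come from conversation text, and an unescaped quote would end the string literal early.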

Tools

  • add_todo
  • add_project
  • get_areas
  • get_todos
  • get_projects
  • get_inbox
  • get_today
  • get_upcoming
  • get_anytime
  • get_someday
  • get_logbook
  • get_trash
  • get_tags
  • get_tagged_items
  • search_todos
  • search_advanced
  • get_recent
  • update_todo
  • update_project
  • show_item
  • search_items
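
Several of these tools (get_inbox through get_trash) appear to be named after built-in Things lists. As a rough sketch, assuming each one reads the list of the same name, they could share a single script template. The mapping, the application name "Things3", the English list names, the `to dos of list` syntax, and both helper functions are assumptions for illustration; the extension's real tools may work differently and return more fields.

```python
# Assumption: each tool reads the built-in list with the matching English name.
LIST_TOOLS = {
    "get_inbox": "Inbox",
    "get_today": "Today",
    "get_upcoming": "Upcoming",
    "get_anytime": "Anytime",
    "get_someday": "Someday",
    "get_logbook": "Logbook",
    "get_trash": "Trash",
}


def build_list_script(tool_name: str) -> str:
    """Hypothetical helper: build a script returning one title per line."""
    if tool_name not in LIST_TOOLS:
        raise ValueError(f"not a list tool: {tool_name}")
    list_name = LIST_TOOLS[tool_name]
    # Assumption: "Things3" supports reading the to-do names of a named list.
    return (
        'tell application "Things3"\n'
        f'    set todoNames to name of to dos of list "{list_name}"\n'
        "end tell\n"
        # Join the names with newlines so titles containing commas survive.
        "set AppleScript's text item delimiters to linefeed\n"
        "return todoNames as text"
    )


def parse_titles(output: str) -> list:
    """Hypothetical helper: split script output into non-empty titles."""
    return [line for line in output.splitlines() if line]
```

With a fixed lookup table, only known list names reach the generated script, and an unrecognized tool name fails before anything is sent to Things.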

Only use plugins from developers you trust. Anthropic does not control which tools developers make available and cannot verify that they will work as intended or that they won’t change.

Other plugins

Gmail

Draft replies, summarize threads, and search your inbox

By Google

Google Calendar

Manage your schedule and coordinate meetings effortlessly

By Google

Google Drive

Search, read, and upload files instantly

By Google

Shopping by Supraise

Shop Amazon, Walmart, Target, Best Buy, and more in one place: compare prices, find gifts, and pay on Supraise

By Supraise

Microsoft 365

Access SharePoint, OneDrive, Outlook, and Teams directly in Claude

By Anthropic

Rampify

SEO and AI search visibility: site audits, keyword research, Search Console insights, and fix-ready specs for your codebase

By Rampify
