Third Bridge

Expert-led enhanced insights

Seamlessly incorporate critical context and trusted insights from industry experts into your financial and business analysis. Focus on extracting high-quality, reliable information by querying Third Bridge’s extensive, best-in-class Library of expert content and data. Our Model Context Protocol (MCP) integration gives Large Language Models (LLMs) a systematic, secure way to query our database and retrieve insights, streamlining your workflows and improving your output.

Tools

  • third_bridge_content_query
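
To give a rough idea of how an MCP client might reach this tool, here is a minimal sketch that builds the two JSON-RPC messages typically involved: one to list the available tools and one to call a tool by name. Only the tool name comes from this listing. The mcp_request helper is hypothetical, and the tool's arguments, the initialization handshake, transport, and authentication are left out.

```python
import json
from itertools import count

# Each JSON-RPC request needs an id so its response can be matched to it.
_request_ids = count(1)


def mcp_request(method, params=None):
    """Hypothetical helper: serialize one JSON-RPC 2.0 request as a string."""
    message = {"jsonrpc": "2.0", "id": next(_request_ids), "method": method}
    if params is not None:
        message["params"] = params
    return json.dumps(message)


# Step 1: ask the server which tools it offers and what inputs they accept.
list_tools = mcp_request("tools/list")

# Step 2: call the tool by name.
# Fill in "arguments" from the input schema in the tools/list response.
call_tool = mcp_request(
    "tools/call",
    {
        "name": "third_bridge_content_query",
        "arguments": {},
    },
)

print(list_tools)
print(call_tool)
```

In practice the client would read the tool's input schema from the tools/list response and use those argument names.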

Only use plugins from developers you trust. Anthropic does not control which tools developers make available and cannot verify that they will work as intended or that they won’t change.

Intuit QuickBooks

Categorize bank transactions, reconcile accounts, send invoices, and run reports with QuickBooks in Claude.

By Intuit QuickBooks

Intuit Accountant Suite (Beta)

Categorize, reconcile, close, and report on QuickBooks client books. Built for accounting and bookkeeping firms.

By Intuit QuickBooks

Bigdata.com

Financial news, SEC filings, earnings call transcripts, fundamentals, sentiment, market data and stock research for AI, with every answer cited. The sources that move markets.

By RavenPack

PitchBook Premium

PitchBook data, embedded in the way you work.

By PitchBook

Pennylane

Ask Claude about your Pennylane data, with read-only access: invoices, bank transactions, ledger, financial statements, and VAT.

By Pennylane

AnythingMCP

Connect Claude to SAP, weclapp, DATEV, Odoo, Etsy, Shopware, Billbee, Sendcloud, Deutsche Bahn, Telegram, Bundesbank, and 180+ business APIs, or turn any REST, SOAP, GraphQL, or SQL API into MCP tools.

By helpcode.ai
