ThoughtSpot Spotter

Your AI data analyst, from question to trusted insights

From everyday data questions to high-level strategic analyses, Spotter by ThoughtSpot helps business and data teams get answers and insights they can trust, validate, and act on, so everyone can use data to drive the business forward.

Tools

  • check_connectivity
  • create_analysis_session
  • send_session_message
  • get_session_updates
  • create_dashboard

Only use plugins from developers you trust. Anthropic does not control which tools developers make available and cannot verify that they will work as intended or that they won’t change.

Other plugins

Google Cloud BigQuery

BigQuery: Advanced analytical insights for agents

By Google

Notion

Auto-connect

Connect your Notion workspace to search, update, and power workflows across tools

By Notion

Supabase

Auto-connect

Manage databases, authentication, and storage

By Supabase

Airtable

Bring your structured data to Claude

By Airtable

Cloudflare

Build websites and applications, and manage your Cloudflare account

By Cloudflare

Lovable

Auto-connect

Build, iterate, inspect, and deploy Lovable apps

By Lovable
