ThoughtSpot Spottercode

ThoughtSpot developer documentation: search the Visual Embed SDK reference, the REST API v2 reference, and the developer guides

What’s included

  • Spottercode: Connects to spottercode.thoughtspot.app

  • get-developer-docs-reference: Guidance for searching general ThoughtSpot developer documentation
  • get-rest-api-reference: Guidance for working with the ThoughtSpot REST API v2
  • get-visual-embed-sdk-reference: Guidance for embedding ThoughtSpot content in web applications using the Visual Embed SDK

Superpowers

Core skills library for Claude Code: TDD, debugging, collaboration patterns, and proven techniques

Supabase

Auto-connect

Manage databases, authentication, and storage

Vercel

Auto-connect

Analyze, debug, and manage projects and deployments

Context7

Up-to-date docs for LLMs and AI code editors

Cloudflare

Build websites and applications, and manage your Cloudflare account

Playwright

Browser automation and end-to-end testing MCP server by Microsoft. Enables Claude to interact with web pages, take screenshots, fill forms, click elements, and perform automated browser testing workflows.
