Threads Insights - Automations.app

Threads analytics skills for post and account insights, follower growth, audience breakdowns, link attribution, content testing, and organic performance reporting.

  • Developer tier: Verified (verified plugins come from developers whose identity Anthropic has verified)
  • Made by Automations.app
  • Categories: Marketing, Websites

What’s included

  • threads-account-audit: Review an authorized Threads account’s organic analytics when a team asks what is working or why overall performance changed.
  • threads-api-readiness: Prepare or troubleshoot authorized Threads API analytics access, and distinguish permission problems from empty or unavailable data.
  • threads-audience-demographics: Interpret available aggregate Threads audience locations or demographic breakdowns without exposing individual data.
  • threads-content-experiments: Design a bounded organic Threads test for hooks, topics, formats, or calls to action.
  • threads-conversation-quality: Assess whether Threads generated meaningful conversation rather than passive views or likes.
  • threads-discovery-sources: Explain where users discovered Threads content when native Insights shows a source breakdown.

Shopify

Build, manage, and analyze your Shopify store

HubSpot

Auto-connect

CRM context for every answer, insight, and action

Firecrawl

Search and extract web data

Metricool Social Media Management

Schedule posts, analyze, and manage social media with AI

Windsor.ai

Instagram, Meta Ads, Google Ads, Google Analytics, Google Search Console, Google Business Profile, YouTube, TikTok, LinkedIn & 350+ sources. Report on them and manage ads and posts.

Playwright

Browser automation and end-to-end testing MCP server by Microsoft. Enables Claude to interact with web pages, take screenshots, fill forms, click elements, and perform automated browser testing workflows.
