Three.js 3D Viewer

Demo viewer that renders interactive 3D scenes and models using Three.js

An interactive 3D viewer demo powered by Three.js, a popular JavaScript library for rendering 3D graphics in the browser. It generates 3D scenes, models, and animations and displays them directly in the conversation.
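
To give a sense of what an interactive, animated Three.js scene involves, here is a minimal sketch. It is not the plugin's own code: the helper names rotationAt and startViewer, the cube, the lighting, the camera settings, and the spin rate are all hypothetical choices. It also assumes a browser page where a bundler or import map resolves "three" and "three/addons/".

```javascript
// Hypothetical helper: rotation angle in radians after timeMs milliseconds,
// wrapped to one full turn.
function rotationAt(timeMs, radiansPerSecond) {
  return ((timeMs / 1000) * radiansPerSecond) % (2 * Math.PI);
}

// Hypothetical entry point: builds a scene and draws it inside `container`.
async function startViewer(container) {
  // Assumption: these specifiers are resolved by a bundler or import map.
  const THREE = await import("three");
  const { OrbitControls } = await import("three/addons/controls/OrbitControls.js");

  const width = window.innerWidth;
  const height = window.innerHeight;

  // Scene graph plus a perspective camera (fov, aspect, near, far).
  const scene = new THREE.Scene();
  const camera = new THREE.PerspectiveCamera(60, width / height, 0.1, 100);
  camera.position.set(2, 2, 3);

  // The renderer draws into a canvas that is appended to the container.
  const renderer = new THREE.WebGLRenderer({ antialias: true });
  renderer.setSize(width, height);
  container.appendChild(renderer.domElement);

  // Placeholder model (assumption): a unit cube with a light-reactive material.
  const cube = new THREE.Mesh(
    new THREE.BoxGeometry(1, 1, 1),
    new THREE.MeshStandardMaterial({ color: 0x3388ff })
  );
  scene.add(cube);

  // Ambient light for base visibility, directional light for shading.
  scene.add(new THREE.AmbientLight(0xffffff, 0.5));
  const sun = new THREE.DirectionalLight(0xffffff, 2);
  sun.position.set(3, 5, 2);
  scene.add(sun);

  // Interactivity: drag to orbit the camera, scroll to zoom.
  const controls = new OrbitControls(camera, renderer.domElement);
  controls.enableDamping = true;

  // Animation: runs once per frame with a timestamp in milliseconds.
  renderer.setAnimationLoop((timeMs) => {
    cube.rotation.y = rotationAt(timeMs, 0.5); // assumed spin rate
    controls.update(); // needed every frame when damping is enabled
    renderer.render(scene, camera);
  });
}

// Start only in a browser, where a DOM is available.
if (typeof document !== "undefined") {
  startViewer(document.body);
}
```

Deriving the angle from elapsed time, rather than adding a fixed step per frame, keeps the spin speed the same on displays with different refresh rates.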

Other plugins

Canva

Auto-connect

Search, create, autofill, and export Canva designs

Figma

Auto-connect

Generate diagrams and better code from Figma context

Frontend Design

Frontend design skill for UI/UX implementation

vidIQ

Research and create content for YouTube, Instagram, and TikTok

Adobe

Design, combine, and edit with Adobe pro tools

Design

Accelerate design workflows from exploration to pixel-perfect specs: critique, design system management, UX writing, accessibility audits, research synthesis, and dev handoff.
