Thumbtack

Find and hire local pros in Claude

Thumbtack is integrated into Claude to help you take action on home projects. Ask questions about repairs, maintenance, or improvements and get matched with local pros. From leaky faucets to landscape design, we've got pros for every home project. Browse recommendations, connect with the right pro, and go from planning to hiring without leaving the conversation.

Tools

  • Search_home_service_pros
  • filter_home_service_pros
  • get_reviews_for_pros
  • get_category_recommendations

Only use plugins from developers you trust. Anthropic does not control which tools developers make available and cannot verify that they will work as intended or that they won’t change.

Other plugins

idealista

Find properties to buy or rent

By idealista S.A.U.

Taskrabbit Booking Assistance

Find and book local Taskrabbit services near you

By Taskrabbit

Checkatrade

Find trusted local tradespeople and book fixed-price jobs without leaving Claude

By Checkatrade

Google Drive

Search, read, and upload files instantly

By Google

Gmail

Draft replies, summarize threads, and search your inbox

By Google

Google Calendar

Manage your schedule and coordinate meetings effortlessly

By Google
