ThunderPhone

Build, test and run AI phone agents from Claude: create agents, get numbers, place calls, run test suites and campaigns, and review recordings and transcripts.

ThunderPhone is a voice AI platform for phone agents that answer and place real calls. This connector gives Claude access to your ThunderPhone workspace.

What you can do:

- Create an agent from a plain-language description, pick a voice and languages, attach a knowledge base, and deploy it.

- Search for and provision phone numbers, or bring your own SIP/VoIP numbers.

- Generate test scenarios, run simulated calls against a draft, and read per-scenario results before going live.

- Place outbound calls and run campaigns that you can pause or stop.

- Review calls: status, transcript, grade, recording link and exports.

- Import existing agents from Vapi, Retell, ElevenLabs or Bland.

- Check balance and pricing, manage webhooks and integrations, and search the ThunderPhone docs.
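
The "test a draft, read per-scenario results, then go live" workflow above can be sketched as a small gate. This is a minimal sketch, not ThunderPhone's API: the function deploy_if_passing, the run_scenario and deploy callbacks, the pass/fail result type, and the scenario names are all hypothetical, and the rule that every scenario must pass is an assumed policy rather than something the connector is stated to enforce.

```python
from typing import Callable, Iterable


def deploy_if_passing(
    scenarios: Iterable[str],
    run_scenario: Callable[[str], bool],  # hypothetical: one simulated call, True on pass
    deploy: Callable[[], None],           # hypothetical: stands in for deploy_agent
) -> dict[str, bool]:
    """Run every scenario against the draft and deploy only if all of them pass."""
    results = {name: run_scenario(name) for name in scenarios}
    # Assumed policy: an empty suite proves nothing, so it does not deploy either.
    if results and all(results.values()):
        deploy()
    return results


# Made-up outcomes standing in for simulated calls.
outcomes = {"books an appointment": True, "handles a wrong number": False}
deployed: list[str] = []
results = deploy_if_passing(
    outcomes,
    lambda name: outcomes[name],
    lambda: deployed.append("draft-1"),
)
failed = [name for name, ok in results.items() if not ok]
print(failed)    # ['handles a wrong number']
print(deployed)  # []
```

Returning the per-scenario results, rather than a single yes or no, shows which part of the draft needs work before the next run.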

Safety: sign-in uses OAuth 2.1 with scoped access, and every tool is limited to the organization you approve. Deleting an agent or phone number, discarding a draft, and starting a campaign all need a second confirmation step before anything changes. Pausing or stopping a campaign never waits for confirmation. Outbound calling requires consent from the people you call.

Tools

  • add_campaign_contacts
  • add_knowledge_document
  • campaign_action
  • create_agent
  • create_campaign
  • create_integration
  • create_knowledge_base
  • create_mcp_server
  • create_test_scenario
  • create_webhook_endpoint
  • delete_agent
  • delete_phone_number
  • deploy_agent
  • discard_agent_draft
  • duplicate_agent
  • export_calls
  • generate_test_scenarios
  • get_agent
  • get_billing_summary
  • get_call
  • get_call_audio_url
  • get_call_grade
  • get_call_transcript
  • get_campaign_stats
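
Assuming the connector exposes these tools over the Model Context Protocol (MCP), a client would invoke one with a JSON-RPC 2.0 tools/call request. The sketch below only builds such a message; the tool name is from the list above, the helper build_tool_call is the example's own, and the arguments are left empty. The real argument schema would come from the server's tools/list response.

```python
import json


def build_tool_call(request_id: int, tool: str, arguments: dict) -> str:
    """Hypothetical helper: serialize an MCP tools/call request (assumes MCP transport)."""
    return json.dumps({
        "jsonrpc": "2.0",
        "id": request_id,  # echoed back so the client can match the response
        "method": "tools/call",
        "params": {"name": tool, "arguments": arguments},
    })


# Arguments left empty; fill them in from the tool's schema in the tools/list response.
message = build_tool_call(1, "get_call_transcript", {})
print(message)
```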

Only use plugins from developers you trust. Anthropic does not control which tools developers make available and cannot verify that they will work as intended or that they won’t change.
