Thuztra

Teaches Claude Code to use the Thuztra desktop app: check data, scan for look-ahead bias, backtest Python strategies, and read the app's curve-fit verdict honestly. This plugin is a skill only; the workflow requires the Thuztra app (Mac, Windows, or Linux).
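
Look-ahead means a strategy's decision at one bar depends on data from later bars. One generic way to check for it is a truncation test: recompute the signal using only the data available up to each bar and see whether the decision changes. This is a minimal sketch of that idea, not Thuztra's scanner or API; the function names, both strategies, and the prices are hypothetical.

```python
# Assumption: all names and data here are hypothetical, not Thuztra's API.

def trailing_signal(prices):
    """Go long (1) when price exceeds the mean of up to 3 bars ending now."""
    signals = []
    for t, price in enumerate(prices):
        window = prices[max(0, t - 2):t + 1]  # past and current bars only
        signals.append(int(price > sum(window) / len(window)))
    return signals


def leaky_signal(prices):
    """Go long (1) when price exceeds the mean of the whole series."""
    mean = sum(prices) / len(prices)  # includes future bars: look-ahead
    return [int(price > mean) for price in prices]


def find_look_ahead(signal_fn, prices):
    """Return the bars whose decision changes once later bars are hidden."""
    full = signal_fn(prices)
    return [t for t in range(len(prices))
            if signal_fn(prices[:t + 1])[t] != full[t]]


prices = [10, 12, 11, 15, 20, 18]  # illustrative values
print(find_look_ahead(trailing_signal, prices))  # []
print(find_look_ahead(leaky_signal, prices))     # [1]
```

For a deterministic strategy, a flagged bar shows that the signal used future data. An empty result is weaker evidence: a leak may simply not flip any decision on this particular series.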

Other plugins

Frontend Design

Frontend design skill for UI/UX implementation.

Superpowers

Core skills library for Claude Code: TDD, debugging, collaboration patterns, and proven techniques.

Code Review

Automated code review for pull requests, using multiple specialized agents with confidence-based scoring.
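
One way confidence-based scoring can work is to merge what the agents report and surface only high-confidence findings. This is a rough sketch, not the plugin's actual logic: the 0 to 100 scale and the cutoff of 80 match the plugin's confidence scale and default threshold, while the Finding type and the sample findings are the sketch's own.

```python
from dataclasses import dataclass


# The 0-100 scale and the cutoff of 80 match the plugin's scale and default threshold.
@dataclass(frozen=True)
class Finding:
    agent: str
    path: str
    line: int
    confidence: int


def select_findings(findings, cutoff=80):
    """Keep the most confident finding per location, then apply the cutoff."""
    best = {}
    for finding in findings:
        key = (finding.path, finding.line)
        if key not in best or finding.confidence > best[key].confidence:
            best[key] = finding
    return [f for f in best.values() if f.confidence >= cutoff]


reported = [
    Finding("bugs", "app.py", 12, 90),
    Finding("style", "app.py", 12, 60),   # same location, lower confidence
    Finding("history", "db.py", 40, 55),  # below the cutoff
]
kept = select_findings(reported)
print([(f.agent, f.path, f.line) for f in kept])  # [('bugs', 'app.py', 12)]
```

A higher cutoff yields fewer false alarms at the cost of missing some real issues.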

Context7

Upstash Context7 MCP server for up-to-date documentation lookup. Connects to Context7's hosted remote MCP server (https://mcp.context7.com/mcp) to pull version-specific documentation and code examples directly from source repositories into your LLM context. No local Node.js or npx is required. Authenticate with Context7 when prompted.
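
Because the server is hosted, a client entry needs a URL rather than a local command to launch. This minimal sketch builds such an entry as JSON. Only the URL comes from the listing; the "mcpServers" layout, the "context7" key, and the "http" type are assumptions about the client's config format, not the plugin's own configuration.

```python
import json

# Assumption: the key names and the "http" type may differ per MCP client.
config = {
    "mcpServers": {
        "context7": {
            "type": "http",  # remote transport, so no local process to start
            "url": "https://mcp.context7.com/mcp",
        }
    }
}

rendered = json.dumps(config, indent=2)
print(rendered)
```

The entry holds no credentials, since authentication happens when Context7 prompts for it.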

Code Simplifier

Agent that simplifies and refines code for clarity, consistency, and maintainability while preserving functionality.

Playwright

Browser automation and end-to-end testing MCP server by Microsoft. Lets Claude interact with web pages, take screenshots, fill forms, click elements, and run automated browser testing workflows.