Ticket Tailor

Event platform for managing tickets, orders & more

Gives event organisers tools to work with a Ticket Tailor box office account. It covers nearly every aspect of event ticketing, from creating events and issuing tickets to managing orders, discounts, products, and more.

Tools

  • bundle_create
  • bundle_delete
  • bundle_update
  • check_in_create
  • check_ins_get
  • checkout_form_element_by_id_get
  • checkout_form_element_update
  • checkout_form_elements_get
  • checkout_forms_get
  • discount_by_id_get
  • discount_create
  • discount_delete
  • discount_update
  • discounts_get
  • event_by_id_get
  • event_occurrence_by_id_get
  • event_occurrence_create
  • event_occurrence_delete
  • event_occurrence_update
  • event_occurrences_get
  • event_series_by_id_get
  • event_series_create
  • event_series_delete
  • event_series_get
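The tool names above appear to follow a resource-then-action pattern, which can help when deciding which tools to allow. Here is a minimal sketch that splits a sample of those names and separates likely read-only tools from ones that may change data. It assumes the final word of each name is the action and that only "get" leaves data untouched; the listing confirms neither. The helpers split_tool_name and partition_tools are hypothetical and not part of the plugin.

```python
# A sample of names taken from the tool list.
SAMPLE_TOOLS = [
    "check_in_create",
    "discount_by_id_get",
    "discount_create",
    "discount_delete",
    "discount_update",
    "discounts_get",
]

# Assumption: only "get" tools are read-only (inferred from the names alone).
READ_ONLY_ACTIONS = {"get"}


def split_tool_name(name):
    """Hypothetical helper: return (resource, action) for a tool name."""
    # Assumption: the text after the last underscore is the action.
    resource, _, action = name.rpartition("_")
    # Drop the "_by_id" qualifier so lookups share their resource's name.
    if resource.endswith("_by_id"):
        resource = resource[: -len("_by_id")]
    return resource, action


def partition_tools(names):
    """Hypothetical helper: return (read_only, may_modify) lists of names."""
    read_only, may_modify = [], []
    for name in names:
        _, action = split_tool_name(name)
        # Any action not known to be read-only counts as possibly modifying.
        target = read_only if action in READ_ONLY_ACTIONS else may_modify
        target.append(name)
    return read_only, may_modify


read_only, may_modify = partition_tools(SAMPLE_TOOLS)
print(read_only)  # ['discount_by_id_get', 'discounts_get']
```

Treating unrecognised actions as possibly modifying is the cautious default, since a name only hints at what a tool does.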

Only use plugins from developers you trust. Anthropic does not control which tools developers make available and cannot verify that they will work as intended or that they won’t change.

Other plugins

Google Calendar

Manage your schedule and coordinate meetings effortlessly

Microsoft 365

Access SharePoint, OneDrive, Outlook, and Teams directly in Claude

Wispr Flow

Your meetings, notes, and tasks from Wispr Flow, now available as native context for Claude.

ADITUS Evo

ADITUS Evo translates the complexity of modern events into clear insights and makes data-driven decisions easier than ever.

Calendly

Manage scheduling and access meeting recaps

Superhuman Mail

The best email & calendar assistant for Gmail & Outlook
