Ticketmaster

Search Ticketmaster for events and view tickets

The Ticketmaster app puts the world of live entertainment in your hands. It makes it easy to discover upcoming concerts, sports games, and theatrical productions, so you can find events you love and secure your seats in just a few taps.

Tools

  • find_tickets
  • unified_search

Only use plugins from developers you trust. Anthropic does not control which tools developers make available and cannot verify that they will work as intended or that they won’t change.

Other plugins

Google Calendar

Manage your schedule and coordinate meetings effortlessly

By Google

Microsoft 365

Access SharePoint, OneDrive, Outlook, and Teams directly in Claude

By Anthropic

Wispr Flow

Auto-connect

Your meetings, notes, and tasks from Wispr Flow, now available as native context for Claude

By Wispr Flow

StubHub

Find tickets on the world's largest ticket marketplace

By StubHub

Fever Event Discovery

Discover live entertainment events worldwide

By Fever

Calendly

Manage scheduling and access meeting recaps

By Calendly
