TikTok Ads by Markifact

Create, manage, and report on TikTok Ads in Claude. Markifact's TikTok Ads MCP server builds campaigns, ad groups, and ads (video and image); manages budgets, statuses, and targeting; and pulls reports, including GMV Max. Every change waits for your approval before it is applied.
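
The approval step can be pictured as a gate between a proposed change and the account state. This is a minimal sketch of that pattern, not Markifact's implementation: `Change`, `apply_if_approved`, the campaign fields, and the in-memory `campaigns` dict are all hypothetical stand-ins.

```python
from dataclasses import dataclass
from typing import Any, Callable


@dataclass(frozen=True)
class Change:
    """Hypothetical description of one proposed edit to a campaign."""
    campaign_id: str
    field: str
    new_value: Any


def apply_if_approved(
    change: Change,
    campaigns: dict[str, dict[str, Any]],
    approve: Callable[[Change], bool],
) -> bool:
    """Hypothetical gate: write the change only if the user approves it."""
    if not approve(change):
        return False  # rejected: state is left untouched
    campaigns[change.campaign_id][change.field] = change.new_value
    return True


def approve_budget_only(change: Change) -> bool:
    # Stand-in for a human prompt: accept budget edits, reject the rest.
    return change.field == "budget"


# Assumed sample data; not real TikTok Ads fields or IDs.
campaigns = {"c1": {"budget": 50, "status": "paused"}}
proposed = [Change("c1", "budget", 80), Change("c1", "status", "active")]

results = [apply_if_approved(c, campaigns, approve_budget_only) for c in proposed]
print(results)    # [True, False]
print(campaigns)  # {'c1': {'budget': 80, 'status': 'paused'}}
```

Describing each change as data before applying it gives the user something concrete to review, and a rejection needs no rollback.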

Other plugins

Frontend Design

Frontend design skill for UI/UX implementation.

Superpowers

Core skills library for Claude Code: TDD, debugging, collaboration patterns, and proven techniques.

Code Review

Automated code review for pull requests, using multiple specialized agents and confidence-based scoring.
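
In confidence-based scoring, each finding from the agents is scored on a 0 to 100 scale, and only high-confidence ones (default threshold: 80) are posted as comments. This sketch shows that idea: the agent names, the sample findings, and `merge_findings` are the example's own, not the plugin's code.

```python
# Each finding is a (location, message, confidence) tuple in this sketch.
Finding = tuple[str, str, int]


def merge_findings(
    reports: dict[str, list[Finding]], threshold: int = 80
) -> list[Finding]:
    """Collect findings across agents, drop low-confidence items."""
    kept = [
        (location, message, confidence)
        for findings in reports.values()
        for location, message, confidence in findings
        if confidence >= threshold
    ]
    return sorted(kept, key=lambda f: f[2], reverse=True)  # most confident first


# Sample output from two example agents.
reports = {
    "bugs": [("app.py:10", "unchecked None", 70), ("app.py:42", "off-by-one", 95)],
    "style": [("app.py:10", "unchecked None", 85), ("app.py:7", "long line", 30)],
}

merged = merge_findings(reports)
print(merged)
# [('app.py:42', 'off-by-one', 95), ('app.py:10', 'unchecked None', 85)]
```

Raising the threshold trades coverage for fewer false positives.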

Context7

Upstash Context7 MCP server for up-to-date documentation lookup. Connects to Context7's hosted remote MCP server (https://mcp.context7.com/mcp) to pull version-specific documentation and code examples directly from source repositories into your LLM context. No local Node.js or npx is required. Authenticate with Context7 when prompted.
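
Because the server is hosted, a client entry needs a URL rather than a local command to launch. This minimal sketch generates such an entry. Only the URL comes from the listing; the `mcpServers`, `type`, and `url` keys and the `context7` name are assumptions based on a common MCP client config shape, so check your client's documentation.

```python
import json

# URL from the listing; the surrounding keys are an assumed config schema.
config = {
    "mcpServers": {
        "context7": {  # hypothetical entry name
            "type": "http",  # remote server, so no local command to spawn
            "url": "https://mcp.context7.com/mcp",
        }
    }
}

config_json = json.dumps(config, indent=2)
print(config_json)
```

The sketch stores no credentials, since authentication happens when you are prompted.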

Code Simplifier

Agent that simplifies and refines code for clarity, consistency, and maintainability while preserving functionality.

Playwright

Browser automation and end-to-end testing MCP server by Microsoft. Lets Claude interact with web pages, take screenshots, fill forms, click elements, and run automated browser tests.
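
In MCP, each of these browser actions reaches the server as a JSON-RPC 2.0 `tools/call` request. This sketch only builds two such messages and does not send them. The tool names, their arguments, the URL, and the `tool_call` helper are assumptions; a real client would discover the available tools with `tools/list`.

```python
import json
from itertools import count
from typing import Any

_ids = count(1)  # each JSON-RPC request carries its own id


def tool_call(name: str, arguments: dict[str, Any]) -> dict[str, Any]:
    """Hypothetical helper that wraps one action in a tools/call request."""
    return {
        "jsonrpc": "2.0",
        "id": next(_ids),
        "method": "tools/call",
        "params": {"name": name, "arguments": arguments},
    }


# Assumed tool names and arguments: open a page, then capture it.
steps = [
    tool_call("browser_navigate", {"url": "https://example.com"}),
    tool_call("browser_take_screenshot", {}),
]

for step in steps:
    print(json.dumps(step))
```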