TikTok Ads Optimizer - Automations.app

Audit TikTok Ads campaigns, diagnose Pixel and Events API issues, plan Spark Ads and creative tests, and review Smart+, budgets, targeting, and catalog performance. Includes 11 read-only agent skills.

What’s included

  • tiktok-ads-account-audit: Audit TikTok campaign performance and isolate measurement, delivery, creative, or conversion bottlenecks.
  • tiktok-ads-action-plan: Turn verified TikTok campaign findings into an evidence-backed optimization plan and review checklist.
  • tiktok-ads-auction-budget: Review TikTok spend pacing, bids, learning status, and marginal cost before proposing budget changes.
  • tiktok-ads-catalog-commerce: Audit TikTok web/app Catalog Ads and eligible TikTok Shop campaigns without conflating workflows.
  • tiktok-ads-conversion-qa: Diagnose browser/server conversion events, deduplication, attribution, and Pixel/Events API discrepancies.
  • tiktok-ads-creative-retention: Review vertical TikTok ads, interpret video retention, and draft testable hook, proof, and CTA variants.
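
Two of the checks named in this list, browser/server deduplication (tiktok-ads-conversion-qa) and marginal cost (tiktok-ads-auction-budget), can be sketched in a few lines. This is a minimal illustration, not the plugin's code or TikTok's API. The Event fields, both function names, the sample numbers, and the rule that a Pixel event and an Events API event match when they share a name and an event ID are all assumptions.

```python
from dataclasses import dataclass
from typing import Optional


@dataclass(frozen=True)
class Event:
    # Hypothetical record shape, not a TikTok schema.
    source: str              # "pixel" (browser) or "server" (Events API)
    name: str                # e.g. "Purchase"
    event_id: Optional[str]  # assumed shared key between the two sources


def dedup_report(events):
    """Count how browser and server events overlap (hypothetical helper)."""
    # Assumption: same (name, event_id) on both sides means one conversion.
    pixel = {(e.name, e.event_id) for e in events
             if e.source == "pixel" and e.event_id}
    server = {(e.name, e.event_id) for e in events
              if e.source == "server" and e.event_id}
    return {
        "matched": len(pixel & server),
        "pixel_only": len(pixel - server),
        "server_only": len(server - pixel),
        # Events without an ID cannot be matched and may be double-counted.
        "missing_id": sum(1 for e in events if not e.event_id),
    }


def marginal_cpa(spend_before, conv_before, spend_after, conv_after):
    """Extra spend per extra conversion; None if conversions did not rise."""
    extra_conversions = conv_after - conv_before
    if extra_conversions <= 0:
        return None
    return (spend_after - spend_before) / extra_conversions


# Made-up sample data for illustration only.
sample = [
    Event("pixel", "Purchase", "a1"),
    Event("server", "Purchase", "a1"),
    Event("pixel", "Purchase", "a2"),
    Event("server", "Purchase", None),
]
print(dedup_report(sample))
# {'matched': 1, 'pixel_only': 1, 'server_only': 0, 'missing_id': 1}
print(marginal_cpa(1000, 50, 1500, 60))  # 50.0
```

In the sample, average cost per conversion rises only from 20 to 25, while each additional conversion costs 50. That gap is why marginal cost is worth checking before a budget increase.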

Shopify

Build, manage, and analyze your Shopify store.

Metricool Social Media Management

Schedule posts and analyze and manage social media with AI.

Windsor.ai

Report on Instagram, Meta Ads, Google Ads, Google Analytics, Google Search Console, Google Business Profile, YouTube, TikTok, LinkedIn, and 350+ sources, and manage ads and posts.

Small Business

Pre-built workflows to help you run and grow your small business. Supports most of the tools you already use. You approve every step that touches money or customers. Install it, then ask Claude to help you get onboarded.

Windsor.ai for Social Media

Analyze and post organic social content across Instagram, Facebook, TikTok, YouTube, LinkedIn, Threads, and Google Business Profile. Reply to comments and reviews, and update videos and listings.

Realize Plugin

Query Realize campaigns, pull performance reports, and create or update campaigns, ad items, and conversion rules through natural language. Powered by the Realize remote MCP.
