TikTok Ads Skills by PaidSync.ai

TikTok Ads skills: account audit, wasted spend, pixel and Events API check, creative fatigue, campaign build and results recap. Work from your TikTok Ads Manager exports, or live through the bundled PaidSync connector. The skills ask for your approval before making any change.

What’s included

  • Paidsync: Connects to mcp.paidsync.ai

  • tiktok-account-audit: Audits a TikTok Ads Manager account end to end: tracking first, whether each ad group can leave learning on its optimisation event, attribution settings, campaign and ad group structure, budget split,…
  • tiktok-campaign-build: Plans a complete TikTok campaign from a short brief: objective, optimisation event, budget and bid, ad groups with locations, audiences and placements, ads with ad text counted to the limit and the vi…
  • tiktok-creative-fatigue: Finds TikTok ads that are wearing out: compares each ad's first and second half on CPM, CTR (destination), frequency, cost per result and, from exports, hook rate (2-second and 6-second views), comple…
  • tiktok-pixel-events-check: Checks whether TikTok is told about the sales and leads an account optimises for: each key event received by the TikTok Pixel and the Events API, deduplication by event ID, the click ID and customer m…
  • tiktok-results-recap: Writes a plain TikTok Ads results recap for a week, a month or any two periods: cost, conversions, cost per result and return against target and against the previous period, what moved and why, the ca…
  • tiktok-wasted-spend: Finds TikTok ad spend that is not paying back: ad groups and ads with cost but no conversions, cost per result far above target, placements and audiences that only buy cheap views, and budgets spread…
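
The first-half versus second-half comparison described for tiktok-creative-fatigue can be pictured with a minimal sketch. It assumes one row per day for a single ad. The `Day` fields, the function names, the 25% threshold and the sample numbers are all hypothetical, and this is not the skill's own code.

```python
from dataclasses import dataclass


@dataclass
class Day:
    """Hypothetical daily row for one ad (field names are assumptions)."""
    cost: float
    impressions: int
    clicks: int  # destination clicks
    results: int


def metrics(days):
    # Sum the raw counts first, then divide, so busy days weigh more.
    cost = sum(d.cost for d in days)
    impressions = sum(d.impressions for d in days)
    clicks = sum(d.clicks for d in days)
    results = sum(d.results for d in days)
    return {
        "cpm": 1000 * cost / impressions,
        "ctr": clicks / impressions,
        "cost_per_result": cost / results if results else float("inf"),
    }


def worsened(days, threshold=0.25):  # threshold is an assumption
    """Return the metrics that got worse by more than `threshold`."""
    half = len(days) // 2
    if half == 0:
        raise ValueError("need at least two days")
    # With an odd number of days the middle day is left out.
    first, second = metrics(days[:half]), metrics(days[-half:])
    flags = []
    if second["cpm"] > first["cpm"] * (1 + threshold):
        flags.append("cpm")
    if second["ctr"] < first["ctr"] * (1 - threshold):
        flags.append("ctr")
    if second["cost_per_result"] > first["cost_per_result"] * (1 + threshold):
        flags.append("cost_per_result")
    return flags


# Made-up numbers: CPM 5 -> 6, CTR 2.0% -> 1.2%, cost per result 5 -> 10.
sample = [Day(50, 10000, 200, 10)] * 2 + [Day(60, 10000, 120, 6)] * 2
print(worsened(sample))  # ['ctr', 'cost_per_result']
```

Frequency is left out of this sketch because it depends on unique reach, which cannot be recovered by summing daily rows.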
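
Deduplication by event ID, as checked by tiktok-pixel-events-check, relies on the Pixel and the Events API sending the same ID for the same action. A rough way to measure that overlap is sketched here, assuming each event is a dict with hypothetical `event` and `event_id` keys.

```python
def coverage(pixel_events, api_events):
    """Hypothetical helper: count how events overlap between two channels."""
    def keys(rows):
        # Matching key: event ID.
        return {r["event_id"] for r in rows if r.get("event_id")}

    pixel, api = keys(pixel_events), keys(api_events)
    missing = sum(1 for r in pixel_events + api_events if not r.get("event_id"))
    return {
        "both": len(pixel & api),        # seen twice, can be merged
        "pixel_only": len(pixel - api),
        "api_only": len(api - pixel),
        "missing_id": missing,           # nothing to match on
    }


# Made-up events; the names and IDs are placeholders.
pixel_events = [
    {"event": "purchase", "event_id": "order-1"},
    {"event": "purchase", "event_id": "order-2"},
    {"event": "purchase"},
]
api_events = [
    {"event": "purchase", "event_id": "order-1"},
    {"event": "purchase", "event_id": "order-3"},
]
print(coverage(pixel_events, api_events))
# {'both': 1, 'pixel_only': 1, 'api_only': 1, 'missing_id': 1}
```

Events without an ID are counted separately because they are the ones at risk of being counted twice when both channels report them.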
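
The arithmetic behind a recap like the one tiktok-results-recap writes might look as follows. This sketch assumes "return" means revenue divided by cost; the function names, targets and figures are hypothetical.

```python
def summarise(cost, conversions, revenue):
    # Assumption: return = revenue / cost. Expects non-zero cost and conversions.
    return {
        "cost": cost,
        "conversions": conversions,
        "cost_per_result": cost / conversions,
        "return": revenue / cost,
    }


def pct_change(current, baseline):
    """Percent change for every metric present in `baseline`."""
    return {k: round((current[k] / v - 1) * 100, 1) for k, v in baseline.items()}


# Made-up periods and targets.
previous = summarise(cost=1000, conversions=50, revenue=3000)
current = summarise(cost=1200, conversions=48, revenue=3000)
target = {"cost_per_result": 25, "return": 2.0}

print(pct_change(current, previous))
# {'cost': 20.0, 'conversions': -4.0, 'cost_per_result': 25.0, 'return': -16.7}
print(pct_change(current, target))
# {'cost_per_result': 0.0, 'return': 25.0}
```

The two baselines can disagree: in this sample the period is worse than the previous one yet still meets both targets.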
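
Two of the tiktok-wasted-spend checks (cost with no conversions, and cost per result far above target) reduce to a simple filter. In this sketch, "far above" is assumed to mean more than twice the target; that multiple, the row keys and the sample ad groups are hypothetical rather than taken from the skill.

```python
def wasted(rows, target_cost_per_result, multiple=2.0):  # multiple is an assumption
    """Return (name, reason) pairs, highest cost first."""
    limit = target_cost_per_result * multiple
    flagged = []
    for row in sorted(rows, key=lambda r: r["cost"], reverse=True):
        if row["conversions"] == 0:
            # Skip rows that have not yet spent up to the limit.
            if row["cost"] >= limit:
                flagged.append((row["name"], "no conversions"))
        elif row["cost"] / row["conversions"] > limit:
            flagged.append((row["name"], "far above target"))
    return flagged


# Made-up ad groups, target cost per result of 20.
ad_groups = [
    {"name": "a", "cost": 90, "conversions": 0},
    {"name": "b", "cost": 300, "conversions": 5},
    {"name": "c", "cost": 200, "conversions": 10},
    {"name": "d", "cost": 15, "conversions": 0},
]
print(wasted(ad_groups, 20))
# [('b', 'far above target'), ('a', 'no conversions')]
```

Ad group "d" is not flagged: it has spent less than the target cost of a single result, so zero conversions says little about it yet.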