TikTok for Business

Create, manage, and analyze advertising campaigns on TikTok

The TikTok for Business MCP Server is a standardized bridge, built on the Model Context Protocol (MCP), that lets developers and advertisers connect Claude directly to the TikTok Ads platform. It exposes core advertising functions (campaign management, performance reporting, audience configuration, and creative operations) as a set of reliable, production-ready tools, so AI agents can manage, optimize, and report on TikTok advertising through simple, structured instructions.
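
To make "structured instructions" concrete, here is a minimal sketch of the JSON-RPC 2.0 message an MCP client sends to invoke a tool. The envelope follows MCP's tools/call method and the tool name comes from this listing. The helper build_tool_call is this example's own, and ARGUMENT_NAME and ARGUMENT_VALUE are placeholders for the arguments in the tool's input schema.

```python
import json
from itertools import count

# Each JSON-RPC request needs its own id so the client can match the response.
_request_ids = count(1)


def build_tool_call(name: str, arguments: dict) -> dict:
    """Hypothetical helper: wrap a tool invocation in an MCP tools/call request."""
    return {
        "jsonrpc": "2.0",
        "id": next(_request_ids),
        "method": "tools/call",
        "params": {"name": name, "arguments": arguments},
    }


# Replace the placeholder with the arguments from the tool's input schema.
request = build_tool_call(
    "report_integrated_get",
    {
        "ARGUMENT_NAME": "ARGUMENT_VALUE",
    },
)
print(json.dumps(request, indent=2))
```

In practice the MCP client builds and sends this message on the agent's behalf, and it learns the arguments each tool accepts from the input schema the server returns in response to tools/list.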

Tools

  • advertiser_info_get
  • app_info_get
  • app_list_get
  • app_optimization_event_get
  • auth_advertiser_get
  • bc_get
  • catalog_feed_get
  • catalog_get
  • catalog_overview_get
  • catalog_product_get
  • catalog_set_get
  • catalog_video_package_get
  • creative_portfolio_list_get
  • custom_conversion_list_get
  • dmp_custom_audience_list_get
  • dmp_saved_audience_list_get
  • file_image_ad_search
  • file_music_get
  • identity_get
  • identity_video_get
  • page_get
  • pixel_list_get
  • report_integrated_get
  • smart_plus_ad_create

Only use plugins from developers you trust. Anthropic does not control which tools developers make available and cannot verify that they will work as intended or that they won’t change.
