Tiller

Connect to the transactions in your Tiller spreadsheet

This plugin gives Claude access to the transactions in your Tiller spreadsheet so that you can ask questions about your spending.

Tools

  • list_categories
  • list_spreadsheets
  • query_transactions
  • update_transactions

Only use plugins from developers you trust. Anthropic does not control which tools developers make available and cannot verify that they will work as intended or that they won’t change.

Other plugins

Stripe

Payment processing and financial infrastructure tools

By Stripe

[Retiring] Intuit QuickBooks

Retiring January 2027. Send QuickBooks invoices, estimates, and payment links; get reports, bills, customers, leads, payroll, benchmarks, and loans. Move to Intuit QuickBooks to keep working in Claude.

By Intuit QuickBooks

Interactive Brokers (IBKR)

Trade, invest, analyze, and manage global markets

By Interactive Brokers

Era Context

Manage your personal finances using Claude

By Tinwell Labs Inc, DBA Era

PocketSmith Complete Access

Search and categorise transactions, track your budgets, analyse spending trends, forecast your net worth and monitor your cash flow! Work with your live PocketSmith data in plain language.

By PocketSmith Ltd

Intuit Credit Karma

Credit score factors & insights

By Intuit Credit Karma
