Timebase Atlas

Timebase Atlas is the knowledge model for industrial data - a knowledge graph that turns tags, rows and topics from across your plant into a model that people and agents can actually reason over.
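
To make that idea concrete, here is a minimal sketch of scattered sources becoming a graph: each tag, row or topic is attached to a property of a typed entity, and entities are linked by relationships. The Entity class, the FEEDS relationship, the helper function and every name and address are hypothetical; this is not the Atlas schema.

```python
from dataclasses import dataclass, field


@dataclass
class Entity:
    """A typed node (hypothetical structure, not the Atlas schema)."""
    name: str
    entity_type: str
    # Property name -> (source kind, source address).
    properties: dict = field(default_factory=dict)


# Hypothetical raw sources: (owning entity, property, kind, address).
raw_sources = [
    ("Pump1", "flow", "tag", "SiteA.Pump1.Flow"),
    ("Pump1", "manufacturer", "row", "assets/1042"),
    ("Tank1", "level", "topic", "sitea/tank1/level"),
]

entities = {
    "Pump1": Entity("Pump1", "Pump"),
    "Tank1": Entity("Tank1", "Tank"),
}

# Hypothetical relationship: (source entity, type, target entity).
relationships = [("Pump1", "FEEDS", "Tank1")]

# Give each raw source a meaning by attaching it to an entity property.
for owner, prop, kind, address in raw_sources:
    entities[owner].properties[prop] = (kind, address)


def sources_fed_by(name):
    """Return the source addresses of every entity that `name` feeds directly."""
    return [
        address
        for src, rel, dst in relationships
        if src == name and rel == "FEEDS"
        for _kind, address in entities[dst].properties.values()
    ]


print(sources_fed_by("Pump1"))  # ['sitea/tank1/level']
```

A flat tag list alone could not say which signal to watch when Pump1 stops; the relationship is what makes that question answerable.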

What’s included

  • Atlas: Sends data to another service

  • bind-historian-tags: Bind Timebase Atlas properties to Timebase Historian tags - find the tags, match them to instances and properties, work out the binding paths for a whole series, check the property ranges and pins, wr…
  • build-domain: Design and build a Timebase Atlas domain ontology end to end - interview the user, plan entity types, properties, data types and relationships, get approval, write them with the Atlas MCP tools, compi…
  • build-library: Create or extend a shared Timebase Atlas library - reusable entity types, properties, data types, enumerations, relationships and functions that several domains import. Use when the user wants a compa…
  • calculate-properties: Add calculated properties to a Timebase Atlas domain or library - write a function (a typed signature with a C# body), wire it to a property with a Calculated strategy in an instance map, compile, and…
  • connect: Connect Claude Code to a Timebase Atlas MCP server, or fix a connection that is not working. Use when the user wants to add, set up or sign in to Atlas from Claude Code, when no Atlas tools (ListDomai…
  • explain-model: Read a Timebase Atlas domain or library and explain its structure in plain language - the type hierarchy, what each type carries, how types relate, which libraries it builds on, and how it is populate…
  • map-instances: Populate a Timebase Atlas domain with instances by authoring instance maps (.map.json definitions) - equipment, sites, tags and the relationships between them, with static values, live connector bindi…
  • query-atlas: Answer questions about a compiled Timebase Atlas domain by writing and running Cypher with ExecuteCypherQuery - what exists, what is connected to what, upstream and downstream impact traces, current l…
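
Two of these tasks can be sketched in plain Python: matching historian tags to instances and properties (as in bind-historian-tags) and tracing downstream impact (as in query-atlas). The Site.Instance.Property tag convention, the FEEDS relationship, both functions and all sample names are assumptions, and a breadth-first search stands in for the Cypher query that would be passed to ExecuteCypherQuery.

```python
import re
from collections import deque

# Assumed tag naming convention: Site.Instance.Property.
TAG_PATTERN = re.compile(r"^(?P<site>\w+)\.(?P<instance>\w+)\.(?P<prop>\w+)$")


def match_tags(tags, instances):
    """Hypothetical helper: map (instance, property) to a tag, collecting misses."""
    bound, unmatched = {}, []
    for tag in tags:
        m = TAG_PATTERN.match(tag)
        # Bind only when the instance exists and declares that property.
        if m and m["prop"].lower() in instances.get(m["instance"], ()):
            bound[(m["instance"], m["prop"].lower())] = tag
        else:
            unmatched.append(tag)
    return bound, unmatched


def downstream(start, edges):
    """Hypothetical helper: breadth-first list of everything `start` reaches.

    A roughly equivalent Cypher query, assuming a FEEDS relationship:
        MATCH (a {name: 'Pump1'})-[:FEEDS*1..]->(b)
        WHERE b <> a
        RETURN DISTINCT b.name
    """
    seen, order, queue = {start}, [], deque([start])
    while queue:
        node = queue.popleft()
        for nxt in edges.get(node, []):
            if nxt not in seen:  # Skipping visited nodes keeps loops finite.
                seen.add(nxt)
                order.append(nxt)
                queue.append(nxt)
    return order


# Hypothetical sample data.
instances = {"Pump1": {"flow"}, "Tank1": {"level"}}
tags = ["SiteA.Pump1.Flow", "SiteA.Tank1.Level", "SiteA.Pump9.Flow"]
feeds = {"Pump1": ["Tank1"], "Tank1": ["Mixer1"], "Mixer1": ["Tank1"]}

bound, unmatched = match_tags(tags, instances)
print(unmatched)                   # ['SiteA.Pump9.Flow']
print(downstream("Pump1", feeds))  # ['Tank1', 'Mixer1']
```

Returning unmatched tags instead of dropping them leaves a list for a person to resolve, and tracking visited nodes matters because process flows often contain recycle loops.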

  • architect: Designs a Timebase Atlas domain ontology or shared library from a confirmed domain summary or brief. Inspects existing domains and libraries over the Atlas MCP tools, reuses library vocabulary, and re…
  • builder: Executes an approved Timebase Atlas ontology or library plan over the Atlas MCP write tools - creates the domain or library, adds imports, defines entity types, enumerations, properties, data types an…
  • domain-analyst: Turns source material about a domain (a description, interview notes, documents, tag lists, equipment registers, exports) into a structured Timebase Atlas domain summary - entity types, records that a…
  • reviewer: Checks a Timebase Atlas domain or library and reports findings without changing anything. Three uses - before a change (does this plan conflict with or duplicate what already exists), after a change (…
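
The reviewer's before-a-change check (does a plan conflict with or duplicate what already exists) might look something like this read-only sketch. The dictionary layout, the review_plan function, the rules for what counts as a duplicate or a conflict, and the type names are all assumptions, not how the reviewer is implemented.

```python
def review_plan(existing, plan):
    """Hypothetical read-only check of planned types against existing ones.

    Both arguments use an assumed layout: {type name: {property: data type}}.
    """
    findings = []
    for type_name, props in plan.items():
        current = existing.get(type_name)
        if current is None:
            continue  # A brand-new type name has nothing to clash with.
        if current == props:
            # Assumed rule: same name and same properties is a duplicate.
            findings.append(("duplicate", type_name))
            continue
        for prop, data_type in props.items():
            # Assumed rule: same property with another data type is a conflict.
            if prop in current and current[prop] != data_type:
                findings.append(("conflict", f"{type_name}.{prop}"))
    return findings


# Hypothetical existing library and proposed plan.
existing = {"Pump": {"flow": "Double"}, "Tank": {"level": "Double"}}
plan = {
    "Pump": {"flow": "Double"},
    "Tank": {"level": "String"},
    "Mixer": {"speed": "Double"},
}

findings = review_plan(existing, plan)
print(findings)  # [('duplicate', 'Pump'), ('conflict', 'Tank.level')]
```

The function returns findings and never mutates its inputs, which mirrors the split between a reviewer that reports and a builder that writes.
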
