Timebase Historian

Timebase Historian is a time-series historian built for easy adoption, fast industrial data ingestion, and millisecond queries.

What’s included

  • Historian: Sends data to another service

  • analyze-history: Read and analyze process history from the Timebase Historian - trends, averages, minimum and maximum, totals of running or stopped time, when something changed, comparisons between tags or periods, ga…
  • connect: Connect Claude Code to a Timebase Historian MCP server, or fix a connection that is not working. Use when the user wants to add, set up or sign in to the Historian from Claude Code, when no Historian…
  • find-tags: Find datasets and tags in the Timebase Historian and say what they hold - which datasets exist, which tags are in one, what a tag measures, its units and its latest value. Use when the user asks what…
  • manage-tags: Create datasets and add or edit tags in the Timebase Historian - a new dataset with its retention, new tags with their data type, description and units, or changes to an existing tag's details or a da…
  • tag-naming: Read and write Timebase Historian tag names using the industrial ISA conventions - ISA-5.1 instrument identification (FIC-101, TT-205, LAH-301) and the ISA-95 and ISA-88 equipment hierarchy (site, are…
  • write-values: Write time-series values into existing tags in the Timebase Historian - manual readings, lab results, values from a file or a calculation, or test data. Use when the user wants to enter, load, import…
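
To show what the ISA-5.1 names handled by tag-naming encode, here is a minimal sketch that reads one: the first letter gives the measured variable, the succeeding letters give the instrument's functions, and the number identifies the loop. It is not the plugin's implementation. The names `parse_tag` and `InstrumentTag` are hypothetical, the letter tables cover only a small subset of the standard, and the LETTERS-NUMBER shape is an assumption based on the three examples above.

```python
import re
from dataclasses import dataclass

# Subset of ISA-5.1 first letters (the measured variable).
FIRST_LETTER = {"F": "flow", "L": "level", "P": "pressure", "T": "temperature"}

# Subset of ISA-5.1 succeeding letters (functions and function modifiers).
SUCCEEDING_LETTER = {
    "A": "alarm",
    "C": "control",
    "H": "high",
    "I": "indicate",
    "L": "low",
    "T": "transmit",
}

# Assumption: tags look like LETTERS-NUMBER, with no area prefix or suffix.
TAG_PATTERN = re.compile(r"([A-Z])([A-Z]+)-(\d+)")


@dataclass(frozen=True)
class InstrumentTag:
    """Hypothetical container for the parts of an instrument tag."""

    variable: str
    functions: tuple[str, ...]
    loop: str  # kept as text so leading zeros survive


def parse_tag(tag: str) -> InstrumentTag:
    """Hypothetical helper: split a tag into variable, functions and loop."""
    match = TAG_PATTERN.fullmatch(tag)
    if match is None:
        raise ValueError(f"not a LETTERS-NUMBER tag: {tag!r}")
    first, rest, loop = match.groups()
    try:
        variable = FIRST_LETTER[first]
        functions = tuple(SUCCEEDING_LETTER[letter] for letter in rest)
    except KeyError as exc:
        raise ValueError(f"letter {exc} in {tag!r} is outside this subset") from exc
    return InstrumentTag(variable, functions, loop)


if __name__ == "__main__":
    for name in ("FIC-101", "TT-205", "LAH-301"):
        parsed = parse_tag(name)
        print(f"{name}: {parsed.variable}, {' + '.join(parsed.functions)}, loop {parsed.loop}")
    # FIC-101: flow, indicate + control, loop 101
    # TT-205: temperature, transmit, loop 205
    # LAH-301: level, alarm + high, loop 301
```

Two tables are needed because a letter's meaning depends on its position: T means temperature as the first letter of TT-205 and transmit as the second.
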

Supabase

Auto-connect

Manage databases, authentication, and storage

Vercel

Auto-connect

Analyze, debug, and manage projects and deployments

Cloudflare

Build websites and applications, and manage your Cloudflare account

Datadog

Auto-connect

Debug and resolve issues using Datadog telemetry

Sentry

Search, query, and debug errors intelligently

Notion

Auto-connect

Connect your Notion workspace to search, update, and power workflows across tools
