Tineo

Connect Tineo to Claude to review trips, flights, hotels, and activities, and to add or update itinerary details. Organize and share plans with friends in Tineo.

Plan trips with friends and your AI assistant, and keep everything in one place. Tineo brings flights, stays, transport, activities, tickets, and travel documents into a shared itinerary you can build and update as your plans take shape.

The Tineo app is available on iOS, Android, macOS, Windows, and the web!

Looking for a TripIt alternative? Tineo combines travel organization with conversational planning, travel search, and collaboration. Add plans directly, forward booking confirmations, connect a supported email account, or tell Claude or the Tineo assistant what you want to add or change.

Connect Tineo to Claude to:

• Create trips and add or edit itinerary items.

• Search flights, hotels, Airbnb stays, restaurants, and things to do.

• Invite travel companions and assign travelers to individual plans.

• Check flight status and trip weather, generate packing lists, and review expenses.

• Find details across your trips and travel documents.

Plan together in Tineo with shared itineraries, polls, and checklists, so everyone can help shape the trip and keep up with changes.

A Tineo account is required. Changes update only your Tineo itinerary; they do not book, cancel, or change reservations with travel providers, and they do not charge your card.

Learn more at https://tineo.ai

Tools

  • affiliate_program_catalog
  • assistant_airbnb_search_trip
  • assistant_airbnb_search_user
  • audit_travel_documents
  • batch_segment_create
  • diagnose_failed_import
  • discover
  • fetch
  • flight_booking_link
  • flight_quickadd
  • flight_quickadd_lookup
  • flight_route_lookup
  • flight_status_for_segment
  • friend_request_accept
  • friend_request_decline
  • friend_request_resend
  • friend_request_send
  • friend_requests_pending
  • friends_list
  • generate_packing_list
  • get_day_of_travel_brief
  • get_flight_airport_conditions
  • get_flight_change_history
  • get_travel_stats

Only use plugins from developers you trust. Anthropic does not control which tools developers make available and cannot verify that they will work as intended or that they won’t change.
