Tines

Securely deploy MCP servers in Tines in seconds

Build custom Model Context Protocol (MCP) servers securely in Tines. Connect templates, send-to-story workflows, and custom tools, then make them accessible to external MCP clients.

Freshservice

Manage tickets, assets, changes, and IT requests

By Freshworks

Drata

Agentic Trust Management on demand

By Drata Inc.

Sprinto MCP

Manage trust workflows

By Sprinto

Phished

Phished's entire ZIR app at your fingertips, directly in Claude

By Phished BV

Fingerprint

Fraud prevention through device intelligence. Query identification events and manage your Fingerprint workspace to detect bots, account takeovers, and suspicious activity.

By Fingerprint

atlasFindings

Search, investigate, and act on Atlas data

By eSentire
