Tines 3B

Create, test, and ship apps, agents, and automations on Tines 3B without leaving Claude.

Tines 3B is an AI-native platform for building agents, apps, and automations. This connector lets Claude work directly in your 3B tenant through a conversation: it can build, run, and ship workflows, and manage the workspace around them.

You sign in with your own 3B account over OAuth, so Claude acts with your permissions across the spaces you can access.
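
A minimal sketch of what acting with your permissions means: you sign in with your own account over OAuth, so Claude acts across the spaces you can access. The token, user, spaces, and the is_allowed helper are all hypothetical; they illustrate the idea and are not the 3B permission model or API.

```python
# Hypothetical data for illustration only; not the 3B permission model.
# The user signs in with their own account over OAuth.
TOKENS = {"example-token": "alice"}

# The spaces the signed-in user can access.
GRANTS = {
    "alice": {"secops", "finance"},
}


def is_allowed(token: str, space: str) -> bool:
    """Hypothetical check: allow only the spaces the signed-in user can access."""
    user = TOKENS.get(token)
    if user is None:
        return False  # unknown token: no access at all
    return space in GRANTS.get(user, set())


print(is_allowed("example-token", "secops"))   # True
print(is_allowed("example-token", "finance"))  # True
print(is_allowed("example-token", "hr"))       # False
```

In this sketch the connector holds no grants of its own, so it can never do more than the signed-in user.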

Key capabilities:

• Build workflows directly: create a workflow, author and edit its steps, test them by running code in a sandbox, checkpoint your changes, and publish them live. In git-synced spaces, publishing opens a pull request against the connected repository instead.

• Run and debug: trigger workflows and inspect their runs, executions, outputs, and logs.

• Manage connectors and skills: connect steps to third-party apps, test connections, and create or publish reusable Agent Skills.

• Administer and report: manage users, roles, and service accounts, and pull usage and dependency reports.
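
The edit, checkpoint, and publish cycle from the first capability can be sketched as a small model showing where git-synced spaces diverge. The Workflow class, its fields and methods, and the step names are hypothetical rather than the 3B API.

```python
from dataclasses import dataclass, field
from typing import List, Optional


@dataclass
class Workflow:
    """Hypothetical model for illustration only; not the 3B API."""

    git_synced: bool
    draft: List[str] = field(default_factory=list)  # steps being edited
    saved: Optional[List[str]] = None               # last checkpoint, if any
    live: List[str] = field(default_factory=list)   # steps currently published

    def checkpoint(self) -> None:
        # Copy the draft so later edits do not alter the checkpoint.
        self.saved = list(self.draft)

    def publish(self) -> str:
        if self.git_synced:
            # The change publishes as a pull request to the connected repo instead.
            return "pull request"
        self.live = list(self.draft)
        return "live"


# The same edit in a regular space and in a git-synced space.
for synced in (False, True):
    workflow = Workflow(git_synced=synced)
    workflow.draft.append("fetch_alerts")  # hypothetical step name
    workflow.checkpoint()
    print(workflow.publish(), workflow.live)
# live ['fetch_alerts']
# pull request []
```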

Read-only tools can run without per-call confirmation; tools that change or delete data are flagged so that Claude asks for your approval before running them.
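
A minimal sketch of that confirmation rule. The tool names are placeholders, and the call_tool helper and its parameters are hypothetical.

```python
from typing import Callable

# Placeholder name standing in for the read-only tools.
READ_ONLY = {"example_read_tool"}


def call_tool(
    name: str,
    run: Callable[[], str],
    confirm: Callable[[str], bool],
) -> str:
    """Hypothetical gate: ask before any tool not known to be read-only."""
    if name not in READ_ONLY and not confirm(name):
        return "skipped"  # the user declined, so nothing runs
    return run()


def decline(name: str) -> bool:
    # Stand-in for a user who refuses every confirmation prompt.
    return False


print(call_tool("example_read_tool", lambda: "ran", decline))    # ran
print(call_tool("example_delete_tool", lambda: "ran", decline))  # skipped
```

Listing the read-only tools, rather than the ones that change data, keeps this sketch cautious: a tool it does not recognize prompts for confirmation by default.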

Tools

  • bash
  • commit_changes
  • connect_step_to_app
  • create_role
  • create_service_account
  • create_service_account_federation
  • create_skill
  • create_user_group
  • create_workflow
  • deactivate_user
  • delete_oidc_provider
  • delete_role
  • delete_service_account_federation
  • delete_user_group
  • disconnect_step_from_app
  • edit_file
  • execute
  • get_ai_report
  • get_billable_usage_report
  • get_connector_docs
  • get_connectors_report
  • get_dependencies_report
  • get_execution
  • get_execution_logs

Only use plugins from developers you trust. Anthropic does not control which tools developers make available and cannot verify that they will work as intended or that they won’t change.
