Tiniest Cloud

With the Tiniest Cloud connector, you can build unlimited apps, websites, dashboards and reports and put them online, free and secure, right from Claude. Each one comes with sign-in, a database, realtime updates, push notifications, scheduled jobs and AI built in, with no server to set up.

What’s included

  • Tiniest Cloud: Connects to app.tiniest.cloud

  • tiny: Build and deploy apps, websites, dashboards and reports to Tiniest Cloud, which gives each one sign-in, per-user storage, backend functions and an LLM with no keys or configuration. Use when building…
  • tiny-design: How apps, websites, dashboards, presentations and forms built for Tiniest Cloud should look and feel: a direction chosen for the product and its industry, palette and type, layout and balance, motion…

Supabase

Auto-connect

Manage databases, authentication, and storage

Netlify

Create, deploy, manage, and secure websites on Netlify

Lovable

Auto-connect

Build, iterate, inspect, and deploy Lovable apps

Vercel

Auto-connect

Analyze, debug, and manage projects and deployments

Cloudflare

Build websites and applications, and manage your Cloudflare account

Notion

Auto-connect

Connect your Notion workspace to search, update, and power workflows across tools
