Tinydot

Write, edit, review and customize tinydot sites from the tinydot folder on your Mac, or through the tinydot connector anywhere

What’s included

  • Tinydot: Connects to mcp.tinydot.com

  • tinydot-content: Use when working with tinydot sites, pages, markdown content, wikilinks, embeds, frontmatter, or site customization. Activates for any tinydot content editing or publishing task.
  • tinydot-sites: Use when the person works on their tinydot sites and the tinydot folder is not on this computer (Claude on the web or a phone, Cowork). Makes and changes sites through the tinydot connector at mcp.tin…

  • /customize: Change a site's settings and look (settings.json for menus, lists and pages; root index.md frontmatter for its template's colors)
  • /draft: Create a new page in a tinydot site
  • /edit: Edit an existing page in a tinydot site
  • /import: Import an external website into a tinydot site
  • /review: Review site content for issues and improvements
  • /sites: List tinydot sites with their URLs and page counts

Google Drive

Search, read, and upload files instantly

Microsoft 365

Access SharePoint, OneDrive, Outlook, and Teams directly in Claude

Slack

Auto-connect

Send messages, create canvases, and fetch Slack data

Notion

Auto-connect

Connect your Notion workspace to search, update, and power workflows across tools

Atlassian

Auto-connect

Search, read, and update Jira, Confluence, Bitbucket, Loom, and other Atlassian apps with your existing Atlassian permissions

Shopify

Build, manage, and analyze your Shopify store
