TinyFish

The complete web toolkit for your agent. Search the web and get answers in milliseconds. Fetch any URL and get clean Markdown back. Send a browser agent to navigate sites, fill forms, and extract structured data. Spin up a headless browser when you need full programmatic control.
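
To give a feel for programmatic control, here is a minimal sketch that attaches Playwright to an already running remote Chrome over CDP (the protocol the tinyfish-browser skill names) and reads a page title. It assumes you already have a CDP endpoint for the session; how TinyFish hands that endpoint to you is not shown. The `CDP_URL` variable, the `read_title` helper, and the example URL are hypothetical names chosen for illustration.

```python
import os


def read_title(browser, url):
    """Hypothetical helper: open `url` in a new tab and return its title."""
    # Reuse the remote browser's existing context if it has one.
    context = browser.contexts[0] if browser.contexts else browser.new_context()
    page = context.new_page()
    try:
        page.goto(url)
        return page.title()
    finally:
        page.close()  # close the tab even if navigation fails


def main():
    # Assumption: the session's CDP endpoint is supplied via CDP_URL.
    endpoint = os.environ.get("CDP_URL")
    if not endpoint:
        print("Set CDP_URL to a Chrome DevTools Protocol endpoint.")
        return

    # Imported here so the helper above loads without Playwright installed.
    from playwright.sync_api import sync_playwright

    with sync_playwright() as p:
        browser = p.chromium.connect_over_cdp(endpoint)
        try:
            print(read_title(browser, "https://example.com"))
        finally:
            browser.close()


if __name__ == "__main__":
    main()
```

Because the script connects to an existing browser instead of launching one, the page logic is the same whether Chrome runs locally or in the cloud.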

What’s included

  • doctor: Diagnose and repair your TinyFish setup (MCP registration, auth, and connectivity). Runs the TinyFish CLI's own doctor for the config checks, then does the one thing the CLI cannot: proving this harn…
  • feedback: File structured feedback about TinyFish, such as bug reports, confusing setup steps, missing features, or a doctor diagnostic report. Creates a GitHub issue on tinyfish-io/tinyfish-cookbook with the user's a…
  • tinyfish-authenticated: Automate websites the user is logged into, using TinyFish Browser Context Profiles and Vault credentials. Use when a task needs a signed-in session: log in to an authenticated website, account portal…
  • tinyfish-automation: Default browser automation and web automation with TinyFish: a goal-driven agent that acts on websites in a live cloud browser. Use when a task needs a real browser to act on a site: navigate websites…
  • tinyfish-browser: Create a remote stealth Chrome session with TinyFish and control it over CDP. Use when the task needs programmatic browser control from code: writing or running Playwright, Puppeteer, or Selenium scr…
  • tinyfish-monitor: Monitor website changes on any web page, or track a topic across the web over time, with TinyFish Monitors. Set up a recurring monitor on a URL for price tracking, a price drop, availability and resto…
  • tinyfish-research: Default, free web search and page reading with TinyFish, faster and more token-efficient than built-in search and fetch. Search the web for current information, news articles, or research papers, with…
  • tinyfish-web: Pick the right TinyFish tool for a web task. Use when a request involves the live web: searching, reading pages, extracting data, filling forms, automating a site, working in a logged-in app, or watc…
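
Choosing between these skills can be sketched as a small decision function built from the descriptions above. The `WebTask` fields, the `pick_skill` name, and the priority order are this example's own.

```python
from dataclasses import dataclass


@dataclass(frozen=True)
class WebTask:
    """Hypothetical summary of what a web request needs."""
    recurring: bool = False    # watch a page or topic over time
    needs_login: bool = False  # requires a signed-in session
    scripted: bool = False     # driven from Playwright, Puppeteer, or Selenium code
    interactive: bool = False  # must act on a site (navigate, fill forms)


def pick_skill(task: WebTask) -> str:
    """Return a skill name, checking more specific needs first."""
    if task.recurring:
        return "tinyfish-monitor"
    if task.needs_login:
        return "tinyfish-authenticated"
    if task.scripted:
        return "tinyfish-browser"
    if task.interactive:
        return "tinyfish-automation"
    # Read-only search and page reading fall through to the default.
    return "tinyfish-research"


print(pick_skill(WebTask()))                                    # tinyfish-research
print(pick_skill(WebTask(interactive=True, needs_login=True)))  # tinyfish-authenticated
```

Checking for a login before general interaction means that, in this sketch, a form inside an account portal goes to the skill that carries the signed-in session.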

Google Drive

Search, read, and upload files instantly

Microsoft 365

Access SharePoint, OneDrive, Outlook, and Teams directly in Claude

Slack

Auto-connect

Send messages, create canvases, and fetch Slack data

Notion

Auto-connect

Connect your Notion workspace to search, update, and power workflows across tools

Atlassian

Auto-connect

Search, read, and update Jira, Confluence, Bitbucket, Loom, and other Atlassian apps with your existing Atlassian permissions

Shopify

Build, manage, and analyze your Shopify store
