Tinyphone

Tinyphone keeps only the apps you choose on a kid's or a parent's iPhone. Ask Claude to see or change any phone's mode, apps, websites and Apple settings, and to find a lost phone. Claude asks you before it deletes, erases, restarts or updates a phone, removes a passcode, turns on Lost Mode or invites someone. One phone is free; more phones and your own modes need Tinyphone Pro, a single payment. You need Tinyphone for Mac on macOS 27.
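
The ask-first rule above amounts to a confirmation gate: the listed actions wait for a yes. Here is a minimal sketch of that rule. The action labels, `run_action`, `confirm` and `perform` are hypothetical names for illustration, not Tinyphone's or Claude's actual tools.

```python
from typing import Callable

# Actions the description says Claude asks about first.
# The string labels are hypothetical, not real Tinyphone tool names.
NEEDS_CONFIRMATION = frozenset({
    "delete", "erase", "restart", "update",
    "remove_passcode", "turn_on_lost_mode", "invite",
})


def run_action(
    action: str,
    phone: str,
    confirm: Callable[[str], bool],       # hypothetical: asks the person, True means yes
    perform: Callable[[str, str], None],  # hypothetical: carries out the action
) -> bool:
    """Run the action, asking first if it is on the list. Return True if it ran."""
    if action in NEEDS_CONFIRMATION and not confirm(f"OK to {action} ({phone})?"):
        return False  # the person declined, so nothing is changed
    perform(action, phone)
    return True
```

In this sketch, erasing a phone does nothing unless the person says yes.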

What’s included

  • Tinyphone: Connects to mcp.tinyphone.app

  • tinyphone-cannot-do: What Tinyphone cannot do, so an assistant says so instead of pretending. Use when the person asks Tinyphone to set up a phone from the chat, read messages, photos or where someone is, arrange the Home…
  • tinyphone-compare: Tinyphone compared with Screen Time, Assistive Access, kid phones (Gabb, Bark Phone, Pinwheel, Troomi), Jitterbug for an older parent, and dumb phones (Light Phone, Wisephone, Punkt): where each works…
  • tinyphone-family-members: The people who manage a family's phones in Tinyphone: a second parent, a grandparent or a sitter helping, their roles, and inviting someone. Use when the person wants someone else to manage or help wi…
  • tinyphone-focus-phone: Your own iPhone, or an old one from a drawer, as a phone with fewer apps through Tinyphone: Essentials, Dumbphone or iPod, and another mode for a while when you need it. Use when someone wants a dumb…
  • tinyphone-guided-access: Guided Access on iPhone and iPad when it fails: why it will not start (outside an app, the Accessibility Shortcut, the iOS 26 "Guided Access Unavailable" reports), will not end, or lets go after a res…
  • tinyphone-lost-phone: A lost or stolen iPhone that Tinyphone manages: locking it with a message, making it ring, seeing where it is, unlocking it when found, or erasing it. Use when a phone is lost, left somewhere, stolen,…

Supabase

Auto-connect

Manage databases, authentication, and storage

Vercel

Auto-connect

Analyze, debug, and manage projects and deployments

Cloudflare

Build websites and applications, and manage your Cloudflare account

Netlify

Create, deploy, manage, and secure websites on Netlify.

Datadog

Auto-connect

Debug and resolve issues using Datadog telemetry

Desktop Commander

MCP server for terminal commands, process management, and file operations across text, code, PDF, DOCX, Excel, images, and structured data.
