Tinysend

Write, send and follow your tinysend newsletters.

  • Developer tier: Verified. Verified plugins come from developers whose identity Anthropic has verified.
  • Made by: system operator

What’s included

  • Tinysend: Connects to mcp.tinysend.com

  • tinysend-newsletters: See how tinysend newsletters and issues performed, start a newsletter, write and edit drafts, send an issue, and add, import or remove subscribers. Use when the person asks about their newsletters, their i…
  • tinysend-onboarding: Get started with tinysend: find the newsletters this connection may use, offer to start one when there are none, and explain what sending does. Use when the person first connects tinysend, asks what it can do,…

Other plugins

Gmail

Draft replies, summarize threads, and search your inbox

Microsoft 365

Access SharePoint, OneDrive, Outlook, and Teams directly in Claude

Slack

Auto-connect

Send messages, create canvases, and fetch Slack data

ClickUp

Auto-connect

Project management and collaboration for teams and agents

Small Business

Pre-built workflows to help you run and grow your small business. Supports most of the tools you already use. You approve every step that touches money or customers. Install it, then ask Claude to help you get onboarded.

Marketing

Create content, plan campaigns, and analyze performance across marketing channels. Maintain brand voice consistency, track competitors, and report on what's working.
