Titan Email

Your email, calendar, tasks, and contacts, all accessible to Claude through Titan's secure Model Context Protocol (MCP) integration.

Titan MCP connects Claude to your Titan business email account. Claude can search and read your mail, reply and send on your behalf, check availability and book meetings, manage your to-do list, and organize your inbox with labels.

What Titan MCP can access: Claude can read your email (search, open messages and threads, browse folders and labels), your calendar availability, your tasks, and your contacts. Claude can also make changes: send and reply to email, create calendar events with invites, create and complete tasks, create folders and labels, set up mail filter rules, and apply labels to messages. Sending email and creating events notify other people, so review these before approving them. Availability depends on your Titan plan, which varies by provider. See the documentation for details.
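
To illustrate how calendar availability can be turned into a meeting time, here is a minimal sketch that scans busy intervals for the first gap that is long enough. It assumes busy time arrives as (start, end) pairs; the function name first_free_slot, that data shape, and the sample times are hypothetical, not Titan's actual response format or Claude's scheduling logic.

```python
from datetime import datetime, timedelta


def first_free_slot(busy, day_start, day_end, duration):
    """Hypothetical helper: return the earliest (start, end) gap, or None."""
    cursor = day_start  # earliest time not yet known to be busy
    for start, end in sorted(busy):
        # The gap ends at the next busy block or at the end of the day.
        if min(start, day_end) - cursor >= duration:
            return cursor, cursor + duration
        # max() handles overlapping busy blocks.
        cursor = max(cursor, end)
    # Check the time left after the last busy block.
    if day_end - cursor >= duration:
        return cursor, cursor + duration
    return None


def at(hour, minute=0):
    """Build a time on an arbitrary sample date (assumption)."""
    return datetime(2025, 1, 6, hour, minute)


# Assumed shape and sample data for busy intervals.
busy = [(at(9), at(10)), (at(9, 30), at(11)), (at(11, 15), at(12))]
slot = first_free_slot(busy, at(9), at(17), timedelta(minutes=30))
print(slot[0].strftime("%H:%M"))  # prints 12:00
```

The 15-minute gap at 11:00 is skipped because it is shorter than the requested 30 minutes. Finding a slot only reads data; creating the event is the step that notifies other people.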

Titan MCP uses OAuth 2.0. Claude never receives your Titan password, and you can set each tool to Always allow, Needs approval, or Blocked in Claude's connector settings.
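
The three per-tool settings can be pictured as a gate in front of each tool call. The sketch below is only a rough model of that behavior: the names Permission, may_run, and ask_user and the sample policy are the example's own, not how Claude implements its connector settings.

```python
from enum import Enum


class Permission(Enum):
    """The three settings offered for each tool."""
    ALWAYS_ALLOW = "Always allow"
    NEEDS_APPROVAL = "Needs approval"
    BLOCKED = "Blocked"


# Hypothetical policy: free searching, reviewed invites, no filter rules.
policy = {
    "searchMsgs": Permission.ALWAYS_ALLOW,
    "insertEvent": Permission.NEEDS_APPROVAL,
    "createRule": Permission.BLOCKED,
}


def may_run(tool, policy, ask_user):
    """Hypothetical gate: return True if the tool call may proceed."""
    setting = policy[tool]
    if setting is Permission.ALWAYS_ALLOW:
        return True
    if setting is Permission.BLOCKED:
        return False
    # Only "Needs approval" prompts the user.
    return ask_user(tool)


def decline(tool):
    """Stand-in for a user who rejects every prompt."""
    return False


print(may_run("searchMsgs", policy, decline))   # prints True
print(may_run("insertEvent", policy, decline))  # prints False
```

Setting tools that notify other people to Needs approval keeps a review step before anything leaves your account.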

Tools

  • completeTask
  • createFolder
  • createLabel
  • createRule
  • createTask
  • getBusySlots
  • getCalendarList
  • getCompletedTasks
  • getCurrentTime
  • getFolderMsgs
  • getFolders
  • getLabelMsgs
  • getLabelThreads
  • getLabels
  • getMsgBody
  • getRecurringRules
  • getRules
  • getTaskList
  • getThreadMsgs
  • getThreads
  • insertEvent
  • lookupContacts
  • searchMsgs
  • searchThreads
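
In MCP, a client invokes a tool by name with a JSON-RPC 2.0 tools/call request. As a minimal sketch, the code below builds such a request for one of the tools listed above. The helper build_tool_call is hypothetical; the real argument schema for each Titan tool would come from the server's tools/list response.

```python
import json


def build_tool_call(request_id, tool, arguments):
    """Hypothetical helper: serialize an MCP tools/call request."""
    return json.dumps({
        "jsonrpc": "2.0",
        "id": request_id,  # lets the client match the response to this call
        "method": "tools/call",
        "params": {"name": tool, "arguments": arguments},
    })


# Arguments are left empty here; fill them in from the tool's schema.
message = build_tool_call(1, "searchMsgs", {})
print(message)
```

This only builds the message; transport and OAuth authorization are left out.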

Only use plugins from developers you trust. Anthropic does not control which tools developers make available and cannot verify that they will work as intended or that they won’t change.

Other plugins

ClickUp

Auto-connect

Project management & collaboration for teams & agents

By ClickUp

Wispr Flow

Auto-connect

Your meetings, notes, and tasks from Wispr Flow, now available to Claude as native context.

By Wispr Flow

Gmail

Draft replies, summarize threads, & search your inbox

By Google

Microsoft 365

Access SharePoint, OneDrive, Outlook, and Teams directly in Claude

By Anthropic

Slack

Auto-connect

Send messages, create canvases, and fetch Slack data

By Slack

Notion

Auto-connect

Connect your Notion workspace to search, update, and power workflows across tools

By Notion
