tldraw

Let Claude sketch, draw, and diagram with you

Draw and diagram while you work with tldraw and Claude. Ask for a flowchart, architecture diagram, wireframe, or mind map, and it appears on the canvas. Edit the drawing, and Claude sees your changes in real time and can build on them, refine them, or use them as a starting point for other tasks.

Tools

  • diagram_drawing_read_me
  • create_shapes
  • update_shapes
  • delete_shapes
  • read_checkpoint
  • save_checkpoint

Only use plugins from developers you trust. Anthropic does not control which tools developers make available and cannot verify that they will work as intended or that they won’t change.

Other plugins

Canva

Auto-connect

Search, create, autofill, and export Canva designs

By Canva

Figma

Auto-connect

Generate diagrams and better code from Figma context

By Figma

vidIQ

Research and create for YouTube, Instagram & TikTok

By vidIQ

Adobe

Design, combine, and edit with Adobe pro tools

By Adobe Inc.

Miro

Access and create new content on Miro boards

By Miro

HyperFrames by HeyGen

Edit videos and build motion effects, hooks, and captions with Claude

By HeyGen Technologies
