tl;dv - AI Note Taker & Meeting Recorder: Transcripts, Summaries & Meeting Minutes

Meeting transcripts, notes & action items in Claude

Ask Claude about any meeting tl;dv has recorded. tl;dv is an AI notetaker and meeting recorder for Google Meet, Zoom and Microsoft Teams. This connector gives Claude read access to what tl;dv has already captured: meeting transcripts, AI notes, summaries and highlights from your own calls and from calls shared across your team and company.

Ask Claude to pull meeting minutes, extract action items and decisions, draft follow-ups, or search your meeting history by topic, client or speaker.

You can use tl;dv to:

Pull a meeting transcript:

"Get the transcript from yesterday's product sync."

Summarize a meeting:

"What were the action items from the Acme kickoff call?"

Search across meetings:

"Find every meeting where we discussed the pricing change."

Catch up on calls you missed:

"Give me the notes from the three calls I missed while I was out."

Write meeting minutes:

"Turn Monday's steering committee call into formatted minutes."

Jump to the highlights:

"What were the key moments in the Northwind demo?"

Draft a follow-up email:

"Draft a follow-up to Northwind based on the demo call."

Review sales calls:

"What objections came up across our discovery calls this quarter?"

Track customer requests:

"Which customers asked for SSO in the last 60 days?"

Prep for your next meeting:

"What did we promise Acme on the last two calls?"

Follow a deal end to end:

"Summarize every call in the Contoso deal from first touch to now."

Write up user interviews:

"Pull the themes from this month's customer interviews."

Recap a standup or team meeting:

"What did the team commit to in Tuesday's standup?"

Prep a 1:1 or performance review:

"Summarize my 1:1s with Dani over the last quarter."

Turn a webinar or training call into notes:

"Key points from Thursday's onboarding session."

Screen recruiting interviews:

"Compare how each candidate answered the design question."

Tools

  • get-meeting-metadata
  • get-meeting-notes
  • get-meeting-transcript
  • get-user-profile
  • search-meetings

Only use plugins from developers you trust. Anthropic does not control which tools developers make available and cannot verify that they will work as intended or that they won’t change.
