Todoist

Search, complete, and manage your tasks in Todoist

Let Claude help you manage your productivity and time blocking by searching, completing, and managing your tasks in Todoist.

Tools

  • add-comments
  • add-projects
  • add-sections
  • add-tasks
  • complete-tasks
  • delete-object
  • fetch
  • fetch-object
  • find-activity
  • find-comments
  • find-completed-tasks
  • find-project-collaborators
  • find-projects
  • find-sections
  • find-tasks
  • find-tasks-by-date
  • get-overview
  • list-workspaces
  • manage-assignments
  • project-management
  • project-move
  • search
  • update-comments
  • update-projects
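
The tool names mostly follow a verb-first pattern, which hints at which tools only look up data and which may change it. The sketch below sorts the list on that basis. It assumes the leading word of a name reflects what the tool does; the listing gives only names, so this is a heuristic rather than documented behavior. READ_VERBS and looks_read_only are hypothetical names introduced for illustration.

```python
# Tool names copied from the listing.
TOOLS = [
    "add-comments", "add-projects", "add-sections", "add-tasks",
    "complete-tasks", "delete-object", "fetch", "fetch-object",
    "find-activity", "find-comments", "find-completed-tasks",
    "find-project-collaborators", "find-projects", "find-sections",
    "find-tasks", "find-tasks-by-date", "get-overview", "list-workspaces",
    "manage-assignments", "project-management", "project-move", "search",
    "update-comments", "update-projects",
]

# ASSUMPTION (hypothetical): names starting with these verbs only read data.
READ_VERBS = {"fetch", "find", "get", "list", "search"}


def looks_read_only(name: str) -> bool:
    """Hypothetical helper: guess from the first word of the tool name."""
    first_word = name.split("-", 1)[0]
    return first_word in READ_VERBS


# Anything not recognized as a read is treated as possibly modifying data.
read_tools = [t for t in TOOLS if looks_read_only(t)]
write_tools = [t for t in TOOLS if not looks_read_only(t)]

print(len(read_tools), "likely read-only")   # 13 likely read-only
print(len(write_tools), "may modify data")   # 11 may modify data
```

Unrecognized prefixes, such as project-management, fall into the "may modify data" group, which is the more cautious default when only the name is known.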

Only use plugins from developers you trust. Anthropic does not control which tools developers make available and cannot verify that they will work as intended or that they won’t change.

Atlassian

Auto-connect

Search, read, and update Jira, Confluence, Bitbucket, Loom, and other Atlassian apps with your existing Atlassian permissions.

By Atlassian

HubSpot

Auto-connect

CRM context for every answer, insight, and action

By HubSpot

Linear

Auto-connect

Manage issues, projects & team workflows in Linear

By Linear (Linear Orbit, Inc.)

Asana

Auto-connect

Connect to Asana to coordinate tasks, projects, and goals

By Asana

ClickUp

Auto-connect

Project management & collaboration for teams & agents

By ClickUp

monday.com

Auto-connect

monday.com project management & CRM for projects, tasks, portfolios, boards, workflows, milestones, dependencies, forms, dashboards, cross-project portfolio status, and critical paths.

By monday.com
