Toffu

Your AI marketing teammate: pulls analytics and runs ad campaigns across Google, Meta, LinkedIn, and more.

Toffu connects Claude to a company's marketing stack: ad accounts (Google Ads, Meta Ads, LinkedIn Ads, and others), analytics, content channels, and marketing memory.

Read-only tools: get_account_context, query_campaign_performance, list_entities, list_campaigns / list_ad_sets / list_ads, api_request (reads only; writes are refused), creative_report, account_health, get_task_result.

Tools that can make changes, and how each is confirmed:

- propose_* tools (propose_change, propose_create_campaign, propose_update_ad_set, propose_write, ...) store the change and return a preview. Nothing reaches the ad account.

- apply_change and apply_write each run one stored proposal. The apply call is the confirmation: the client makes it after showing the user the preview, and the server runs only what it was asked to apply. undo_change reverts an applied change within 24 hours.

- All writes are off until a workspace owner or admin turns on MCP write access in Toffu, and server-side budget limits are enforced on every apply call.

- send_message hands a task to the Toffu agent for analysis, reports and drafts. It cannot change ad accounts, publish content, send messages or edit Toffu settings; it returns any proposed change as a draft for the user to apply with propose_* and apply_change.
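
The propose, apply, and undo flow above can be sketched as a small in-memory model. This is an illustration, not Toffu's server code: the `Workspace` and `Proposal` classes, their method signatures, the budget limit value, and the example campaign are hypothetical.

```python
# Hypothetical model of a propose/apply/undo flow; not Toffu's implementation.
import itertools
from dataclasses import dataclass
from typing import Optional

UNDO_WINDOW_SECONDS = 24 * 60 * 60  # undo is allowed within 24 hours


@dataclass
class Proposal:
    campaign: str
    new_budget: float
    old_budget: Optional[float] = None  # recorded at apply time, used by undo
    applied_at: Optional[float] = None
    undone: bool = False


class Workspace:
    def __init__(self, budgets, budget_limit):
        self.budgets = dict(budgets)      # stands in for the live ad account
        self.budget_limit = budget_limit  # stands in for the server-side budget limits
        self.write_access = False         # off until an owner or admin enables it
        self._proposals = {}
        self._ids = itertools.count(1)

    def propose(self, campaign, new_budget):
        """Store the change and return a preview; the account is untouched."""
        preview = f"{campaign}: {self.budgets[campaign]} -> {new_budget}"
        proposal_id = next(self._ids)
        self._proposals[proposal_id] = Proposal(campaign, new_budget)
        return proposal_id, preview

    def apply(self, proposal_id, now):
        """Run exactly one stored proposal; this call is the confirmation."""
        if not self.write_access:
            raise PermissionError("write access is off")
        proposal = self._proposals[proposal_id]
        if proposal.applied_at is not None:
            raise ValueError("proposal already applied")
        if proposal.new_budget > self.budget_limit:
            raise ValueError("budget limit exceeded")
        proposal.old_budget = self.budgets[proposal.campaign]
        proposal.applied_at = now
        self.budgets[proposal.campaign] = proposal.new_budget

    def undo(self, proposal_id, now):
        """Restore the previous value if still inside the undo window."""
        if not self.write_access:
            raise PermissionError("write access is off")
        proposal = self._proposals[proposal_id]
        if proposal.applied_at is None or proposal.undone:
            raise ValueError("nothing to undo")
        if now - proposal.applied_at > UNDO_WINDOW_SECONDS:
            raise ValueError("undo window has passed")
        self.budgets[proposal.campaign] = proposal.old_budget
        proposal.undone = True


# Usage with a hypothetical campaign; timestamps are plain seconds.
ws = Workspace({"spring_sale": 100}, budget_limit=500)
ws.write_access = True  # an owner or admin turns on write access
pid, preview = ws.propose("spring_sale", 150)
print(preview)          # prints "spring_sale: 100 -> 150"
ws.apply(pid, now=0)    # made only after the user has seen the preview
ws.undo(pid, now=3600)  # one hour later, inside the window
```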

Tools

  • apply_change
  • creative_report
  • get_account_context
  • get_task_result
  • propose_change
  • query_campaign_performance
  • send_message
  • undo_change

Only use plugins from developers you trust. Anthropic does not control which tools developers make available and cannot verify that they will work as intended or that they won’t change.
