Together AI Skills

Agent Skills for the Together AI platform: inference, training, embeddings, audio, video, images, function calling, and infrastructure

  • Installs: 568

The skills cover serverless chat completions, image and video generation, fine-tuning, batch inference, evaluations, sandboxes, dedicated endpoints, and GPU clusters.
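
As a rough picture of the serverless chat completions these skills deal with, here is a minimal sketch that builds such a request using only the standard library. The endpoint URL, the OpenAI-style request and response fields, and the TOGETHER_API_KEY variable are assumptions not stated on this page; the model name and both helper functions are hypothetical.

```python
import json
import os
import urllib.request

# Assumption: endpoint URL and OpenAI-style schema; verify against the official docs.
API_URL = "https://api.together.xyz/v1/chat/completions"


def build_chat_request(model, prompt, api_key):
    """Hypothetical helper: build (but do not send) a single-turn chat request."""
    body = {"model": model, "messages": [{"role": "user", "content": prompt}]}
    return urllib.request.Request(
        API_URL,
        data=json.dumps(body).encode("utf-8"),
        headers={
            "Authorization": f"Bearer {api_key}",
            "Content-Type": "application/json",
        },
        method="POST",
    )


def send(request):
    """Hypothetical helper: send the request and return the first reply's text."""
    with urllib.request.urlopen(request, timeout=30) as response:
        payload = json.load(response)
    # Assumption: replies are found under choices[0].message.content.
    return payload["choices"][0]["message"]["content"]


# Hypothetical model name; the environment variable name is also an assumption.
request = build_chat_request(
    "example-org/example-model",
    "Say hello.",
    os.environ.get("TOGETHER_API_KEY", "placeholder-key"),
)
print(request.get_method(), request.full_url)
```

Building and sending are kept separate so the payload can be inspected without a network call; with a real key and model name, send(request) would perform the call.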

Other plugins

Frontend Design

Frontend design skill for UI/UX implementation

Superpowers

Core skills library for Claude Code: test-driven development (TDD), debugging, collaboration patterns, and proven techniques

Code Review

Automated code review for pull requests using multiple specialized agents with confidence-based scoring
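
With confidence-based scoring, each finding is scored on a 0 to 100 confidence scale and only high-confidence ones (default threshold: 80) are posted as comments. The sketch below illustrates that general idea and is not the plugin's implementation: the Finding type, the merge rule, and the sample data are all hypothetical.

```python
from dataclasses import dataclass


@dataclass(frozen=True)
class Finding:
    """Hypothetical record for one issue reported by one review agent."""
    agent: str
    location: str
    message: str
    confidence: int  # scale: 0 to 100


def filter_findings(findings, threshold=80):  # 80 is the plugin's default threshold
    """Merge duplicate reports, drop low-confidence ones, sort highest first."""
    best = {}
    for finding in findings:
        key = (finding.location, finding.message)
        # When agents report the same issue, keep the most confident report.
        if key not in best or finding.confidence > best[key].confidence:
            best[key] = finding
    kept = [f for f in best.values() if f.confidence >= threshold]
    return sorted(kept, key=lambda f: f.confidence, reverse=True)


# Hypothetical sample data from three agents.
reports = [
    Finding("bugs", "app.py:10", "possible None dereference", 75),
    Finding("security", "app.py:10", "possible None dereference", 90),
    Finding("style", "app.py:22", "unclear variable name", 40),
    Finding("security", "db.py:5", "SQL built by string concatenation", 95),
]
kept = filter_findings(reports)
for f in kept:
    print(f.confidence, f.location, f.message)
```

Raising the threshold trades fewer false positives for a higher chance of missing a real issue.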

Context7

Upstash Context7 MCP server for up-to-date documentation lookup. Connects to Context7's hosted remote MCP server (https://mcp.context7.com/mcp) to pull version-specific documentation and code examples directly from source repositories into your LLM context. No local Node.js or npx is required. Authenticate with Context7 when prompted.
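
To show why no local runtime is needed, here is a minimal sketch of a client configuration entry for a hosted server: it holds a URL rather than a command to launch. Only the URL comes from the description above; the mcpServers, type, and url keys and the server name are assumptions about the client's config format, and the helper is hypothetical.

```python
import json


def remote_server_config(name, url):
    """Hypothetical helper: describe a remote MCP server reached over HTTP."""
    # Assumption: the client reads "mcpServers" entries with "type" and "url" keys.
    return {"mcpServers": {name: {"type": "http", "url": url}}}


# The URL is from the listing; the name "context7" is an arbitrary label.
config = remote_server_config("context7", "https://mcp.context7.com/mcp")
print(json.dumps(config, indent=2))
```

No credentials appear in the entry, since the listing says authentication happens when prompted.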

Code Simplifier

Agent that simplifies and refines code for clarity, consistency, and maintainability while preserving functionality

Playwright

Browser automation and end-to-end testing MCP server by Microsoft. Enables Claude to interact with web pages, take screenshots, fill forms, click elements, and perform automated browser testing workflows.
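
MCP clients invoke server tools with JSON-RPC 2.0 tools/call messages, so a browser workflow can be pictured as a sequence of such calls. The sketch below only builds the messages and omits the initialization handshake and the transport. The tool names and their arguments are assumptions to check against the server's tools/list response, and the helper is hypothetical.

```python
import json


def tool_call(request_id, name, arguments):
    """Hypothetical helper: build one MCP tools/call JSON-RPC request."""
    return {
        "jsonrpc": "2.0",
        "id": request_id,
        "method": "tools/call",
        "params": {"name": name, "arguments": arguments},
    }


# Assumption: tool names and argument keys; confirm them with tools/list.
steps = [
    ("browser_navigate", {"url": "https://example.com"}),
    ("browser_take_screenshot", {}),
]

# Give each request a unique id so responses can be matched to requests.
messages = [tool_call(i, name, args) for i, (name, args) in enumerate(steps, start=1)]
for message in messages:
    print(json.dumps(message))
```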