Toggl Time Tracker

Track time and pull reports from Toggl Track: start and stop timers, log hours, and get weekly summaries.

  • Developer tier: Verified. Verified plugins come from developers whose identity Anthropic has verified.

What’s included

toggl (Skill): Track time and pull reports from Toggl Track. Use this skill whenever the user wants to start a timer, stop a timer, log time, check what's running, see time reports, or anything related to time track…

Other integrations

Atlassian

Auto-connect

Search, read, and update Jira, Confluence, Bitbucket, Loom, and other Atlassian apps with your existing Atlassian permissions.

HubSpot

Auto-connect

Bring HubSpot CRM context to every answer, insight, and action.

Linear

Auto-connect

Manage issues, projects, and team workflows in Linear.

Asana

Auto-connect

Connect to Asana to coordinate tasks, projects, and goals.

ClickUp

Auto-connect

Project management and collaboration for teams and agents.

monday.com

Auto-connect

Project management and CRM on monday.com, covering projects, tasks, portfolios, boards, workflows, milestones, dependencies, forms, dashboards, cross-project portfolio status, and critical paths.
