Token Efficiency Audit

SOSA Level 3 plugin that audits and optimizes token usage across skills, scheduled tasks, plugins, and MCP connectors. Enforces the Orchestrated pillar's efficiency requirements (O6).

What’s included

  • token-efficiency-audit: Run a comprehensive token-efficiency audit on Claude usage patterns. Identify input/output token waste, context-window inefficiency, and low cache-hit rates, and surface 11 standard optimization patterns…
  • token-efficiency-expert
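
To make "low cache-hit rates" concrete, here is a minimal sketch of how such a check could work. It is not the plugin's own code. It assumes usage records with three input-token counters (uncached, written to cache, read from cache) and defines the hit rate as the share of input tokens read from cache. The `Usage` class, its field names, both functions, the 0.5 threshold, and the sample figures are all hypothetical.

```python
from dataclasses import dataclass


@dataclass
class Usage:
    """Hypothetical record of the input tokens for one request."""
    uncached: int     # tokens processed without the cache
    cache_write: int  # tokens written to the cache
    cache_read: int   # tokens served from the cache


def cache_hit_rate(records):
    """Assumed definition: cache reads divided by all input tokens."""
    total = sum(r.uncached + r.cache_write + r.cache_read for r in records)
    if total == 0:
        return 0.0  # avoid dividing by zero when there is no usage
    return sum(r.cache_read for r in records) / total


def low_cache_sources(usage_by_source, threshold=0.5):
    """Return sorted names of sources below the (assumed) threshold."""
    return sorted(
        name
        for name, records in usage_by_source.items()
        # Skip sources with no records; there is nothing to audit.
        if records and cache_hit_rate(records) < threshold
    )


# Hypothetical source names and token counts, for illustration only.
usage = {
    "daily-report-task": [Usage(200, 0, 800), Usage(100, 100, 800)],
    "search-connector": [Usage(900, 0, 100)],
}
print(low_cache_sources(usage))  # prints ['search-connector']
```

Summing tokens before dividing, rather than averaging per-request rates, keeps a few small requests from hiding a large uncached one.
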

Supabase

Auto-connect

Manage databases, authentication, and storage

Vercel

Auto-connect

Analyze, debug, and manage projects and deployments

Netlify

Create, deploy, manage, and secure websites on Netlify.

Atlassian

Auto-connect

Search, read and update Jira, Confluence, Bitbucket, Loom and other Atlassian apps with your existing Atlassian permissions.

Superpowers

Core skills library for Claude Code: TDD, debugging, collaboration patterns, and proven techniques

Linear

Auto-connect

Manage issues, projects, and team workflows in Linear
