Tomba MCP Server

MCP server for the Tomba email finder and verification API

This Model Context Protocol (MCP) server integrates with the Tomba.io API to find and verify email addresses, enrich contact information, and discover phone numbers. Its tools, resources, and prompts support lead generation, email verification, and contact enrichment.

Tools

  • domain_search
  • email_finder
  • email_verifier
  • email_enrichment
  • author_finder
  • linkedin_finder
  • phone_finder
  • phone_validator
  • email_count
  • similar_finder
  • technology_finder
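
As a rough illustration of how a client might invoke one of these tools, here is a minimal sketch that builds an MCP tools/call request, which is a JSON-RPC 2.0 message. The tool names come from the list above. The build_tool_call helper is hypothetical, and the arguments are left empty.

```python
import json

# Tool names as listed for the Tomba MCP server.
TOMBA_TOOLS = {
    "domain_search", "email_finder", "email_verifier", "email_enrichment",
    "author_finder", "linkedin_finder", "phone_finder", "phone_validator",
    "email_count", "similar_finder", "technology_finder",
}


def build_tool_call(request_id: int, name: str, arguments: dict) -> str:
    """Hypothetical helper: serialize an MCP tools/call request as JSON."""
    # Reject names that are not in the listed tool set before building the message.
    if name not in TOMBA_TOOLS:
        raise ValueError(f"unknown Tomba tool: {name}")
    message = {
        "jsonrpc": "2.0",
        "id": request_id,  # lets the client match the response to this request
        "method": "tools/call",
        "params": {"name": name, "arguments": arguments},
    }
    return json.dumps(message)


# Fill in the arguments from the tool's input schema.
request = build_tool_call(1, "email_verifier", {})
print(request)
```

The sketch only builds the message and does not send it. In practice, an MCP client would first complete the initialization handshake, then read each tool's input schema from a tools/list response to get the argument names.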

Only use plugins from developers you trust. Anthropic does not control which tools developers make available and cannot verify that they will work as intended or that they won’t change.
