Tomorrow.io Weather MCP App

Interactive weather, air quality, pollen, and wildfire-risk widgets powered by Tomorrow.io, with live forecasts and conditions for any location, right inside Claude.

Tomorrow.io Weather Widgets brings rich, interactive weather visualizations straight into your Claude conversations. Ask about the weather, air quality, pollen, or wildfire risk anywhere in the world and get a live, at-a-glance widget instead of a wall of text.

Available widgets:

• Weather Forecast — current conditions plus a 6-day outlook for any location

• Weather Summary — a quick snapshot with a 24-hour natural-language forecast and a today-vs-yesterday comparison

• Multi-Location Weather — compare current conditions across up to 6 cities side by side

• Air Quality Index (AQI) — current air quality alongside weather, ideal for deciding whether to head outside

• Multi-Location Air Quality — compare AQI across up to 6 locations

• Pollen Forecast — tree, grass, and weed pollen levels for allergy planning

• Pollutant Breakdown — detailed concentrations of PM2.5, PM10, O₃, NO₂, CO, and SO₂

• Fire Risk Index — wildfire danger (Fire Weather Index) and wind conditions across up to 6 locations

Every widget is powered by Tomorrow.io's global weather intelligence platform, uses real-time data, and works for any location you name. Just ask something like "What's the weather in Tokyo?", "Compare air quality in LA and Beijing", or "Is there wildfire risk near me?", and Claude renders the right widget automatically.

Tools

  • tio_mcp_apps_list_widgets
  • tio_mcp_apps_show_aqi_6
  • tio_mcp_apps_show_aqi_mini
  • tio_mcp_apps_show_aqi_pollen
  • tio_mcp_apps_show_aqi_pollutant
  • tio_mcp_apps_show_current_6
  • tio_mcp_apps_show_fire
  • tio_mcp_apps_show_summary
  • tio_mcp_apps_show_upcoming

Only use plugins from developers you trust. Anthropic does not control which tools developers make available and cannot verify that they will work as intended or that they won’t change.
