TomTom Maps

TomTom maps, routing, geocoding & traffic data

The TomTom Maps MCP Server simplifies geospatial development by exposing TomTom's location services, including search, routing, traffic, and dynamic map rendering. Native modules come bundled.

Tools

  • tomtom-geocode
  • tomtom-reverse-geocode
  • tomtom-fuzzy-search
  • tomtom-poi-search
  • tomtom-nearby
  • tomtom-poi-categories
  • tomtom-area-search
  • tomtom-ev-search
  • tomtom-search-along-route
  • tomtom-routing
  • tomtom-reachable-range
  • tomtom-ev-routing
  • tomtom-traffic
  • tomtom-dynamic-map
  • tomtom-data-viz
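
MCP clients invoke tools like these by name, using JSON-RPC 2.0 messages. Here is a minimal sketch of how a client might build those messages, using the standard MCP `tools/list` and `tools/call` methods. The tool names come from the list above. The helper `build_tool_call` is hypothetical and `<argument-name>` is a placeholder, since this listing does not give each tool's parameters. The sketch only builds the messages and does not connect to a server.

```python
import json

# Tool names copied from the listing above.
TOMTOM_TOOLS = frozenset({
    "tomtom-geocode", "tomtom-reverse-geocode", "tomtom-fuzzy-search",
    "tomtom-poi-search", "tomtom-nearby", "tomtom-poi-categories",
    "tomtom-area-search", "tomtom-ev-search", "tomtom-search-along-route",
    "tomtom-routing", "tomtom-reachable-range", "tomtom-ev-routing",
    "tomtom-traffic", "tomtom-dynamic-map", "tomtom-data-viz",
})


def build_tool_call(request_id: int, name: str, arguments: dict) -> str:
    """Hypothetical helper: serialize an MCP tools/call request as JSON."""
    if name not in TOMTOM_TOOLS:
        # Catch typos locally instead of sending an unknown tool name.
        raise ValueError(f"unknown tool: {name}")
    return json.dumps({
        "jsonrpc": "2.0",
        "id": request_id,
        "method": "tools/call",
        "params": {"name": name, "arguments": arguments},
    })


# Request asking the server to describe its tools and their input schemas.
list_request = json.dumps({"jsonrpc": "2.0", "id": 1, "method": "tools/list"})

# Placeholder: replace <argument-name> with a name from the tool's inputSchema.
geocode_request = build_tool_call(2, "tomtom-geocode", {"<argument-name>": "Amsterdam"})

print(list_request)
print(geocode_request)
```

In a real session, the client would read each tool's `inputSchema` from the `tools/list` response to learn the actual argument names.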

Only use plugins from developers you trust. Anthropic does not control which tools developers make available and cannot verify that they will work as intended or that they won’t change.

Atlassian

Auto-connect

Search, read and update Jira, Confluence, Bitbucket, Loom and other Atlassian apps with your existing Atlassian permissions.

By Atlassian

Supabase

Auto-connect

Manage databases, authentication, and storage

By Supabase

Vercel

Auto-connect

Analyze, debug, and manage projects and deployments

By Vercel

Linear

Auto-connect

Manage issues, projects & team workflows in Linear

By Linear (Linear Orbit, Inc.)

Context7

Up-to-date docs for LLMs and AI code editors

By Context7

Cloudflare

Build websites and applications, and manage your Cloudflare account

By Cloudflare
