ToolUniverse

Democratizing AI scientists with ToolUniverse

  • Developer tier: Verified. Verified plugins come from developers whose identity Anthropic has verified.

What’s included

Github.com (Connector, runs on your computer)

Other plugins

Google Drive

Search, read, and upload files instantly

Gmail

Draft replies, summarize threads, and search your inbox

Google Calendar

Manage your schedule and coordinate meetings effortlessly

Microsoft 365

Access SharePoint, OneDrive, Outlook, and Teams directly in Claude

Canva

Auto-connect

Search, create, autofill, and export Canva designs

Slack

Auto-connect

Send messages, create canvases, and fetch Slack data
