ToolUniverse

ToolUniverse: An ecosystem for democratizing AI scientists with 600+ scientific tools.

ToolUniverse is an ecosystem for creating AI scientist systems from any large language model (LLM). It standardizes how LLMs interact with tools, integrating more than 600 machine learning models, datasets, APIs, and scientific packages for data analysis, knowledge retrieval, and experimental design. This bundle exposes ToolUniverse's capabilities through the Model Context Protocol (MCP), so AI assistants can call these tools to perform complex scientific tasks.
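
As a rough illustration of what standardized tool access over MCP can look like, here is a minimal sketch of the two JSON-RPC methods an assistant uses to discover tools (`tools/list`) and run them (`tools/call`). It is not ToolUniverse's implementation: the `gc_content` tool, the `TOOLS` registry, and the `handle` function are hypothetical, and transport, initialization, and schema validation are left out.

```python
import json


def gc_content(sequence):
    """Hypothetical tool: fraction of G and C bases in a DNA sequence."""
    seq = sequence.upper()
    return (seq.count("G") + seq.count("C")) / len(seq)


# Hypothetical registry (assumption, not a ToolUniverse structure): every tool
# is described the same way, whatever model, dataset, or API sits behind it.
TOOLS = {
    "gc_content": {
        "description": "Compute the GC fraction of a DNA sequence",
        "inputSchema": {
            "type": "object",
            "properties": {"sequence": {"type": "string"}},
            "required": ["sequence"],
        },
        "run": gc_content,
    },
}


def handle(raw):
    """Hypothetical dispatcher: one JSON-RPC request in, one response out."""
    request = json.loads(raw)
    reply = {"jsonrpc": "2.0", "id": request["id"]}
    method = request["method"]

    if method == "tools/list":
        # Advertise names, descriptions, and schemas, but not the callables.
        reply["result"] = {"tools": [
            {"name": name,
             "description": tool["description"],
             "inputSchema": tool["inputSchema"]}
            for name, tool in TOOLS.items()
        ]}
    elif method == "tools/call":
        params = request["params"]
        tool = TOOLS.get(params["name"])
        if tool is None:
            reply["error"] = {"code": -32602, "message": "Unknown tool"}
        else:
            try:
                output = tool["run"](**params.get("arguments", {}))
                text, failed = str(output), False
            except Exception as exc:
                # Tool failures go in the result so the model can see them.
                text, failed = str(exc), True
            reply["result"] = {
                "content": [{"type": "text", "text": text}],
                "isError": failed,
            }
    else:
        reply["error"] = {"code": -32601, "message": "Method not found"}
    return json.dumps(reply)


# Example call with a made-up sequence.
response = json.loads(handle(json.dumps({
    "jsonrpc": "2.0",
    "id": 1,
    "method": "tools/call",
    "params": {"name": "gc_content", "arguments": {"sequence": "ATGC"}},
})))
print(response["result"]["content"][0]["text"])  # prints 0.5
```

Because each tool in this sketch is described by a name, a description, and an input schema, adding another tool means adding a registry entry, while the way the model discovers and calls tools stays the same.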

Other plugins

Google Drive

Search, read, and upload files instantly

Gmail

Draft replies, summarize threads, and search your inbox

Google Calendar

Manage your schedule and coordinate meetings effortlessly

Microsoft 365

Access SharePoint, OneDrive, Outlook, and Teams directly in Claude

Canva

Auto-connect

Search, create, autofill, and export Canva designs

Slack

Auto-connect

Send messages, create canvases, and fetch Slack data
