TopCounsel by The L Suite

Outside counsel recommendations from in-house counsel

Find the right outside counsel for your specific matter using insights and rankings from The L Suite, the leading community of 5,000+ in-house counsel. Our proprietary ranking algorithm is driven by aggregated member sentiment, each outside counsel's speaking engagements and content, evidence of expertise that outside counsel provide, interviews with outside counsel, and other internal datasets. Learn more at topcounsel.ai and lsuite.co.

Tools

  • find_outside_counsel

Only use plugins from developers you trust. Anthropic does not control which tools developers make available and cannot verify that they will work as intended or that they won’t change.

Docusign

Intelligent, secure contract management by Docusign

By Docusign

Legal Data Hunter

Search 23M+ legal docs in 160+ jurisdictions.

By GoodLegal

CourtListener

Legal research across millions of court records

By Free Law Project

iManage Work

Governed knowledge. AI ready.

By iManage LLC

Ironclad Contracts

Plain-language search to get contract answers faster and manage your contractual obligations

By Ironclad, Inc.

CoCounsel Legal

Thomson Reuters CoCounsel Legal, in Claude

By Thomson Reuters
