TouchDesigner

Build and refine TouchDesigner projects with Claude. TouchDesigner must be installed, with the tdmcp.tox component running in it. Claude gets full control of the project you allow: it writes and runs Python inside TouchDesigner on your computer, and that code can reach your files, the network, and other programs.
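
To give a sense of what such a script can look like, here is a minimal sketch that creates a chain of operators, spaces them out, and wires them in series. It is not the plugin's actual code: the helper names plan_positions and build_chain and the 200-unit spacing are hypothetical, and it assumes TouchDesigner's create, nodeX, nodeY, and inputConnectors members behave as documented.

```python
def plan_positions(op_types, start_x=0, start_y=0, spacing=200):
    """Hypothetical helper: one (x, y) network position per operator, in a row."""
    # The 200-unit spacing is an assumed value, chosen only for readability.
    return [(start_x + i * spacing, start_y) for i in range(len(op_types))]


def build_chain(container, op_types):
    """Hypothetical helper: create operators in a COMP and wire them in series."""
    created = []
    for op_type, (x, y) in zip(op_types, plan_positions(op_types)):
        # Assumes container is a TouchDesigner COMP, which provides create().
        node = container.create(op_type)
        node.nodeX, node.nodeY = x, y
        if created:
            # Feed the previous operator into this one's first input.
            node.inputConnectors[0].connect(created[-1])
        created.append(node)
    return created
```

Inside TouchDesigner, a call such as build_chain(op('/project1'), [lfoCHOP, mathCHOP, nullCHOP]) would build a three-operator chain, assuming a component exists at /project1.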

What’s included

  • Tdmcp: Runs on your computer

  • td-build-planning: Plan TouchDesigner builds by scouting networks, choosing operators, allocating positions, and phasing the work. Use before any multi-operator build.
  • td-chop-family: Build CHOP chains for audio, LFOs, animation, and data-driven control. Use when creating CHOPs or driving parameters from CHOPs.
  • td-colab: Collaborative mode, in which Claude is a thinking partner in TouchDesigner, not a builder. Load when Claude is sliding into auto-building or the collaborative frame needs a reset.
  • td-comp-architecture: Component design, covering baseCOMPs, extensions, custom parameters, parent shortcuts, and modularity. Use when creating COMPs or structuring projects.
  • td-dat-family: DAT operations, covering table data, Python callbacks, parameter execute, and CHOP execute. Use when creating or populating any DAT.
  • td-general: Core TouchDesigner conventions and the skill map, covering workflow phases, naming, paths, tool preferences, and universal pitfalls. Load FIRST on any TouchDesigner task, before any other td- skill.
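
The CHOP and DAT skills in this list meet when a channel drives a parameter through a callback. The following is a minimal sketch of a CHOP Execute DAT script, not taken from the skills themselves. The remap helper, the channel name chan1, the target operator geo1, and both value ranges are assumptions, and the DAT is assumed to have its Value Change toggle on.

```python
def remap(value, in_low, in_high, out_low, out_high):
    """Hypothetical helper: linearly map value between ranges, with clamping."""
    t = (value - in_low) / (in_high - in_low)
    t = min(max(t, 0.0), 1.0)  # Clamp so the result stays in the output range.
    return out_low + t * (out_high - out_low)


def onValueChange(channel, sampleIndex, val, prev):
    """Called by a CHOP Execute DAT when a watched channel changes value."""
    # 'chan1' and 'geo1' are assumed names; op() exists only inside TouchDesigner.
    if channel.name == 'chan1':
        # Assumes the input swings from -1 to 1; map it to a Y offset of 0 to 2.
        op('geo1').par.ty = remap(val, -1.0, 1.0, 0.0, 2.0)
    return
```

For a plain continuous mapping like this one, a Math CHOP plus a parameter reference or export is often simpler; a callback tends to pay off when the response needs conditional logic.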

Figma

Generate diagrams and better code from Figma context

Adobe

Design, combine, and edit with Adobe pro tools

Design

Accelerate design workflows: critique, design system management, UX writing, accessibility audits, research synthesis, and dev handoff. From exploration to pixel-perfect specs.

Small Business

Pre-built workflows to help you run and grow your small business. Supports most of the tools you already use. You approve every step that touches money or customers. Install it, then ask Claude to help you get onboarded.

Miro

Access and create new content on Miro boards

Google Drive

Search, read, and upload files instantly
