Tournament Bracket Maker

Give Claude the teams or players and get a printable tournament bracket: a straight knockout, or a knockout preceded by a group stage with tables. The bracket can be left empty to fill in by hand, or include byes, times, courts and the results so far.
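
Byes appear in a knockout when the number of entrants is not a power of two. As a minimal sketch of how such a draw could be laid out, the code pads the field to the next power of two and uses conventional seeded placement, so the top seeds receive the byes. The seeding rule and the function name `first_round` are assumptions for illustration, not the plugin's own method.

```python
def first_round(teams):
    """Hypothetical helper: pair teams for round one of a knockout.

    Assumption: `teams` is ordered by seed, strongest first.
    A pair whose second entry is None is a bye.
    """
    n = len(teams)
    if not 2 <= n <= 64:
        raise ValueError("expected 2 to 64 teams or players")

    # Smallest power of two that holds every entrant; size - n slots are byes.
    size = 1 << (n - 1).bit_length()

    # Assumed conventional seeding: each time the bracket doubles, pair every
    # seed with the seed that makes their sum equal the new size plus one.
    order = [1]
    while len(order) < size:
        total = 2 * len(order) + 1
        order = [s for seed in order for s in (seed, total - seed)]

    # Seeds beyond the number of entrants become empty slots.
    slots = [teams[s - 1] if s <= n else None for s in order]
    return list(zip(slots[0::2], slots[1::2]))


for home, away in first_round(["A", "B", "C", "D", "E", "F"]):
    print(f"{home} has a bye" if away is None else f"{home} vs {away}")
```

With six entrants the bracket has eight slots, so A and B get byes while D plays E and C plays F. This placement also keeps the top two seeds in opposite halves, so they can only meet in the final.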

What’s included

  • Pagespool for Graphviz: Connects to api.pagespool.com

  • tournament-bracket-maker: Use when someone organizes a tournament, cup, playoff or game night and wants the bracket, the knockout or elimination draw, or the plan of who plays whom, for 2 to 64 teams or players in any sport or…

Google Drive

Search, read, and upload files instantly

Microsoft 365

Access SharePoint, OneDrive, Outlook, and Teams directly in Claude

Slack

Auto-connect

Send messages, create canvases, and fetch Slack data

Notion

Auto-connect

Connect your Notion workspace to search, update, and power workflows across tools

Atlassian

Auto-connect

Search, read and update Jira, Confluence, Bitbucket, Loom and other Atlassian apps with your existing Atlassian permissions.

Linear

Auto-connect

Manage issues, projects & team workflows in Linear
