HighQ

Securely search your HighQ matter data

Connect Claude to the matters your team already manages in HighQ. Retrieve data from files, folders, and iSheets, such as a matter tracker, a due diligence review, client documentation, or a contract register, and bring that legal matter context directly into your Claude workflows. Administrators can also review audit history across sites and iSheets. Access is read-only and always follows your existing HighQ permissions.

Tools

  • get_file_metadata
  • get_file_text
  • get_site
  • list_favourites
  • list_files
  • list_folders
  • list_isheet_audit_events
  • list_isheet_columns
  • list_isheet_views
  • list_isheets
  • list_isheets_with_configuration
  • list_site_users
  • list_sitepurposes
  • list_sites
  • list_system_audit_events
  • list_users
  • search_content
  • search_isheet_items

Only use plugins from developers you trust. Anthropic does not control which tools developers make available and cannot verify that they will work as intended or that they won’t change.

Other plugins

Wispr Flow

Auto-connect

Your meetings, notes, and tasks from Wispr Flow, now available as native context for Claude.

By Wispr Flow

Notion

Auto-connect

Connect your Notion workspace to search, update, and power workflows across tools.

By Notion

Atlassian

Auto-connect

Search, read, and update Jira, Confluence, Bitbucket, Loom, and other Atlassian apps with your existing Atlassian permissions.

By Atlassian

HubSpot

Auto-connect

CRM context for every answer, insight, and action.

By HubSpot

Linear

Auto-connect

Manage issues, projects, and team workflows in Linear.

By Linear (Linear Orbit, Inc.)

Granola

Auto-connect

The AI notepad for meetings, now in Claude. Ask about your notes, transcripts, and meeting context.

By Granola
