Tracy AI Interviewer

Set up one-to-one video interviews that Tracy, an AI interviewer, runs as a natural two-way conversation: get suggested questions, invite participants after a preview, and read each participant's result.

Tracy AI Interviewer runs one-to-one AI video and audio interviews for hiring, recruiting and candidate screening. You can also use it for user research and customer interviews, where it holds a natural two-way conversation with each participant.

Tracy AI Interviewer is Qode's AI interviewer. Tell it who you are interviewing and what you want to find out, and it suggests a title, 5 to 8 questions and the fields each result should report. Review and edit the questions in the chat, then save the interview.

When you are ready, invite participants by email or turn on a public link you can post anywhere. Before sending anything, Tracy AI Interviewer shows you a preview of who will receive what, and it acts only after you confirm. Each participant gets a private link by email from tracy@qode.world.
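
The preview-then-confirm step can be pictured with a minimal sketch. It illustrates the general pattern and is not Tracy AI Interviewer's own code: Invitation, preview, invite, the confirm and send callbacks, and the sample address and title are all hypothetical names.

```python
from dataclasses import dataclass
from typing import Callable


@dataclass(frozen=True)
class Invitation:
    """Hypothetical record of one email to send (not a Tracy type)."""
    email: str
    interview_title: str


def preview(invitations: list[Invitation]) -> list[str]:
    """Describe who would receive what, without sending anything."""
    return [f"{inv.email}: {inv.interview_title}" for inv in invitations]


def invite(
    invitations: list[Invitation],
    confirm: Callable[[list[str]], bool],  # hypothetical: asks the host
    send: Callable[[Invitation], None],    # hypothetical: delivers one email
) -> int:
    """Send only after the host approves the preview; return the count sent."""
    if not confirm(preview(invitations)):
        return 0  # declined: nothing is sent
    for inv in invitations:
        send(inv)
    return len(invitations)


# Made-up sample data; the list stands in for an email service.
outbox: list[Invitation] = []
batch = [Invitation("participant@example.com", "Onboarding research")]

declined = invite(batch, confirm=lambda lines: False, send=outbox.append)
approved = invite(batch, confirm=lambda lines: True, send=outbox.append)
```

In this sketch the preview has no side effects, so declining it leaves the outbox untouched.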

Ask for results at any time. For each participant, you can see whether they completed the interview and read a summary of their answers against the fields you chose. Tracy AI Interviewer does not score, rank or reject people, and never makes a decision about a participant. A person decides. Review every result yourself before acting on it.
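
As a rough sketch of what such a result holds, assume one completion flag and one summary per chosen field. Result, review_lines and the sample values are hypothetical and may not match the format Tracy AI Interviewer actually returns.

```python
from dataclasses import dataclass


@dataclass(frozen=True)
class Result:
    """Hypothetical result shape; it deliberately has no score or rank."""
    participant: str
    completed: bool
    summary: dict[str, str]  # chosen field name -> summary of the answers


def review_lines(result: Result, fields: list[str]) -> list[str]:
    """Lay out one result for a person to read, in the host's field order."""
    status = "completed" if result.completed else "not completed"
    lines = [f"{result.participant}: {status}"]
    for name in fields:
        # Show a gap explicitly instead of dropping the field.
        text = result.summary.get(name, "(no summary)")
        lines.append(f"  {name}: {text}")
    return lines


# Made-up sample data.
sample = Result("Participant A", True, {"Current tools": "Uses spreadsheets"})
report = review_lines(sample, ["Current tools", "Main frustration"])
```

The function only formats what was said, so any judgment about the participant stays with the person reading it.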

You need a Tracy AI Interviewer account. Signing in from Claude for the first time creates one. Tracy AI Interviewer reads and changes only your own interviews.

Your first 3 interview results are free.

Every invitation and interview starts with a fixed notice that the participant is speaking with an AI, and the host cannot remove it.

Tools

  • create_interview
  • create_top_up_link
  • get_balance
  • get_interview
  • get_open_link
  • get_results
  • invite_participants
  • list_interviews
  • list_participants
  • list_templates
  • set_host_name
  • set_open_link
  • suggest_interview
  • update_interview

Only use plugins from developers you trust. Anthropic does not control which tools developers make available and cannot verify that they will work as intended or that they won’t change.
