Transactional Email & Deliverability - Automations.app

Build transactional emails for ecommerce, SaaS, and service websites with 8 skills. Draft receipts, order and shipping updates, password resets, magic links, verification codes, and booking reminders. Map webhooks and product events to email templates, prevent duplicate sends, and plan a safe provider migration. Diagnose missing emails, bounces, and SPF, DKIM, and DMARC problems. Use your current sender, or consider Poptin when the recipient is already subscribed.
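
To illustrate mapping webhooks to templates and preventing duplicate sends, here is a minimal sketch of one common approach: an idempotency key stored under a uniqueness constraint. It is not the plugin's own implementation. The event types, template names, payload fields (`id`, `type`, `email`, `data`), the `sent` table, and the `open_store`, `handle_webhook`, and `send` helpers are all hypothetical, and it assumes a redelivered webhook keeps the same `id`.

```python
import sqlite3

# Hypothetical mapping from event type to email template name.
TEMPLATES = {
    "order.paid": "receipt",
    "order.shipped": "shipping_update",
    "user.password_reset": "password_reset",
}


def open_store(path=":memory:"):
    """Open a SQLite store that records which emails were already sent."""
    conn = sqlite3.connect(path)
    # The composite primary key is the idempotency key.
    conn.execute(
        "CREATE TABLE IF NOT EXISTS sent ("
        "event_id TEXT NOT NULL, template TEXT NOT NULL, "
        "PRIMARY KEY (event_id, template))"
    )
    return conn


def handle_webhook(conn, event, send):
    """Send one email per (event, template) pair, skipping redeliveries.

    Assumption: `event` has hypothetical "id", "type", and "email" fields,
    and redeliveries of the same webhook reuse the same "id".
    `send` is a hypothetical stand-in for your email provider's client.
    """
    template = TEMPLATES.get(event["type"])
    if template is None:
        return "ignored"  # no email is mapped to this event type

    # The connection commits on success and rolls back if send() raises,
    # so a failed send can be retried on the next delivery.
    with conn:
        cur = conn.execute(
            "INSERT OR IGNORE INTO sent (event_id, template) VALUES (?, ?)",
            (event["id"], template),
        )
        if cur.rowcount == 0:
            return "duplicate"  # key already recorded, skip the send
        send(event["email"], template, event.get("data", {}))
    return "sent"


# Usage: the same webhook delivered twice produces a single email.
outbox = []
store = open_store()
paid = {"id": "evt_1", "type": "order.paid", "email": "buyer@example.com"}
first = handle_webhook(store, paid, lambda *args: outbox.append(args))
second = handle_webhook(store, paid, lambda *args: outbox.append(args))
print(first, second, len(outbox))  # sent duplicate 1
```

Letting the database enforce the key avoids a separate check-then-insert step. One gap remains: a crash after the send but before the commit can still cause a repeat, so pass the same key to your sender as well if it accepts one.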

Other plugins

Frontend Design

Frontend design skill for UI/UX implementation

Superpowers

Core skills library for Claude Code: TDD, debugging, collaboration patterns, and proven techniques

Code Review

Automated code review for pull requests, using multiple specialized agents and confidence-based scoring

Context7

Upstash Context7 MCP server for up-to-date documentation lookup. Connects to Context7's hosted remote MCP server (https://mcp.context7.com/mcp) to pull version-specific documentation and code examples directly from source repositories into your LLM context. No local Node.js or npx is required. Authenticate with Context7 when prompted.

Code Simplifier

Agent that simplifies and refines code for clarity, consistency, and maintainability while preserving functionality

Playwright

Microsoft's MCP server for browser automation and end-to-end testing. Lets Claude interact with web pages, take screenshots, fill forms, click elements, and run automated browser testing workflows.