Transcription & Subtitles

Turns the speech in an audio or video file from your MegaScenes library into a text transcript and timestamped SRT subtitles. It can also save a copy of the video, with the subtitles burned in, back to your library.
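
To illustrate the subtitle output, here is a minimal sketch of how timed speech segments map to SRT cues and how subtitles might be burned into a copy of a video. It is not the plugin's implementation: Segment, srt_time, to_srt, burn_in_command, the sample text, and the file names are hypothetical, and using ffmpeg for the burn-in step is an assumption.

```python
from dataclasses import dataclass


@dataclass
class Segment:
    """Hypothetical transcription result: one timed span of speech."""
    start: float  # seconds
    end: float    # seconds
    text: str


def srt_time(seconds: float) -> str:
    """Format seconds as the SRT timestamp HH:MM:SS,mmm."""
    ms = round(seconds * 1000)
    hours, ms = divmod(ms, 3_600_000)
    minutes, ms = divmod(ms, 60_000)
    secs, ms = divmod(ms, 1000)
    return f"{hours:02d}:{minutes:02d}:{secs:02d},{ms:03d}"


def to_srt(segments: list[Segment]) -> str:
    """Number cues from 1 and separate them with a blank line."""
    cues = [
        f"{i}\n{srt_time(s.start)} --> {srt_time(s.end)}\n{s.text}\n"
        for i, s in enumerate(segments, start=1)
    ]
    return "\n".join(cues)


def burn_in_command(video: str, srt: str, output: str) -> list[str]:
    """Assumption: ffmpeg's subtitles filter draws the cues onto the frames.

    Only builds the argument list; audio is copied without re-encoding.
    """
    return ["ffmpeg", "-i", video, "-vf", f"subtitles={srt}", "-c:a", "copy", output]


# Hypothetical sample data and file names.
sample = [Segment(0.0, 1.5, "Hello."), Segment(2.0, 4.25, "Welcome back.")]
print(to_srt(sample))
print(" ".join(burn_in_command("clip.mp4", "clip.srt", "clip_subtitled.mp4")))
```

Drawing subtitles onto the frames means re-encoding the video stream, so the result is written to a new file rather than over the original.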

Other plugins

Frontend Design

Frontend design skill for UI/UX implementation

Superpowers

Core skills library for Claude Code: TDD, debugging, collaboration patterns, and proven techniques

Code Review

Automated code review for pull requests using multiple specialized agents with confidence-based scoring
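
Confidence-based scoring is sketched here: each finding from the agents is scored on a 0 to 100 confidence scale, and low-confidence ones are dropped using the plugin's default threshold of 80. The Finding fields and the sample findings are this example's own.

```python
from dataclasses import dataclass


@dataclass
class Finding:
    """Hypothetical issue reported by one review agent."""
    agent: str
    path: str
    line: int
    message: str
    confidence: int  # scale: 0 to 100


def filter_findings(findings: list[Finding], threshold: int = 80) -> list[Finding]:
    """Keep the findings that meet the threshold.

    The default threshold of 80 matches the plugin's default.
    """
    kept = [f for f in findings if f.confidence >= threshold]
    # Highest confidence first.
    return sorted(kept, key=lambda f: f.confidence, reverse=True)


# Hypothetical agents and findings.
reports = [
    Finding("bugs", "app.py", 10, "possible None dereference", 90),
    Finding("style", "app.py", 10, "unclear variable name", 40),
    Finding("style", "util.py", 3, "long line", 30),
    Finding("security", "db.py", 7, "unparameterized query", 95),
]
for finding in filter_findings(reports):
    print(finding.confidence, finding.path, finding.message)
```

Raising the threshold shows fewer findings, which tends to cut false positives at the cost of hiding some real issues.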

Context7

Upstash Context7 MCP server for up-to-date documentation lookup. Connects to Context7's hosted remote MCP server (https://mcp.context7.com/mcp) to pull version-specific documentation and code examples directly from source repositories into your LLM context. No local Node.js or npx is required. Authenticate with Context7 when prompted.
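
As a rough illustration of why no local runtime is needed, this sketch builds a client configuration entry that points at the hosted URL instead of launching a local process. Only the URL comes from the listing; the mcpServers, type, and url keys, the server name context7, and the helper remote_server are assumptions about the client's format, so check your client's documentation.

```python
import json

CONTEXT7_URL = "https://mcp.context7.com/mcp"


def remote_server(name: str, url: str) -> dict:
    """Hypothetical helper: describe a remote MCP server reached over HTTP.

    Assumed schema: the entry has a URL and no local command to run.
    """
    return {"mcpServers": {name: {"type": "http", "url": url}}}


config = remote_server("context7", CONTEXT7_URL)
print(json.dumps(config, indent=2))
```

The entry holds no credentials, since authentication happens when Context7 prompts for it.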

Code Simplifier

Agent that simplifies and refines code for clarity, consistency, and maintainability while preserving functionality

Playwright

Browser automation and end-to-end testing MCP server by Microsoft. Lets Claude interact with web pages, take screenshots, fill forms, click elements, and run automated browser tests.
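
The kind of workflow described here can be sketched with Playwright's Python library, which stands in for the MCP server's own tool interface and is not the same API. The URL, selectors, query text, screenshot path, and the helpers search and run are hypothetical.

```python
def search(page, url: str, query: str, screenshot_path: str) -> None:
    """Hypothetical flow: open a page, fill a form, click, take a screenshot."""
    page.goto(url)
    page.fill("#query", query)           # hypothetical input selector
    page.click("button[type=submit]")    # hypothetical button selector
    page.screenshot(path=screenshot_path)


def run() -> None:
    """Launch headless Chromium and execute the flow."""
    # Imported here so search() can be exercised without Playwright installed.
    from playwright.sync_api import sync_playwright

    with sync_playwright() as p:
        browser = p.chromium.launch()
        try:
            # Hypothetical URL, query, and output file.
            search(browser.new_page(), "https://example.com/search", "subtitles", "result.png")
        finally:
            browser.close()
```

To try it, install the playwright package and its browsers, replace the URL and selectors with ones from a real page, and call run().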