Translate Listings for Etsy

Translate Etsy listings for buyers abroad: see the title, description and 13 tags side by side in German, French, Spanish and other languages, for one listing or many. Translate buyer messages too. You approve what goes to your shop.

What’s included

  • Makebox: Connects to mcp.makebox.ai

  • choose-languages: Show which languages an Etsy shop has turned on and help choose which to translate into first. Use when a seller asks about Etsy languages, selling abroad, or where to start with translations.
  • review-translation: Check an existing translation of an Etsy listing for lost facts, tags over 20 characters, wrong words and unnatural phrases. Use when a seller pastes a translation, asks if it is good, or wants to che…
  • translate-buyer-messages: Translate an Etsy buyer's message or order note and write a reply in the buyer's language. Use when a seller gets a message, question, personalization text or complaint in another language.
  • translate-listing: Translate an Etsy listing into one or more languages, with title, description and 13 tags written the way buyers in that language search. Use when a seller asks to translate a listing or wants German,…
  • translate-many-listings: Translate several Etsy listings into one language, with the same words used throughout, and send each after approval. Use when a seller wants to translate a section, a list of listings or the whole sh…
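
Two of the rules above are mechanical enough to check in code: a translated listing carries 13 tags, and review-translation flags tags over 20 characters. Here is a minimal sketch of such a check, not the plugin's own code. The function name check_tags and the sample tags are hypothetical, and counting characters after Unicode NFC normalization is an assumption, since Etsy may count them differently.

```python
import unicodedata

EXPECTED_TAGS = 13   # tag count stated in the listing description
MAX_TAG_LENGTH = 20  # tags longer than this are flagged


def check_tags(tags: list[str]) -> list[str]:
    """Hypothetical helper: return a list of problems found in translated tags."""
    problems = []
    if len(tags) != EXPECTED_TAGS:
        problems.append(f"expected {EXPECTED_TAGS} tags, found {len(tags)}")
    for tag in tags:
        # Assumption: count code points after NFC, so "ü" counts as one character
        # even if it arrived as "u" plus a combining diaeresis.
        length = len(unicodedata.normalize("NFC", tag))
        if length > MAX_TAG_LENGTH:
            problems.append(f"tag too long ({length} characters): {tag}")
    return problems


# Hypothetical German tags, deliberately incomplete
sample_tags = ["Geschenk für Mama", "handgemachte Keramiktasse"]
for problem in check_tags(sample_tags):
    print(problem)
# expected 13 tags, found 2
# tag too long (25 characters): handgemachte Keramiktasse
```

A check like this covers only count and length. Lost facts, wrong words and unnatural phrases still need a reading of the translation itself.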