TravExp

Create rich, interactive travel itineraries

Realize the trips that matter with TravExp. Plan your next adventure directly in Claude and get rich, interactive itineraries tailored to your preferences, destination, and time of year. Start fresh with a new trip plan, or instantly transform any Claude-generated itinerary into a beautiful TravExp experience. Then continue refining your trip on TravExp with one click.

Tools

  • generate_itinerary
  • text_to_itinerary

Only use plugins from developers you trust. Anthropic does not control which tools developers make available and cannot verify that they will work as intended or that they won’t change.

Other plugins

Booking.com

Find hotels, homes and more

By Booking BV

Expedia

Plan travel: search flights and hotels with real-time prices and maps

By Expedia Group

Kiwi.com

Search flights in Claude

By Kiwi.com

AccuWeather®

Hyper-local forecasts & alerts

By AccuWeather Inc.

lastminute.com

Search, compare and book flights, dynamic packages (flight + hotel) and hotels across global airlines and hotel suppliers.

By lastminute.com

SlickTrip

Search flights, hotels and seats, then get alerted the moment a price drops.

By SlickTrip
