Tray.ai

Automate workflows across 700+ apps, with governance

Tray.ai connects Claude to your applications and lets you build and automate workflows for marketing leads, sales opportunities, orders, renewals, reporting, and more. With 700+ connectors and support for complex, multi-step workflows, it can handle virtually any automation your business needs. Centralized management, audit trails, and governance controls give your team visibility into and oversight of every automation.

Tools

  • ct_log_activity_df0b4e00
  • ct_log_activity_write_c959ec6c

Only use plugins from developers you trust. Anthropic does not control which tools developers make available and cannot verify that they will work as intended or that they won’t change.

Wispr Flow

Auto-connect

Your meetings, notes, and tasks from Wispr Flow, now available as native context for Claude.

Notion

Auto-connect

Connect your Notion workspace to search and update its content and to power workflows across tools.

Atlassian

Auto-connect

Search, read, and update Jira, Confluence, Bitbucket, Loom, and other Atlassian apps with your existing Atlassian permissions.

HubSpot

Auto-connect

CRM context for every answer, insight, and action.

Linear

Auto-connect

Manage issues, projects, and team workflows in Linear.

Granola

Auto-connect

The AI notepad for meetings, now in Claude. Ask about your notes, transcripts, and meeting context.
