Tray iPaaS

Build, run, and validate Tray workflows in natural language. Research connectors, configure authentication, and test integrations without leaving your AI IDE. Intended for Tray workspaces in the US region.

Other plugins

Frontend Design

Frontend design skill for UI/UX implementation.

Superpowers

Core skills library for Claude Code: test-driven development (TDD), debugging, collaboration patterns, and proven techniques.

Code Review

Automated code review for pull requests, performed by multiple specialized agents with confidence-based scoring.

Context7

Upstash Context7 MCP server for up-to-date documentation lookup. Connects to Context7's hosted remote MCP server (https://mcp.context7.com/mcp) to pull version-specific documentation and code examples directly from source repositories into your LLM context. No local Node.js or npx is required. Authenticate with Context7 when prompted.

Code Simplifier

Agent that simplifies and refines code for clarity, consistency, and maintainability while preserving its functionality.

Playwright

Microsoft's MCP server for browser automation and end-to-end testing. Enables Claude to interact with web pages, take screenshots, fill forms, click elements, and run automated browser tests.
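
Two of the plugins above (Context7 and Playwright) are MCP servers. The following minimal sketch shows how a hosted remote server might differ from a locally launched one in an MCP client configuration. Only the Context7 URL comes from this listing. The `mcpServers` layout, the `type`, `url`, `command`, and `args` fields, the entry names, and launching Playwright via `npx @playwright/mcp@latest` are assumptions; the plugins may register their servers differently, so check your client's documentation.

```python
import json

# Assumption: the client reads an "mcpServers" map with the field names below.
# The entry names "context7" and "playwright" are illustrative.
config = {
    "mcpServers": {
        # Remote server: the client only needs a URL, so no local Node.js or npx.
        "context7": {
            "type": "http",
            "url": "https://mcp.context7.com/mcp",
        },
        # Assumption: Playwright is started as a local process through npx.
        "playwright": {
            "command": "npx",
            "args": ["@playwright/mcp@latest"],
        },
    }
}

# Serialize the configuration as JSON and print it.
config_json = json.dumps(config, indent=2)
print(config_json)
```

The remote entry has no `command` field because nothing is launched on your machine, which is why the Context7 listing needs no local Node.js or npx.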