Treblle

Read-only access to your Treblle APIs, requests, endpoints, customers, incidents, specifications, and governance reports.

  • Developer tier: Verified (verified plugins come from developers whose identity Anthropic has verified)
  • Categories: Engineering, APIs

What’s included

  • Treblle: Runs on your computer

  • api-discovery: Check Treblle for APIs and endpoints that already exist before building new ones, and discover what APIs an organization already has. Use when the user is about to build, add, design, scaffold, or spe…
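
The check-before-building idea behind api-discovery can be illustrated with a minimal sketch that compares a proposed endpoint against a list of known ones. The inventory, the helper names (normalize, find_existing), and the matching rule (same HTTP method and same path once parameter names are ignored) are all assumptions for illustration; this is not Treblle's API or the plugin's actual logic.

```python
import re

# Hypothetical inventory of (method, path) pairs; not real Treblle data.
EXISTING_ENDPOINTS = [
    ("GET", "/users/{id}"),
    ("POST", "/orders"),
]


def normalize(path):
    """Hypothetical helper: replace {name} and :name parameters with {}."""
    path = re.sub(r"\{[^}]+\}|(?<=/):[^/]+", "{}", path)
    # Drop trailing slashes, but keep the root path as "/".
    return path.rstrip("/") or "/"


def find_existing(method, path, inventory):
    """Hypothetical helper: return entries matching the method and normalized path."""
    key = (method.upper(), normalize(path))
    return [(m, p) for m, p in inventory if (m.upper(), normalize(p)) == key]


# Same route under a different parameter name counts as already existing.
print(find_existing("GET", "/users/:userId", EXISTING_ENDPOINTS))  # [('GET', '/users/{id}')]
# Same path with a different method does not match.
print(find_existing("DELETE", "/orders", EXISTING_ENDPOINTS))  # []
```

Ignoring parameter names catches duplicates such as /users/{id} and /users/:userId, which a plain string comparison would treat as different routes.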

Atlassian

Auto-connect

Search, read and update Jira, Confluence, Bitbucket, Loom and other Atlassian apps with your existing Atlassian permissions.

Superpowers

Core skills library for Claude Code: TDD, debugging, collaboration patterns, and proven techniques

Supabase

Auto-connect

Manage databases, authentication, and storage

Vercel

Auto-connect

Analyze, debug, and manage projects and deployments

Linear

Auto-connect

Manage issues, projects, and team workflows in Linear

Context7

Up-to-date docs for LLMs and AI code editors
