Tree-Structured Planning

Tree-Structured Planning (TSP) integration for coding agents. Read TSP plans, route implementation work, record progress back to the canvas, and reverse-map code to the plan nodes that govern it. Learn more at https://treestructuredplanning.com.

  • Made by Tree-Structured Planning

Other plugins

Frontend Design

Frontend design skill for UI/UX implementation.

Superpowers

Core skills library for Claude Code: test-driven development (TDD), debugging, collaboration patterns, and proven techniques.

Code Review

Automated code review for pull requests, using multiple specialized agents with confidence-based scoring.

Context7

Upstash Context7 MCP server for up-to-date documentation lookup. Connects to Context7's hosted remote MCP server (https://mcp.context7.com/mcp) to pull version-specific documentation and code examples directly from source repositories into your LLM context. No local Node.js or npx installation is required. Authenticate with Context7 when prompted.
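
As a rough illustration of why nothing runs locally, a remote server entry needs only a URL rather than a command to launch. The sketch below builds such an entry. The URL comes from the description above; the `mcpServers`, `type`, and `url` keys assume a Claude Code style `.mcp.json` layout, and the server name `context7` is an arbitrary choice, so the plugin's own configuration may differ.

```python
import json

# Assumption: a Claude Code style .mcp.json layout for a remote HTTP server.
config = {
    "mcpServers": {
        "context7": {  # Hypothetical server name
            "type": "http",  # Remote transport, so no local command or args
            "url": "https://mcp.context7.com/mcp",
        }
    }
}

# Print the JSON; no credentials are included in this entry.
print(json.dumps(config, indent=2))
```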

Code Simplifier

Agent that simplifies and refines code for clarity, consistency, and maintainability while preserving functionality.

Playwright

Microsoft's MCP server for browser automation and end-to-end testing. Enables Claude to interact with web pages, take screenshots, fill forms, click elements, and run automated browser testing workflows.