Trellis

Claude for Trial Court Litigators

Trellis - Claude for Trial Court Litigators gives Claude direct access to the largest state trial court dataset in the U.S., including dockets, rulings, verdicts, and filings. This access supports legal research, analytics on judges and opposing counsel, expert witness vetting, and motion drafting grounded in real precedent.

Tools

  • get_server_instructions
  • list_skills
  • get_skill
  • Search-get_server_instructions
  • Analytics-get_server_instructions
  • Search-search_cases
  • Search-get_case
  • Search-get_case_complaints
  • Search-search_documents
  • Search-get_document
  • Search-search_rulings
  • Search-get_ruling
  • Search-search_verdicts
  • Search-search_judges
  • Search-get_judge_profile
  • Search-search_experts
  • Search-get_specialties
  • Search-get_matter_types
  • Search-search_parties
  • Search-search_attorneys
  • Analytics-get_judge_analytics
  • Analytics-get_lawfirm_analytics
  • Analytics-get_verdict_stats
  • Analytics-get_verdict_stats_by_attorney
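
Most of the tool names above follow a Prefix-name pattern, and get_server_instructions shows up three times. The following is a minimal sketch of sorting the names into groups by the text before the first hyphen. The tool names are a subset copied from the list; the group_tools helper and the "(none)" label are hypothetical and are not part of the plugin.

```python
from collections import defaultdict

# A subset of the tool names from the listing.
TOOLS = [
    "get_server_instructions",
    "list_skills",
    "Search-get_server_instructions",
    "Analytics-get_server_instructions",
    "Search-search_cases",
    "Search-get_judge_profile",
    "Analytics-get_judge_analytics",
]


def group_tools(names):
    """Hypothetical helper: group tool names by their prefix."""
    groups = defaultdict(list)
    for name in names:
        # The text before the first hyphen is the prefix.
        prefix, sep, rest = name.partition("-")
        if sep:
            groups[prefix].append(rest)
        else:
            # Names without a hyphen go under a hypothetical "(none)" label.
            groups["(none)"].append(name)
    return dict(groups)


for prefix, tools in group_tools(TOOLS).items():
    print(f"{prefix}: {', '.join(tools)}")
```

Splitting on the first hyphen works for these names because the words within each name are joined by underscores, so the hyphen only ever separates a prefix from the rest.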

Only use plugins from developers you trust. Anthropic does not control which tools developers make available and cannot verify that they will work as intended or that they won’t change.

Vercel

Auto-connect

Analyze, debug, and manage projects and deployments

By Vercel

Context7

Up-to-date docs for LLMs and AI code editors

By Context7

Stripe

Payment processing and financial infrastructure tools

By Stripe

Microsoft Learn

Search trusted Microsoft docs to power your development

By Microsoft

CoCounsel Legal

Thomson Reuters CoCounsel Legal, in Claude

By Thomson Reuters

Midpage Legal Research

Research US case law, statutes, and regulations, plus live dockets from federal and state courts.

By Midpage
