Trello

Get things done in Trello

The Trello MCP server lets Claude work with your Trello boards, cards, and tasks through natural-language requests. All communication between Claude and Trello is encrypted for privacy and authenticated according to security best practices. Once the connector is configured, you can manage your to-dos without switching tabs.

You can use the Trello connector in Claude to:

• Capture and organize new ideas into an actionable plan

“Create a Trello board for the Italy travel plan we just discussed.”

• Get a clear view of what's on your plate and schedule time to get things done

“Show me any Trello cards due this week and book focus time on my calendar to get them done.”

• Enrich your Trello content without opening the app

“Review the tasks I have on my wedding planning board and add anything missing.”

• Clean up and triage your to-dos automatically

“Move everything in my Trello Inbox onto boards.”

Tools

  • trelloReadBoard
  • trelloReadCard
  • trelloReadChecklist
  • trelloReadInbox
  • trelloReadList
  • trelloReadMember
  • trelloReadPlanner
  • trelloReadWorkspace
  • trelloSearch
  • trelloWriteBoard
  • trelloWriteCard
  • trelloWriteChecklist
  • trelloWriteInbox
  • trelloWriteList
  • trelloWritePlanner
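
The tool names above suggest a split between tools that only read Trello data and tools that change it. Here is a minimal sketch of how a client might use that split and wrap a call in MCP's JSON-RPC "tools/call" request. It groups the tools by whether their names start with trelloWrite. The helper names (modifies_data, tool_call) are hypothetical, and the arguments are placeholders, since this page does not list each tool's parameters.

```python
import json

# Tool names as listed for the Trello connector.
TOOLS = [
    "trelloReadBoard", "trelloReadCard", "trelloReadChecklist",
    "trelloReadInbox", "trelloReadList", "trelloReadMember",
    "trelloReadPlanner", "trelloReadWorkspace", "trelloSearch",
    "trelloWriteBoard", "trelloWriteCard", "trelloWriteChecklist",
    "trelloWriteInbox", "trelloWriteList", "trelloWritePlanner",
]


def modifies_data(name):
    """Hypothetical helper: True for tool names that start with trelloWrite."""
    return name.startswith("trelloWrite")


def tool_call(request_id, name, arguments):
    """Hypothetical helper: build an MCP tools/call request without sending it."""
    if name not in TOOLS:
        raise ValueError(f"unknown tool: {name}")
    return {
        "jsonrpc": "2.0",
        "id": request_id,
        "method": "tools/call",
        "params": {"name": name, "arguments": arguments},
    }


# Partition the tools by name prefix.
read_tools = [t for t in TOOLS if not modifies_data(t)]
write_tools = [t for t in TOOLS if modifies_data(t)]

# Replace the placeholder with an argument name from the tool's input schema.
request = tool_call(1, "trelloSearch", {"<argument_name>": "wedding planning"})
print(json.dumps(request, indent=2))
```

A client could let read tools run freely and ask for confirmation before any write tool. The actual argument names would come from the input schemas the server returns for a "tools/list" request.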

Only use plugins from developers you trust. Anthropic does not control which tools developers make available and cannot verify that they will work as intended or that they won’t change.

Other plugins

Atlassian

Auto-connect

Search, read, and update Jira, Confluence, Bitbucket, Loom, and other Atlassian apps with your existing Atlassian permissions.

By Atlassian

HubSpot

Auto-connect

CRM context for every answer, insight, and action

By HubSpot

Linear

Auto-connect

Manage issues, projects & team workflows in Linear

By Linear (Linear Orbit, Inc.)

Asana

Auto-connect

Connect to Asana to coordinate tasks, projects, and goals

By Asana

ClickUp

Auto-connect

Project management & collaboration for teams & agents

By ClickUp

monday.com

Auto-connect

monday.com project management & CRM for projects, tasks, portfolios, boards, workflows, milestones, dependencies, forms, dashboards, cross-project portfolio status, and critical paths.

By monday.com
