TreppMCP

Bring Trepp's trusted CRE, CMBS, CRE CLO, and Lending data, analytics, and market intelligence directly into your AI workflows.

TreppMCP brings four decades of trusted commercial real estate and structured finance intelligence to your AI.

Not a Trepp client? Request access to TreppMCP here: https://www.trepp.com/request-more-info-on-treppmcp-claude

The TreppMCP connector is a single gateway to Trepp’s data, knowledge, and analytics, the same intelligence relied on by lenders, investors, servicers, rating agencies, and regulators. Rather than approximating, your AI responds with sourced, institutional-grade facts and reasoning grounded in datasets Trepp independently sources and maintains.

Data. Authoritative coverage across commercial properties, loans, CMBS deals, and bonds. Resolve a property by address, screen populations by geography, property type, performance, vintage, or deal structure, and drill into financials, occupancy, leases, loan terms, servicing and watchlist status, collateral exposure, and bond-level detail.

Knowledge. Trepp's research, market commentary, and methodology supply the context behind the numbers, so your AI can interpret data the way the market does and point back to Trepp's published perspective.

Analytics. Benchmarking, comparables, market aggregates, risk and performance measures, and cash flow analysis, exposed not as static reports but as callable capabilities your agent can compose into real analytical workflows.
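
To make "compose" concrete, here is a minimal sketch of a two-step workflow: screen a loan population by geography and property type, then roll the result up into a market aggregate. The Loan fields, the screen and aggregate helpers, the choice of balance weighting, and the sample records are all hypothetical. They are not TreppMCP's schema, Trepp's methodology, or real data.

```python
from dataclasses import dataclass


@dataclass(frozen=True)
class Loan:
    # Hypothetical fields for illustration, not the TreppMCP schema.
    loan_id: str
    state: str
    property_type: str
    balance: float      # outstanding balance, in arbitrary units
    occupancy: float    # fraction between 0 and 1
    on_watchlist: bool


def screen(loans, state, property_type):
    """Step 1 (hypothetical helper): filter by geography and property type."""
    return [
        loan for loan in loans
        if loan.state == state and loan.property_type == property_type
    ]


def aggregate(loans):
    """Step 2 (hypothetical helper): balance-weighted summary (assumed weighting)."""
    total = sum(loan.balance for loan in loans)
    if total == 0:
        raise ValueError("nothing to aggregate")
    return {
        "count": len(loans),
        # Larger loans count for more in the occupancy figure.
        "weighted_occupancy": sum(loan.balance * loan.occupancy for loan in loans) / total,
        # Share of total balance that sits on the watchlist.
        "watchlist_share": sum(loan.balance for loan in loans if loan.on_watchlist) / total,
    }


# Made-up placeholder records, not real loans.
sample = [
    Loan("loan-a", "NY", "office", 30.0, 0.90, False),
    Loan("loan-b", "NY", "office", 10.0, 0.70, True),
    Loan("loan-c", "TX", "retail", 20.0, 0.95, False),
]

summary = aggregate(screen(sample, "NY", "office"))
print(summary)
```

Because the output of the first step is the input of the second, changing the screen changes the benchmark without touching the aggregation.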

Built to grow. Every tool shares a consistent schema and common identifiers that link property, loan, and securitization data, so multi-step workflows compose naturally and results reconcile across domains. Trepp is continuously extending the connector across all three layers. New tools plug into the same framework, so the workflows you build today carry forward as coverage deepens.
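
As a rough illustration of what shared identifiers allow, the sketch below walks from a property to the deals exposed to it, then checks that loan-level balances add up to the deal-level figure. The key names (property_id, loan_id, deal_id, balance, collateral_balance), both helper functions, and the records are assumptions made for this example; the connector's actual identifiers may differ.

```python
import math
from collections import defaultdict

# Made-up placeholder records; every key name here is an assumption.
loans = [
    {"loan_id": "loan-a", "property_id": "prop-1", "deal_id": "deal-x", "balance": 30.0},
    {"loan_id": "loan-b", "property_id": "prop-1", "deal_id": "deal-y", "balance": 15.0},
    {"loan_id": "loan-c", "property_id": "prop-2", "deal_id": "deal-x", "balance": 20.0},
]
deals = [
    {"deal_id": "deal-x", "collateral_balance": 50.0},
    {"deal_id": "deal-y", "collateral_balance": 15.0},
]


def deals_exposed_to(property_id, loans):
    """Hypothetical helper: follow property -> loan -> deal via shared IDs."""
    return sorted({
        loan["deal_id"] for loan in loans if loan["property_id"] == property_id
    })


def reconcile(loans, deals):
    """Hypothetical helper: does each deal's balance match the sum of its loans?"""
    totals = defaultdict(float)
    for loan in loans:
        totals[loan["deal_id"]] += loan["balance"]
    # isclose tolerates floating-point rounding in the sums.
    return {
        deal["deal_id"]: math.isclose(totals[deal["deal_id"]], deal["collateral_balance"])
        for deal in deals
    }


print(deals_exposed_to("prop-1", loans))  # ['deal-x', 'deal-y']
print(reconcile(loans, deals))            # {'deal-x': True, 'deal-y': True}
```

Joining on identifiers rather than on names or addresses avoids fuzzy matching between steps.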

Tools

  • get_bonds
  • get_comparables
  • get_deal
  • get_entity
  • get_financials
  • get_leases
  • get_loans
  • get_proforma
  • get_property
  • get_usage_summary
  • get_articles
  • get_bond_pricing
  • get_portfolio
  • get_market_data
  • search_bonds
  • search_properties_loans
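
An MCP client invokes a tool by name with a JSON-RPC 2.0 tools/call request. The minimal sketch below only builds such a message for one of the tools above; it does not connect to or authenticate with any server. The build_tool_call helper is hypothetical, and the arguments are left empty, since this listing does not give the tools' parameters.

```python
import json

# A subset of the tool names from the list above.
KNOWN_TOOLS = {"get_property", "get_loans", "get_deal", "search_bonds"}


def build_tool_call(request_id, name, arguments):
    """Hypothetical helper: serialize an MCP tools/call request."""
    if name not in KNOWN_TOOLS:
        raise ValueError(f"unknown tool: {name}")
    return json.dumps({
        "jsonrpc": "2.0",
        "id": request_id,  # lets the client match the response to this request
        "method": "tools/call",
        "params": {"name": name, "arguments": arguments},
    })


# The arguments are left empty because the listing does not give the tool's parameters.
message = build_tool_call(1, "get_property", {})
print(message)
```

In practice, a client would first send tools/list and read each tool's inputSchema to learn the real argument names.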

Only use plugins from developers you trust. Anthropic does not control which tools developers make available and cannot verify that they will work as intended or that they won’t change.
