TRES Finance Plugin

The first official TRES Finance plugin for Claude Code, covering blockchain accounting workflows, ledger management, and transaction analysis. It connects to the hosted TRES Finance MCP server and collects no usage telemetry. Privacy: https://tres.finance/privacy-policy/

What’s included

  • TRES Finance: Connects to ai.tres.finance

  • tres-asc845-swap-reprice-skill: Reprice swap transaction legs under ASC 845 (Nonmonetary Transactions) to ensure clearing accounts net to zero. Use this skill whenever the user wants to: reprice swaps, fix clearing account residuals…
  • tres-asset-balance-validation: Validate wallet balances in TRES Finance against DeBank and generate a discrepancy report. Use this skill whenever the user asks to validate, verify, cross-check, or audit their TRES balances against…
  • tres-cost-basis: Manage cost basis calculation in TRES Finance: check status, view/change strategy (FIFO, LIFO, AVG, MAX_GAINS, MAX_LOSSES, FIFO_IMPAIRMENT), trigger recalculation, review financial issues, manage reev…
  • tres-data-collection-commit: Trigger on-chain data collection (a "Commit") in TRES Finance for wallets that have already been onboarded. Use this skill whenever the user wants to collect data, pull balances, sync wallets, refresh…
  • tres-erp-rule-suggestions: Guide users through creating ERP accounting rules for crypto organizations on the TRES Finance platform. Maps every transaction type to the correct chart of accounts entries using a layered rule engin…
  • tres-explorer-tx-to-ledger: Add a blockchain explorer transaction to the TRES Finance ledger. Use when the user provides a blockchain explorer URL (Etherscan, Polygonscan, Arbiscan, Basescan, Snowtrace, BscScan, etc.) or a raw t…
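
To show what "clearing accounts net to zero" means for tres-asc845-swap-reprice-skill, here is a minimal sketch, not the skill's actual code. The fiat value of the assets sent is the basis for the assets received, and the difference is spread across the received legs in proportion to their token amounts. The Leg type, the function names, the token names, and the amounts are all hypothetical.

```python
from dataclasses import dataclass, replace
from decimal import Decimal

CENT = Decimal("0.01")


@dataclass(frozen=True)
class Leg:
    """Hypothetical swap leg; fiat_value is stored as a positive amount."""
    asset: str
    amount: Decimal
    fiat_value: Decimal


def total(legs: list[Leg]) -> Decimal:
    return sum((leg.fiat_value for leg in legs), Decimal(0))


def clearing_residual(sent: list[Leg], received: list[Leg]) -> Decimal:
    """Amount left in the clearing account when the two sides differ."""
    return total(sent) - total(received)


def reprice_received(sent: list[Leg], received: list[Leg]) -> list[Leg]:
    """Spread the difference across received legs in proportion to token amounts."""
    target = total(sent)
    difference = target - total(received)
    total_tokens = sum((leg.amount for leg in received), Decimal(0))

    def share(leg: Leg) -> Decimal:
        # With no received tokens, split the difference equally.
        if total_tokens == 0:
            return Decimal(1) / len(received)
        return leg.amount / total_tokens

    repriced = [
        replace(leg, fiat_value=(leg.fiat_value + difference * share(leg)).quantize(CENT))
        for leg in received[:-1]
    ]
    # The last leg absorbs any rounding so both sides match exactly.
    repriced.append(replace(received[-1], fiat_value=target - total(repriced)))
    return repriced


# Hypothetical swap: one asset out, two assets in.
sent = [Leg("TOKEN_A", Decimal("100"), Decimal("2000.00"))]
received = [
    Leg("TOKEN_B", Decimal("75"), Decimal("1500.00")),
    Leg("TOKEN_C", Decimal("25"), Decimal("490.00")),
]
repriced = reprice_received(sent, received)

print(clearing_residual(sent, received))  # 10.00
print(clearing_residual(sent, repriced))  # 0.00
```

Letting the last leg take the rounding remainder avoids leaving a stray cent in the clearing account.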
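
The strategy chosen in tres-cost-basis changes the gain reported on the same sale. The sketch below assumes the textbook meanings of FIFO (oldest lots first), LIFO (newest lots first), and AVG (weighted average cost), and is not TRES Finance's implementation. It leaves out MAX_GAINS, MAX_LOSSES, and FIFO_IMPAIRMENT. The function name, lot layout, and amounts are hypothetical.

```python
from decimal import Decimal

# Hypothetical layout: (quantity, unit cost), ordered oldest to newest.
Lot = tuple[Decimal, Decimal]


def disposal_cost(lots: list[Lot], quantity: Decimal, strategy: str) -> Decimal:
    """Cost basis of selling `quantity` units, assuming textbook definitions."""
    held = sum((qty for qty, _ in lots), Decimal(0))
    if not 0 < quantity <= held:
        raise ValueError("quantity must be positive and no more than is held")

    if strategy == "AVG":
        total_cost = sum((qty * cost for qty, cost in lots), Decimal(0))
        return quantity * total_cost / held
    if strategy == "FIFO":
        ordered = lots
    elif strategy == "LIFO":
        ordered = list(reversed(lots))
    else:
        raise ValueError(f"strategy not covered by this sketch: {strategy}")

    # Consume lots in order until the sale quantity is covered.
    basis, remaining = Decimal(0), quantity
    for qty, cost in ordered:
        used = min(qty, remaining)
        basis += used * cost
        remaining -= used
        if remaining == 0:
            break
    return basis


# Hypothetical holdings, then a sale of 2 units at 2200 each.
lots = [
    (Decimal(1), Decimal(1000)),
    (Decimal(1), Decimal(1500)),
    (Decimal(2), Decimal(2000)),
]
sold, price = Decimal(2), Decimal(2200)
gains = {
    name: sold * price - disposal_cost(lots, sold, name)
    for name in ("FIFO", "LIFO", "AVG")
}

for name, gain in gains.items():
    print(name, gain)  # FIFO 1900, LIFO 400, AVG 1150 (one per line)
```

Because unit costs rise over time in this example, FIFO reports the largest gain and LIFO the smallest.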

Small Business

Pre-built small business workflows to help you run and grow your business. Supports most of the tools you already use. You approve every step that touches money or customers. Install it, then ask Claude to help you get onboarded.

Notion

Auto-connect

Connect your Notion workspace to search, update, and power workflows across tools

monday.com

Auto-connect

monday.com project management & CRM for projects, tasks, portfolios, boards, workflows, milestones, dependencies, forms, dashboards, cross-project portfolio status, and critical paths.

Stripe

Payment processing and financial infrastructure tools

Google Drive

Search, read, and upload files instantly

Microsoft 365

Access SharePoint, OneDrive, Outlook, and Teams directly in Claude
