Tripadvisor

Find your perfect hotel based on Tripadvisor reviews

This server provides tools to query Tripadvisor hotel data. It can search for hotels in an area and retrieve hotel details, photos, reviews, review ratings, availability, pricing, and nearby points of interest. Its primary function is to ground accommodation planning in factual, real-time data and the opinions of other travelers.

The server should be invoked for user queries that involve researching hotels, comparing them, checking ratings, or gathering context about a hotel's surroundings (e.g., attractions, amenities). The tools operate on specific Tripadvisor location or hotel IDs, so follow-up requests should reuse these identifiers to refine results accurately. The model must handle edge cases such as ambiguous location names (e.g., "Springfield") by asking the user for clarification before running a search.
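
The rule about ambiguous location names can be illustrated with a minimal sketch that searches only when a name resolves to exactly one location ID and asks a question otherwise. The Location type, the next_step helper, and the sample IDs are hypothetical; they are not part of the plugin and are not real Tripadvisor identifiers.

```python
from dataclasses import dataclass
from typing import List, Optional, Tuple


@dataclass(frozen=True)
class Location:
    """Hypothetical location record; the plugin's real fields may differ."""
    location_id: str
    name: str
    region: str


# Placeholder data for illustration; these are not real Tripadvisor IDs.
SAMPLE_LOCATIONS = [
    Location("loc-1", "Springfield", "Illinois"),
    Location("loc-2", "Springfield", "Massachusetts"),
    Location("loc-3", "Chicago", "Illinois"),
]


def next_step(
    name: str, locations: List[Location], region: Optional[str] = None
) -> Tuple[str, str]:
    """Hypothetical helper: return ("search", id) or ("clarify", question)."""
    # Case-insensitive match on name, narrowed by region when one is given.
    matches = [
        loc for loc in locations
        if loc.name.casefold() == name.casefold()
        and (region is None or loc.region.casefold() == region.casefold())
    ]
    if len(matches) == 1:
        return ("search", matches[0].location_id)
    if not matches:
        return ("clarify", f"I could not find {name}. Which area do you mean?")
    # Several candidates: ask the user instead of guessing.
    options = " or ".join(f"{loc.name}, {loc.region}" for loc in matches)
    return ("clarify", f"Did you mean {options}?")


print(next_step("Springfield", SAMPLE_LOCATIONS))
# ('clarify', 'Did you mean Springfield, Illinois or Springfield, Massachusetts?')
print(next_step("Springfield", SAMPLE_LOCATIONS, region="Illinois"))
# ('search', 'loc-1')
```

Treating "no match" and "several matches" alike, as reasons to ask, means a search runs only once a single location ID is known.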

Tools

  • compare_hotels
  • hotel_details
  • search_hotels

Only use plugins from developers you trust. Anthropic does not control which tools developers make available and cannot verify that they will work as intended or that they won’t change.

Other plugins

Booking.com

Find hotels, homes and more

By Booking BV

Expedia

Plan travel: search flights and hotels with real-time prices and maps

By Expedia Group

Kiwi.com

Search flights in Claude

By Kiwi.com

AccuWeather®

Hyper-local forecasts & alerts

By AccuWeather Inc.

lastminute.com

Search, compare and book flights, dynamic packages (flight + hotel) and hotels across global airlines and hotel suppliers.

By lastminute.com

SlickTrip

Search flights, hotels and seats, then get alerted the moment a price drops.

By SlickTrip
