Triple Whale

Analyze your real-time data across every channel

Connect Claude to Triple Whale and ask plain-language questions about your business across every channel. Pull KPIs, compare channels, break down performance, and understand what changed and what's driving results, all without writing SQL or switching dashboards. Every answer is grounded in your Triple Whale data and scoped to your store, timezone, and currency, so Claude works from the same source of truth your team already trusts.

Tools

  • explain-metric-change
  • find-sql-examples
  • get-available-tables
  • get-date-range
  • get-shop-info
  • get-summary-kpis
  • get-table-schemas
  • pixel-attribution
  • run-sql
  • search-knowledge-base

Only use plugins from developers you trust. Anthropic does not control which tools developers make available and cannot verify that they will work as intended or that they won’t change.

Other plugins

Shopify

Build, manage, and analyze your Shopify store

By Shopify

Shopping by Supraise

Shop Amazon, Walmart, Target, Best Buy and more in one place: compare prices, find gifts, and pay on Supraise.

By Supraise

Subtotal: For Shoppers

Link your retail accounts, ask about your own purchases at Walmart, Target, Amazon and more, and choose which brands receive that purchase data.

By Subtotal, Inc.

Zillow

Search homes, rentals, neighborhoods, and affordability

By Zillow Inc.

Merch Maker

Turn an idea into merch

By Merch Maker

Squarespace

Find a domain name for your next idea, and manage your Squarespace store's orders, products and customers, all from Claude.

By Squarespace
