Trivago

Use trivago's powerful metasearch to find your ideal hotel and compare prices from multiple providers.

The trivago MCP server lets users search for hotels and other accommodations by travel dates and location, which can be as broad as a country or city or as specific as a venue, landmark, or other point of interest. For each search, it returns matching hotel options with prices from multiple booking sites, plus photos, key accommodation details, and links to more information. In short, it gives AI assistants an efficient way to help users find the right stay at the right price.

Tools

  • trivago-accommodation-radius-search
  • trivago-accommodation-search
  • trivago-destination-price-trends
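
To show how a client might invoke these tools, here is a minimal sketch that builds the JSON-RPC 2.0 messages MCP uses to discover tools (tools/list) and call one (tools/call). The tool names come from the list above. The helper functions are hypothetical, and the arguments are left empty, since this page does not give the tools' input schemas. Transport and session initialization are left out.

```python
import json

# Tool names as listed for the trivago MCP server.
TRIVAGO_TOOLS = {
    "trivago-accommodation-radius-search",
    "trivago-accommodation-search",
    "trivago-destination-price-trends",
}


def tools_list_request(request_id: int) -> dict:
    """Hypothetical helper: ask the server for its tools and their input schemas."""
    return {"jsonrpc": "2.0", "id": request_id, "method": "tools/list"}


def tools_call_request(request_id: int, name: str, arguments: dict) -> dict:
    """Hypothetical helper: build a call to one of the listed tools."""
    if name not in TRIVAGO_TOOLS:
        raise ValueError(f"unknown tool: {name}")
    return {
        "jsonrpc": "2.0",
        "id": request_id,
        "method": "tools/call",
        "params": {"name": name, "arguments": arguments},
    }


# Fill in the arguments from the tool's inputSchema.
search = tools_call_request(
    2,
    "trivago-accommodation-search",
    {},
)

# Serialize both messages, one JSON object per line.
print(json.dumps(tools_list_request(1)))
print(json.dumps(search))
```

A real client would read each tool's inputSchema from the tools/list response and use those field names in place of the empty arguments.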

Only use plugins from developers you trust. Anthropic does not control which tools developers make available and cannot verify that they will work as intended or that they won’t change.

Other plugins

Booking.com

Find hotels, homes and more

By Booking BV

Expedia

Plan travel: search flights and hotels with real-time prices and maps

By Expedia Group

Kiwi.com

Search flights in Claude

By Kiwi.com

AccuWeather®

Hyper-local forecasts & alerts

By AccuWeather Inc.

lastminute.com

Search, compare and book flights, dynamic packages (flight + hotel) and hotels across global airlines and hotel suppliers.

By lastminute.com

SlickTrip

Search flights, hotels and seats, then get alerted the moment a price drops.

By SlickTrip
