Tropic

Save money on Software + AI contracts

Software + AI pricing isn't public, so searching the internet won't tell you if you're overpaying. Tropic will. Connect Tropic to Claude to benchmark your pricing against $18B+ in verified technology transactions.

Tools

  • get_supplier_intelligence
  • get_negotiation_playbook
  • run_price_benchmark
  • list_supplier_products
  • get_server_status
  • query_contract_documents
  • create_manual_benchmark_request
  • list_price_benchmarks
  • get_price_benchmark
  • list_contracts
  • list_expert_insights
  • list_market_insights
  • list_redundant_spend
  • get_redundant_spend

Only use plugins from developers you trust. Anthropic does not control which tools developers make available and cannot verify that they will work as intended or that they won’t change.

Small Business

Pre-built workflows to help you run and grow your small business. Supports most of the tools you already use. You approve every step that touches money or customers. Install it, then ask Claude to help you get onboarded.

Stripe

Payment processing and financial infrastructure tools

[Retiring] Intuit QuickBooks

Retiring January 2027. Send QuickBooks invoices, estimates, and payment links; get reports, bills, customers, leads, payroll, benchmarks, and loans. Move to Intuit QuickBooks to keep working in Claude.

Xero

Access your Xero financials from any conversation

Hostinger Connector

Manage your Hostinger services via Claude: deploy websites, launch eCommerce stores, configure domains and DNS, control VPS servers, run email marketing campaigns, and manage your subscriptions.

Interactive Brokers (IBKR)

Trade, invest, analyze, and manage across global markets
