TrueGradient Planning Analysis

TrueGradient Planning Analysis provides five skills that make Claude answer demand, supply and inventory questions using only final, approved TrueGradient data: forecast lookup with uncertainty intervals, accuracy and bias measurement, forecast-risk ranking, forecast-family change comparison, and supply/inventory analysis covering stock position, coverage, stockout timing, reorder plans and excess. It requires the TrueGradient connector, published in Claude's connector directory.
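
As a rough illustration of what coverage and stockout timing can mean, here is a minimal sketch that draws stock down against a daily forecast. It assumes no inbound replenishment and counts only fully served days. The function name, parameters and numbers are hypothetical, and TrueGradient's own calculation may differ.

```python
from datetime import date, timedelta


def cover_and_stockout(on_hand, daily_forecast, start):
    """Hypothetical helper: return (full days of cover, stockout date or None).

    Assumption: no replenishment arrives during the forecast horizon.
    """
    remaining = on_hand
    for day, demand in enumerate(daily_forecast):
        if demand > remaining:
            # First day whose demand cannot be fully served from stock.
            return day, start + timedelta(days=day)
        remaining -= demand
    # Stock lasts the whole horizon, so no stockout date is known.
    return len(daily_forecast), None


# Illustrative numbers only, not TrueGradient data.
days, stockout = cover_and_stockout(100, [30, 30, 25, 30, 30], date(2024, 3, 1))
print(days, stockout)  # 3 2024-03-04
```

Stepping through the forecast day by day, rather than dividing stock by average demand, keeps the result sensitive to demand peaks.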

What’s included

  • Truegradient: Connects to mcp-server.truegradient.ai

  • truegradient-forecast-accuracy: Measure TrueGradient forecast accuracy, bias, or error trend over past months, including accuracy percentages computed as 1 − WMAPE, whether the forecast systematically over- or under-forecasts, and which prod…
  • truegradient-forecast-change: Compare two TrueGradient forecast families within one experiment and report exactly what changed, for example the frozen baseline versus the current operational forecast, the model output versus a pl…
  • truegradient-forecast-lookup: Look up the final forecast, actual sales, or forecast uncertainty interval for a specific product, SKU, variant, category, brand, channel, customer, region, or time period from TrueGradient demand pla…
  • truegradient-forecast-risk: Rank which products, SKUs, variants, categories, brands, channels or regions carry the most forecast risk in TrueGradient, combining the stored accuracy, bias, volume-contribution and trust_zone colum…
  • truegradient-supply-inventory: Answer supply and inventory questions from TrueGradient inventory-optimization data, including stock on hand, total inventory, days of cover, stockout timing, reorder plans, points and quantities, safety stock…
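
The accuracy skill reports accuracy as 1 − WMAPE. A minimal sketch of that arithmetic, assuming the common definition of WMAPE (total absolute error divided by total actuals) and a bias measure where positive values mean over-forecasting. The function name, the bias formula and the sample numbers are assumptions, not TrueGradient's implementation.

```python
def accuracy_and_bias(actuals, forecasts):
    """Hypothetical helper: return (1 - WMAPE, bias) as fractions."""
    if len(actuals) != len(forecasts):
        raise ValueError("actuals and forecasts must have the same length")
    total_actual = sum(actuals)
    if total_actual <= 0:
        raise ValueError("total actuals must be positive")

    errors = [f - a for a, f in zip(actuals, forecasts)]
    # WMAPE: absolute errors summed, then scaled by total actual volume.
    wmape = sum(abs(e) for e in errors) / total_actual
    # Assumed bias convention: signed errors, positive = over-forecast.
    bias = sum(errors) / total_actual
    return 1 - wmape, bias


# Illustrative monthly values only, not TrueGradient data.
accuracy, bias = accuracy_and_bias([100, 200, 100], [110, 180, 130])
print(f"accuracy {accuracy:.1%}, bias {bias:+.1%}")  # accuracy 85.0%, bias +5.0%
```

Over- and under-forecasts cancel in the bias figure but not in WMAPE, so the two numbers answer different questions and are best read together.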

Small Business

Pre-built small business workflows to help you run and grow your business. Supports most of the tools you already use. You approve every step that touches money or customers. Install it, then ask Claude to help you get onboarded.

Notion

Auto-connect

Connect your Notion workspace to search, update, and power workflows across tools

Supabase

Auto-connect

Manage databases, authentication, and storage

Cloudflare

Build websites and applications, and manage your Cloudflare account

Airtable

Bring your structured data to Claude

Lovable

Auto-connect

Build, iterate, inspect, and deploy Lovable apps
