Trussi AI
Bring your Trussi roofing CRM into Claude: find projects and customers, track your pipeline and schedules, pull dashboards and reports, and log updates without leaving the chat.
Trussi AI connects your Trussi roofing CRM to Claude so your team can run the business in plain language.
Ask about your work:
- Find and open projects and customers, with full job detail (status, quotes, files, measurements)
- Check your sales pipeline, dashboard, and leaderboard
- Pull month-by-month revenue, accounts receivable (AR) and collections, and marketing-channel performance
- See calendar, labor, and delivery schedules for any day or date range
- Review profit analysis, worksheets (signed value / collected / balance due), and insurance supplements
- Read project and per-user activity timelines, and run your saved reports
Take action (with your permissions):
- Add comments, create calendar events and quotes, and move projects through the pipeline
Built for security:
- OAuth 2.0 sign-in with PKCE; Claude sees only the data your account is already allowed to access
- Every request is account-scoped and capability-checked, exactly as in the Trussi app
- Read and write are separate scopes you approve when connecting
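To show what PKCE adds to the sign-in, here is a minimal sketch of the standard mechanism from RFC 7636, not Trussi's own code. It assumes the S256 challenge method, which the listing does not specify, and the function names are hypothetical.

```python
import base64
import hashlib
import secrets


def make_verifier() -> str:
    """Hypothetical client helper: create a one-time secret."""
    # 32 random bytes encode to 43 URL-safe characters, the RFC 7636 minimum.
    return secrets.token_urlsafe(32)


def s256_challenge(verifier: str) -> str:
    """Assumed method S256: unpadded base64url of SHA-256(verifier)."""
    digest = hashlib.sha256(verifier.encode("ascii")).digest()
    return base64.urlsafe_b64encode(digest).rstrip(b"=").decode("ascii")


def server_accepts(verifier: str, stored_challenge: str) -> bool:
    """Hypothetical server check when the code is exchanged for a token."""
    return secrets.compare_digest(s256_challenge(verifier), stored_challenge)


verifier = make_verifier()            # stays with the client during sign-in
challenge = s256_challenge(verifier)  # sent with the authorization request
accepted = server_accepts(verifier, challenge)
```

Only the hash travels with the authorization request, so an intercepted authorization code cannot be redeemed without the original verifier.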
Access is scoped automatically by role and branch, so reps, production staff, and owners each see the right data.
Tools
- trussi_create_calendar_event
- trussi_create_comment
- trussi_create_quote
- trussi_get_activity
- trussi_get_collections
- trussi_get_dashboard
- trussi_get_leaderboard
- trussi_get_marketing_channels
- trussi_get_pipeline
- trussi_get_profit_analysis
- trussi_get_project
- trussi_get_project_worksheets
- trussi_get_revenue_trend
- trussi_list_calendar_events
- trussi_list_company_documents
- trussi_list_customers
- trussi_list_dead_lead_reasons
- trussi_list_job_catalog
- trussi_list_locations
- trussi_list_production_orders
- trussi_list_project_activity
- trussi_list_project_comments
- trussi_list_project_files
- trussi_list_project_supplements
Only use plugins from developers you trust. Anthropic does not control which tools developers make available and cannot verify that they will work as intended or that they won’t change.