Trustfull

Bring Trustfull fraud intelligence and risk assessments into Claude.

Trustfull is a fraud intelligence platform that helps organizations detect and investigate fraud using signals from phone numbers, email addresses and IP addresses.

Fraud teams use this intelligence across account creation, account takeover, payments, merchant risk and ongoing investigations.

The Trustfull connector brings this intelligence into Claude. Users can retrieve risk signals and reason codes, investigate multiple identifiers together, and ask Claude to analyze and explain the findings.

Where a custom risk model is configured, Claude can retrieve its rules, apply them to Trustfull results, and report both a clear risk assessment and the rules that were triggered.
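
Applying rules to results can be pictured with a minimal sketch, assuming a simple weighted-rule model in which each rule compares one result field to a value. The Rule shape, the assess function, the field names, the reason code, the weights and the thresholds are all hypothetical. They are not Trustfull's rule format or scoring method.

```python
import operator
from dataclasses import dataclass
from typing import Any

# Assumption: a small hypothetical set of comparison operators.
# operator.contains(a, b) evaluates "b in a".
OPS = {"eq": operator.eq, "lt": operator.lt, "contains": operator.contains}


@dataclass(frozen=True)
class Rule:
    """Hypothetical rule: compare result[field] to value, add weight on a match."""
    name: str
    field: str
    op: str
    value: Any
    weight: int


def assess(result, rules, medium_at=40, high_at=70):
    """Return a score, a risk level and the names of the triggered rules."""
    # A rule whose field is absent from the result is skipped, not triggered.
    triggered = [
        rule for rule in rules
        if rule.field in result and OPS[rule.op](result[rule.field], rule.value)
    ]
    score = sum(rule.weight for rule in triggered)
    # Assumption: hypothetical thresholds map the summed weight to a level.
    if score >= high_at:
        level = "high"
    elif score >= medium_at:
        level = "medium"
    else:
        level = "low"
    return {"score": score, "level": level,
            "triggered": [rule.name for rule in triggered]}


# Hypothetical rules and result fields, for illustration only.
rules = [
    Rule("disposable_email", "is_disposable", "eq", True, 50),
    Rule("proxy_ip", "reason_codes", "contains", "EXAMPLE_PROXY", 30),
    Rule("new_phone", "phone_age_days", "lt", 30, 20),
]
result = {"is_disposable": True, "reason_codes": ["EXAMPLE_PROXY"]}

print(assess(result, rules))
# {'score': 80, 'level': 'high', 'triggered': ['disposable_email', 'proxy_ip']}
```

Returning the triggered rule names alongside the level keeps the assessment explainable, since a reviewer can see which signals drove the outcome.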

Tools

  • get_product_fields_catalog
  • get_reason_codes_catalog
  • score_email
  • score_ip
  • score_phone
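
To show how a mixed set of identifiers might map onto the three scoring tools, here is a minimal sketch, assuming each score_* tool handles the identifier type its name suggests. Only the tool names come from the list. The helper functions and detection heuristics are hypothetical, and the sketch does not call the connector.

```python
import ipaddress
import re

# Assumption: a loose, hypothetical phone pattern, not a full validator.
PHONE_PATTERN = re.compile(r"\+?[0-9][0-9 ()\-]{5,}")


def pick_tool(identifier):
    """Hypothetical helper: return the scoring tool name for one identifier."""
    value = identifier.strip()
    try:
        ipaddress.ip_address(value)  # accepts IPv4 and IPv6 addresses
        return "score_ip"
    except ValueError:
        pass  # not an IP address, so try the remaining types
    if "@" in value:  # assumption: any value containing "@" is an email address
        return "score_email"
    if PHONE_PATTERN.fullmatch(value):
        return "score_phone"
    raise ValueError(f"unrecognized identifier: {identifier!r}")


def group_by_tool(identifiers):
    """Hypothetical helper: group identifiers by the tool that would score them."""
    groups = {}
    for identifier in identifiers:
        groups.setdefault(pick_tool(identifier), []).append(identifier)
    return groups


# Placeholder identifiers, for illustration only.
case = ["user@example.com", "203.0.113.7", "+1 555 0100"]
print(group_by_tool(case))
```

The IP check runs first because it is the strictest of the three, and anything that matches no type raises an error instead of being sent to the wrong tool.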

Only use plugins from developers you trust. Anthropic does not control which tools developers make available and cannot verify that they will work as intended or that they won’t change.
