Tseha.io

Your coding standards, live in Claude

Tseha is the source of truth for your organization's development standards, delivered directly to Claude so that generated code matches how your team actually builds.

Instead of guessing component names, props, or design values from training data, Claude queries Tseha for live, organization-specific information before writing any code.

What Tseha provides:

• Components - the full list of UI components in your design system, with import paths, usage context, and a complete spec for each component (props, variants, examples, anti-patterns).

• Design tokens - colors, typography, spacing, radius, and shadows, so styling uses your real theme values instead of hardcoded ones.

• Development standards - your organization's coding conventions, project structure, and framework-specific rules.

• Package definitions - which component packages are assigned to a project, so imports always come from approved sources.

• Component updates - breaking changes and migration guidance between package versions.
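
To make the design token and package definition items concrete, here is a minimal sketch of how such data could be used to check generated code. The token names and values, the package names, the use of CSS custom properties, and both helper functions are hypothetical; they do not reflect Tseha's actual data format or behavior.

```python
import re

# Hypothetical data for illustration only; not Tseha's actual response format.
TOKENS = {"color-primary": "#1a73e8", "spacing-md": "16px", "radius-sm": "4px"}
APPROVED_PACKAGES = {"@acme/ui", "@acme/icons"}


def apply_tokens(css: str, tokens: dict[str, str]) -> str:
    """Hypothetical helper: swap values that exactly match a token for var(--name)."""
    by_value = {value.lower(): name for name, value in tokens.items()}

    def swap(match: re.Match) -> str:
        prop, value = match.group(1), match.group(2).strip()
        name = by_value.get(value.lower())
        # Leave the declaration unchanged when no token has this value.
        return f"{prop}: var(--{name});" if name else match.group(0)

    # Match "property: value;" declarations.
    return re.sub(r"([\w-]+)\s*:\s*([^;{}]+);", swap, css)


def unapproved_imports(source: str, approved: set[str]) -> list[str]:
    """Hypothetical helper: list imported packages that are not in the approved set."""
    flagged = []
    for spec in re.findall(r"""from\s+['"]([^'"]+)['"]""", source):
        if spec.startswith("."):
            continue  # Relative imports belong to the project itself.
        parts = spec.split("/")
        # Scoped package names have two segments, as in "@acme/ui".
        package = "/".join(parts[:2]) if spec.startswith("@") else parts[0]
        if package not in approved:
            flagged.append(package)
    return flagged


css = ".card { color: #1A73E8; padding: 16px; margin: 3px; }"
source = (
    'import { Button } from "@acme/ui/button";\n'
    'import { Modal } from "random-modal";\n'
    'import { helper } from "./utils";\n'
)
print(apply_tokens(css, TOKENS))
print(unapproved_imports(source, APPROVED_PACKAGES))  # ['random-modal']
```

Matching by value after the fact is ambiguous when two tokens share a value (for example, a spacing token and a radius token that are both 4px). Having the token names available before the code is written avoids that guesswork.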

Tseha is read-only and scoped per project. Once you connect it and sign in, Claude automatically pulls your standards, components, and tokens whenever it helps with design or front-end work, which keeps AI-generated code consistent with your design system.

Tools

  • get_component
  • get_component_updates
  • get_standards
  • get_style
  • get_style_tokens
  • list_components
  • list_packages
  • list_projects
  • search_components

Only use plugins from developers you trust. Anthropic does not control which tools developers make available and cannot verify that they will work as intended or that they won’t change.
