Tumblr Posts Skills - Automations.app

14 practical Agent Skills for writing, formatting, tagging, planning and reviewing Tumblr posts, media, reblogs, community discussions and queue-ready editorial calendars.

What’s included

  • tumblr-accessibility-review: Review Tumblr text and media for accessible structure, alt text, transcripts, contextual tags and applicable mature-content labels.
  • tumblr-blog-post-brief: Plan a Tumblr-specific post around one audience, creative purpose, blog identity, format, community context and evidence.
  • tumblr-campaign-announcement: Write Tumblr-native launch posts, product announcements, creator drops and clearly disclosed commercial offers.
  • tumblr-community-conversation: Draft useful community prompts, discussion starters and responses to authorized Tumblr asks with respectful boundaries.
  • tumblr-correction-review: Draft accurate Tumblr corrections, clarification posts and community notices with transparent attribution, dates and next actions.
  • tumblr-editorial-calendar: Plan an achievable Tumblr publishing calendar, distinguish regular queue slots from fixed-time scheduling and preserve draft states.
