Turbooffice

Work your real estate deals in TurboOffice from Claude: offers, contracts, documents, tasks and what each deal still needs. Its tools read and change your deals and can email your clients and teammates. Four actions wait for your approval: sending paperwork for signatures, voiding paperwork that is out for signatures, ending an offer and recording a contract.
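
The approval rule can be pictured as a gate in front of the four actions the listing names. This is a minimal sketch, not TurboOffice's code: the action names, `run_action` and the `approve` callback are hypothetical.

```python
from typing import Callable

# Hypothetical names for the four actions the listing says wait for approval.
NEEDS_APPROVAL = {
    "send_for_signatures",
    "void_out_for_signatures",
    "end_offer",
    "record_contract",
}


def run_action(
    action: str,
    execute: Callable[[], None],
    approve: Callable[[str], bool],
) -> str:
    """Hypothetical helper: run `execute` for a listed action, asking `approve` first."""
    if action not in NEEDS_APPROVAL:
        raise ValueError("this sketch covers only the four listed actions")
    if not approve(action):
        return "not approved"  # execute() is never called, so the deal is unchanged
    execute()
    return "done"


log: list[str] = []

# The user declines the first call and approves the second; only the approved action goes through.
ended = run_action("end_offer", lambda: log.append("end_offer"), lambda a: False)
recorded = run_action("record_contract", lambda: log.append("record_contract"), lambda a: True)
print(ended, recorded, log)  # not approved done ['record_contract']
```

In this sketch the check comes before `execute`, so declining a gated action leaves nothing to undo.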

What’s included

  • Turbooffice: Connects to turbooffice.ai

  • account: In TurboOffice, your own account, not a deal: the plan, the trial and what it costs, who pays for it, what is limited, the setup still open (association forms such as GAR, a license, the AI assistant)…
  • agreement-terms: In TurboOffice, a deal's pricing and its agreement's period: move a listing or a buy deal to another pricing plan, adjust its commission or a fee, extend or shorten the listing or engagement period, o…
  • cma: In TurboOffice, a CMA (comparative market analysis), which prices a home from the sales around it: "run a CMA on 117 Terrace Dr", "what should we list the Loridans house at?"
  • contract: In TurboOffice, an offer that already exists, ours or theirs, and everything done to it afterward: a change to its terms, whatever the request calls it, such as "move closing on the Brooks contract to Aug 19", "d…
  • deal: In TurboOffice, the deal itself, its clients or its photos: archive a deal or take it out of the archive, move it between stages (including under contract), change a listing's list price, add, reorder, capti…
  • forms: In TurboOffice, a form from the brokerage's library that no other skill composes (a disclosure, an addendum, a repair request, a touring or agency agreement, the brokerage's own form), the paper a de…

Small Business

Pre-built small business workflows to help you run and grow your business. Supports most of the tools you already use. You approve every step that touches money or customers. Install it, then ask Claude to help you get onboarded.

HubSpot

Auto-connect

CRM context for every answer, insight, and action

ClickUp

Auto-connect

Project management & collaboration for teams & agents

monday.com

Auto-connect

monday.com project management & CRM for projects, tasks, portfolios, boards, workflows, milestones, dependencies, forms, dashboards, cross-project portfolio status, and critical paths.

Microsoft 365

Access SharePoint, OneDrive, Outlook, and Teams directly in Claude

Slack

Auto-connect

Send messages, create canvases, and fetch Slack data
