Turf

Self-hosted, autonomous infrastructure-as-code tool, built on OpenTofu. Plan, apply, and destroy your Terraform-compatible configurations from Claude Code. By default, Claude applies a low-risk plan on its own and asks you before applying any other plan or running a destroy; instructions in your AGENTS.md or CLAUDE.md can change that default. The only requirement is Node 18+ on macOS or Linux: the first start downloads Turf, and the engine starts on demand.
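
The default approval rule can be sketched as a small decision function. This is an illustration, not Turf's code: the names needs_confirmation, low_risk, and always_ask are hypothetical, and whether a plan is low risk is passed in as an input, since this listing does not say how risk is judged.

```python
from typing import Optional


def needs_confirmation(action: str, low_risk: Optional[bool] = None,
                       always_ask: bool = False) -> bool:
    """Return True when the user should be asked before proceeding.

    always_ask is a hypothetical stand-in for a stricter rule written
    in AGENTS.md or CLAUDE.md.
    """
    if action == "destroy":
        return True  # by default, a destroy is always confirmed
    if action != "apply" or low_risk is None:
        raise ValueError("expected 'destroy', or 'apply' with low_risk set")
    return always_ask or not low_risk
```

By default, a low-risk plan goes through unattended, while any other plan or a destroy waits for you.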

What’s included

  • Turf: Runs on your computer

  • destroy: Tear down all infrastructure a configuration directory manages, with Turf. Runs only when the user types /turf:destroy.
  • guide: A hands-on walkthrough of Turf on real examples, one use case at a time. Runs only when the user types /turf:guide.
  • up: Deploy or update the infrastructure in a configuration directory with Turf. Runs only when the user types /turf:up.
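
All three commands share one rule: they run only when the user types them. A minimal sketch of that gate; COMMANDS, resolve_command, and typed_by_user are hypothetical names, not part of Turf or Claude Code.

```python
from typing import Optional

# The three slash commands from the listing, mapped to their short names.
COMMANDS = {
    "/turf:destroy": "destroy",
    "/turf:guide": "guide",
    "/turf:up": "up",
}


def resolve_command(command: str, typed_by_user: bool) -> Optional[str]:
    """Return the command to run, or None if nothing should run."""
    if not typed_by_user:
        return None  # text not typed by the user never triggers a command
    return COMMANDS.get(command)
```

In this sketch, a /turf:destroy that the user did not type does not trigger a teardown.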

Supabase

Auto-connect

Manage databases, authentication, and storage

Vercel

Auto-connect

Analyze, debug, and manage projects and deployments

Cloudflare

Build websites and applications, and manage your Cloudflare account

Netlify

Create, deploy, manage, and secure websites on Netlify.

Superpowers

Core skills library for Claude Code: TDD, debugging, collaboration patterns, and proven techniques

Playwright

Browser automation and end-to-end testing MCP server by Microsoft. Enables Claude to interact with web pages, take screenshots, fill forms, click elements, and perform automated browser testing workflows.
