Turkish Airlines

Search flights, plan trips, and manage bookings

The official Turkish Airlines MCP App. Search and compare flights, check live flight status, look up booking details and baggage allowance, browse city guides, and discover promotions, all directly inside Claude.

Tools

  • flight-status
  • flight-status-by-route
  • search_flights
  • search_inbound_flights
  • get_city_guide
  • get_airline_promotions
  • get_booking_details
  • get_booking_baggage_allowance
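
As a rough illustration of how an MCP client might address these tools, here is a minimal sketch that builds the JSON-RPC 2.0 messages MCP uses to list tools (tools/list) and invoke one (tools/call). The tool names come from this listing. The helper functions are the example's own, and the tool arguments are left as placeholders, since the listing does not document each tool's inputs. Transport, session initialization, and authentication are left out.

```python
import json
from itertools import count

# Tool names exactly as listed; note the mix of hyphens and underscores.
TOOLS = {
    "flight-status",
    "flight-status-by-route",
    "search_flights",
    "search_inbound_flights",
    "get_city_guide",
    "get_airline_promotions",
    "get_booking_details",
    "get_booking_baggage_allowance",
}

# Each JSON-RPC request gets its own id so responses can be matched to it.
_request_ids = count(1)


def build_request(method, params=None):
    """Hypothetical helper: serialize a JSON-RPC 2.0 request."""
    message = {"jsonrpc": "2.0", "id": next(_request_ids), "method": method}
    if params is not None:
        message["params"] = params
    return json.dumps(message)


def build_tool_call(name, arguments):
    """Hypothetical helper: build a tools/call request for a listed tool."""
    if name not in TOOLS:
        raise ValueError(f"unknown tool: {name}")
    return build_request("tools/call", {"name": name, "arguments": arguments})


# Ask the server which tools it offers and what inputs they accept.
list_message = build_request("tools/list")

# Replace the placeholders with the inputs that tools/list reports for this tool.
call_message = build_tool_call("get_city_guide", {"<argument_name>": "<value>"})

print(list_message)
print(call_message)
```

In practice a client would likely read tool names and input schemas from the tools/list response rather than hard-coding them, because the available tools can change.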

Only use plugins from developers you trust. Anthropic does not control which tools developers make available and cannot verify that they will work as intended or that they won’t change.

Booking.com

Find hotels, homes and more

Expedia

Plan travel: search flights and hotels with real-time prices and maps

Kiwi.com

Search flights in Claude

AccuWeather®

Hyper-local forecasts & alerts

lastminute.com

Search, compare and book flights, dynamic packages (flight + hotel) and hotels across global airlines and hotel suppliers.

SlickTrip

Search flights, hotels and seats, then get alerted the moment a price drops.
