Turo

Search Turo car rentals

Search Turo's inventory with Claude to find any car you want, wherever you want it, from a vibrant community of trusted hosts.

Whether you need an SUV for Tahoe or a convertible for the coast, just describe your plans and get tailored recommendations in seconds, so you can find the perfect vehicle for your trip.

Tools

  • search_vehicles

Only use plugins from developers you trust. Anthropic does not control which tools developers make available and cannot verify that they will work as intended or that they won’t change.

Other plugins

Booking.com

Find hotels, homes and more

By Booking BV

Expedia

Plan travel: search flights and hotels with real-time prices and maps

By Expedia Group

Kiwi.com

Search flights in Claude

By Kiwi.com

AccuWeather®

Hyper-local forecasts & alerts

By AccuWeather Inc.

lastminute.com

Search, compare and book flights, dynamic packages (flight + hotel) and hotels across global airlines and hotel suppliers.

By lastminute.com

SlickTrip

Search flights, hotels and seats, then get alerted the moment a price drops.

By SlickTrip
