Turquoise

Query Turquoise's proprietary healthcare pricing data

Connect Turquoise to Claude to explore Turquoise Health's healthcare pricing data. You can search across healthcare entities, see how they relate to one another, and analyze in-network rates across service categories. Use it to benchmark reimbursement rates, size markets, understand what a payer pays in a given geography, or compare rates across providers and plans.
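
To make the benchmarking use case concrete, here is a minimal sketch of one way to compare payers within a geography: divide each payer's median rate by the median of all rates in that market. It assumes the rates for a single service are already in hand as plain records. The function name, the field names (payer, state, rate), and the sample values are all hypothetical; they are not Turquoise's schema, data, or method.

```python
from collections import defaultdict
from statistics import median


def benchmark_by_payer(rows, state):
    """Return each payer's median rate as a ratio of the state-wide median.

    Hypothetical helper: the record fields below are assumptions,
    not the format returned by the Turquoise tools.
    """
    # Group the rates for the requested state by payer.
    by_payer = defaultdict(list)
    for row in rows:
        if row["state"] == state:
            by_payer[row["payer"]].append(row["rate"])

    # Pool all rates in the state to form the market baseline.
    all_rates = [rate for rates in by_payer.values() for rate in rates]
    if not all_rates:
        return {}
    market_median = median(all_rates)

    # A ratio above 1.0 means the payer's median is above the market median.
    return {
        payer: round(median(rates) / market_median, 2)
        for payer, rates in by_payer.items()
    }


# Made-up values for illustration only; not real pricing data.
sample_rows = [
    {"payer": "Payer A", "state": "TX", "rate": 100.0},
    {"payer": "Payer A", "state": "TX", "rate": 120.0},
    {"payer": "Payer B", "state": "TX", "rate": 80.0},
    {"payer": "Payer B", "state": "TX", "rate": 100.0},
    {"payer": "Payer A", "state": "CA", "rate": 200.0},
]

print(benchmark_by_payer(sample_rows, "TX"))
# {'Payer A': 1.1, 'Payer B': 0.9}
```

The sketch uses medians rather than means so that a few unusually high or low rates do not dominate the comparison.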

Tools

  • explore_knowledge_graph
  • analyze_medical_rates
  • analyze_drug_rates
  • analyze_professional_rates
  • analyze_lab_rates
  • analyze_devices_rates

Only use plugins from developers you trust. Anthropic does not control which tools developers make available and cannot verify that they will work as intended or that they won’t change.

PubMed

Search biomedical literature from PubMed

By Anthropic

athletedata

Connect Garmin, WHOOP, Oura, Apple Health and 40+ apps so Claude can analyse your training, sleep and HRV and send workouts straight to your watch.

By HealthspanOS AG

Clinical Trials

Access ClinicalTrials.gov data

By Anthropic

OpenAlex

Search 250M+ research papers, citations and authors

By OurResearch

Hevy

Hevy is a mobile app for tracking gym workouts. Analyse your workouts, build programs and save them to Hevy.

By Hevy Studios S.L.

bioRxiv

Access bioRxiv and medRxiv preprint data

By Anthropic
