Twelve Data

Real-time prices, 100+ technical indicators, and fundamentals for stocks, forex, crypto, and ETFs. Ask in plain English; no API knowledge is needed.

Twelve Data gives Claude instant access to global financial market data through a single, AI-powered interface. Describe what you need in plain English and the connector automatically selects the right endpoint, builds the parameters, and returns clean results.
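
To make that flow concrete, here is a toy sketch of turning a plain-English request into a tool name. It swaps in simple keyword matching for the connector's AI-driven selection, so it only illustrates the shape of the step. The tool names come from this page's tool list; the keyword table and the `route` helper are hypothetical.

```python
import re

# Hypothetical keyword table: a stand-in for AI-driven selection.
# Earlier entries take priority over later ones.
ROUTES = [
    ("rsi", "get_technical_indicator"),
    ("dividends", "get_dividends"),
    ("history", "get_time_series"),
    ("price", "get_price"),
]


def route(request):
    """Hypothetical helper: return the tool name for a request, or None."""
    # Match whole words so that "conversion" does not trigger "rsi".
    words = set(re.findall(r"[a-z]+", request.lower()))
    return next((name for kw, name in ROUTES if kw in words), None)


print(route("What is the RSI for AAPL?"))
# get_technical_indicator
```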

What you can do:

- Get real-time and historical OHLCV (open, high, low, close, volume) prices for stocks, forex pairs, cryptocurrencies, ETFs, commodities, and bonds across 50+ global exchanges

- Calculate 100+ technical indicators: RSI, MACD, Bollinger Bands, EMA, SMA, ATR, Stochastic, Ichimoku, SuperTrend, VWAP, and more

- Access company fundamentals: income statements, balance sheets, cash flow, earnings history, analyst ratings, insider transactions, and key executives

- Monitor earnings calendars, IPO calendars, dividends, splits, and market movers

- Search and filter instruments by exchange, type, or country
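
For a sense of what two of those indicators measure, here is a minimal sketch of SMA and RSI computed from closing prices. It uses the textbook definitions, with Wilder's smoothing for RSI; whether Twelve Data seeds and smooths its values the same way is an assumption. The function names are hypothetical and the sample prices are made up for illustration.

```python
def sma(closes, period):
    """Simple moving average of the most recent `period` closes."""
    if len(closes) < period:
        raise ValueError("need at least `period` closes")
    return sum(closes[-period:]) / period


def rsi(closes, period=14):
    """Latest RSI value. Assumption: Wilder's smoothing, seeded by a mean."""
    if len(closes) <= period:
        raise ValueError("need at least `period` + 1 closes")
    changes = [b - a for a, b in zip(closes, closes[1:])]
    gains = [max(c, 0.0) for c in changes]
    losses = [max(-c, 0.0) for c in changes]

    # Seed both averages with a plain mean over the first window.
    avg_gain = sum(gains[:period]) / period
    avg_loss = sum(losses[:period]) / period

    # Each later change enters the average with weight 1 / period.
    for gain, loss in zip(gains[period:], losses[period:]):
        avg_gain = (avg_gain * (period - 1) + gain) / period
        avg_loss = (avg_loss * (period - 1) + loss) / period

    if avg_loss == 0:
        return 100.0  # avoid dividing by zero when there are no losses
    return 100.0 - 100.0 / (1.0 + avg_gain / avg_loss)


closes = [10.0, 11.0, 10.5, 11.5, 12.0]  # made-up sample prices
print(round(sma(closes, 3), 2))  # 11.33
print(round(rsi(closes, 2), 2))  # 90.91
```

The short periods keep the arithmetic easy to check by hand; 14 periods is the conventional RSI setting.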

Getting started:

A free API key is available at twelvedata.com. Paid plans unlock higher rate limits, real-time data, and premium datasets, including extended fundamentals and global exchange coverage.
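
The connector builds requests for you, but it can help to see where a key might fit. This sketch only assembles a request URL and sends nothing. The base URL, the `/time_series` path, and the parameter names (`symbol`, `interval`, `outputsize`, `apikey`) are assumptions not stated on this page, so check them against the Twelve Data API documentation. The `build_time_series_url` helper is hypothetical.

```python
from urllib.parse import urlencode

# Assumption: base URL and path are not confirmed by this page.
BASE_URL = "https://api.twelvedata.com/time_series"


def build_time_series_url(symbol, api_key, interval="1day", outputsize=30):
    """Hypothetical helper: build a URL for an OHLCV request."""
    # Parameter names are assumptions. urlencode escapes characters
    # such as the slash in a forex pair.
    query = urlencode({
        "symbol": symbol,
        "interval": interval,
        "outputsize": outputsize,
        "apikey": api_key,
    })
    return f"{BASE_URL}?{query}"


# A placeholder key keeps real credentials out of printed output.
print(build_time_series_url("EUR/USD", "YOUR_KEY"))
```

In real use, load the key from an environment variable or secret store and avoid logging the full URL, since it contains the key.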

Twelve Data is used by thousands of developers, quant researchers, and financial professionals worldwide.

Tools:

  • auth_status
  • currency_conversion
  • get_analyst_data
  • get_api_usage
  • get_company_info
  • get_company_news
  • get_dividends
  • get_earliest_timestamp
  • get_earnings
  • get_etf_data
  • get_financials
  • get_ipo_calendar
  • get_market_cap
  • get_market_movers
  • get_market_state
  • get_mutual_fund_data
  • get_price
  • get_quote
  • get_reference_data
  • get_regulatory_data
  • get_splits
  • get_statistics
  • get_technical_indicator
  • get_time_series

Only use plugins from developers you trust. Anthropic does not control which tools developers make available and cannot verify that they will work as intended or that they won’t change.
