TwelveLabs
Anthropic verified
TwelveLabs video AI integration. Index, search, and analyze videos using TwelveLabs' multimodal AI platform.
Other plugins
Frontend Design
Anthropic verified
Frontend design skill for UI/UX implementation.
Superpowers
Anthropic verified
Core skills library for Claude Code: TDD, debugging, collaboration patterns, and proven techniques.
Code Review
Anthropic verified
Automated code review for pull requests using multiple specialized agents with confidence-based scoring.
Context7
Anthropic verified
Upstash Context7 MCP server for up-to-date documentation lookup. Connects to Context7's hosted remote MCP server (https://mcp.context7.com/mcp) to pull version-specific documentation and code examples directly from source repositories into your LLM context. No local Node.js or npx is required. Authenticate with Context7 when prompted.
Code Simplifier
Anthropic verified
Agent that simplifies and refines code for clarity, consistency, and maintainability while preserving functionality.
Playwright
Anthropic verified
Browser automation and end-to-end testing MCP server by Microsoft. Enables Claude to interact with web pages, take screenshots, fill forms, click elements, and perform automated browser testing workflows.
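
The Context7 entry describes a hosted remote server, so a client points at a URL instead of launching a local process. Here is a minimal sketch of what such a client entry might look like. Only the URL comes from the listing. The key layout (mcpServers, type, url), the server name "context7", and the helper remote_server_config are assumptions for illustration, not the plugin's actual configuration.

```python
import json

# URL taken from the Context7 listing.
CONTEXT7_URL = "https://mcp.context7.com/mcp"


def remote_server_config(name: str, url: str) -> dict:
    """Hypothetical helper: build a config entry for a remote MCP server."""
    # Assumption: the client expects an "mcpServers" map whose remote
    # entries use "type" and "url" keys. Check your client's documentation.
    return {"mcpServers": {name: {"type": "http", "url": url}}}


# Assumption: "context7" is an arbitrary label chosen for this sketch.
config = remote_server_config("context7", CONTEXT7_URL)

# The entry holds a URL and no launch command, so nothing runs locally.
print(json.dumps(config, indent=2))
```

The sketch stores no credentials, since the listing says authentication happens when Context7 prompts for it.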