Twilio

Find the right Twilio API for SMS, voice AI agents, email and OTP

Build SMS, voice, email and AI agent features with Twilio's docs and API specs, right inside Claude and Claude Code. Ask how to send SMS, WhatsApp, RCS or Twilio Email messages, make and receive calls, build voice AI agents, verify users with one-time passcodes (OTP), or register for A2P 10DLC and toll-free messaging. Claude then finds the right API, parameters and code samples across 1,800+ endpoints. The plugin also covers Lookup, phone numbers, Flex, TaskRouter and Studio. No sign-in is needed, and the plugin only reads documentation.
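
To give a sense of what "the right API and parameters" means for a question like "how do I send an SMS?", here is a minimal sketch that builds (but does not send) a request to Twilio's Messages REST resource. The endpoint path, the To/From/Body form fields and HTTP Basic authentication come from Twilio's public API rather than from this listing, so check them against the current docs. The helper name build_sms_request, the credentials and the phone numbers are hypothetical placeholders.

```python
import base64
from urllib.parse import urlencode
from urllib.request import Request

# Assumption: Twilio's 2010-04-01 REST API base URL (not stated in this listing).
API_BASE = "https://api.twilio.com/2010-04-01"


def build_sms_request(account_sid, auth_token, to, from_, body):
    """Hypothetical helper: build a POST request that would create one SMS."""
    url = f"{API_BASE}/Accounts/{account_sid}/Messages.json"
    # Parameters are form-encoded, so "+" in a phone number becomes "%2B".
    data = urlencode({"To": to, "From": from_, "Body": body}).encode("utf-8")
    # HTTP Basic auth: base64 of "<account SID>:<auth token>".
    creds = base64.b64encode(f"{account_sid}:{auth_token}".encode()).decode("ascii")
    headers = {
        "Authorization": f"Basic {creds}",
        "Content-Type": "application/x-www-form-urlencoded",
    }
    return Request(url, data=data, headers=headers, method="POST")


# Placeholder credentials and numbers; nothing is sent over the network here.
req = build_sms_request("ACtest", "tok", "+15550100001", "+15550100002", "Hello")
```

Sending the message would mean passing req to urllib.request.urlopen from your own application with real credentials. The plugin itself only reads documentation, so that step stays in your code.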

Tools

  • twilio__search
  • twilio__retrieve

Only use plugins from developers you trust. Anthropic does not control which tools developers make available and cannot verify that they will work as intended or that they won’t change.

Other plugins

Vercel

Auto-connect

Analyze, debug, and manage projects and deployments

By Vercel

Context7

Up-to-date docs for LLMs and AI code editors

By Context7

Microsoft Learn

Search trusted Microsoft docs to power your development

By Microsoft

Atlassian

Auto-connect

Search, read and update Jira, Confluence, Bitbucket, Loom and other Atlassian apps with your existing Atlassian permissions

By Atlassian

Supabase

Auto-connect

Manage databases, authentication, and storage

By Supabase

Linear

Auto-connect

Manage issues, projects and team workflows in Linear

By Linear (Linear Orbit, Inc.)
