Twilio

Build on Twilio from Claude Code. Send SMS, WhatsApp, RCS, and Twilio Email messages; make and receive calls; build voice AI agents; verify users with one-time passcodes (OTP); and complete A2P 10DLC and toll-free registration. Includes Twilio's skills and the Twilio docs MCP server.
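
To give a sense of what sending an SMS involves, here is a minimal sketch that builds (but does not send) a request to Twilio's REST Messages endpoint using only the standard library. The endpoint path and form fields come from Twilio's public REST API rather than from this listing; the helper `build_sms_request`, the credentials, and the phone numbers are hypothetical placeholders, and this is not necessarily the code the plugin's skills would produce.

```python
import base64
import urllib.parse
import urllib.request


def build_sms_request(account_sid, auth_token, to, sender, body):
    """Hypothetical helper: build a POST request for Twilio's Messages resource."""
    # Assumed endpoint: the Messages resource of the 2010-04-01 REST API.
    url = f"https://api.twilio.com/2010-04-01/Accounts/{account_sid}/Messages.json"
    # Parameters are form-encoded; urlencode escapes the leading "+" in numbers.
    data = urllib.parse.urlencode({"To": to, "From": sender, "Body": body}).encode()
    # HTTP Basic auth: account SID as username, auth token as password.
    credentials = base64.b64encode(f"{account_sid}:{auth_token}".encode()).decode()
    return urllib.request.Request(
        url,
        data=data,
        headers={"Authorization": f"Basic {credentials}"},
        method="POST",
    )


# Placeholder credentials and numbers; nothing is sent over the network here.
request = build_sms_request(
    "AC_PLACEHOLDER", "TOKEN_PLACEHOLDER", "+15555550100", "+15555550101", "Hello"
)
print(request.get_method(), request.full_url)
```

With real credentials, passing the request to `urllib.request.urlopen` would submit the message.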

  • Installs: 1,776

Twilio Skills give AI coding agents procedural knowledge: which APIs to use, in what order, and what to avoid. They cover 30+ products, including SMS, Voice, WhatsApp, Verify, and SendGrid, as well as compliance.
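
OTP verification is one case where call order matters. The sketch below assumes the Verify v2 endpoints (`Verifications`, then `VerificationCheck`) from Twilio's public API; `verify_user`, the injected `post` function, the fake transport, and all SIDs, numbers, and codes are hypothetical stand-ins, not the contents of the skills themselves.

```python
def verify_user(post, service_sid, phone, read_code):
    """Hypothetical helper: send an OTP, then check the code the user entered."""
    # Assumed base URL for a Verify v2 service.
    base = f"https://verify.twilio.com/v2/Services/{service_sid}"
    # Step 1: start a verification, which sends the code over the chosen channel.
    post(f"{base}/Verifications", {"To": phone, "Channel": "sms"})
    # Step 2: submit the user's code for checking.
    result = post(f"{base}/VerificationCheck", {"To": phone, "Code": read_code()})
    # Only an "approved" status counts as success.
    return result.get("status") == "approved"


calls = []


def fake_post(url, form):
    """Stand-in for an authenticated HTTP POST; records the endpoint name."""
    endpoint = url.rsplit("/", 1)[-1]
    calls.append(endpoint)
    # Placeholder rule: accept only the code "123456" on the check endpoint.
    if endpoint == "VerificationCheck" and form["Code"] == "123456":
        return {"status": "approved"}
    return {"status": "pending"}


ok = verify_user(fake_post, "VA_PLACEHOLDER", "+15555550100", lambda: "123456")
print(ok, calls)
```

One pitfall the sketch avoids is treating any response from the check call as success: it inspects the `status` field instead.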

Other plugins

Frontend Design

Frontend design skill for UI/UX implementation

Superpowers

Core skills library for Claude Code: TDD, debugging, collaboration patterns, and proven techniques

Code Review

Automated code review for pull requests using multiple specialized agents with confidence-based scoring

Context7

Upstash Context7 MCP server for up-to-date documentation lookup. Connects to Context7's hosted remote MCP server (https://mcp.context7.com/mcp) to pull version-specific documentation and code examples directly from source repositories into your LLM context. No local Node.js or npx is required. Authenticate with Context7 when prompted.
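
A rough sketch of why no local runtime is needed: a remote server entry carries a URL rather than a command to launch. The URL is the one listed for Context7; the `mcpServers`, `type`, and `url` keys assume Claude Code's `.mcp.json` layout, the entry name `context7` is illustrative, and the plugin's own configuration may differ.

```python
import json

# Assumed .mcp.json shape: a remote server over HTTP, with no local command.
config = {
    "mcpServers": {
        "context7": {  # illustrative entry name
            "type": "http",
            "url": "https://mcp.context7.com/mcp",
        }
    }
}

# Serialize the entry as indented JSON.
text = json.dumps(config, indent=2)
print(text)
```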

Code Simplifier

Agent that simplifies and refines code for clarity, consistency, and maintainability while preserving functionality

Playwright

Browser automation and end-to-end testing MCP server by Microsoft. Lets Claude interact with web pages, take screenshots, fill forms, click elements, and run automated browser tests.