Twinkle Hub

Government and parliamentary open data from seven jurisdictions (legislation, court rulings, parliamentary records, procurement) in one queryable interface, with source and licence on every result.

Official open data, made queryable. Public records are scattered across hundreds of agencies in inconsistent formats, and are often available only as bulk downloads. We fetch, normalise and index them behind one consistent interface.

United States: Federal Register, Congress (bills, votes, members), SEC filings, Federal Reserve data, Census, federal spending, the US Code.

United Kingdom: Parliamentary bills, members, food hygiene ratings, national data catalogue.

Taiwan:

  • Statute law with full amendment history and the legislature's stated reasoning for each change
  • Court judgments, constitutional interpretations and precedents
  • Parliamentary bills, interpellations, floor votes and attendance
  • Full-text gazette search down to a single motion with its proposers and co-signers
  • Procurement tenders and awards since 2015
  • Real-estate transaction, pre-sale and rental registries

Hong Kong: Legislative Council Hansard and bills, Monetary Authority data, spatial layers.

South Korea: Statutes and court precedents.

Japan and Singapore: National open data catalogues.

Every response states its source and licence. Content we generate ourselves is labelled and never presented as an official record.
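
One way to enforce that rule is to make provenance part of the result type, so a result cannot be built without it. A minimal sketch, assuming a hypothetical Result type, Origin labels and render function; none of these names come from Twinkle Hub's actual response schema.

```python
from dataclasses import dataclass
from enum import Enum


class Origin(Enum):
    # Hypothetical labels separating agency records from generated content.
    OFFICIAL = "Official record"
    GENERATED = "Generated, not an official record"


@dataclass(frozen=True)
class Result:
    # Hypothetical fields, for illustration only.
    text: str
    source: str
    licence: str
    origin: Origin

    def __post_init__(self) -> None:
        # Refuse to build a result whose source or licence is blank.
        if not self.source.strip() or not self.licence.strip():
            raise ValueError("source and licence are required")


def render(result: Result) -> str:
    """Format a result with its origin label, source and licence."""
    return (
        f"[{result.origin.value}] {result.text} "
        f"(source: {result.source}; licence: {result.licence})"
    )


# Placeholder values, not real records.
print(render(Result("Summary of a bill", "Example agency", "Example licence", Origin.GENERATED)))
```

Origin has no default value here, so whoever builds a result has to state whether it is official or generated.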

Coverage is reported honestly: results carry the date range we actually hold. When nothing matches, we say the query found nothing within the collected range, so that an empty result is not mistaken for proof that the event never happened.
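
The difference between "not found in what we hold" and "did not happen" can be carried in the response itself. A minimal sketch, assuming records are dictionaries with a title and a date, and that matching is a plain substring test; the search function and every field name are hypothetical.

```python
from datetime import date


def search(records: list, term: str) -> dict:
    """Hypothetical search that reports the held date range with every answer."""
    if not records:
        return {"held": None, "results": [], "note": "No records held."}

    # The reported range comes from the records held, not from the query.
    dates = [record["date"] for record in records]
    first, last = min(dates).isoformat(), max(dates).isoformat()

    # Assumed matching rule: case-insensitive substring match on the title.
    hits = [r for r in records if term.lower() in r["title"].lower()]

    response = {"held": (first, last), "results": hits}
    if not hits:
        # Scope the negative answer to the collected range.
        response["note"] = f"Nothing found within the collected range {first} to {last}."
    return response


# Placeholder records, not real data.
sample = [
    {"title": "Road maintenance tender", "date": date(2015, 3, 1)},
    {"title": "School meals award", "date": date(2020, 6, 30)},
]
print(search(sample, "bridge")["note"])
```

Taking the earliest and latest dates is the simplest reading of "range held"; a collection with gaps in the middle would need a list of ranges instead.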

Data refreshes daily behind automated quality gates: if an upstream source breaks, returns an implausible row count or changes structure, the pipeline stops instead of publishing bad data.
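
Those three conditions can be sketched as checks that all run before anything is published. A minimal sketch, assuming "implausible" means a row count more than 50% away from the previous run and "changes structure" means a different set of columns; the threshold, the refresh function, GateFailure and the fetch and publish callbacks are all hypothetical.

```python
class GateFailure(Exception):
    """Hypothetical error raised when a refresh must not be published."""


def refresh(fetch, publish, expected_columns, previous_count, tolerance=0.5):
    """Fetch rows, run three gates, and publish only if all of them pass."""
    # Gate 1: the upstream source broke (assumed to surface as an OSError).
    try:
        rows = fetch()
    except OSError as exc:
        raise GateFailure("upstream source failed") from exc

    # Gate 2: row count drifted too far from the previous run (assumed threshold).
    if abs(len(rows) - previous_count) > tolerance * previous_count:
        raise GateFailure(f"implausible row count: {len(rows)} vs {previous_count}")

    # Gate 3: a row gained or lost columns.
    for row in rows:
        if set(row) != expected_columns:
            raise GateFailure(f"unexpected columns: {sorted(row)}")

    # Reached only when every gate has passed.
    publish(rows)
    return len(rows)


# Placeholder batch, not real data.
published = []
batch = [{"id": i, "title": f"record {i}"} for i in range(10)]
refresh(lambda: batch, published.extend, {"id", "title"}, previous_count=9)
```

Because publish is called last, a failed gate in this sketch leaves whatever was published before untouched.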

Typical uses: legal and regulatory research, policy analysis, tracking what an elected representative has said and proposed, procurement and property research, fact-checking.

This is an independent service, not an official government one. For anything with legal effect, the originating agency's published document governs.

Tools

  • discover_tools
  • execute_tool
  • inspect_tool

Only use plugins from developers you trust. Anthropic does not control which tools developers make available and cannot verify that they will work as intended or that they won’t change.
