TwinMind

AI notes & memory

TwinMind is your AI meeting memory. It automatically captures and transcribes your meetings, then makes everything searchable and retrievable directly from Claude.

With the TwinMind connector, Claude can:

  • Search your meeting notes and summaries: ask "What did we decide about the Q4 launch?" and get answers grounded in your actual conversations
  • Retrieve tasks and action items: surface what was assigned to you across all your meetings
  • Pull full meeting context: fetch complete summaries and transcripts so Claude can draft follow-ups, recap decisions, or prepare you for your next call

Unlike reactive AI tools, TwinMind builds a persistent memory of your work conversations, so Claude always has the context of what was said, decided, and promised without you having to re-explain anything.

Works with your existing TwinMind account.

Tools

  • fetch
  • search
  • summary_search
  • todo_search

Only use plugins from developers you trust. Anthropic does not control which tools developers make available and cannot verify that they will work as intended or that they won’t change.

Wispr Flow

Auto-connect

Your meetings, notes, and tasks from Wispr Flow, now available as native context for Claude.

By Wispr Flow

Notion

Auto-connect

Connect your Notion workspace to search, update, and power workflows across tools.

By Notion

Atlassian

Auto-connect

Search, read, and update Jira, Confluence, Bitbucket, Loom, and other Atlassian apps with your existing Atlassian permissions.

By Atlassian

HubSpot

Auto-connect

CRM context for every answer, insight, and action.

By HubSpot

Linear

Auto-connect

Manage issues, projects, and team workflows in Linear.

By Linear (Linear Orbit, Inc.)

Granola

Auto-connect

The AI notepad for meetings, now in Claude. Ask about your notes, transcripts, and meeting context.

By Granola
