Type

Bring your team's context, tools, and work to Claude

Type is a shared workspace where teams build on each other's AI work. Connect Claude to your team's conversations, documents, skills, and business tools so you can move from understanding the work to getting it done.

Search discussions and catch up on decisions with links to the original threads. Bring together data from connected tools for campaign analysis and weekly business reviews. Create and update shared documents, build apps and dashboards, and set up recurring workflows in your Type workspace.

Your work stays organized in Spaces and Channels, where your team can find it and build on it. Access follows the Type organization you select during sign-in and your existing permissions.
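
One way to picture that access rule is as two checks that must both pass: the item belongs to the organization selected at sign-in, and your existing permissions already cover it. The following is a minimal sketch, not Type's implementation. The class names, the function name, and the sample values are all hypothetical.

```python
from dataclasses import dataclass


@dataclass(frozen=True)
class Item:
    """Hypothetical model of an item in an organization."""
    org: str
    name: str


@dataclass(frozen=True)
class Session:
    """Hypothetical model of a signed-in user."""
    selected_org: str
    # The (org, name) items the user's existing permissions already cover.
    permissions: frozenset


def can_access(session: Session, item: Item) -> bool:
    """Allow access only in the selected org and only where already permitted."""
    in_selected_org = item.org == session.selected_org
    already_permitted = (item.org, item.name) in session.permissions
    return in_selected_org and already_permitted


# Hypothetical user with permissions in two orgs, signed in to "acme".
session = Session(
    selected_org="acme",
    permissions=frozenset({("acme", "campaigns"), ("globex", "leads")}),
)

print(can_access(session, Item("acme", "campaigns")))  # True
print(can_access(session, Item("acme", "budget")))  # False
print(can_access(session, Item("globex", "leads")))  # False
```

In this sketch the last call fails even though the user holds a permission in "globex", because that is not the organization selected at sign-in.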

Tools

  • type_apps_checkout
  • type_apps_deploy_development
  • type_apps_get_access
  • type_apps_get_build
  • type_apps_get_publish_approval
  • type_apps_list
  • type_apps_logs
  • type_apps_prepare
  • type_apps_publish
  • type_apps_publish_first
  • type_apps_resolve
  • type_apps_resolve_session
  • type_apps_save_source
  • type_apps_scaffold
  • type_apps_set_access
  • type_apps_share
  • type_auth_status
  • type_automations_history
  • type_automations_status
  • type_automations_test
  • type_channels_archive
  • type_channels_create
  • type_channels_list
  • type_channels_merge
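
The tool names above appear to follow a type_<area>_<action> pattern, which makes it easy to see what each part of the plugin covers. This small sketch groups them on that assumption. The pattern is inferred from the names alone, and the group_by_area helper is hypothetical, not part of Type.

```python
from collections import defaultdict

TOOLS = [
    "type_apps_checkout", "type_apps_deploy_development",
    "type_apps_get_access", "type_apps_get_build",
    "type_apps_get_publish_approval", "type_apps_list",
    "type_apps_logs", "type_apps_prepare",
    "type_apps_publish", "type_apps_publish_first",
    "type_apps_resolve", "type_apps_resolve_session",
    "type_apps_save_source", "type_apps_scaffold",
    "type_apps_set_access", "type_apps_share",
    "type_auth_status",
    "type_automations_history", "type_automations_status",
    "type_automations_test",
    "type_channels_archive", "type_channels_create",
    "type_channels_list", "type_channels_merge",
]


def group_by_area(names):
    """Hypothetical helper: map each area to the actions listed under it."""
    groups = defaultdict(list)
    for name in names:
        # Assumption: names look like type_<area>_<action>.
        # Splitting at most twice keeps multi-word actions such as get_build whole.
        _prefix, area, action = name.split("_", 2)
        groups[area].append(action)
    return dict(groups)


groups = group_by_area(TOOLS)
for area, actions in groups.items():
    print(f"{area} ({len(actions)}): {', '.join(actions)}")
```

Grouped this way, 16 of the 24 listed tools fall under apps, four under channels, three under automations, and one under auth.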

Only use plugins from developers you trust. Anthropic does not control which tools developers make available and cannot verify that they will work as intended or that they won’t change.

Notion

Auto-connect

Connect your Notion workspace to search, update, and power workflows across tools

HubSpot

Auto-connect

CRM context for every answer, insight, and action

Small Business

Pre-built workflows to help you run and grow your small business. Supports most of the tools you already use. You approve every step that touches money or customers. Install it, then ask Claude to help you get onboarded.

Wispr Flow

Auto-connect

Your meetings, notes, and tasks from Wispr Flow, now native context for Claude.

Atlassian

Auto-connect

Search, read, and update Jira, Confluence, Bitbucket, Loom, and other Atlassian apps with your existing Atlassian permissions.

Supabase

Auto-connect

Manage databases, authentication, and storage
