Typefully - Social Media Scheduler

Social media scheduler for great writing on X (Twitter), LinkedIn, Substack, Threads, Bluesky, and Mastodon.

Typefully is the social media scheduler top creators and brands use to write, schedule, and publish tweets, threads, and posts across X (Twitter), LinkedIn, Substack, Threads, Bluesky, and Mastodon.

Connect once, and Claude can manage every social media account in your Typefully workspace.

Ask Claude to:

• Draft tweets, threads, and posts, then cross-post them to each platform

• Turn ideas, docs, voice notes, and meeting transcripts into drafts

• Schedule posts for your best times, or publish them right away

• Plan the week ahead on your content calendar

• Collaborate with your team: add, reply to, and resolve comments on drafts

Every draft lands in Typefully with a realistic preview of how it will look once live, ready for you to review, polish, and publish. Nothing goes live immediately unless you explicitly confirm it.
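
A minimal sketch of that review-first rule, assuming a simple three-state model (draft, scheduled, published). The `Draft` class, the state names, and the `schedule` and `publish_now` helpers are hypothetical names chosen for illustration, not Typefully's API.

```python
from dataclasses import dataclass
from datetime import datetime
from typing import Optional


# Hypothetical model for illustration only; not Typefully's data structure.
@dataclass
class Draft:
    text: str
    status: str = "draft"  # assumed states: "draft", "scheduled", "published"
    publish_at: Optional[datetime] = None


def schedule(draft: Draft, when: datetime) -> None:
    """Hypothetical helper: queue the draft for a later time."""
    draft.status = "scheduled"
    draft.publish_at = when


def publish_now(draft: Draft, confirmed: bool = False) -> bool:
    """Hypothetical helper: publish only with explicit confirmation."""
    if not confirmed:
        return False  # leave the draft unchanged so it can still be reviewed
    draft.status = "published"
    draft.publish_at = None
    return True


post = Draft("Launch day!")
first_try = publish_now(post)  # not confirmed, so the status stays "draft"
status_after_first_try = post.status
second_try = publish_now(post, confirmed=True)  # confirmed, so it is published
```

Defaulting `confirmed` to `False` makes the safe outcome the one you get when the confirmation is forgotten.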

Purpose-built for founders building an audience, creators trying to post consistently, and marketers running brand accounts.

Tools

  • comments_add_comment_to_thread
  • comments_resolve_thread
  • create_comment
  • create_draft
  • create_engagement
  • create_media_upload
  • create_tag
  • delete_comment
  • delete_draft
  • delete_thread
  • edit_draft
  • engagements_detach_engagement
  • get_draft
  • get_engagement_parent
  • get_me
  • get_media_status
  • get_queue
  • get_queue_schedule
  • get_social_set_details
  • linkedin_resolve_linkedin_organization_from_url
  • list_comments
  • list_drafts
  • list_engagements
  • list_social_sets

Only use plugins from developers you trust. Anthropic does not control which tools developers make available and cannot verify that they will work as intended or that they won’t change.

Other plugins

OpusClip

Turn long videos into viral short clips

By Opusclip Inc.

Buffer

Plan, schedule, and analyze your social media posts

By Buffer

Google Drive

Search, read, and upload files instantly

By Google

Gmail

Draft replies, summarize threads, and search your inbox

By Google

Google Calendar

Manage your schedule and coordinate meetings effortlessly

By Google

Microsoft 365

Access SharePoint, OneDrive, Outlook, and Teams directly in Claude

By Anthropic
