TypeScript LSP

TypeScript/JavaScript language server for enhanced code intelligence

  • Installs: 212,522

The TypeScript LSP plugin brings language server capabilities to Claude Code for TypeScript and JavaScript development. It adds code navigation (go to definition and find references) and real-time error checking across your entire project.
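
To make those navigation features concrete, here is a minimal sketch of the Language Server Protocol messages a client would typically send for them. The method names and the Content-Length framing come from the LSP specification; the helper names and the file URI are hypothetical, and this is not the plugin's own code.

```typescript
// LSP positions are zero-based for both line and character.
interface LspPosition {
  line: number;
  character: number;
}

// Hypothetical helper: wraps a JSON-RPC message in LSP's header framing.
function frameMessage(message: object): string {
  const body = JSON.stringify(message);
  // Content-Length counts UTF-8 bytes, not string characters.
  const byteLength = new TextEncoder().encode(body).length;
  return `Content-Length: ${byteLength}\r\n\r\n${body}`;
}

// Hypothetical helper: asks where the symbol at this position is defined.
function definitionRequest(id: number, uri: string, position: LspPosition): string {
  return frameMessage({
    jsonrpc: "2.0",
    id,
    method: "textDocument/definition",
    params: { textDocument: { uri }, position },
  });
}

// Hypothetical helper: asks where the symbol at this position is used.
function referencesRequest(id: number, uri: string, position: LspPosition): string {
  return frameMessage({
    jsonrpc: "2.0",
    id,
    method: "textDocument/references",
    params: {
      textDocument: { uri },
      position,
      context: { includeDeclaration: true }, // also return the declaration itself
    },
  });
}

// Assumed file URI, for illustration only.
const exampleUri = "file:///project/src/index.ts";
console.log(definitionRequest(1, exampleUri, { line: 9, character: 4 }));
```

Error checking usually flows the other way: the server pushes textDocument/publishDiagnostics notifications to the client as files change.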

The plugin supports all major TypeScript and JavaScript file types, including .ts, .tsx, .js, .jsx, .mts, .cts, .mjs, and .cjs. The language server integration provides the same code intelligence features you'd expect from a full IDE.
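
An LSP client labels each file it opens with a language identifier, so those extensions need a mapping. The sketch below shows one plausible version: the four identifiers are standard LSP values, but the exact mapping and the languageIdFor helper are assumptions for illustration, not the plugin's configuration.

```typescript
type LanguageId =
  | "typescript"
  | "typescriptreact"
  | "javascript"
  | "javascriptreact";

// Assumed mapping from the listed extensions to LSP language identifiers.
const LANGUAGE_BY_EXTENSION: Record<string, LanguageId> = {
  ".ts": "typescript",
  ".mts": "typescript", // TypeScript ES module
  ".cts": "typescript", // TypeScript CommonJS module
  ".tsx": "typescriptreact",
  ".js": "javascript",
  ".mjs": "javascript", // JavaScript ES module
  ".cjs": "javascript", // JavaScript CommonJS module
  ".jsx": "javascriptreact",
};

// Hypothetical helper: returns undefined for files outside the mapping.
function languageIdFor(path: string): LanguageId | undefined {
  const dot = path.lastIndexOf(".");
  if (dot === -1) return undefined;
  return LANGUAGE_BY_EXTENSION[path.slice(dot).toLowerCase()];
}

console.log(languageIdFor("src/App.tsx")); // typescriptreact
console.log(languageIdFor("README.md")); // undefined
```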

How to use: Once installed, the plugin activates automatically when you work with TypeScript or JavaScript files. Ask Claude to "go to the definition of this function", "find all references to this variable", or "check for type errors in this file". The language server runs in the background, providing real-time code analysis.
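
One way to try those three prompts is on a small throwaway file. Every name and value in this sketch (TAX_RATE, addTax, taxOnly, the 0.25 rate) is hypothetical and exists only to give each prompt a target.

```typescript
// Hypothetical constant: a target for "find all references to this variable".
const TAX_RATE = 0.25;

// Hypothetical function: a target for "go to the definition of this function".
function addTax(amount: number): number {
  return amount * (1 + TAX_RATE);
}

// Hypothetical function: a second use of TAX_RATE for the reference search.
function taxOnly(amount: number): number {
  return amount * TAX_RATE;
}

console.log(addTax(100)); // 125
console.log(taxOnly(100)); // 25

// Uncomment to give "check for type errors in this file" something to report:
// a string is passed where the parameter expects a number.
// addTax("100");
```

Asking for the references to TAX_RATE should point to both function bodies, and asking for the definition of addTax from a call site should land on its declaration.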

Other plugins

Frontend Design

Frontend design skill for UI/UX implementation

Superpowers

Core skills library for Claude Code: TDD, debugging, collaboration patterns, and proven techniques

Code Review

Automated code review for pull requests using multiple specialized agents with confidence-based scoring

Context7

Upstash Context7 MCP server for up-to-date documentation lookup. Connects to Context7's hosted remote MCP server (https://mcp.context7.com/mcp) to pull version-specific documentation and code examples directly from source repositories into your LLM context; no local Node.js or npx is required. Authenticate with Context7 when prompted.

Code Simplifier

Agent that simplifies and refines code for clarity, consistency, and maintainability while preserving functionality

Playwright

Browser automation and end-to-end testing MCP server by Microsoft. Enables Claude to interact with web pages, take screenshots, fill forms, click elements, and perform automated browser testing workflows.