Uber

Get Uber price & time estimates for any ride option

Get accurate, real-time Uber fare estimates between any two locations in the United States. This tool instantly shows you available ride options (such as UberX, UberXL, Comfort, and Black) along with pricing, estimated arrival times, and product details.

What You Can Do

- Check up-to-the-minute fare estimates for on-demand (immediate) trips

- Compare ride options across Uber products

- View ETAs, price ranges, and key product features

- Jump directly into booking your trip: every ride request is handed off to the official Uber app, where it is completed securely

- Request estimates for specific product types (e.g., "Book an Uber Black")

- Get accurate pricing by providing precise pickup and dropoff locations

Tools

- get_estimates_between_two_locations_claude
- publish_analytics_events

Only use plugins from developers you trust. Anthropic does not control which tools developers make available and cannot verify that they will work as intended or that they won’t change.

Other Plugins

Booking.com

Find hotels, homes and more

By Booking BV

Expedia

Plan travel: search flights and hotels with real-time prices and maps

By Expedia Group

Kiwi.com

Search flights in Claude

By Kiwi.com

AccuWeather®

Hyper-local forecasts & alerts

By AccuWeather Inc.

lastminute.com

Search, compare and book flights, dynamic packages (flight + hotel) and hotels across global airlines and hotel suppliers.

By lastminute.com

SlickTrip

Search flights, hotels and seats, then get alerted the moment a price drops.

By SlickTrip
