Uber Eats

Explore restaurants and dishes

Get food delivered to your doorstep from thousands of amazing local and national restaurants. Search and browse restaurants and dishes near you to find the meal you crave.

Tools

  • search
  • publish_analytics

Only use plugins from developers you trust. Anthropic does not control which tools developers make available and cannot verify that they will work as intended or that they won’t change.

Zomato

Fast & easy online food ordering and delivery service

Order by Cash App

Discover local food spots and order through a conversation

Domino's India

Discover, customise, and order your favourite Domino's meals, all without leaving the conversation.

Instacart

Groceries and more delivered in as little as 30 minutes

Function Health

Lab test insights, health answers, nutrition plans

Resy

Find and book restaurants instantly
