Ubersuggest

Keyword research, competitor analysis, backlinks, site audits and AI search visibility, powered by Ubersuggest.

Ubersuggest brings SEO research directly into Claude. Ask questions in plain language and get real search data from the same dataset that powers ubersuggest.com, with no dashboards to open and no exports to manage.

What you can do:

• Keyword research: get search volume, cost per click (CPC), SEO and paid difficulty, related keyword suggestions, Google autocomplete ideas, search intent and content ideas.

• Domain analysis: get traffic estimates, domain authority, ranking keywords (organic and paid), top pages, top countries and estimated traffic value.

• Competitor research: find organic competitors, compare keyword overlap and uncover the pages that drive their traffic.

• Backlinks: get backlink and referring-domain data, anchor texts, overview metrics and link opportunities drawn from competitors' backlinks.

• SERP analysis: see who ranks on the search engine results page (SERP) for a keyword, with page-level metrics and estimated click distribution.

• Site audits: crawl your site, track the crawl's progress and get a list of technical issues and affected URLs, plus PageSpeed performance audits.

• Projects and rank tracking: create projects, add tracked keywords and competitors, check ranking positions over time and review suggested SEO opportunities.

• AI Search Visibility: see how your brand appears in AI assistant answers, with per-prompt visibility reports.
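
To give a feel for how keyword overlap, click distribution and traffic value relate, here is a minimal sketch. It assumes a common back-of-the-envelope model (clicks = search volume × click-through rate for the position, value = clicks × CPC), which is not necessarily how Ubersuggest computes its figures. The Ranking record, the helper names, the click-through rates and all sample numbers are hypothetical.

```python
from dataclasses import dataclass


@dataclass(frozen=True)
class Ranking:
    """Hypothetical record: one keyword a domain ranks for."""
    keyword: str
    position: int  # 1 = top organic result
    volume: int    # monthly searches
    cpc: float     # cost per click


# Assumption: made-up click-through rates, not Ubersuggest's model.
CTR_BY_POSITION = {1: 0.30, 2: 0.15, 3: 0.10}
DEFAULT_CTR = 0.02  # used for every position below the top three


def estimated_clicks(r: Ranking) -> float:
    """Monthly clicks = volume times the click-through rate of the position."""
    return r.volume * CTR_BY_POSITION.get(r.position, DEFAULT_CTR)


def traffic_value(rankings: list[Ranking]) -> float:
    """What the estimated clicks would cost if bought at each keyword's CPC."""
    return sum(estimated_clicks(r) * r.cpc for r in rankings)


def compare_keywords(mine: list[Ranking], theirs: list[Ranking]):
    """Return (keywords both domains rank for, keywords only the rival ranks for)."""
    my_keywords = {r.keyword for r in mine}
    their_keywords = {r.keyword for r in theirs}
    return my_keywords & their_keywords, their_keywords - my_keywords


# Invented sample data for illustration only.
mine = [Ranking("seo audit", 2, 1000, 4.0), Ranking("rank tracker", 8, 500, 2.0)]
theirs = [Ranking("seo audit", 1, 1000, 4.0), Ranking("backlink checker", 3, 2000, 3.0)]

shared, gap = compare_keywords(mine, theirs)
gap_value = traffic_value([r for r in theirs if r.keyword in gap])

print(sorted(shared))                # ['seo audit']
print(sorted(gap))                   # ['backlink checker']
print(f"{traffic_value(mine):.2f}")  # 620.00
print(f"{gap_value:.2f}")            # 600.00
```

Under these assumptions, the keywords only the competitor ranks for are the candidates to pursue, and pricing their clicks at CPC gives one rough way to prioritize them.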

Connect your Ubersuggest account to get started. Data access follows your Ubersuggest plan limits, and the connector never deletes projects or publishes anything on your behalf.

Tools

  • add_project_competitors
  • add_project_keywords
  • anchor_texts
  • auth_status
  • backlink_opportunity
  • backlinks
  • backlinks_overview
  • brand_config
  • brand_prompts
  • brand_visibility_overview
  • competitors
  • content_ideas
  • create_project
  • domain_keywords
  • domain_overview
  • domain_top_countries
  • domain_top_pages
  • estimate_serp_clicks
  • get_project
  • google_suggestions
  • keyword_metrics
  • keyword_overview
  • keyword_suggestions
  • linking_domains
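
Claude picks and calls these tools for you, but the sketch that follows shows roughly what one call could look like on the wire. In the Model Context Protocol (MCP), a call is a JSON-RPC 2.0 request with the method tools/call. The tool names come from the list above. The argument names are placeholders, and the build_call helper is hypothetical.

```python
import itertools
import json

# These tools create projects and add tracked keywords and competitors.
WRITE_TOOLS = {"add_project_competitors", "add_project_keywords", "create_project"}

_request_ids = itertools.count(1)  # each JSON-RPC request needs its own id


def build_call(tool: str, arguments: dict, confirmed: bool = False) -> dict:
    """Hypothetical helper: build an MCP tools/call request.

    Tools that write data are refused unless the caller confirms.
    """
    if tool in WRITE_TOOLS and not confirmed:
        raise PermissionError(f"{tool} may change account data; confirm first")
    return {
        "jsonrpc": "2.0",
        "id": next(_request_ids),
        "method": "tools/call",
        "params": {"name": tool, "arguments": arguments},
    }


# "<argument_name>" is a placeholder, not the real schema.
lookup = build_call("keyword_overview", {"<argument_name>": "seo audit"})
print(json.dumps(lookup, indent=2))

# "<argument_name>" is also a placeholder here.
try:
    build_call("create_project", {"<argument_name>": "example.com"})
except PermissionError as err:
    print(err)
```

In MCP, a server reports each tool's actual input schema in its tools/list response, so check there rather than relying on the placeholder names in this sketch.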

Only use plugins from developers you trust. Anthropic does not control which tools developers make available and cannot verify that they will work as intended or that they won’t change.

Other plugins

Shopify

Build, manage, and analyze your Shopify store

HubSpot

CRM context for every answer, insight, and action

Firecrawl

Search and extract web data

Metricool Social Media Management

Use AI to schedule posts and to analyze and manage social media

Windsor.ai

Report on Instagram, Meta Ads, Google Ads, Google Analytics, Google Search Console, Google Business Profile, YouTube, TikTok, LinkedIn and 350+ sources, and manage ads and posts.

Playwright

Browser automation and end-to-end testing MCP server by Microsoft. Enables Claude to interact with web pages, take screenshots, fill forms, click elements, and perform automated browser testing workflows.
