Udemy Business

Search and explore skill-building resources

Udemy Business MCP (Model Context Protocol) brings our comprehensive, AI-powered skills development platform directly into your AI tools. Employees can discover and access expertly curated courses through personalized search and recommendations, enabling just-in-time learning in the flow of work with enterprise-grade security and scalability.

Tools

  • search_courses
  • search_learning_paths
  • search_lectures
  • search_labs
  • get_course_curriculum
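
An MCP client such as Claude invokes tools like these by sending a JSON-RPC 2.0 "tools/call" request that names the tool and passes its arguments. The minimal sketch here only builds that message and does not contact any server. The tool names come from the list above. The helper build_tool_call is hypothetical, and the argument name is a placeholder, since this page does not document the parameters each tool accepts.

```python
import json

# Tool names as listed for this plugin.
UDEMY_TOOLS = {
    "search_courses",
    "search_learning_paths",
    "search_lectures",
    "search_labs",
    "get_course_curriculum",
}


def build_tool_call(request_id: int, name: str, arguments: dict) -> str:
    """Hypothetical helper: serialize an MCP tools/call request as JSON."""
    # Reject names that are not in the listed tool set.
    if name not in UDEMY_TOOLS:
        raise ValueError(f"unknown tool: {name}")
    return json.dumps({
        "jsonrpc": "2.0",
        "id": request_id,        # lets the client match the response to this request
        "method": "tools/call",
        "params": {"name": name, "arguments": arguments},
    })


# Replace <argument_name> with a name from the tool's input schema.
message = build_tool_call(1, "search_courses", {"<argument_name>": "intro to SQL"})
print(message)
```

In practice, a client would first send a "tools/list" request and read each tool's input schema to learn the real argument names, rather than hard-coding them.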

Only use plugins from developers you trust. Anthropic does not control which tools developers make available and cannot verify that they will work as intended or that they won’t change.

Coursera

Transform your prompts into active skill-building

By Coursera

Articulate

Build interactive training right from Claude

By Articulate

Brisk Teaching

Turn your ideas into interactive student activities, standards-aligned materials, and teaching resources

By Brisk Teaching

ClickFunnels

Connect Claude to ClickFunnels to view, create, and update your funnels, contacts, courses, and store data

By ClickFunnels

O’Reilly

Discover O’Reilly’s expert learning content

By O’Reilly Media

DataCamp

DataCamp catalog and team admin for your AI assistant

By DataCamp
