UGC Video Ads Skills - Automations.app

17 practical skills for authentic user-generated content (UGC) video ads, covering creator briefs, first-three-second hooks, scripts, product demonstrations, testimonials, vertical 9:16 production, captions, editing, creative variants, testing, measurement, localization and compliance. The skills are instruction-only, with no built-in publishing, recording or media generation.

What’s included

  • ugc-attribution-testing: Build a measurement plan for UGC video ad experiments with clear metrics, attribution windows, conversion definitions and honest causal limits.
  • ugc-caption-overlays: Write caption and text-overlay plans for UGC video ads, including readable subtitles, accessibility, disclosure visibility and synchronized proof.
  • ugc-compliance-qa: Review a UGC video ad script, storyboard, footage or edit for truthful claims, endorsements, disclosure, user consent, policy fit and production readiness.
  • ugc-creative-variants: Design controlled UGC ad variations for hooks, creative angles, proof, call to action (CTA), length or format while preserving production feasibility and experimental clarity.
  • ugc-creator-brief: Prepare a clear UGC creator production brief, including deliverables, proof, talking points, filming instructions, review and usage rights, without contacting or booking creators.
  • ugc-creator-script: Plan or draft conversational UGC video ad scripts using a supplied product brief, authentic creator voice, timed beats, evidence and a clear CTA.