UI Theme Designer

General plugin for coding agents that work with the SAP Help pages for UI theme designer and with the SAP Design System, including SAP Fiori design tokens.

  • Installs: 614

Plugin for coding agents working with UI theme designer. Bundles two skills. The first gives how-to and conceptual answers about UI theme designer on SAP Business Technology Platform (BTP). The second answers questions about the SAP Design System and SAP Fiori design tokens, covering theme parameters and component-level parameter usage in UI5, UI5 Web Components, and Fundamental Styles.

Other plugins

Frontend Design

Frontend design skill for UI/UX implementation

Superpowers

Core skills library for Claude Code: TDD, debugging, collaboration patterns, and proven techniques

Code Review

Automated code review for pull requests using multiple specialized agents with confidence-based scoring

Context7

Upstash Context7 MCP server for up-to-date documentation lookup. Connects to Context7's hosted remote MCP server (https://mcp.context7.com/mcp) to pull version-specific documentation and code examples directly from source repositories into your LLM context. No local Node.js or npx is required. Authenticate with Context7 when prompted.
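
A rough sketch of why a hosted server removes the Node.js and npx requirement: a remote entry needs only a URL, while a local entry needs a command to launch. Only the Context7 URL comes from the listing. The field names (type, url, command, args), the package name, and the needsLocalProcess helper are assumptions for illustration, not the plugin's actual configuration.

```typescript
// Assumption: this entry shape is illustrative; real MCP clients may differ.
type McpServer =
  | { type: "http"; url: string } // remote server reached over the network
  | { type: "stdio"; command: string; args: string[] }; // locally launched process

// Remote entry using the URL from the listing.
const remoteEntry: McpServer = { type: "http", url: "https://mcp.context7.com/mcp" };

// Hypothetical local entry; the package name is a placeholder.
const localEntry: McpServer = { type: "stdio", command: "npx", args: ["example-mcp-server"] };

// Hypothetical helper: only stdio entries require starting a local process.
function needsLocalProcess(server: McpServer): boolean {
  return server.type === "stdio";
}

console.log(needsLocalProcess(remoteEntry)); // false
console.log(needsLocalProcess(localEntry)); // true
```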

Code Simplifier

Agent that simplifies and refines code for clarity, consistency, and maintainability while preserving functionality

Playwright

Browser automation and end-to-end testing MCP server by Microsoft. Enables Claude to interact with web pages, take screenshots, fill forms, click elements, and perform automated browser testing workflows.