UI5

SAPUI5 / OpenUI5 plugin for coding agents. Creates and validates UI5 projects, accesses API documentation, runs the UI5 linter, and retrieves guidelines and best practices for UI5 development.

  • Installs: 1,853

SAPUI5 / OpenUI5 plugin for Claude. Create and validate UI5 projects, access API documentation, run the UI5 linter, and get guidelines and best practices for UI5 development.

Other plugins

Frontend Design

Frontend design skill for UI/UX implementation

Superpowers

Core skills library for Claude Code: TDD, debugging, collaboration patterns, and proven techniques

Code Review

Automated code review for pull requests, performed by multiple specialized agents with confidence-based scoring

Context7

Upstash Context7 MCP server for up-to-date documentation lookup. Connects to Context7's hosted remote MCP server (https://mcp.context7.com/mcp) to pull version-specific documentation and code examples directly from source repositories into your LLM context. No local Node.js or npx is required. Authenticate with Context7 when prompted.

Code Simplifier

Agent that simplifies and refines code for clarity, consistency, and maintainability while preserving functionality

Playwright

Microsoft's MCP server for browser automation and end-to-end testing. Enables Claude to interact with web pages, take screenshots, fill forms, click elements, and run automated browser testing workflows.