UI5 Modernization

A plugin that provides a complete toolkit for modernizing SAPUI5/OpenUI5 applications.

  • Installs: 381

A complete toolkit for modernizing SAPUI5 and OpenUI5 applications. The plugin provides a structured five-phase workflow that upgrades your UI5 app to manifest version 2.0.0 with a minimum framework version of 1.136.0 — covering test infrastructure, manifest and component configuration, module system globals, deprecated API replacements, and CSP compliance. Each phase commits separately for easy rollback, and a final report documents any issues requiring manual attention.
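
To make the two version targets concrete, here is a minimal sketch that checks a parsed manifest.json against them. It assumes the manifest version is stored in _version and the framework minimum is a single version string in "sap.ui5".dependencies.minUI5Version. The helpers compareVersions and findVersionGaps are hypothetical and are not part of the plugin.

```javascript
// Version targets named for the workflow.
const TARGET_MANIFEST_VERSION = "2.0.0";
const MIN_FRAMEWORK_VERSION = "1.136.0";

// Hypothetical helper: compares "major.minor.patch" strings numerically.
// Returns a negative number if a < b, 0 if equal, a positive number if a > b.
function compareVersions(a, b) {
  const pa = a.split(".").map(Number);
  const pb = b.split(".").map(Number);
  for (let i = 0; i < Math.max(pa.length, pb.length); i++) {
    const diff = (pa[i] ?? 0) - (pb[i] ?? 0);
    if (diff !== 0) return diff;
  }
  return 0;
}

// Hypothetical helper: lists the manifest fields that are still below target.
function findVersionGaps(manifest) {
  const gaps = [];
  if (compareVersions(manifest._version ?? "0", TARGET_MANIFEST_VERSION) < 0) {
    gaps.push("_version");
  }
  // Assumption: minUI5Version is a single string; anything else is flagged.
  const declared = manifest["sap.ui5"]?.dependencies?.minUI5Version;
  if (typeof declared !== "string" || compareVersions(declared, MIN_FRAMEWORK_VERSION) < 0) {
    gaps.push("minUI5Version");
  }
  return gaps;
}

// Illustrative manifest that predates the upgrade.
const legacyManifest = {
  _version: "1.12.0",
  "sap.ui5": { dependencies: { minUI5Version: "1.96.0" } },
};
console.log(findVersionGaps(legacyManifest)); // both fields are reported
```

The comparison is numeric on purpose: as plain strings, "1.96.0" sorts after "1.136.0" and would wrongly pass the check.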

The plugin includes 19 specialized fix skills, each targeting a specific category of UI5 linter rules. These include:

  • Global namespace elimination (/fix-js-globals, /fix-xml-globals)
  • Deprecated control replacement (/fix-deprecated-controls)
  • Module dependency resolution (/fix-cyclic-deps, /fix-pseudo-modules)
  • Manifest and component modernization (/fix-manifest-json, /fix-component-async)
  • CSP compliance (/fix-csp-compliance)
  • Bootstrap parameter updates (/fix-bootstrap-params)

Each skill uses the UI5 linter both to detect issues and to verify its fixes.
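
As an illustration of global namespace elimination, the sketch below shows the general kind of change involved: access through the sap.m global is replaced by a dependency declared in sap.ui.define. It is not the output of /fix-js-globals. The sap object, the modules map, and the onSave handler are hypothetical stand-ins so the example runs in plain Node.js; the real UI5 loader resolves modules itself.

```javascript
// Hypothetical stand-in for the UI5 runtime (assumption: not the real loader).
const shown = [];
const messageToastStub = { show: (text) => shown.push(text) };
const modules = { "sap/m/MessageToast": messageToastStub };
const defined = [];
const sap = {
  m: { MessageToast: messageToastStub },
  ui: {
    // Resolves each dependency from the stub map and records the module value.
    define: (deps, factory) => {
      defined.push(factory(...deps.map((name) => modules[name])));
    },
  },
};

// Before: the dependency is undeclared and reached through the global namespace.
sap.ui.define([], () => ({
  onSave() {
    sap.m.MessageToast.show("Saved");
  },
}));

// After: the dependency is declared and passed into the factory.
sap.ui.define(["sap/m/MessageToast"], (MessageToast) => ({
  onSave() {
    MessageToast.show("Saved");
  },
}));

const [legacyHandler, modernHandler] = defined;

// Simulate a runtime where the global is unavailable.
delete sap.m;
modernHandler.onSave(); // still works; legacyHandler.onSave() would throw a TypeError
console.log(shown);
```

Declaring the dependency means the module no longer relies on some other code having loaded sap.m.MessageToast first.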

The plugin supports three verification modes:

  • Full autonomous: automated build and test, with up to three self-remediation retries
  • Half autonomous: build and test, with decision points for the user
  • Manual: a summary only, for external verification

It can optionally integrate Chrome DevTools MCP for automated browser testing.

How to use: Run /modernize-ui5-app to launch the end-to-end modernization workflow across all five phases. For targeted fixes, invoke individual skills such as /fix-deprecated-controls, /fix-js-globals, /fix-csp-compliance, or /modernize-test-starter. Use /modernize-flp-sandbox to modernize FLP Sandbox configurations separately. The plugin requires a UI5 project with a ui5.yaml file and a clean git working directory.
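
Both prerequisites can be checked before running a command. The Node.js sketch below assumes ui5.yaml sits in the project root and treats empty output from git status --porcelain as a clean working directory. The gitStatus and preflight helpers are hypothetical and are not part of the plugin.

```javascript
const fs = require("node:fs");
const path = require("node:path");
const { execFileSync } = require("node:child_process");

// Hypothetical helper: returns short-format git status (empty when clean).
function gitStatus(dir) {
  return execFileSync("git", ["status", "--porcelain"], {
    cwd: dir,
    encoding: "utf8",
    stdio: ["ignore", "pipe", "ignore"],
  });
}

// Hypothetical helper: lists unmet prerequisites; an empty array means ready.
function preflight(dir, readStatus = gitStatus) {
  const problems = [];
  // Assumption: ui5.yaml lives in the project root.
  if (!fs.existsSync(path.join(dir, "ui5.yaml"))) {
    problems.push("ui5.yaml not found");
  }
  try {
    if (readStatus(dir).trim() !== "") {
      problems.push("working directory has uncommitted changes");
    }
  } catch {
    // git is missing or the directory is not a repository.
    problems.push("git status failed");
  }
  return problems;
}

console.log(preflight(process.cwd()));
```

A clean starting state keeps your own uncommitted edits out of the per-phase commits, so each one can be reverted on its own.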

Other plugins

Frontend Design

Frontend design skill for UI/UX implementation

Superpowers

Core skills library for Claude Code: TDD, debugging, collaboration patterns, and proven techniques

Code Review

Automated code review for pull requests using multiple specialized agents with confidence-based scoring

Context7

Upstash Context7 MCP server for up-to-date documentation lookup. Connects to Context7's hosted remote MCP server (https://mcp.context7.com/mcp) to pull version-specific documentation and code examples directly from source repositories into your LLM context. No local Node.js or npx is required. Authenticate with Context7 when prompted.

Code Simplifier

Agent that simplifies and refines code for clarity, consistency, and maintainability while preserving functionality

Playwright

Browser automation and end-to-end testing MCP server by Microsoft. Enables Claude to interact with web pages, take screenshots, fill in forms, click elements, and run automated browser testing workflows.