UI5 TypeScript Conversion

SAPUI5 / OpenUI5 plugin for coding agents. Converts JavaScript-based UI5 projects to TypeScript.

  • Installs: 2,089

SAPUI5 / OpenUI5 plugin for Claude. Converts JavaScript-based UI5 projects to TypeScript.
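
To give a feel for what such a conversion involves, here is a minimal sketch of one common pattern: a controller written with `sap.ui.define` and `Controller.extend` becomes a typed class. It is illustrative only and may differ from the plugin's actual output. The namespace `demo.app.controller`, the class `Main`, and the members `prefix` and `formatGreeting` are hypothetical, and `Controller` is a local stand-in so the snippet runs without the UI5 runtime.

```typescript
// Before (classic UI5 JavaScript), shown for comparison. All demo names are hypothetical.
//
//   sap.ui.define(["sap/ui/core/mvc/Controller"], function (Controller) {
//     "use strict";
//     return Controller.extend("demo.app.controller.Main", {
//       onInit: function () { this.prefix = "Hello"; },
//       formatGreeting: function (sUser) { return this.prefix + ", " + sUser; }
//     });
//   });

// Assumption: a local stand-in for the UI5 base class. A real project would use
//   import Controller from "sap/ui/core/mvc/Controller";
class Controller {
  public onInit(): void {}
}

/**
 * After: the namespace from the extend() string moves into a JSDoc tag.
 * In a real project this class would be the module's default export.
 * @namespace demo.app.controller
 */
class Main extends Controller {
  // The implicit instance property is now declared and typed.
  // The "!" tells the compiler it is assigned later, in onInit().
  private prefix!: string;

  public onInit(): void {
    this.prefix = "Hello";
  }

  // Parameter and return types replace the Hungarian "s" prefix.
  public formatGreeting(user: string): string {
    return `${this.prefix}, ${user}`;
  }
}

// UI5 normally instantiates the controller and calls onInit(); here we do it by hand.
const controller = new Main();
controller.onInit();
console.log(controller.formatGreeting("UI5")); // prints "Hello, UI5"
```

With explicit types in place, a call such as `formatGreeting(42)` is rejected at compile time instead of slipping through to the browser.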

Other plugins

Frontend Design

Frontend design skill for UI/UX implementation

Superpowers

Core skills library for Claude Code: TDD, debugging, collaboration patterns, and proven techniques

Code Review

Automated code review for pull requests using multiple specialized agents with confidence-based scoring

Context7

Upstash Context7 MCP server for up-to-date documentation lookup. Connects to Context7's hosted remote MCP server (https://mcp.context7.com/mcp) to pull version-specific documentation and code examples directly from source repositories into your LLM context. No local Node.js or npx is required. Authenticate with Context7 when prompted.

Code Simplifier

Agent that simplifies and refines code for clarity, consistency, and maintainability while preserving functionality

Playwright

Browser automation and end-to-end testing MCP server by Microsoft. Lets Claude interact with web pages, take screenshots, fill forms, click elements, and run automated browser testing workflows.