UKG Anywhere

UKG Anywhere for Claude brings your HR and workforce data into Claude via the UKG MCP server. Skills: UKG Directory (employee directory, employment details, work location, and org charts), Time Off & Accruals (balances, time-off requests, and accrual history), Employee Pay Statement (pay statements, earnings, deductions, and taxes), and Search Documents (answers from your company's policies and published documents). UKG customer administrators can submit a request to purchase UKG Anywhere.

What’s included

  • employee-pay-statement-skill: Shows the signed-in employee's pay statements in UKG: the latest or last N statements, pay for a month, quarter, year, or date range, and totals. Explains earnings, deductions, taxes, taxable wages, r…
  • search-documents-skill: Answers questions about the user's own company policies, procedures and workplace guidance in UKG: leave and PTO rules, benefits, holidays, expenses, travel, onboarding, IT how-to and anything else t…
  • time-off-skill: Requests time off and answers leave questions in UKG: submit PTO, vacation, or sick requests, check balances and request status, and review how leave was earned or used. Use for any request to take or…
  • ukg-directory-skill: Answers read-only UKG directory questions: who someone is, their employment details, work location, work email, and who reports to whom, including team rosters and org charts. Use for questions about…

Small Business

Pre-built small business workflows to help you run and grow your business. Supports most of the tools you already use. You approve every step that touches money or customers. Install it, then ask Claude to help you get onboarded.

HubSpot

Auto-connect

CRM context for every answer, insight, and action

monday.com

Auto-connect

monday.com project management & CRM for projects, tasks, portfolios, boards, workflows, milestones, dependencies, forms, dashboards, cross-project portfolio status, and critical paths.

Stripe

Payment processing and financial infrastructure tools

Atlassian

Auto-connect

Search, read and update Jira, Confluence, Bitbucket, Loom and other Atlassian apps with your existing Atlassian permissions.

Shopify

Build, manage, and analyze your Shopify store
