UKG Bryte

Bring your UKG HR and workforce data into Claude: find people and org charts, check time-off balances, and request and track time off.

UKG Bryte brings your organization's UKG HR and workforce data into Claude, using your own UKG sign-in.

Read:

  • Employee directory, employment details, work locations, work email, reporting lines, team rosters, and org charts
  • Time-off balances, accrual history, and request status
  • For managers: team balances, requests, and time-off schedules

Write:

  • Submit time-off requests, only after you confirm the details

You see only what your UKG permissions allow. UKG Bryte is in Beta Early Access: UKG customer administrators can apply for access.

Tools

  • run_read_tool
  • run_write_tool
  • search_tool

Only use plugins from developers you trust. Anthropic does not control which tools developers make available and cannot verify that they will work as intended or that they won’t change.

Wispr Flow

Auto-connect

Your meetings, notes, and tasks from Wispr Flow, now available as native context for Claude.

By Wispr Flow

Notion

Auto-connect

Connect your Notion workspace to search and update content and to power workflows across tools.

By Notion

Atlassian

Auto-connect

Search, read, and update Jira, Confluence, Bitbucket, Loom, and other Atlassian apps with your existing Atlassian permissions.

By Atlassian

HubSpot

Auto-connect

CRM context for every answer, insight, and action.

By HubSpot

Linear

Auto-connect

Manage issues, projects, and team workflows in Linear.

By Linear (Linear Orbit, Inc.)

Granola

Auto-connect

The AI notepad for meetings, now in Claude. Ask about your notes, transcripts, and meeting context.

By Granola
