Ultipa

Manage Ultipa Cloud instances, run GQL graph queries and algorithms, handle backups, and view metrics from Claude.

A Model Context Protocol server for Ultipa Cloud and any self-managed Ultipa GQLDB instance. Provision and operate instances, run GQL queries and graph algorithms, manage backups and firewall rules, and view metrics and billing, all through natural language.

Tools

  • get_account
  • list_instances
  • list_deleted_instances
  • get_instance
  • get_instance_credentials
  • list_regions
  • list_instance_sizes
  • get_enterprise_status
  • get_operations_lock
  • get_trial_status
  • get_latest_version
  • create_instance
  • rename_instance
  • pause_instance
  • resume_instance
  • restart_instance
  • upgrade_version
  • delete_instance
  • reset_admin_password
  • set_log_level
  • wait_for_instance_status
  • get_live_metrics
  • get_metrics_history
  • get_instance_logs

Only use plugins from developers you trust. Anthropic does not control which tools developers make available and cannot verify that they will work as intended or that they won’t change.
