Ultralytics YOLO

Agent skills for Ultralytics YOLO and Platform: model selection, dataset annotation, training, tuning, inference, export, and deployment through the Platform web UI, the Python package, and the yolo and ul CLIs.

What’s included

  • platform-cli: Use when operating Ultralytics Platform from a terminal, script, or app code with the ul cloud CLI (ul cloud RESOURCE OPERATION key=value), the Python SDK (PyPI package ultralytics-platform, ultralyti…
  • yolo: Use for ANY task involving Ultralytics Platform, the ultralytics Python package, the yolo CLI, YOLO model weights (.pt), dataset annotation, training, validation, prediction, tracking, export, deployment,…
  • yolo-datasets: Use when uploading, annotating, building, converting, analyzing, or debugging datasets in Ultralytics Platform or local YOLO. Covers Platform dataset management, Smart and Batch Annotation with Ultralytics…
  • yolo-export: Use when exporting or deploying Ultralytics YOLO models in Platform or code. Covers the Platform Export tab and yolo export/model.export() for ONNX, TensorRT, CoreML, Core AI, OpenVINO, LiteRT, NCNN, ExecuT…
  • yolo-inference: Use when testing, running, or deploying Ultralytics YOLO inference in Platform or code on images, video, webcams, or streams. Covers Platform Predict and dedicated endpoints, model.predict()/yolo predict, R…
  • yolo-models: Use when choosing or comparing Ultralytics models in Platform or code. Covers picking a model family (YOLO26/YOLO11/YOLOv8, YOLO-World, YOLOE, SAM/SAM2/FastSAM, RT-DETR, YOLO-NAS), size (n/s/m/l/x), task va…
  • yolo-training: Use when training, fine-tuning, or validating Ultralytics YOLO models in Platform, on cloud GPUs, or in local code. Covers model.train(), yolo train/val, remote metric streaming, epochs, batch, imgsz, devices, au…
  • yolo-tuning: Use when improving or comparing Ultralytics YOLO models in Platform or code, or when running hyperparameter search/autotraining. Covers Platform experiment comparison, the systematic improvement playbook, model.…
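
The skills above refer to two command-line tools, yolo and ul cloud. As a rough illustration of how a script might drive them, here is a minimal sketch that assembles their commands without running anything. It assumes that yolo takes key=value options in the same shape listed for ul cloud. The helpers kv_args, yolo_cmd, and ul_cloud_cmd are hypothetical and are not part of any Ultralytics package. The file names (yolo11n.pt, coco8.yaml, best.pt, image.jpg), the option keys model, data, source, and format, and all option values are assumptions to check against the Ultralytics docs. RESOURCE and OPERATION stay as placeholders because no concrete values are listed here.

```python
import shlex


def kv_args(**options):
    """Hypothetical helper: render keyword options as key=value tokens."""
    return [f"{key}={value}" for key, value in options.items()]


def yolo_cmd(mode, **options):
    """Hypothetical helper: build the argv list for `yolo MODE key=value ...`."""
    return ["yolo", mode, *kv_args(**options)]


def ul_cloud_cmd(resource, operation, **options):
    """Hypothetical helper: build the argv list for
    `ul cloud RESOURCE OPERATION key=value ...`."""
    return ["ul", "cloud", resource, operation, *kv_args(**options)]


# Assumed file names, option keys, and values, chosen only for illustration.
workflow = [
    yolo_cmd("train", model="yolo11n.pt", data="coco8.yaml", epochs=10, imgsz=640),
    yolo_cmd("val", model="best.pt", data="coco8.yaml"),
    yolo_cmd("predict", model="best.pt", source="image.jpg"),
    yolo_cmd("export", model="best.pt", format="onnx"),
    # Placeholders: substitute a real resource, operation, and option.
    ul_cloud_cmd("RESOURCE", "OPERATION", key="value"),
]

# Print each command as a shell-quoted string; nothing is executed.
for argv in workflow:
    print(shlex.join(argv))
```

Keeping each command as a list means it can be passed directly to subprocess.run without a shell, so a path containing spaces remains a single argument.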