Unblocked

Bring full context to every agent and AI tool

Unblocked is the context layer for agentic software development. It reasons across your code, conversations, issues, docs, product, and production systems so agents can complete work correctly with less human intervention.

Coding agents know the code. They do not know why it was written that way, which of two conflicting docs is current, what a ticket decided, or what production is doing right now. Unblocked gives them that organizational understanding by connecting the context scattered across your code, messaging platforms, issue trackers, documentation, and product and production data, reconciling conflicts between sources, and enforcing the permissions you already set in each tool.
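
To make "enforcing permissions" and "reconciling conflicts" concrete, here is a minimal sketch of the general idea, not Unblocked's implementation. The Snippet record, the resolve_context helper, the sample data, and the "most recently updated wins" rule are all hypothetical.

```python
from dataclasses import dataclass
from datetime import date


@dataclass(frozen=True)
class Snippet:
    """Hypothetical record for one piece of context from a connected tool."""
    source: str          # tool the text came from
    topic: str           # snippets sharing a topic are treated as competing
    text: str
    updated: date
    readers: frozenset   # users allowed to read it in the source tool


def resolve_context(snippets, user):
    """Hypothetical helper: return one snippet per topic that `user` may read."""
    current = {}
    for snippet in snippets:
        # Skip anything the source tool does not let this user see.
        if user not in snippet.readers:
            continue
        # Assumed conflict rule: the most recently updated snippet wins.
        best = current.get(snippet.topic)
        if best is None or snippet.updated > best.updated:
            current[snippet.topic] = snippet
    return current


# Made-up sample data: an older doc and a newer, restricted ticket disagree.
snippets = [
    Snippet("Confluence", "retries", "Retry five times.",
            date(2024, 1, 10), frozenset({"ana", "ben"})),
    Snippet("Jira", "retries", "Decided: retry three times.",
            date(2024, 6, 2), frozenset({"ana"})),
]

print(resolve_context(snippets, "ana")["retries"].source)  # Jira
print(resolve_context(snippets, "ben")["retries"].source)  # Confluence
```

In this sketch the permission check runs before the conflict rule, so a restricted source never influences what an unauthorized user receives. Recency is only the simplest possible tiebreaker; a real system would likely weigh other signals too.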

One MCP server replaces a dozen. Context is ranked, compressed, and assembled server-side before it reaches the agent, so the agent reasons over higher-quality input. The result: reliable code that reflects how your team actually builds software, generated with fewer tokens and less back-and-forth.
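
A toy sketch of a rank, compress, assemble pipeline shows why doing this work before the agent sees anything can save tokens. It is not how Unblocked does it: keyword overlap stands in for ranking, sentence filtering stands in for compression, word count stands in for tokens, and every function name and sample passage is hypothetical.

```python
import re


def words(text):
    """Hypothetical tokenizer: the set of lowercase alphanumeric words."""
    return set(re.findall(r"[a-z0-9]+", text.lower()))


def compress(passage, query_words):
    """Stand-in for compression: keep sentences sharing a word with the query."""
    sentences = re.split(r"(?<=[.!?])\s+", passage.strip())
    return " ".join(s for s in sentences if words(s) & query_words)


def assemble(query, passages, budget):
    """Hypothetical pipeline; `budget` counts words as a proxy for tokens."""
    query_words = words(query)
    # Rank: passages sharing more words with the query come first.
    ranked = sorted(passages, key=lambda p: len(words(p) & query_words),
                    reverse=True)
    picked, used = [], 0
    for passage in ranked:
        short = compress(passage, query_words)
        cost = len(short.split())
        # Assemble: add a non-empty passage only if it still fits the budget.
        if short and used + cost <= budget:
            picked.append(short)
            used += cost
    return "\n".join(picked)


# Made-up sample passages.
passages = [
    "Lunch moved to noon. Bring a laptop.",
    "Each retry waits longer than the last. Logs rotate daily.",
    "The payment retry limit is three. The team met on Monday.",
]

print(assemble("payment retry limit", passages, budget=10))
# The payment retry limit is three.
```

Because packing follows rank order, the most relevant passages get the first claim on a tight budget, and unrelated text never reaches the agent.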

Works with Claude Code, Cursor, Windsurf, GitHub Copilot, and Codex over MCP, or through the Unblocked CLI and API. Connects to GitHub, GitLab, Slack, Microsoft Teams, Jira, Linear, Confluence, Notion, Google Drive, Sentry, Datadog, and more.

Tools

  • context_research
  • context_get_urls

Only use plugins from developers you trust. Anthropic does not control which tools developers make available and cannot verify that they will work as intended or that they won’t change.
