Unbounce Landing Page Builder

Author and manage Unbounce landing pages through Unbounce MCP.

What’s included

  • Unbounce: Connects to mcp.unbounce.com

  • mcp-ai-builder-authoring: How to build or edit an Unbounce AI Builder v1 page through Unbounce MCP, using get_ai_builder_catalog, create_ai_builder_page, get_ai_builder_document, edit_ai_builder_page, create_ai_builder_variant for…
  • mcp-feedback: Send a user's feedback about the Unbounce MCP tools (a bug, praise, a feature request, confusion, or anything else) straight to the team via the submit_feedback tool, with no copy/paste. Use when…
  • mcp-modernize: Rewrite an imported (absolutely positioned) Unbounce Classic page variant as clean, responsive HTML through Unbounce MCP. Use when the user asks to modernize a page, make a page responsive, get rid of…
  • mcp-page-authoring: Best practices for authoring a Classic Unbounce landing page from HTML/CSS/JS through Unbounce MCP, using create_page_from_html, create_variant_from_html, and update_variant_from_html. Use when the user as…
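
The skills above work by invoking named tools on an MCP server. The following is a minimal sketch of the JSON-RPC 2.0 messages an MCP client sends to list tools and to call one. The tool name create_page_from_html comes from the list above; the rpc_request helper is hypothetical, and the sketch omits the tool's arguments, session initialization, transport, and authentication.

```python
import itertools
import json

# Each JSON-RPC request in a session needs its own id.
_ids = itertools.count(1)


def rpc_request(method, params=None):
    """Hypothetical helper: build a JSON-RPC 2.0 request (nothing is sent)."""
    message = {"jsonrpc": "2.0", "id": next(_ids), "method": method}
    if params is not None:
        message["params"] = params
    return message


# Ask the server which tools it exposes and what input each one accepts.
list_request = rpc_request("tools/list")

# Call one tool by name.
# Fill in "arguments" from the tool's input schema in the tools/list response.
call_request = rpc_request(
    "tools/call",
    {
        "name": "create_page_from_html",
        "arguments": {},
    },
)

print(json.dumps(call_request, indent=2))
```

The tools/list response includes an input schema for each tool, so the real argument names should be read from there rather than guessed.
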

Figma

Auto-connect

Generate diagrams and better code from Figma context

Design

Accelerate design workflows: critique, design system management, UX writing, accessibility audits, research synthesis, and dev handoff. From exploration to pixel-perfect specs.

Playwright

Browser automation and end-to-end testing MCP server by Microsoft. Enables Claude to interact with web pages, take screenshots, fill forms, click elements, and perform automated browser testing workflows.

Lovable

Auto-connect

Build, iterate, inspect, and deploy Lovable apps

Canva

Auto-connect

Search, create, autofill, and export Canva designs

Superpowers

Core skills library for Claude Code: TDD, debugging, collaboration patterns, and proven techniques
