Unify

Find, enrich, and sequence prospects from 40+ data sources.

Connect Unify to Claude to run your outbound end to end: build target lists, enrich contacts with verified emails and phone numbers, draft personalized sequences, and sync it all back to your CRM. Then ask what's working: reply rates by sequence, rep activity, and conversion.

Try asking:

  • "Find champions from my customer accounts who recently started new roles, get their verified emails and mobile numbers, and draft a sequence."
  • "Show me the breakdown of tasks completed by reps over the last 30 days."

Unify searches 1.1B+ people and 65M+ companies across 40+ data providers. Find, enrich, and sequence prospects in one chat.

Tools

  • answer_question
  • cancel_agent
  • complete_task
  • create_object
  • create_object_attribute
  • create_object_attribute_option
  • create_object_record
  • create_sequence_enrollment
  • create_task
  • delete_object
  • delete_object_attribute
  • delete_object_attribute_option
  • delete_object_record
  • delete_sequence
  • delete_sequence_enrollment
  • delete_task
  • find_unique_object_record
  • get_me
  • get_object
  • get_object_attribute
  • get_object_attribute_option
  • get_object_record
  • get_sequence_enrollment
  • list_agent_runs

Only use plugins from developers you trust. Anthropic does not control which tools developers make available and cannot verify that they will work as intended or that they won’t change.

HubSpot

Auto-connect

CRM context for every answer, insight, and action

By HubSpot

ClickUp

Auto-connect

Project management & collaboration for teams & agents

By ClickUp

monday.com

Auto-connect

Project management & CRM covering projects, tasks, portfolios, boards, workflows, milestones, dependencies, forms, dashboards, cross-project portfolio status, and critical paths

By monday.com

Apollo.io

Auto-connect

Find leads by hiring and funding signals, enrich contacts, and manage outreach sequences

By Apollo.io

Gmail

Draft replies, summarize threads, & search your inbox

By Google

Microsoft 365

Access SharePoint, OneDrive, Outlook, and Teams directly in Claude

By Anthropic
