Unity

Unity's official plugin for Claude Code, with curated skills for game development, monetization, and performance optimization.

The skills cover UI (uGUI and UI Toolkit), 2D and tilemaps, in-app purchases, localization, multiplayer, and Shader Graph. They load automatically when you work on a Unity project in Claude Code.

Other plugins

Frontend Design

Frontend design skill for UI/UX implementation.

Superpowers

Core skills library for Claude Code: test-driven development (TDD), debugging, collaboration patterns, and proven techniques.

Code Review

Automated code review for pull requests, using multiple specialized agents with confidence-based scoring.
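
With confidence-based scoring, each finding is independently scored on a 0 to 100 scale and only high-scoring ones (default threshold: 80) are reported. The minimal sketch here illustrates that idea only: the Finding type, the filter_findings helper, and the sample data are all hypothetical.

```python
from dataclasses import dataclass


@dataclass(frozen=True)
class Finding:
    """Hypothetical record of one issue reported by one review agent."""
    agent: str
    location: str
    message: str
    confidence: int  # scale: 0 to 100


def filter_findings(findings, threshold=80):
    """Drop low-confidence findings (default threshold: 80)."""
    kept = []
    for finding in findings:
        if finding.confidence < threshold:
            continue  # not confident enough to report
        kept.append(finding)
    return kept


# Illustrative sample data, not real plugin output.
sample = [
    Finding("bugs", "app.py:10", "possible None dereference", 85),
    Finding("claude-md", "app.py:20", "missing error handling", 92),
    Finding("history", "app.py:30", "long function", 40),
]
reported = filter_findings(sample)
for finding in reported:
    print(finding.location, finding.message, finding.confidence)
```

Raising the threshold reports fewer findings, trading missed issues for less review noise.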

Context7

Upstash Context7 MCP server for up-to-date documentation lookup. It connects to Context7's hosted remote MCP server (https://mcp.context7.com/mcp), so no local Node.js or npx is required, and pulls version-specific documentation and code examples directly from source repositories into your LLM context. Authenticate with Context7 when prompted.
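
To show why no local runtime is needed, this minimal sketch builds the kind of configuration entry a client might use for a hosted server. Only the URL comes from this listing; the mcpServers, type, and url keys, the server name context7, and the remote_server_config helper are assumptions, and the plugin's own configuration may look different.

```python
import json


def remote_server_config(name, url):
    """Hypothetical helper: describe a remote MCP server reached over HTTP."""
    # Assumed layout: a remote entry holds a URL and no local command to launch.
    return {"mcpServers": {name: {"type": "http", "url": url}}}


config = remote_server_config("context7", "https://mcp.context7.com/mcp")
print(json.dumps(config, indent=2))
```

The entry names an endpoint rather than a command to run, so nothing has to be installed or started on the local machine.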

Code Simplifier

Agent that simplifies and refines code for clarity, consistency, and maintainability while preserving functionality.

Playwright

Microsoft's MCP server for browser automation and end-to-end testing. It enables Claude to interact with web pages, take screenshots, fill forms, click elements, and run automated browser testing workflows.
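
MCP clients invoke such actions as JSON-RPC 2.0 tools/call requests. This minimal sketch only builds one such message and does not send it; the tool name browser_navigate, its url argument, the example.com address, and the tool_call helper are assumptions, so check the server's own tool list for the actual names.

```python
import json


def tool_call(request_id, name, arguments):
    """Hypothetical helper: build a JSON-RPC 2.0 request for an MCP tool."""
    return {
        "jsonrpc": "2.0",
        "id": request_id,  # lets the client match the response to this request
        "method": "tools/call",
        "params": {"name": name, "arguments": arguments},
    }


# Assumed tool name and argument; the URL is a placeholder.
request = tool_call(1, "browser_navigate", {"url": "https://example.com"})
print(json.dumps(request))
```

A testing workflow would then be a sequence of such calls (navigate, fill, click, screenshot), each with its own id.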