Unleash Feature Flags

Unleash feature management for Claude Code: skills for the full flag lifecycle, backed by the bundled Unleash MCP server. The skills evaluate risk, create flags and wrap code behind them, plan rollouts, clean up stale flags, and migrate flags from GitLab.
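
To make "wrap" and "rollout" concrete, here is a minimal sketch of a code path guarded by a flag with a percentage rollout. It does not use the Unleash SDK. The `Flag` record, the `bucket`, `is_enabled`, and `checkout` functions, and the returned path names are all hypothetical, and SHA-256 is a stand-in for whatever hashing a real client uses to assign users.

```python
import hashlib
from dataclasses import dataclass


@dataclass
class Flag:
    """Hypothetical flag record; not Unleash's actual schema."""
    name: str
    enabled: bool
    rollout_percent: int  # 0 to 100


def bucket(flag_name: str, user_id: str) -> int:
    """Map a (flag, user) pair to a stable bucket from 1 to 100.

    Assumption: SHA-256 stands in for a real SDK's hash function.
    """
    digest = hashlib.sha256(f"{flag_name}:{user_id}".encode()).digest()
    return int.from_bytes(digest[:4], "big") % 100 + 1


def is_enabled(flag: Flag, user_id: str) -> bool:
    """Hypothetical check: the flag is on and the user is inside the rollout."""
    return flag.enabled and bucket(flag.name, user_id) <= flag.rollout_percent


def checkout(flag: Flag, user_id: str) -> str:
    """Hypothetical call site wrapped behind the flag."""
    if is_enabled(flag, user_id):
        return "new-checkout"
    # The old path stays in place until the flag is cleaned up.
    return "legacy-checkout"
```

Because a user's bucket never changes, raising `rollout_percent` only adds users to the new path. Once the flag is permanently on, cleanup means deleting the check and the old branch.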

What’s included

  • MCP: Runs on your computer

  • featureops: Manage feature flags with Unleash. Evaluate whether a code change needs a flag, create flags with consistent naming, wrap code behind flags, plan progressive rollouts, and clean up stale flags. Use w…
  • migrate-gitlab-flags: Migrates a codebase from GitLab Feature Flags (the Unleash-compatible legacy API authenticated with UNLEASH-INSTANCEID) to a modern Unleash v8 server. Inventories flags and strategies, maps GitLab con…
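
The code-side half of the inventory step in a migration might look like the sketch below, which lists where each flag is checked and where the legacy UNLEASH-INSTANCEID header appears. This is an illustration, not the skill's implementation. The `inventory` function is hypothetical, and it assumes flags are checked through calls named `isEnabled` or `is_enabled` with a string literal as the first argument.

```python
import re
from collections import defaultdict

# Assumption: flag checks look like isEnabled("name") or is_enabled("name").
FLAG_CALL = re.compile(r"""\b(?:isEnabled|is_enabled)\(\s*['"]([^'"]+)['"]""")
# HTTP header names are case-insensitive, so match any casing.
LEGACY_HEADER = re.compile(r"UNLEASH-INSTANCEID", re.IGNORECASE)


def inventory(files):
    """Hypothetical helper: scan {path: source text} for flag usage.

    Returns ({flag name: ["path:line", ...]}, ["path:line", ...]), where the
    second item lists lines that mention the legacy authentication header.
    """
    flags = defaultdict(list)
    legacy_auth = []
    for path, text in sorted(files.items()):
        for lineno, line in enumerate(text.splitlines(), start=1):
            location = f"{path}:{lineno}"
            for name in FLAG_CALL.findall(line):
                flags[name].append(location)
            if LEGACY_HEADER.search(line):
                legacy_auth.append(location)
    return dict(flags), legacy_auth
```

A line-based scan like this misses flag names that are built at runtime or stored in constants, and it cannot see strategies, which are configured on the server rather than at the call site.
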

Supabase

Auto-connect

Manage databases, authentication, and storage

Superpowers

Core skills library for Claude Code: TDD, debugging, collaboration patterns, and proven techniques

Vercel

Auto-connect

Analyze, debug, and manage projects and deployments

Cloudflare

Build websites and applications, and manage your Cloudflare account

Playwright

Browser automation and end-to-end testing MCP server by Microsoft. Enables Claude to interact with web pages, take screenshots, fill forms, click elements, and perform automated browser testing workflows.

Netlify

Create, deploy, manage, and secure websites on Netlify.
