Unpaid Intern

A free second brain for work. Turns your meeting transcripts, docs, tickets, and email into a morning briefing, meeting prep, status updates, and follow-ups with owners and dates, all in plain files you own. Setup is guided, and it works with as much or as little access as your company allows, from fully connected to chat only.

What’s included

  • unpaid-intern: Unpaid Intern runs a portable second brain for knowledge work: a plain-file workspace for projects, decisions, follow-ups, and meeting notes, plus optional live reads of mail, chat, calendar, tracker,…

  • /briefing: The day: what needs you, the calendar, what you are waiting on, prep for tomorrow
  • /bro: Re-explain the last answer like I got lost
  • /capture: Log one commitment with owner, date, deliverable, and source
  • /close: Day log, live threads, unfinished work, first move next session
  • /connect: Connect another work tool, pick up where setup left off, or fix one that won't connect
  • /debrief: Turn a transcript or notes into decisions, follow-ups, a meeting row, and sources

Small Business

Pre-built small business workflows to help you run and grow your business. Supports most of the tools you already use. You approve every step that touches money or customers. Install it, then ask Claude to help you get onboarded.

ClickUp

Auto-connect

Project management & collaboration for teams & agents

Microsoft 365

Access SharePoint, OneDrive, Outlook, and Teams directly in Claude

Slack

Auto-connect

Send messages, create canvases, and fetch Slack data

Notion

Auto-connect

Connect your Notion workspace to search, update, and power workflows across tools

Atlassian

Auto-connect

Search, read and update Jira, Confluence, Bitbucket, Loom and other Atlassian apps with your existing Atlassian permissions.
