Unreal Engine Skills

Control Unreal Editor directly from Claude Code via MCP. Exposes hundreds of tools through Unreal's ToolsetRegistry across 30+ toolsets: actors, Blueprints, materials, Niagara, Control Rigs, Sequencer, State Trees, widgets, Gameplay Ability System, automation testing, and more.

  • Installs: 871

Control Unreal Editor directly from Claude Code through the Model Context Protocol (MCP). This plugin exposes hundreds of tools across 30+ toolsets via Unreal's ToolsetRegistry. Without leaving your terminal, you can spawn actors, edit Blueprints, author materials, build UI widgets, script Sequencer animations, configure Niagara VFX, set up Control Rigs, wire up Gameplay Ability System logic, run automation tests, and more.

The plugin uses a three-step discover-and-dispatch workflow: it lists the available toolsets, describes their schemas, and then invokes tools with validated arguments. A SessionStart hook auto-detects Unreal projects (including engine source trees) and injects project context so that Claude defaults to Unreal Engine conventions such as UObject patterns, Slate UI, and Unreal Header Tool (UHT) reflection. Built-in safety rules require saving before and after bulk changes, running tool calls serially to avoid game-thread deadlocks, and waiting for compilation to finish before continuing.
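
To show how the three steps and the safety rules could fit together, here is a minimal sketch in Python. It is not the plugin's code: FakeEditor, Dispatcher, the method names, the spawn_actor tool, its parameters, the "bulk" flag, and the timeout values are all hypothetical stand-ins, and a lock is assumed as the way to keep calls serial.

```python
import threading
import time


class FakeEditor:
    """Hypothetical stand-in for Unreal Editor; not a real API."""

    def __init__(self, busy_polls=0):
        self.log = []                  # records saves and tool calls in order
        self._busy_polls = busy_polls  # number of polls that report "compiling"

    def is_compiling(self):
        if self._busy_polls > 0:
            self._busy_polls -= 1
            return True
        return False

    def save_all(self):
        self.log.append("save")

    def run(self, tool):
        self.log.append(tool)


# Hypothetical toolset schema: parameter types plus an assumed "bulk" flag.
TOOLSETS = {
    "actors": {
        "spawn_actor": {"params": {"blueprint": str, "count": int}, "bulk": True},
    },
}


class Dispatcher:
    """Hypothetical discover-and-dispatch loop with the three safety rules."""

    def __init__(self, editor, toolsets):
        self.editor = editor
        self.toolsets = toolsets
        self._lock = threading.Lock()  # assumption: a lock keeps calls serial

    def list_toolsets(self):
        # Step 1: discover which toolsets exist.
        return sorted(self.toolsets)

    def describe_toolset(self, name):
        # Step 2: return the schemas of the tools in one toolset.
        return self.toolsets[name]

    def call_tool(self, toolset, tool, args):
        # Step 3: validate the arguments against the schema, then invoke.
        spec = self.describe_toolset(toolset)[tool]
        if set(args) != set(spec["params"]):
            raise ValueError(f"{tool} expects {sorted(spec['params'])}")
        for name, expected in spec["params"].items():
            if not isinstance(args[name], expected):
                raise TypeError(f"{name} must be {expected.__name__}")
        with self._lock:
            self._wait_for_compile()
            if spec["bulk"]:
                self.editor.save_all()  # save before the bulk change
            self.editor.run(tool)
            if spec["bulk"]:
                self.editor.save_all()  # save after the bulk change

    def _wait_for_compile(self, timeout=5.0, interval=0.01):
        # Poll until compilation ends; the timeout values are illustrative.
        deadline = time.monotonic() + timeout
        while self.editor.is_compiling():
            if time.monotonic() > deadline:
                raise TimeoutError("editor is still compiling")
            time.sleep(interval)


editor = FakeEditor(busy_polls=2)
dispatcher = Dispatcher(editor, TOOLSETS)
dispatcher.call_tool("actors", "spawn_actor", {"blueprint": "BP_Enemy", "count": 3})
print(editor.log)  # ['save', 'spawn_actor', 'save']
```

In this sketch, validation runs before the lock is taken, so a malformed call fails without touching the editor or blocking other calls.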

How to use: Make sure the ModelContextProtocol and AllToolsets plugins are enabled in Unreal Editor, then start the MCP server by running ModelContextProtocol.StartServer in the editor console. Once connected, describe what you want done in your Unreal project in plain language. For example:

  • "Spawn a BP_Enemy at the player start location"
  • "Create a new material instance from M_Base with roughness set to 0.3"
  • "Add a Niagara emitter to the campfire actor"
  • "Set up a montage in Sequencer for the intro cutscene"
  • "Run the automation tests for the inventory system"

The plugin also supports project-specific Agent Skills that override its defaults for custom studio workflows.
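
As a quick check on the two required plugins before starting the server, the sketch below reads a project's .uproject file, which is JSON with a Plugins array of Name and Enabled entries. It assumes the Name values match the plugin names given above; the missing_plugins helper and the sample project Demo.uproject are hypothetical.

```python
import json
import tempfile
from pathlib import Path

# Assumption: these strings match the "Name" fields in the .uproject file.
REQUIRED_PLUGINS = ("ModelContextProtocol", "AllToolsets")


def missing_plugins(uproject_path):
    """Hypothetical helper: list required plugins not marked as enabled."""
    # utf-8-sig also accepts files that start with a byte order mark.
    text = Path(uproject_path).read_text(encoding="utf-8-sig")
    descriptor = json.loads(text)
    enabled = {
        entry["Name"]
        for entry in descriptor.get("Plugins", [])
        if entry.get("Enabled")
    }
    return [name for name in REQUIRED_PLUGINS if name not in enabled]


# Hypothetical sample project with one required plugin switched off.
sample = {
    "Plugins": [
        {"Name": "ModelContextProtocol", "Enabled": True},
        {"Name": "AllToolsets", "Enabled": False},
    ]
}

with tempfile.TemporaryDirectory() as folder:
    path = Path(folder) / "Demo.uproject"
    path.write_text(json.dumps(sample), encoding="utf-8")
    missing = missing_plugins(path)

print(missing)  # ['AllToolsets']
```

A plugin that is enabled by default may not be listed in the .uproject file at all, so treat a reported name as a prompt to confirm its state in the editor rather than as proof that it is off.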

Other plugins

Frontend Design

Frontend design skill for UI/UX implementation

Superpowers

Core skills library for Claude Code: TDD, debugging, collaboration patterns, and proven techniques

Code Review

Automated code review for pull requests using multiple specialized agents with confidence-based scoring

Context7

Upstash Context7 MCP server for up-to-date documentation lookup. Connects to Context7's hosted remote MCP server (https://mcp.context7.com/mcp) to pull version-specific documentation and code examples directly from source repositories into your LLM context. No local Node.js or npx is required. Authenticate with Context7 when prompted.

Code Simplifier

Agent that simplifies and refines code for clarity, consistency, and maintainability while preserving functionality

Playwright

Browser automation and end-to-end testing MCP server by Microsoft. Enables Claude to interact with web pages, take screenshots, fill forms, click elements, and run automated browser tests.