Unsplash

Find and use free HD images

Find and use free, high-quality images from Unsplash for websites, blog posts, presentations, and more.

Tools

  • add_asset_to_bookmarks
  • add_asset_to_collection
  • create_collection
  • create_collection_from_bookmarks
  • delete_asset_from_bookmarks
  • delete_asset_from_collection
  • delete_bookmarks
  • delete_collection
  • get_assets_from_collection
  • get_bookmarks
  • get_collection
  • get_current_user
  • get_featured_collections
  • get_related_collections
  • get_user_collections
  • search_by_image
  • search_collections
  • search_illustrations
  • search_photos
  • search_related
  • search_users
  • update_collection
  • upload_image_for_search

Only use plugins from developers you trust. Anthropic does not control which tools developers make available and cannot verify that they will work as intended or that they won’t change.

Other plugins

Canva

Auto-connect

Search, create, autofill, and export Canva designs

By Canva

Figma

Auto-connect

Generate diagrams and better code from Figma context

By Figma

vidIQ

Research and create content for YouTube, Instagram, and TikTok

By vidIQ

Adobe

Design, combine, and edit with Adobe pro tools

By Adobe Inc.

Miro

Access existing content and create new content on Miro boards

By Miro

HyperFrames by HeyGen

Edit videos and build motion effects, hooks, and captions with Claude

By HeyGen Technologies
