Unstructured Foundation

Connect sources and search processed documents with Unstructured Foundation. Provides Model Context Protocol (MCP) access to source setup, processing status, document search, and document retrieval.

Other plugins

Frontend Design

Frontend design skill for UI/UX implementation.

Superpowers

Core skills library for Claude Code, covering test-driven development (TDD), debugging, collaboration patterns, and other proven techniques.

Code Review

Automated code review for pull requests, using multiple specialized agents and confidence-based scoring.
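
A minimal sketch of one way confidence-based scoring could combine output from several agents, not the plugin's actual logic. The 0 to 100 scale and the default threshold of 80 are the plugin's. The `Finding` fields and the sample findings are this example's own.

```python
from typing import NamedTuple


class Finding(NamedTuple):
    """Hypothetical record for one issue reported by one agent."""
    agent: str
    path: str
    line: int
    message: str
    confidence: int  # scored from 0 to 100


def select_findings(findings, threshold=80):  # default threshold of 80
    """Drop low scores, sort descending."""
    kept = [f for f in findings if f.confidence >= threshold]
    return sorted(kept, key=lambda f: f.confidence, reverse=True)


# Hypothetical sample input from three made-up agents.
sample = [
    Finding("bugs", "app.py", 10, "possible None dereference", 85),
    Finding("security", "app.py", 10, "unchecked input", 92),
    Finding("style", "app.py", 40, "unclear name", 55),
    Finding("bugs", "db.py", 7, "connection never closed", 80),
]

for finding in select_findings(sample):
    print(finding.confidence, finding.path, finding.line, finding.message)
```

Raising the threshold reports fewer findings, which cuts noise at the risk of hiding a real issue that scored low.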

Context7

Upstash's Context7 MCP server for up-to-date documentation lookup. Connects to Context7's hosted remote MCP server (https://mcp.context7.com/mcp) to pull version-specific documentation and code examples directly from source repositories into your LLM context. No local Node.js or npx is required. Authenticate with Context7 when prompted.
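
A minimal sketch of what a client configuration entry for the hosted server could look like. Only the URL comes from the listing. The `mcpServers` layout, the `type` and `url` keys, the entry name `context7`, and the `remote_server_config` helper are assumptions, and key names can differ between MCP clients.

```python
import json


def remote_server_config(name, url):
    """Hypothetical helper: describe one MCP server reached over HTTP."""
    # ASSUMPTION: the client reads an "mcpServers" map with these keys.
    return {"mcpServers": {name: {"type": "http", "url": url}}}


config = remote_server_config("context7", "https://mcp.context7.com/mcp")

# Print the entry as JSON; no credentials are stored in it.
print(json.dumps(config, indent=2))
```

The entry holds a URL and no command to launch, which is why nothing has to run locally through Node.js or npx.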

Code Simplifier

Agent that simplifies and refines code for clarity, consistency, and maintainability while preserving functionality.

Playwright

Microsoft's MCP server for browser automation and end-to-end testing. Lets Claude interact with web pages, take screenshots, fill forms, click elements, and run automated browser tests.
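
A minimal sketch of a client configuration entry, assuming the server runs as a local process started with npx. The listing does not say how the plugin launches it, so the `@playwright/mcp` package name, the `mcpServers` layout, the `command` and `args` keys, and the `local_server_config` helper are assumptions.

```python
import json


def local_server_config(name, command, args):
    """Hypothetical helper: describe one MCP server run as a local process."""
    # ASSUMPTION: the client reads an "mcpServers" map with these keys.
    return {"mcpServers": {name: {"command": command, "args": list(args)}}}


# ASSUMPTION: the server is launched from the @playwright/mcp npm package.
config = local_server_config("playwright", "npx", ["@playwright/mcp@latest"])

# Print the entry as JSON; this does not start the server or a browser.
print(json.dumps(config, indent=2))
```

Under this assumption the client starts the server itself, so Node.js and npx would need to be installed on the same machine.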