Unstructured Transform

Turn any document into AI-ready structured data

Unstructured Transform turns real-world documents into clean, structured, AI-ready data. Point it at a file (PDF, Word, PowerPoint, Excel, HTML, email, a scanned image, or one of about 70 other formats) and it returns the content as Markdown, element-level JSON, HTML, or plain text that an agent can act on immediately.

Under the hood it runs a configurable pipeline: partition documents into structured elements (titles, paragraphs, tables, lists, images) with layout and page metadata; optionally enrich those elements with vision-language passes (image and table descriptions, table-to-HTML conversion, named-entity recognition, generative OCR); chunk the content for retrieval; and generate embeddings for a vector store. It can also extract structured JSON from a document against a schema you provide, or draft that schema for you.
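
To make the chunk and embed stages concrete, here is a minimal local sketch that starts from already-partitioned elements. The Element shape, the rule of splitting at titles, the max_chars limit, and both function names are hypothetical, and a word-hashing vector stands in for a real embedding model; none of this is Unstructured's actual implementation or output format.

```python
import hashlib
import math
from dataclasses import dataclass


@dataclass
class Element:
    # Hypothetical element shape, not Unstructured's JSON format.
    kind: str  # e.g. "title", "paragraph", "table"
    text: str
    page: int


def group_into_chunks(elements, max_chars=200):
    """Hypothetical chunker: split at each title or when max_chars is exceeded."""
    groups, current = [], []
    for el in elements:
        size = sum(len(e.text) for e in current) + len(el.text)
        if current and (el.kind == "title" or size > max_chars):
            groups.append(current)
            current = []
        current.append(el)
    if current:
        groups.append(current)
    # Keep page metadata so a retrieved chunk can be traced to its source.
    return [
        {"text": "\n".join(e.text for e in g), "pages": sorted({e.page for e in g})}
        for g in groups
    ]


def toy_embed(text, dims=8):
    """Stand-in for an embedding model: unit-length hashed word counts."""
    vec = [0.0] * dims
    for word in text.lower().split():
        vec[int(hashlib.sha256(word.encode()).hexdigest(), 16) % dims] += 1.0
    norm = math.sqrt(sum(v * v for v in vec)) or 1.0
    return [v / norm for v in vec]


elements = [
    Element("title", "Scope", 1),
    Element("paragraph", "This policy covers all staff.", 1),
    Element("title", "Leave", 2),
    Element("paragraph", "Requests need manager approval.", 2),
    Element("table", "Type | Days", 3),
]
chunks = group_into_chunks(elements)
records = [{**c, "vector": toy_embed(c["text"])} for c in chunks]
print([c["pages"] for c in chunks])  # [[1], [2, 3]]
```

Chunking on element boundaries rather than raw character offsets keeps a heading together with the text that follows it.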

Work is submitted as an asynchronous job, and results are delivered out of band through a short-lived download link, so even the output of a large document does not flood the conversation. Each request accepts up to 10 files of up to 50 MB each.
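
A document set larger than these limits has to be split across requests. A minimal sketch of that planning step follows; the plan_batches helper and the file names are hypothetical, and reading 50 MB as 50,000,000 bytes (the stricter interpretation) is an assumption.

```python
MAX_FILES_PER_REQUEST = 10
MAX_FILE_BYTES = 50 * 1000 * 1000  # Assumption: decimal megabytes.


def plan_batches(files):
    """Hypothetical helper: files is a list of (name, size_in_bytes) pairs."""
    accepted = [name for name, size in files if size <= MAX_FILE_BYTES]
    rejected = [name for name, size in files if size > MAX_FILE_BYTES]
    # Slice the accepted files into groups that fit in one request.
    batches = [
        accepted[i:i + MAX_FILES_PER_REQUEST]
        for i in range(0, len(accepted), MAX_FILES_PER_REQUEST)
    ]
    return batches, rejected


# 23 hypothetical 1 MB files plus one 80 MB file that is over the limit.
files = [(f"doc{i}.pdf", 1_000_000) for i in range(23)]
files.append(("scan.tiff", 80_000_000))
batches, rejected = plan_batches(files)
print([len(b) for b in batches], rejected)  # [10, 10, 3] ['scan.tiff']
```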

Common uses: feed specification PDFs into a coding task, ground answers in policy or contract documents, build a searchable Q&A corpus over enterprise files, pull structured fields from forms, invoices, or contracts against a JSON schema, or prepare large document sets for a RAG pipeline.
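
For the invoice case, a schema might look like the sketch below, paired with a quick check of the extracted record. The field names, the sample values, and the check_record helper are hypothetical, and it is an assumption that the schema is written in standard JSON Schema keywords; the helper checks only required fields and top-level types, so it is not a full validator.

```python
# Hypothetical invoice schema; assumes standard JSON Schema keywords.
invoice_schema = {
    "type": "object",
    "properties": {
        "invoice_number": {"type": "string"},
        "vendor": {"type": "string"},
        "total": {"type": "number"},
    },
    "required": ["invoice_number", "total"],
}

PY_TYPES = {"string": str, "number": (int, float)}


def check_record(record, schema):
    """Hypothetical partial check: required fields and top-level types only."""
    problems = [f"missing: {k}" for k in schema["required"] if k not in record]
    for key, spec in schema["properties"].items():
        if key not in record:
            continue
        value = record[key]
        # bool is a subclass of int in Python, so reject it explicitly.
        if isinstance(value, bool) or not isinstance(value, PY_TYPES[spec["type"]]):
            problems.append(f"wrong type: {key}")
    return problems


good = {"invoice_number": "INV-1", "vendor": "Example Co", "total": 120.5}
bad = {"vendor": "Example Co", "total": "120.50"}
print(check_record(good, invoice_schema))  # []
print(check_record(bad, invoice_schema))  # ['missing: invoice_number', 'wrong type: total']
```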

Requires a free Unstructured account. Learn more at docs.unstructured.io/transform.

Tools

  • check_job_status
  • get_job_results
  • request_file_upload_url
  • start_extraction_job
  • start_transform_job
  • suggest_extraction_schema_for_file

Only use plugins from developers you trust. Anthropic does not control which tools developers make available and cannot verify that they will work as intended or that they won’t change.
