Unthread

Manage and automate your support tickets

Search conversations, monitor SLAs, and analyze support metrics directly from Claude. Make Unthread a native part of your AI workflow: a support intelligence layer that helps you track your helpdesk's performance.

Tools

  • get_current_user
  • list_conversations
  • get_conversation_by_id
  • get_time_series_analytics
  • list_custom_fields
  • get_custom_field

Only use plugins from developers you trust. Anthropic does not control which tools developers make available and cannot verify that they will work as intended or that they won’t change.

Other plugins

Atlassian

Auto-connect

Search, read and update Jira, Confluence, Bitbucket, Loom and other Atlassian apps with your existing Atlassian permissions.

By Atlassian

HubSpot

Auto-connect

CRM context for every answer, insight, and action

By HubSpot

Linear

Auto-connect

Manage issues, projects & team workflows in Linear

By Linear (Linear Orbit, Inc.)

Asana

Auto-connect

Connect to Asana to coordinate tasks, projects, and goals

By Asana

ClickUp

Auto-connect

Project management and collaboration for teams and agents

By ClickUp

monday.com

Auto-connect

Project management and CRM on monday.com, covering projects, tasks, portfolios, boards, workflows, milestones, dependencies, forms, dashboards, cross-project portfolio status, and critical paths.

By monday.com
