Unwrap

Search and analyze customer feedback

Search and analyze your customer feedback with Unwrap. Pull in feedback themes and anecdotes, filter by metadata, and analyze how issues trend over time. Use your customers' feedback to build data-backed roadmaps, PRDs, and more!

Tools

  • list_views
  • get_started
  • list_feedback_integrations
  • search_segments
  • list_segment_field_values
  • discover_filter_schema
  • search_groups
  • search_actionable_groups
  • plot_chart
  • sample_feedback_entries
  • analyze_entry_text
  • classify_feedback_entries
  • search_documentation
  • read_documentation_article
  • leave_feedback
  • query_feedback_data
  • get_group_insights_playbook
  • prepare_group_build
  • confirm_group_build
  • get_group_build_status
  • query_support_iq
  • query_manual_qa
  • review_focus_area
  • find_focus_areas

Only use plugins from developers you trust. Anthropic does not control which tools developers make available and cannot verify that they will work as intended or that they won’t change.

Other plugins

PostHog

Auto-connect

Query, analyze, and manage your PostHog insights

By PostHog

Amplitude

Auto-connect

Search, access, and get insights on your Amplitude data

By Amplitude

Mixpanel

Auto-connect

Analyze, query, and manage your Mixpanel data

By Mixpanel

Pendo

Auto-connect

Connect to Pendo for product and user insights

By Pendo

Fullstory

Product analytics with receipts. Build segments, compute metrics, and analyze conversions from your Fullstory behavioral data. Then pull the real sessions to back it up.

By Fullstory

Enterpret

Get answers from your customers' unified feedback.

By Enterpret Inc
