Upbound

Skills for working with the Upbound Platform: control planes, spaces, realms, packages, and fleet-wide resource queries.

What’s included

upbound-hub (Skill): Query and mutate Upbound Hub, the central API for an Upbound Platform deployment, which gives one cross-fleet view of control planes, spaces, realms, types, packages, resources, identity providers, an…

Supabase

Auto-connect

Manage databases, authentication, and storage.

Vercel

Auto-connect

Analyze, debug, and manage projects and deployments.

Netlify

Create, deploy, manage, and secure websites on Netlify.

Cloudflare

Build websites and applications, and manage your Cloudflare account.

Datadog

Auto-connect

Debug and resolve issues using Datadog telemetry.

Atlassian

Auto-connect

Search, read, and update Jira, Confluence, Bitbucket, Loom, and other Atlassian apps with your existing Atlassian permissions.
