UpHome Control

UpHome Control for Claude: ask about the buildings, apartments and controllers you manage in UpHome Admin. Read-only. For UpHome customers in the European Union.

What’s included

  • UpHome Control: Connects to ai.up.homes

  • control: How to answer questions about UpHome projects, buildings, apartments, controllers, heating zones and meters with the UpHome Control connector, and how to connect it. Use whenever the user mentions UpH…

  • /project-health: Weekly health report for one UpHome project

Supabase

Auto-connect

Manage databases, authentication, and storage

Vercel

Auto-connect

Analyze, debug, and manage projects and deployments

Small Business

Pre-built small business workflows to help you run and grow your business. Supports most of the tools you already use. You approve every step that touches money or customers. Install it, then ask Claude to help you get onboarded.

Cloudflare

Build websites and applications, and manage your Cloudflare account

Datadog

Auto-connect

Debug and resolve issues using Datadog telemetry

Netlify

Create, deploy, manage, and secure websites on Netlify.
