Upwork

Post jobs, hire talent, or find work

Connect Claude directly to Upwork. As a client, search for and hire talent, post jobs, and manage contracts. As a freelancer, find work, submit proposals, and track jobs. Claude handles the drafting and matching, while hiring, contracts, and payments stay on Upwork.

Tools

  • upwork__boost_profile
  • upwork__confirm_attachment_upload
  • upwork__confirm_draft
  • upwork__end_contract
  • upwork__find_freelancers
  • upwork__find_jobs
  • upwork__find_saved_jobs
  • upwork__get_account
  • upwork__get_agency
  • upwork__get_agency_dashboard
  • upwork__get_client_dashboard
  • upwork__get_client_financials
  • upwork__get_draft
  • upwork__get_freelancer_dashboard
  • upwork__get_freelancer_financials
  • upwork__get_job_posting
  • upwork__get_messages
  • upwork__get_profile
  • upwork__get_rate_insights
  • upwork__get_tool_help
  • upwork__get_upload_status
  • upwork__invite_freelancer
  • upwork__list_accounts
  • upwork__list_client_invitations

Only use plugins from developers you trust. Anthropic does not control which tools developers make available and cannot verify that they will work as intended or that they won’t change.

Other plugins

Gmail

Draft replies, summarize threads, and search your inbox

By Google

Microsoft 365

Access SharePoint, OneDrive, Outlook, and Teams directly in Claude

By Anthropic

Slack

Auto-connect

Send messages, create canvases, and fetch Slack data

By Slack

ClickUp

Auto-connect

Project management and collaboration for teams and agents

By ClickUp

Indeed

Search for jobs on Indeed

By Indeed

Hostinger Connector

Manage your Hostinger services via Claude: deploy websites, launch eCommerce stores, configure domains and DNS, control virtual private servers (VPS), run email marketing campaigns, and manage your subscriptions.

By Hostinger
