USAFacts Government Data Connector

Give Claude a better source for government data

Connect Claude to government data organized and maintained by USAFacts. Ask questions about the state of the nation and get answers grounded in real data from dozens of federal sources, including the Census Bureau, the Bureau of Labor Statistics (BLS), and the Treasury, with added context to help Claude interpret and explain the numbers.

Start any prompt with "use usafacts" to activate the connector, then ask about topics like unemployment, housing, inflation, federal spending, and the national debt.

Not sure where to start? Try these prompts:

- What's the national debt, and how fast is it growing?

- How does unemployment in my state compare to the national rate?

- What's actually driving inflation right now: rent, groceries, or something else?

- Where does federal spending go, and which agencies spend the most?

- How is the population in my state changing?

We're starting with economic data and adding more government datasets over time. Learn more about this connector and see what data is currently available: https://usafacts.org/claude-connector/

Tools

- call_source_tool
- get_source
- get_source_tools
- list_sources

Only use plugins from developers you trust. Anthropic does not control which tools developers make available and cannot verify that they will work as intended or that they won’t change.
