UserTesting

Real customer insight in your AI workflow.

Connect UserTesting to your AI workflow to build tests, launch them, and access customer insights without leaving your tools. From your AI chat interface, use natural language to generate a test plan, configure and launch a test, and retrieve the results. Built for designers, product managers, marketers, and researchers who need real customer understanding at AI speed.

Tools

  • ut___accounts
  • ut___audiences
  • ut___check_approval_status
  • ut___create_test
  • ut___launch_test
  • ut___test
  • ut___test_plan
  • ut___test_summary
  • ut___workspaces
  • x_amz_bedrock_agentcore_search

Only use plugins from developers you trust. Anthropic does not control which tools developers make available and cannot verify that they will work as intended or that they won’t change.
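
Because a plugin's tools can change, one way to notice is to compare the names it currently advertises against the list you reviewed. Here is a minimal sketch, assuming you can obtain the current tool names as strings by some means (how to do so is not covered on this page). The reviewed names come from the Tools list on this page; `diff_tools`, `REVIEWED_TOOLS`, and `ut___example_new_tool` are hypothetical names, not part of any UserTesting or Anthropic API.

```python
from collections.abc import Iterable

# Tool names copied from the Tools list on this page.
REVIEWED_TOOLS = frozenset({
    "ut___accounts",
    "ut___audiences",
    "ut___check_approval_status",
    "ut___create_test",
    "ut___launch_test",
    "ut___test",
    "ut___test_plan",
    "ut___test_summary",
    "ut___workspaces",
    "x_amz_bedrock_agentcore_search",
})


def diff_tools(advertised: Iterable[str]) -> tuple[list[str], list[str]]:
    """Hypothetical helper: return (added, removed) names, each sorted."""
    current = set(advertised)
    added = sorted(current - REVIEWED_TOOLS)    # advertised now, never reviewed
    removed = sorted(REVIEWED_TOOLS - current)  # reviewed, no longer advertised
    return added, removed


# Assumption: a made-up snapshot in which one tool disappeared and a
# hypothetical one ("ut___example_new_tool") appeared.
snapshot = (REVIEWED_TOOLS - {"ut___test_summary"}) | {"ut___example_new_tool"}
added, removed = diff_tools(snapshot)
print("added:", added)      # added: ['ut___example_new_tool']
print("removed:", removed)  # removed: ['ut___test_summary']
```

This check compares names only, so a tool that keeps its name but changes its behavior would pass unnoticed.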

Other plugins

Notion

Auto-connect

Connect your Notion workspace to search and update content and to power workflows across tools.

By Notion

Wispr Flow

Auto-connect

Your meetings, notes, and tasks from Wispr Flow, now available as native context for Claude.

By Wispr Flow

Google Cloud BigQuery

BigQuery: advanced analytical insights for agents.

By Google

Atlassian

Auto-connect

Search, read, and update Jira, Confluence, Bitbucket, Loom, and other Atlassian apps with your existing Atlassian permissions.

By Atlassian

Supabase

Auto-connect

Manage databases, authentication, and storage.

By Supabase

HubSpot

Auto-connect

CRM context for every answer, insight, and action.

By HubSpot
