v0

Build Full-Stack Web Apps with AI

v0 MCP is Vercel's official Model Context Protocol (MCP) server for v0, its AI app builder. Use it to import designs, start and manage chats, send prompts, and get live previews of generated apps, all in one place.

Tools

  • createChat
  • getChat
  • getPreview
  • import-claude-design-from-url
  • listChats
  • listMessages
  • resolveTask
  • sendChatMessage

Only use plugins from developers you trust. Anthropic does not control which tools developers make available and cannot verify that those tools will work as intended or that they won’t change.
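Because a plugin's tools can change, one possible safeguard is to compare the tools a server currently advertises with the set you last reviewed. The sketch below does this against the tool list above, assuming the standard shape of an MCP tools/list result (a "tools" array whose entries each have a "name"). The diff_tools helper and the sample result, including the tool name exampleNewTool, are hypothetical.

```python
# Tool names from the listing above, treated as the reviewed baseline.
REVIEWED_TOOLS = {
    "createChat",
    "getChat",
    "getPreview",
    "import-claude-design-from-url",
    "listChats",
    "listMessages",
    "resolveTask",
    "sendChatMessage",
}


def diff_tools(list_result, reviewed=REVIEWED_TOOLS):
    """Hypothetical helper: return (added, removed) tool names, each sorted."""
    current = {tool["name"] for tool in list_result["tools"]}
    return sorted(current - reviewed), sorted(reviewed - current)


# Made-up tools/list result: resolveTask is missing and a hypothetical tool is new.
# Only the "name" field is included, since that is all the comparison reads.
sample_names = (REVIEWED_TOOLS - {"resolveTask"}) | {"exampleNewTool"}
sample_result = {"tools": [{"name": name} for name in sorted(sample_names)]}

added, removed = diff_tools(sample_result)
print("added:", added)      # added: ['exampleNewTool']
print("removed:", removed)  # removed: ['resolveTask']
```

A name comparison like this catches added, removed, and renamed tools, but not a tool whose description, input schema, or behavior changes under the same name.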

Other plugins

Figma

Auto-connect

Generate diagrams and better code from Figma context

By Figma

Lovable

Auto-connect

Build, iterate, inspect, and deploy Lovable apps

By Lovable

Canva

Auto-connect

Search, create, autofill, and export Canva designs

By Canva

Supabase

Auto-connect

Manage databases, authentication, and storage

By Supabase

Shopify

Build, manage, and analyze your Shopify store

By Shopify

vidIQ

Research and create content for YouTube, Instagram, and TikTok

By vidIQ
