Vaadin

Build Vaadin applications with current Vaadin documentation, Java API lookups, and Vaadin Directory add-on search. Includes skills for project setup, Aura theming, visual design, form layouts, browserless UI tests, and reviewing code for workarounds where Vaadin already provides an API. Checks theme usage automatically after styling edits.

Other plugins

Frontend Design

Skill for designing and implementing frontend UI/UX

Superpowers

Core skills library for Claude Code: test-driven development (TDD), debugging, collaboration patterns, and other proven techniques

Code Review

Automated code review for pull requests using multiple specialized agents with confidence-based scoring
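
With confidence-based scoring, each finding is scored on a 0 to 100 scale and only high-confidence findings (default threshold: 80) are posted. The minimal sketch below applies that cutoff. The Finding fields and the agent names are the sketch's own sample names.

```python
from dataclasses import dataclass


@dataclass(frozen=True)
class Finding:
    """Hypothetical review finding reported by one agent."""
    agent: str
    location: str
    message: str
    confidence: int  # scale: 0 to 100


def filter_findings(findings: list[Finding], threshold: int = 80) -> list[Finding]:
    """Drop findings below threshold."""
    kept = [f for f in findings if f.confidence >= threshold]
    # Highest confidence first.
    return sorted(kept, key=lambda f: f.confidence, reverse=True)


# Made-up agents and findings.
reports = [
    Finding("bugs", "app.py:10", "possible None access", 70),
    Finding("history", "app.py:10", "possible None access", 90),
    Finding("style", "app.py:22", "rename variable", 40),
]
print([f.agent for f in filter_findings(reports)])  # ['history']
```

Raising the threshold yields fewer false positives at the cost of missing more real issues.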

Context7

Upstash Context7 MCP server for up-to-date documentation lookup. Connects to Context7's hosted remote MCP server (https://mcp.context7.com/mcp) to pull version-specific documentation and code examples directly from source repositories into your LLM context. No local Node.js or npx is required. Authenticate with Context7 when prompted.
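
Because the server is hosted, a client entry should need only a URL rather than a local command to launch. The sketch below builds such an entry. Only the URL comes from the listing; the mcpServers, type, and url keys and the helper remote_mcp_entry are assumptions, so check your client's configuration format.

```python
import json


def remote_mcp_entry(name: str, url: str) -> dict:
    """Hypothetical helper: describe a remote MCP server by URL."""
    # Assumption: the client accepts "mcpServers" with "type" and "url" keys.
    # There is no "command" key because nothing is started locally.
    return {"mcpServers": {name: {"type": "http", "url": url}}}


config = remote_mcp_entry("context7", "https://mcp.context7.com/mcp")
print(json.dumps(config, indent=2))
```

No credentials appear in the entry, on the assumption that authentication happens at the prompt.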

Code Simplifier

Agent that simplifies and refines code for clarity, consistency, and maintainability while preserving functionality

Playwright

Browser automation and end-to-end testing MCP server by Microsoft. Lets Claude interact with web pages, take screenshots, fill forms, click elements, and run automated browser testing workflows.
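
MCP clients invoke server tools with JSON-RPC 2.0 tools/call requests, so a browser workflow amounts to a sequence of such calls. A minimal sketch that only builds the messages, with no connection or initialization handshake: the tool names browser_navigate and browser_take_screenshot, their arguments, the example URL, and the helper tool_call are assumptions to verify against the server's tools/list response.

```python
import itertools
import json

_ids = itertools.count(1)  # each JSON-RPC request gets a unique id


def tool_call(name: str, arguments: dict) -> dict:
    """Hypothetical helper: build one MCP tools/call request."""
    return {
        "jsonrpc": "2.0",
        "id": next(_ids),
        "method": "tools/call",
        "params": {"name": name, "arguments": arguments},
    }


# Assumed tool names and arguments: open a page, then capture it.
workflow = [
    tool_call("browser_navigate", {"url": "https://example.com"}),
    tool_call("browser_take_screenshot", {}),
]
for request in workflow:
    print(json.dumps(request))
```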