Vaadin Skills

Skills and tools for building high-quality Vaadin 25 applications with Java/Flow: theming, visual design, form layout, browserless UI testing, and code review that flags workarounds where Vaadin already has an API. Includes the hosted Vaadin MCP server for current documentation and API lookup.

What’s included

  • Vaadin: Connects to mcp.vaadin.com

  • aura-theme: Generates and customizes Vaadin Aura theme CSS configurations. Use when the user wants to create a new theme, adjust visual styles, customize a design system, pick colors, change typography, or configur…
  • vaadin-browserless-testing: Writes browserless tests for Vaadin Flow (Java) applications. The tests verify use cases end to end inside the JVM, without a browser or a server, and are written so that a human can read the use case straig…
  • vaadin-form-layout: Builds the visual structure and layout of a form, entity editor, or data-entry view in Vaadin Flow (Java) from any spec source (Figma URL, screenshot, text, or prompt), choosing the fields and compon…
  • vaadin-frontend-design: Guides the agent in creating visually distinctive, polished Vaadin 25 interfaces that go beyond default theme styling. Use when the user asks to "make it look good", "improve the…
  • vaadin-usage-review: Reviews Vaadin code for custom workarounds where an official Vaadin API or component already exists, and reports them without editing anything. Use when asked to review, audit, or check whether Vaadin…

Other plugins

Figma

Auto-connect

Generate diagrams and better code from Figma context

Superpowers

Core skills library for Claude Code: TDD, debugging, collaboration patterns, and proven techniques

Supabase

Auto-connect

Manage databases, authentication, and storage

Cloudflare

Build websites and applications, and manage your Cloudflare account

Design

Accelerate design workflows: critique, design system management, UX writing, accessibility audits, research synthesis, and dev handoff. From exploration to pixel-perfect specs.

Playwright

Microsoft's MCP server for browser automation and end-to-end testing. Enables Claude to interact with web pages, take screenshots, fill forms, click elements, and run automated browser testing workflows.
