Vaisala Xweather

Access real-time, forecast, and historical weather.

Provides access to real-time, forecast, and historical weather intelligence for analysis and planning. Designed to support operational decisions based on observed and forecast conditions.

Tools

  • xweather_get_aggregated_daily_weather_summaries
  • xweather_get_aggregated_weather_conditions
  • xweather_get_current_active_tropical_systems
  • xweather_get_current_active_weather_alerts
  • xweather_get_current_airquality
  • xweather_get_current_tropical_storms_near_location
  • xweather_get_current_weather
  • xweather_get_current_weather_impacts
  • xweather_get_daily_weather_summaries
  • xweather_get_forecast_airquality
  • xweather_get_forecast_hail_threats
  • xweather_get_forecast_precipitation_timing
  • xweather_get_forecast_weather
  • xweather_get_historical_hail
  • xweather_get_historical_lightning_strikes
  • xweather_get_historical_tropical_cyclones
  • xweather_get_raster_maps
  • xweather_get_roadweather
  • xweather_get_roadweather_routes
  • xweather_get_tropical_cyclone_detail
  • xweather_get_weather_conditions

Only use plugins from developers you trust. Anthropic does not control which tools developers make available and cannot verify that they will work as intended or that they won’t change.

Other plugins

Supabase

Auto-connect

Manage databases, authentication, and storage

Cloudflare

Build websites and applications, and manage your Cloudflare account

Notion

Auto-connect

Connect your Notion workspace to search, update, and power workflows across tools

Atlassian

Auto-connect

Search, read, and update Jira, Confluence, Bitbucket, Loom, and other Atlassian apps with your existing Atlassian permissions

Superpowers

Core skills library for Claude Code: TDD, debugging, collaboration patterns, and proven techniques

Vercel

Auto-connect

Analyze, debug, and manage projects and deployments
