Validity Engage

Connects to Validity Engage to retrieve Inbox Placement, Deliverability, and Competitor Intelligence & Inspiration data.

The plugin is read-only and does not currently support Pre-send QA. It requires an authenticated Validity account (users sign in with their Litmus login). Data is pulled directly from Validity's APIs and surfaced in Claude.

Tools

  • ask_ValidityEngage
  • engage_suggestions
  • get_user_profile
  • get_weekly_trends
  • show_email_preview

Only use plugins from developers you trust. Anthropic does not control which tools developers make available and cannot verify that they will work as intended or that they won’t change.

Notion

Auto-connect

Connect your Notion workspace to search, update, and power workflows across tools

By Notion

HubSpot

Auto-connect

CRM context for every answer, insight, and action

By HubSpot

Wispr Flow

Auto-connect

Your meetings, notes, and tasks from Wispr Flow, now available as native context for Claude.

By Wispr Flow

Google Cloud BigQuery

BigQuery: Advanced analytical insights for agents

By Google

Atlassian

Auto-connect

Search, read, and update Jira, Confluence, Bitbucket, Loom, and other Atlassian apps with your existing Atlassian permissions.

By Atlassian

Supabase

Auto-connect

Manage databases, authentication, and storage

By Supabase
