Vals

  • Made by Val Town

Build and deploy on Val Town. This plugin bundles the Val Town MCP (Model Context Protocol) server with platform skills covering HTTP vals, cron/intervals, SQLite, email, OAuth, React UI, third-party integrations, and templates.

Google Drive

Search, read, and upload files instantly

Gmail

Draft replies, summarize threads, and search your inbox

Google Calendar

Manage your schedule and coordinate meetings effortlessly

Microsoft 365

Access SharePoint, OneDrive, Outlook, and Teams directly in Claude

Canva

Auto-connect

Search, create, autofill, and export Canva designs

Slack

Auto-connect

Send messages, create canvases, and fetch Slack data
