Val Town

Build and deploy on Val Town. Bundles the Val Town MCP server and platform skills (HTTP vals, cron/intervals, SQLite, email, OAuth, React UI, third-party integrations, templates).

  • Installs: 255
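
To give a sense of what an HTTP val might look like, here is a minimal sketch. It assumes an HTTP val is a default-exported function that takes a web-standard Request and returns a Response; check the Val Town documentation to confirm. The greeting helper and the name query parameter are hypothetical.

```typescript
// Hypothetical helper: builds a greeting from the "name" query parameter,
// falling back to "world" when the parameter is absent.
function greeting(requestUrl: string): string {
  const name = new URL(requestUrl).searchParams.get("name") ?? "world";
  return `Hello, ${name}`;
}

// Assumption: an HTTP val is a default-exported Request -> Response function.
export default function handler(req: Request): Response {
  // Reject anything other than GET.
  if (req.method !== "GET") {
    return new Response("Method not allowed", { status: 405 });
  }
  // Return the greeting as a JSON body.
  return new Response(JSON.stringify({ greeting: greeting(req.url) }), {
    headers: { "Content-Type": "application/json" },
  });
}
```

Keeping the logic in a plain function makes it easy to test without deploying.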

Other plugins

Frontend Design

Frontend design skill for UI/UX implementation.

Superpowers

Core skills library for Claude Code: TDD, debugging, collaboration patterns, and proven techniques.

Code Review

Automated code review for pull requests, using multiple specialized agents and confidence-based scoring.
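
One way confidence-based scoring could work is sketched here; it illustrates the idea and is not the plugin's actual logic. The Finding type and the selectFindings function are this example's own; the plugin scores each finding on a 0 to 100 scale.

```typescript
// Hypothetical shape of an issue reported by one review agent.
interface Finding {
  agent: string;
  file: string;
  line: number;
  message: string;
  confidence: number; // scale: 0 to 100
}

// Hypothetical selection step (not the plugin's API).
function selectFindings(findings: Finding[], threshold: number): Finding[] {
  // Drop findings below the threshold, then sort most confident first.
  return findings
    .filter((f) => f.confidence >= threshold)
    .sort((a, b) => b.confidence - a.confidence);
}
```

A higher threshold reports fewer issues, trading some missed problems for less noise on the pull request.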

Context7

Upstash Context7 MCP server for up-to-date documentation lookup. Connects to Context7's hosted remote MCP server (https://mcp.context7.com/mcp) to pull version-specific documentation and code examples directly from source repositories into your LLM context. No local Node.js or npx is required. Authenticate with Context7 when prompted.
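
As a rough sketch of what a remote MCP entry can look like, this snippet prints a client configuration pointing at the hosted URL. Only the URL comes from the description; the mcpServers, type, and url keys and the context7 entry name are assumptions about the client's config format.

```typescript
// Assumed config layout: an "mcpServers" map keyed by server name.
const remoteConfig = {
  mcpServers: {
    // Hypothetical entry name. No command is listed because nothing runs locally.
    context7: {
      type: "http", // assumed label for a remote HTTP transport
      url: "https://mcp.context7.com/mcp",
    },
  },
};

// Print the configuration as formatted JSON.
console.log(JSON.stringify(remoteConfig, null, 2));
```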

Code Simplifier

Agent that simplifies and refines code for clarity, consistency, and maintainability while preserving functionality.

Playwright

Browser automation and end-to-end testing MCP server by Microsoft. Lets Claude interact with web pages, take screenshots, fill forms, click elements, and run automated browser tests.
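
A minimal sketch of how a client might launch such a server as a local process, printed as JSON. Running it locally through npx, the @playwright/mcp package name, the playwright entry name, and the mcpServers, command, and args keys are assumptions; the plugin's own setup may differ.

```typescript
// Assumed config layout: an "mcpServers" map keyed by server name.
const localConfig = {
  mcpServers: {
    // Hypothetical entry name. The client would spawn this command itself.
    playwright: {
      command: "npx", // assumption: Node.js and npx are available locally
      args: ["@playwright/mcp@latest"], // assumed package name
    },
  },
};

// Print the configuration as formatted JSON.
console.log(JSON.stringify(localConfig, null, 2));
```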