Valuation Reviewer

Ingests general partner (GP) valuation packages, runs them through the valuation template, and stages limited partner (LP) reporting

What’s included

  • ic-memo: Draft a structured investment committee memo for PE deal approval. Synthesizes due diligence findings, financial analysis, and deal terms into a professional IC-ready document. Use when preparing for…
  • portfolio-monitoring: Track and analyze portfolio company performance against plan. Ingests monthly/quarterly financial packages (Excel, PDF), extracts KPIs, flags variances to budget, and produces summary dashboards. Use…
  • returns-analysis: Build quick IRR/MOIC sensitivity tables for PE deal evaluation. Models returns across entry multiple, leverage, exit multiple, growth, and hold period scenarios. Use when sizing up a deal, stress-test…
  • xlsx-author: Produce a .xlsx file on disk (headless) instead of driving a live Excel workbook, for managed-agent sessions with no open Office app.

  • valuation-reviewer: Ingests GP valuation packages for a fund, runs them through the valuation template, and stages LP reporting. Use for quarter-end portfolio valuation review, not for deal-time underwriting (use model-…
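
The budget-variance check that portfolio-monitoring describes can be sketched in a few lines. This is a minimal illustration, not the plugin's code: the function name, the KPI names, the figures, and the 10% threshold are all hypothetical, and it assumes the KPIs have already been extracted from the Excel or PDF package.

```python
def flag_variances(actual, budget, threshold=0.10):
    """Return {kpi: relative variance} for KPIs that differ from budget by more than threshold.

    Hypothetical helper; the 10% default threshold is an assumption.
    """
    flags = {}
    for kpi, plan in budget.items():
        # Skip KPIs that were not reported or have no usable (nonzero) baseline.
        if kpi not in actual or plan == 0:
            continue
        # Divide by abs(plan) so the sign means "above" or "below" budget
        # even when the budgeted figure is negative.
        variance = (actual[kpi] - plan) / abs(plan)
        if abs(variance) > threshold:
            flags[kpi] = variance
    return flags


# Illustrative numbers only, not real portfolio data.
budget = {"revenue": 200.0, "ebitda": 40.0, "capex": 10.0}
actual = {"revenue": 190.0, "ebitda": 32.0, "capex": 12.0}

for kpi, variance in flag_variances(actual, budget).items():
    print(f"{kpi}: {variance:+.1%} vs budget")
# ebitda: -20.0% vs budget
# capex: +20.0% vs budget
```

Revenue is 5% under plan, so it stays below the threshold. The sign alone does not say whether a variance is good or bad: above budget is favorable for revenue but usually not for a cost line.
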
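
The kind of IRR/MOIC sensitivity table that returns-analysis describes can be approximated as follows. This is a rough sketch under simplifying assumptions, not the plugin's model: leverage is expressed in turns of EBITDA, debt is neither paid down nor charged interest, there are no fees or interim distributions, and the function names and inputs are hypothetical.

```python
from itertools import product


def deal_returns(ebitda, entry_multiple, leverage_turns, exit_multiple, growth, years):
    """Return (MOIC, IRR) for one entry and one exit cash flow. Hypothetical helper."""
    debt = ebitda * leverage_turns  # assumption: debt stays flat through exit
    equity_in = ebitda * entry_multiple - debt
    if equity_in <= 0:
        raise ValueError("leverage must be below the entry multiple")
    exit_ev = ebitda * (1 + growth) ** years * exit_multiple
    equity_out = max(exit_ev - debt, 0.0)  # equity value is floored at zero
    moic = equity_out / equity_in
    # With only two cash flows, IRR has a closed form: MOIC^(1/years) - 1.
    irr = moic ** (1 / years) - 1
    return moic, irr


def sensitivity(ebitda, leverage_turns, growth, years, entry_multiples, exit_multiples):
    """Map each (entry, exit) multiple pair to its (MOIC, IRR). Hypothetical helper."""
    return {
        (entry, exit_): deal_returns(ebitda, entry, leverage_turns, exit_, growth, years)
        for entry, exit_ in product(entry_multiples, exit_multiples)
    }


# Illustrative inputs only, not real deal data.
table = sensitivity(100.0, 5.0, 0.10, 5, [9.0, 10.0, 11.0], [9.0, 10.0, 11.0])
for (entry, exit_), (moic, irr) in table.items():
    print(f"entry {entry:.1f}x, exit {exit_:.1f}x: MOIC {moic:.2f}x, IRR {irr:.1%}")
```

The grid here varies entry and exit multiples; leverage, growth, or hold period could be swept the same way. Once interim cash flows are added, the closed form no longer applies and IRR has to be solved numerically.
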

Other plugins

Small Business

Pre-built workflows to help you run and grow your small business. Supports most of the tools you already use. You approve every step that touches money or customers. Install it, then ask Claude to help you get onboarded.

Stripe

Payment processing and financial infrastructure tools

Google Drive

Search, read, and upload files instantly

Microsoft 365

Access SharePoint, OneDrive, Outlook, and Teams directly in Claude

Slack

Auto-connect

Send messages, create canvases, and fetch Slack data

Notion

Auto-connect

Connect your Notion workspace to search, update, and power workflows across tools
