Valuecase App

Create customer onboarding portals and digital sales rooms, update action plans, and track client onboarding progress

Valuecase MCP connects Claude to your Valuecase workspace, letting you create, manage, and monitor digital sales rooms and onboarding spaces directly from the conversation. Spin up personalised spaces from templates, set custom properties, and filter your spaces, all without switching tools. Claude gets full context on your spaces, so you can review engagement, check progress, and keep customer-facing workflows moving from one place.

Tools

  • add_or_edit_content_items
  • add_space_stakeholder
  • archive_space
  • create_block
  • create_page
  • create_space
  • create_space_comment
  • delete_content_items
  • edit_content_item
  • get_block
  • get_block_types
  • get_content_editing_guide
  • get_content_outline
  • get_space_content_tree
  • get_space_summary
  • get_template
  • get_template_space_properties
  • get_visibility_options
  • insert_asset_library_item
  • list_space_action_plans
  • list_space_comments
  • list_space_form_submissions
  • list_space_owners
  • list_space_properties

Only use plugins from developers you trust. Anthropic does not control which tools developers make available and cannot verify that they will work as intended or that they won’t change.

Other plugins

HubSpot

Auto-connect

CRM context for every answer, insight, and action

By HubSpot

Apollo.io

Auto-connect

Find leads by hiring and funding signals, enrich contacts, and manage outreach sequences

By Apollo.io

Salesforce - Beta

Sell, serve, and operate at scale with Salesforce.

By Salesforce

Pipedrive

Find deals, update records, manage activities, and work with your live CRM data using natural language.

By Pipedrive

Jotform

Create forms, surveys, and quizzes, and analyze submissions

By Jotform

Tally

Create beautiful forms

By Tally Forms
