Vanguard Advisor Tools

Access Vanguard model data and content from Claude

Vanguard Advisor Tools brings Vanguard’s model portfolio data into Claude. When an advisor needs to solve for a target portfolio, the connector returns detailed model portfolio data, including expense ratios, asset class, start date, and portfolio characteristics, so that the advisor can research and compare solutions and move from analysis to implementation with conviction.
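
To show what comparing models on these fields might look like, here is a minimal sketch that filters by asset class and start date, then ranks by expense ratio. The record layout, field names, basis-point units, helper functions, and sample values are all hypothetical: they are not Vanguard data and not the connector's actual response format.

```python
from dataclasses import dataclass
from datetime import date


# Hypothetical record layout; the connector's real schema may differ.
@dataclass(frozen=True)
class ModelPortfolio:
    name: str
    asset_class: str
    expense_ratio_bps: int  # assumed unit: basis points (10 bps = 0.10%)
    start_date: date


def rank_by_cost(portfolios, asset_class, started_by):
    """Hypothetical helper: keep models in one asset class that started
    on or before a cutoff date, sorted from lowest expense ratio up."""
    matches = [
        p for p in portfolios
        if p.asset_class == asset_class and p.start_date <= started_by
    ]
    return sorted(matches, key=lambda p: p.expense_ratio_bps)


def annual_cost(portfolio, amount):
    """Hypothetical helper: yearly expense on a constant invested amount."""
    return amount * portfolio.expense_ratio_bps / 10_000


# Placeholder values for illustration only, not real model portfolios.
sample = [
    ModelPortfolio("Example A", "balanced", 12, date(2015, 1, 1)),
    ModelPortfolio("Example B", "balanced", 8, date(2018, 1, 1)),
    ModelPortfolio("Example C", "equity", 5, date(2012, 1, 1)),
    ModelPortfolio("Example D", "balanced", 6, date(2023, 1, 1)),
]

ranked = rank_by_cost(sample, "balanced", started_by=date(2020, 1, 1))
for p in ranked:
    print(p.name, annual_cost(p, 100_000))
# Example B 80.0
# Example A 120.0
```

Example C drops out on asset class and Example D on start date. Expense ratio is only one of the returned fields, so a fuller comparison would also weigh the portfolio characteristics.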

Data Scope: The connector is read-only and exposes only publicly available US model data. It does not access, return, or store any client, account, or personally identifiable information (PII).

Third-party tools are provided for informational purposes only and do not constitute investment advice.

Tools

  • get_model_portfolios
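
Claude invokes this tool on the user's behalf. As a rough sketch of the message behind such a call, the code below builds a request assuming the connector follows the Model Context Protocol (MCP), where tools are invoked with a JSON-RPC 2.0 "tools/call" request. Only the tool name comes from this listing. The helper function is hypothetical, and the arguments are left empty because the tool's parameters are not documented here.

```python
import json


def build_tool_call(request_id, name, arguments=None):
    """Hypothetical helper: serialize an MCP-style tools/call request.
    Assumption: the connector is exposed over MCP (JSON-RPC 2.0)."""
    request = {
        "jsonrpc": "2.0",
        "id": request_id,
        "method": "tools/call",
        "params": {"name": name, "arguments": arguments or {}},
    }
    return json.dumps(request)


# Arguments are empty because the tool's parameters are not listed here.
message = build_tool_call(1, "get_model_portfolios")
print(message)
```

The sketch only builds the message and does not send it. Under the same assumption, an MCP client would read the tool's input schema from a "tools/list" response before filling in any arguments.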

Only use plugins from developers you trust. Anthropic does not control which tools developers make available and cannot verify that they will work as intended or that they won’t change.

Intuit QuickBooks

Categorize bank transactions, reconcile accounts, send invoices, and run reports with QuickBooks in Claude.

By Intuit QuickBooks

Intuit Accountant Suite (Beta)

Categorize, reconcile, close and report on QuickBooks client books, built for accounting and bookkeeping firms.

By Intuit QuickBooks

Bigdata.com

Financial news, SEC filings, earnings call transcripts, fundamentals, sentiment, market data and stock research for AI, with every answer cited. The sources that move markets.

By RavenPack

PitchBook Premium

PitchBook data, embedded in the way you work.

By PitchBook

Pennylane

Ask Claude about your Pennylane data (read-only): invoices, bank transactions, ledger, financial statements and VAT.

By Pennylane

AnythingMCP

Connect Claude to SAP, weclapp, DATEV, Odoo, Etsy, Shopware, Billbee, Sendcloud, Deutsche Bahn, Telegram, Bundesbank and 180+ business APIs, or turn any REST, SOAP, GraphQL or SQL API into MCP tools.

By helpcode.ai
