Vani by Zoho

Create diagrams, visualize workflows, and manage Spaces in Vani.

Connect Vani to Claude and build your workspace by describing it. Say what you need, and your Space takes shape with diagrams, shapes, text, connectors, Kanban boards, and more, all without leaving the chat.

Tools

  • acceptSpaceRequest
  • acceptTeamRequest
  • applyTextStyle
  • batchUpdateData
  • createAudio
  • createConnection
  • createDatabaseTable
  • createDatabaseTableColumn
  • createDatabaseTableQuery
  • createDatabaseTableRecord
  • createEditionMember
  • createExternalShare
  • createFile
  • createFlowchart
  • createKanban
  • createMindmap
  • createPicture
  • createSpace
  • createSpaceMembers
  • createSpaceRequest
  • createStack
  • createTable
  • createTeamMember
  • createTeamRequest

Only use plugins from developers you trust. Anthropic does not control which tools developers make available and cannot verify that they will work as intended or that they won’t change.

Other plugins

Canva

Auto-connect

Search, create, autofill, and export Canva designs

By Canva

Figma

Auto-connect

Generate diagrams and better code from Figma context

By Figma

vidIQ

Research and create content for YouTube, Instagram, and TikTok

By vidIQ

Adobe

Design, combine, and edit with Adobe pro tools

By Adobe Inc.

Miro

Access and create new content on Miro boards

By Miro

HyperFrames by HeyGen

Edit videos and build motion effects, hooks, and captions with Claude

By HeyGen Technologies
