Vanta

The Vanta plugin connects Claude to Vanta's security and compliance platform through the Vanta MCP server. List failing compliance tests, get remediation context for a specific test, and fix failures with code changes, all from your Claude session.

  • Installs: 2,572

The Vanta plugin brings your trust program directly into Claude. You can ask about your compliance status, see which tests need attention, and draft infrastructure fixes without leaving your session. Vanta remains your source of truth, while Claude orchestrates your security and compliance workflows.

The plugin launches with two specialized skills:

  • List Tests prioritizes failures by framework, cloud provider, or status so you know what to tackle first.
  • Fix Test writes targeted infrastructure-as-code (IaC) remediation against your local code and opens a pull request when you're ready.
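
To picture what prioritizing by framework, cloud provider, or status can look like, here is a minimal sketch. It is not Vanta's implementation or API: the ComplianceTest record, the prioritize function, the status names, the ranking rules, and the sample data are all hypothetical.

```python
from dataclasses import dataclass
from typing import Iterable, Optional


# Hypothetical record: these fields are assumptions, not Vanta's schema.
@dataclass(frozen=True)
class ComplianceTest:
    name: str
    frameworks: tuple[str, ...]
    cloud: str
    status: str


# Assumed statuses that need attention; a lower rank means more urgent.
STATUS_RANK = {"overdue": 0, "failing": 1}


def prioritize(
    tests: Iterable[ComplianceTest],
    framework: Optional[str] = None,
    cloud: Optional[str] = None,
) -> list[ComplianceTest]:
    """Hypothetical helper: filter to tests needing attention, then rank them."""
    selected = [
        t
        for t in tests
        if t.status in STATUS_RANK
        and (framework is None or framework in t.frameworks)
        and (cloud is None or t.cloud == cloud)
    ]
    # Assumed ordering: most urgent status first, then tests that affect
    # more frameworks, then name as a deterministic tie-breaker.
    return sorted(
        selected,
        key=lambda t: (STATUS_RANK[t.status], -len(t.frameworks), t.name),
    )


# Made-up sample data, for illustration only.
SAMPLE = [
    ComplianceTest("bucket-encryption", ("SOC 2",), "aws", "failing"),
    ComplianceTest("mfa-enabled", ("SOC 2", "ISO 27001"), "aws", "failing"),
    ComplianceTest("log-retention", ("SOC 2",), "gcp", "overdue"),
    ComplianceTest("backup-policy", ("SOC 2",), "aws", "passing"),
]

print([t.name for t in prioritize(SAMPLE, framework="SOC 2")])
# ['log-retention', 'mfa-enabled', 'bucket-encryption']
```

In this sketch, framework and cloud provider narrow the list while status sets the order. Ranking multi-framework tests higher is one reasonable choice, since a single fix then clears a failure in several frameworks.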

How to use: After installation, ask questions in plain language. Try:

  • "What's my SOC 2 completion status?"
  • "Show all my most important failing tests"
  • "Draft a PR to fix my infrastructure misconfigurations within this repo"
  • "Summarize our gaps ahead of the audit"

Go to the Vanta Help Center to learn more.

Other plugins

Frontend Design

Frontend design skill for UI/UX implementation

Superpowers

Core skills library for Claude Code: TDD, debugging, collaboration patterns, and proven techniques

Code Review

Automated code review for pull requests using multiple specialized agents with confidence-based scoring

Context7

Upstash Context7 MCP server for up-to-date documentation lookup. Connects to Context7's hosted remote MCP server (https://mcp.context7.com/mcp) to pull version-specific documentation and code examples directly from source repositories into your LLM context. No local Node.js or npx is required. Authenticate with Context7 when prompted.

Code Simplifier

Agent that simplifies and refines code for clarity, consistency, and maintainability while preserving functionality

Playwright

Browser automation and end-to-end testing MCP server by Microsoft. Lets Claude interact with web pages, take screenshots, fill forms, click elements, and run automated browser tests.