Read from and manage your trust management program in Vanta. Which tools are available depends on the features enabled for the connected organization and on the user's permissions.
Tools
- addAnswerLibraryTags
- addDocumentsToEvidenceRequest
- addKnowledgeBaseResource
- addKnowledgeBaseTags
- addPendingAnswerLibraryQuestionAnswers
- addTagsToCategory
- approvePendingAnswerLibraryQuestionAnswers
- assignTestOwnership
- checkRemainingPolicyDrafts
- createControllerProcessingActivity
- createControls
- createCustomDocuments
- createDataController
- createDataInventoryCustomFields
- createDataSubjectRequest
- createPolicies
- createPolicyControlMappings
- createPrivacyAssessment
- createPrivacyAssessmentVersion
- createProcessorCategoryOfProcessing
- createRiskScenarios
- createTPRMVendorCustomFields
- createTagCategories
- createThirdPartyTicket
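
Because availability depends on enabled features and permissions, a given connection may expose only some of these tools. Below is a minimal sketch of checking for gaps before starting a multi-step task, assuming the client can obtain the exposed tool names as strings. The helper `missing_tools`, the grouping of tools into one task, and the sample `advertised` list are hypothetical and not part of Vanta's API; only the tool names come from the list above.

```python
from collections.abc import Iterable


def missing_tools(required: Iterable[str], advertised: Iterable[str]) -> list[str]:
    """Hypothetical helper: return required tool names that are not advertised."""
    # Set difference drops duplicates; sorting keeps the result deterministic.
    return sorted(set(required) - set(advertised))


# Assumption: a task that needs these three tools (illustrative grouping only).
required = ["createPolicies", "createControls", "createPolicyControlMappings"]

# Assumption: sample of what one connection exposes, not real Vanta output.
advertised = ["assignTestOwnership", "createControls", "createPolicies"]

gaps = missing_tools(required, advertised)
print(gaps)  # ['createPolicyControlMappings']
```

Checking up front avoids leaving a task half done, such as creating policies and controls and only then finding that the mapping tool is unavailable. A name check alone does not reveal whether the cause is a disabled feature or a missing permission.
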
Only use plugins from developers you trust. Anthropic does not control which tools developers make available and cannot verify that they will work as intended or that they won’t change.
