Vapi

Build, test, and manage Vapi voice AI agents from Claude. The plugin bundles the Vapi connector with skills for assistants, prompts, tools, calls, squads, phone numbers, webhooks, structured outputs, and simulations. Calls placed through the connector need your approval and open by saying that an AI assistant is calling on your behalf. The skills tell Claude to do the same for direct API calls and to let people know when a call is recorded.
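
For direct API calls, these rules could be enforced with a small check before dialing. This is a minimal sketch, assuming that both the approval step and the AI disclosure apply. CallRequest, its fields, opening_line, and the spoken wording are all hypothetical; none of them come from Vapi's API or from the plugin.

```python
from dataclasses import dataclass


@dataclass(frozen=True)
class CallRequest:
    # Hypothetical fields for illustration, not Vapi's request schema.
    on_behalf_of: str
    recorded: bool
    approved: bool


def opening_line(call: CallRequest) -> str:
    """Hypothetical helper: build the first line spoken, or raise if unapproved."""
    if not call.approved:
        raise PermissionError("the user has not approved this call")
    # The AI disclosure always comes first (the wording is an assumption).
    parts = [f"Hi, this is an AI assistant calling on behalf of {call.on_behalf_of}."]
    # The recording notice is added only when the call is recorded.
    if call.recorded:
        parts.append("This call is being recorded.")
    return " ".join(parts)


print(opening_line(CallRequest("Sam", recorded=True, approved=True)))
```

Because the approval check and the disclosure live in one function, code that gets its opening line this way cannot skip either step.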

Other plugins

Frontend Design

Frontend design skill for UI/UX implementation

Superpowers

Core skills library for Claude Code: TDD, debugging, collaboration patterns, and proven techniques

Code Review

Automated code review for pull requests using multiple specialized agents with confidence-based scoring

Context7

Upstash Context7 MCP server for up-to-date documentation lookup. Connects to Context7's hosted remote MCP server (https://mcp.context7.com/mcp) to pull version-specific documentation and code examples directly from source repositories into your LLM context. No local Node.js or npx is required. Authenticate with Context7 when prompted.

Code Simplifier

Agent that simplifies and refines code for clarity, consistency, and maintainability while preserving functionality

Playwright

Browser automation and end-to-end testing MCP server by Microsoft. Lets Claude interact with web pages, take screenshots, fill in forms, click elements, and run automated browser tests.
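
To show why a hosted server such as Context7 needs no local Node.js or npx, here is a rough sketch of how a client config might describe a remote server next to a locally launched one. Only the Context7 URL comes from this listing. The mcpServers layout, the type, url, command, and args keys, and launching Playwright with npx and @playwright/mcp@latest are assumptions to check against your client's documentation, and needs_local_process is a hypothetical helper.

```python
import json

# Assumed config layout; key names can differ between MCP clients.
config = {
    "mcpServers": {
        # Remote server: the client only needs a URL to connect to.
        "context7": {"type": "http", "url": "https://mcp.context7.com/mcp"},
        # Local server (assumed command and package): the client starts a process.
        "playwright": {"command": "npx", "args": ["@playwright/mcp@latest"]},
    }
}


def needs_local_process(entry: dict) -> bool:
    """Hypothetical helper: an entry with a command is launched on this machine."""
    return "command" in entry


local_servers = [
    name for name, entry in config["mcpServers"].items() if needs_local_process(entry)
]
print(json.dumps(config, indent=2))
print(local_servers)
```

Under these assumptions, only the entry with a command depends on what is installed locally; the remote entry depends on network access and on authenticating with Context7.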