Vapi MCP

Build, test and manage Vapi voice AI agents from Claude.

Vapi is a platform for building voice AI agents that make and answer phone calls. This connector lets Claude work in your Vapi account, so you can build and run voice agents by describing what you want.

Build agents: create and update assistants, including prompts, voices, models and first messages.

Give agents tools: create and edit the tools your agents use during calls, such as booking, lookups and call transfers.

Test before going live: create simulations, run them against your agent and review the results.

Place calls: start outbound calls from your agents.

Review calls: list calls and read transcripts, summaries and outcomes to see what happened.

Manage phone numbers: see your numbers and which agent each one routes to.

Get answers: search Vapi’s documentation through its docs provider and load Vapi’s best-practice skills, so Claude builds agents the recommended way.

Tools

  • ask_vapi_docs
  • create_assistant
  • create_call
  • create_simulation
  • create_simulation_personality
  • create_simulation_scenario
  • create_simulation_suite
  • create_tool
  • get_api_schema
  • get_assistant
  • get_call
  • get_connection_info
  • get_phone_number
  • get_simulation_run
  • get_simulation_run_item
  • get_tool
  • list_assistants
  • list_calls
  • list_phone_numbers
  • list_simulation_personalities
  • list_simulation_runs
  • list_simulation_scenarios
  • list_simulation_suites
  • list_simulations
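
MCP clients invoke tools like these with a JSON-RPC 2.0 tools/call request that carries the tool name and its arguments. This sketch builds such a request and sorts tools by name prefix. The tool name and arguments in the request are placeholders. The helper functions are hypothetical.

```python
import json
from typing import Any

CREATE_PREFIX = "create_"


def has_create_prefix(tool_name: str) -> bool:
    """Return True if the tool name starts with the create_ prefix."""
    return tool_name.startswith(CREATE_PREFIX)


def tool_call_request(request_id: int, name: str, arguments: dict[str, Any]) -> str:
    """Serialize an MCP tools/call request as a JSON-RPC 2.0 message."""
    return json.dumps({
        "jsonrpc": "2.0",
        "id": request_id,
        "method": "tools/call",
        "params": {"name": name, "arguments": arguments},
    })


# Placeholder tool name and arguments.
request = tool_call_request(1, "your_tool", {})
print(request)
print(has_create_prefix("list_calls"), has_create_prefix("create_call"))  # False True
```

A prefix check like this could be used to ask for confirmation before create_ tools, since create_call starts a real outbound call.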

Only use plugins from developers you trust. Anthropic does not control which tools developers make available and cannot verify that they will work as intended or that they won’t change.
