Variations & Personalization for Etsy

Set up Etsy variations and personalization: sizes, colours and styles with a price and stock for each combination, plus text, dropdown and photo upload fields for buyers. See the full grid before anything goes to your listing.
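
To picture that grid, here is a minimal sketch that builds one row per size and colour combination, each with its own price and stock, and prints it for review. The Combination type, the function names, the per-size surcharge rule and all values are hypothetical; they are not the data model Etsy or Makebox uses.

```python
from dataclasses import dataclass
from decimal import Decimal
from itertools import product


# Hypothetical model for illustration only, not an Etsy or Makebox schema.
@dataclass
class Combination:
    size: str
    colour: str
    price: Decimal
    stock: int


def build_grid(base_price, size_surcharges, colours, default_stock):
    """Return one row per (size, colour) pair."""
    # Assumed pricing rule: base price plus a surcharge that depends on size.
    return [
        Combination(size, colour, base_price + size_surcharges[size], default_stock)
        for size, colour in product(size_surcharges, colours)
    ]


def preview(grid):
    """Render the grid as text so it can be reviewed before publishing."""
    return "\n".join(
        f"{c.size} | {c.colour} | {c.price} | {c.stock}" for c in grid
    )


# Made-up example values.
grid = build_grid(
    base_price=Decimal("20.00"),
    size_surcharges={"S": Decimal("0.00"), "L": Decimal("2.50")},
    colours=["red", "blue"],
    default_stock=5,
)
print(preview(grid))
# S | red | 20.00 | 5
# S | blue | 20.00 | 5
# L | red | 22.50 | 5
# L | blue | 22.50 | 5
```

The row count is the product of the option counts, so two sizes and two colours give four rows, while five sizes and six colours give thirty.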

What’s included

  • Makebox: Connects to mcp.makebox.ai

  • add-personalization: Set up personalization on an Etsy listing: a text field, a dropdown or a photo upload, with clear instructions and an optional extra price. Use when a seller sells custom, engraved, printed or embroid…
  • add-variations: Add variations such as size, colour, material or style to an Etsy listing, with a price and stock for each combination. Use when a seller wants to add options, sizes, colours or different prices to on…
  • change-option-prices: Change the price or stock of variations on an Etsy listing, for one option, one combination or the whole grid. Use when a seller wants a size to cost more, restocks a colour, turns off a sold-out opti…
  • check-options: Check the variations and personalization of an Etsy listing for mistakes such as sold-out options, odd prices, confusing names or unclear instructions. Use when a seller asks to review options, or buy…
  • option-photos: Link listing photos to variations on Etsy, so the picture changes when the buyer chooses a colour or style. Use when a seller wants variation photos, or says the photo does not match the chosen option…
  • plan-options: Plan how to set up product choices on Etsy: what should be a variation, what personalization, and what a separate listing. Use when a seller has many sizes, colours or custom choices, hits the variati…
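
The ideas behind change-option-prices and check-options can be sketched on a small in-memory grid: one update that targets an option, a combination or every row, and one check for sold-out rows and odd prices. The row fields, function names, values and the "more than twice or less than half the median price" rule are assumptions for illustration, not how the plugin itself works.

```python
from decimal import Decimal
from statistics import median


# Hypothetical helpers and row fields, not the plugin's or Etsy's API.
def update_rows(grid, match, **changes):
    """Apply changes to every row whose fields equal all entries in match."""
    for row in grid:
        # An empty match selects the whole grid, since all([]) is True.
        if all(row[key] == value for key, value in match.items()):
            row.update(changes)


def check_rows(grid, ratio=Decimal(2)):
    """Return a message for each sold-out row and each price outlier."""
    typical = median(row["price"] for row in grid)
    problems = []
    for row in grid:
        label = f"{row['size']} / {row['colour']}"
        if row["stock"] == 0:
            problems.append(f"{label}: sold out")
        # Assumed rule: flag prices more than ratio times away from the median.
        if row["price"] > typical * ratio or row["price"] < typical / ratio:
            problems.append(f"{label}: odd price {row['price']}")
    return problems


# Made-up example values, including a misplaced decimal point in the last row.
grid = [
    {"size": "S", "colour": "red", "price": Decimal("20.00"), "stock": 5},
    {"size": "S", "colour": "blue", "price": Decimal("20.00"), "stock": 0},
    {"size": "L", "colour": "red", "price": Decimal("22.50"), "stock": 3},
    {"size": "L", "colour": "blue", "price": Decimal("225.00"), "stock": 3},
]

before = check_rows(grid)
print(before)  # ['S / blue: sold out', 'L / blue: odd price 225.00']

update_rows(grid, {"size": "L", "colour": "blue"}, price=Decimal("22.50"))  # one combination
update_rows(grid, {"colour": "blue"}, stock=10)  # one option

after = check_rows(grid)
print(after)  # []
```

The median is used here because a single mistyped price shifts it far less than it would shift the mean.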