Vasara

Search case law and legislation across Lithuania and the EU, with verifiable citations.

Vasara gives Claude direct access to Lithuania's primary legal sources, with citations it can verify.

Search Lithuanian legislation, EU regulations and directives, and case law from Lithuania's Constitutional Court, Supreme Court, and Supreme Administrative Court, as well as the Court of Justice of the European Union (CJEU) and the European Court of Human Rights (ECtHR). Look up a decision by case number, search by topic, pull specific passages from long documents, or check guidance from state authorities and municipalities.

Read-only: the plugin doesn't create, edit, or submit anything. Requires a free or paid Vasara account.

Tools

  • get-court-case-by-case-number
  • get-legal-research-instructions
  • search-case-law
  • search-chunks-from-court-case-by-number
  • search-chunks-from-document-by-id
  • search-chunks-from-document-by-title
  • search-echr-judgments
  • search-laws
  • search-legal-acts
  • search-legal-sources
  • search-municipalities-documents
  • search-organization-documents
  • search-organization-websites
  • search-specific-court-case-law
  • get-insight-grid-snapshot
  • get-project-document-content
  • get-project-documents-list
  • list-project-insight-grids
  • calculate-insight-grid
  • query-insight-grid-cells
  • select-project-or-grid

Only use plugins from developers you trust. Anthropic does not control which tools developers make available and cannot verify that they will work as intended or that they won’t change.

Vercel

Analyze, debug, and manage projects and deployments

By Vercel

Context7

Up-to-date docs for LLMs and AI code editors

By Context7

Stripe

Payment processing and financial infrastructure tools

By Stripe

Microsoft Learn

Search trusted Microsoft docs to power your development

By Microsoft

CoCounsel Legal

Thomson Reuters CoCounsel Legal, in Claude

By Thomson Reuters

Midpage Legal Research

Research US case law, statutes, and regulations, plus live dockets from federal and state courts.

By Midpage
