Ideals

Search, manage, and update your Ideals project from Claude

Run your Ideals data room from Claude: build project structures, manage users, search and summarise documents, track project activity, and more. Do it all through natural conversation, without compromising on security or switching tools.

Tools

  • add_users_to_project
  • answer_question
  • ask_question
  • cancel_closure_schedule
  • close_project
  • copy_documents
  • create_folder
  • create_folders
  • create_group
  • create_project
  • delete_documents
  • delete_documents_from_recycle_bin
  • delete_groups
  • delete_users
  • download_file
  • export_activity_logs
  • export_document_index
  • get_activity_logs
  • get_attributes
  • get_corporate_accounts
  • get_current_user
  • get_document_summary
  • get_folder_documents
  • get_group_details

Only use plugins from developers you trust. Anthropic does not control which tools developers make available and cannot verify that they will work as intended or that they won’t change.

Other plugins

Google Drive

Search, read, and upload files instantly

By Google

Microsoft 365

Access SharePoint, OneDrive, Outlook, and Teams directly in Claude

By Anthropic

Slack

Auto-connect

Send messages, create canvases, and fetch Slack data

By Slack

Notion

Auto-connect

Connect your Notion workspace to search, update, and power workflows across tools

By Notion

Atlassian

Auto-connect

Search, read, and update Jira, Confluence, Bitbucket, Loom, and other Atlassian apps with your existing Atlassian permissions

By Atlassian

Linear

Auto-connect

Manage issues, projects, and team workflows in Linear

By Linear (Linear Orbit, Inc.)
