Velocity for Shopify

Velocity is a Shopify app for B2B brands that sell through sales reps, and it calculates commission on every order. This plugin lets you manage sales reps, teams, customer ownership, and commissions in Velocity for your Shopify store. Use it to add and update reps, give them Rep Portal access, assign customers and companies to them, set up commission programs, and find commissions by rep, order, or date range.

What’s included

Velocity (Connector): connects to api.velocity.shop

Other plugins

HubSpot

Auto-connect

CRM context for every answer, insight, and action.

Small Business

Pre-built small business workflows to help you run and grow your business. Supports most of the tools you already use. You approve every step that touches money or customers. Install it, then ask Claude to help you get onboarded.

Shopify

Build, manage, and analyze your Shopify store.

monday.com

Auto-connect

Project management and CRM from monday.com, covering projects, tasks, portfolios, boards, workflows, milestones, dependencies, forms, dashboards, cross-project portfolio status, and critical paths.

[Retiring] Intuit QuickBooks

Retiring January 2027. Send QuickBooks invoices, estimates, and payment links; get reports, bills, customers, leads, payroll, benchmarks, and loans. Move to Intuit QuickBooks to keep working in Claude.

Atlassian

Auto-connect

Search, read, and update Jira, Confluence, Bitbucket, Loom, and other Atlassian apps with your existing Atlassian permissions.
