Vendr Software Pricing Tools

Model Context Protocol tools for Vendr software pricing insights. Get price estimates, company information, and product catalog data.

Tools

  • searchCompaniesAndProducts
  • getCustomPriceEstimate
  • getNegotiationInsights
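
A Model Context Protocol client invokes a tool by sending a JSON-RPC 2.0 request with the method tools/call. The following is a minimal sketch of how such a request might be built for the tools listed here. Only the three tool names come from this listing; the helper build_tool_call is hypothetical, and the arguments are left empty, since the listing does not publish the tools' input schemas.

```python
import json

# Tool names as they appear in this listing.
VENDR_TOOLS = (
    "searchCompaniesAndProducts",
    "getCustomPriceEstimate",
    "getNegotiationInsights",
)


def build_tool_call(request_id: int, name: str, arguments: dict) -> str:
    """Hypothetical helper: serialize a tools/call request as JSON-RPC 2.0."""
    # Reject names that are not in the listing before anything is sent.
    if name not in VENDR_TOOLS:
        raise ValueError(f"unknown tool: {name}")
    message = {
        "jsonrpc": "2.0",
        "id": request_id,
        "method": "tools/call",
        "params": {"name": name, "arguments": arguments},
    }
    return json.dumps(message)


# Arguments are left empty here; fill them in from the tool's input schema.
request = build_tool_call(1, "searchCompaniesAndProducts", {})
print(request)
```

This sketch only builds the message and does not send it. The actual argument names would come from the input schema the server returns for each tool in response to a tools/list request.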

Only use plugins from developers you trust. Anthropic does not control which tools developers make available and cannot verify that they will work as intended or that they won’t change.
