Vercel

Build and deploy web apps and agents

  • Installs: 227,688

Deploy and manage your applications on Vercel directly from Claude Code. This plugin connects Vercel's deployment platform to your development workflow, so you can deploy to production, monitor logs in real time, and configure projects without leaving your coding environment.

Key features include one-command production deployments, live log streaming with the --follow flag for debugging, and project setup that covers environment variable management. The plugin handles Vercel CLI authentication and project linking automatically.
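
To show what live log streaming involves, here is a minimal sketch that reads a command's output line by line and surfaces matches as they arrive. It is not the plugin's implementation. The helper names (logs_command, stream_matching) and the "error" filter are hypothetical, and it assumes --follow is passed to the Vercel CLI's logs command with a deployment URL; flag support may vary by CLI version. The demo uses a local stand-in process with made-up output, so it runs without Vercel installed.

```python
import subprocess
import sys
from collections.abc import Iterator


def logs_command(deployment_url: str) -> list[str]:
    # Hypothetical helper. Assumption: the installed Vercel CLI accepts
    # --follow on its logs command.
    return ["vercel", "logs", deployment_url, "--follow"]


def stream_matching(cmd: list[str], needle: str = "error") -> Iterator[str]:
    """Hypothetical helper: yield output lines containing needle (case-insensitive)."""
    with subprocess.Popen(
        cmd,
        stdout=subprocess.PIPE,
        stderr=subprocess.STDOUT,  # merge both streams into one pipe
        text=True,
    ) as proc:
        try:
            # Lines are handled as they are read, not after the process exits.
            for line in proc.stdout:
                if needle.lower() in line.lower():
                    yield line.rstrip("\n")
        finally:
            # A followed stream may keep running, so stop it when the caller is done.
            proc.terminate()


if __name__ == "__main__":
    # Stand-in process with made-up output; not real Vercel logs.
    demo = [sys.executable, "-c", "print('ready'); print('Error: timeout')"]
    for hit in stream_matching(demo):
        print(hit)
```

To try it against a real deployment, pass logs_command(your_url) in place of demo. A generator suits this case because a followed stream has no fixed end, so waiting for the full output could block indefinitely.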

How to use: Run /vercel-setup to initialize the Vercel CLI and link your project, /deploy to push your application to production, or /vercel-logs to fetch and analyze deployment logs. You can also trigger these actions in plain language, for example "deploy my app to Vercel" or "check my deployment logs".

Other plugins

Frontend Design

Frontend design skill for UI/UX implementation

Superpowers

Core skills library for Claude Code: TDD, debugging, collaboration patterns, and proven techniques

Code Review

Automated code review for pull requests using multiple specialized agents with confidence-based scoring

Context7

Upstash Context7 MCP server for up-to-date documentation lookup. Connects to Context7's hosted remote MCP server (https://mcp.context7.com/mcp) to pull version-specific documentation and code examples directly from source repositories into your LLM context. No local Node.js or npx is required. Authenticate with Context7 when prompted.

Code Simplifier

Agent that simplifies and refines code for clarity, consistency, and maintainability while preserving functionality

Playwright

Browser automation and end-to-end testing MCP server by Microsoft. Lets Claude interact with web pages, take screenshots, fill forms, click elements, and run automated browser tests.