Vercel

Analyze, debug, and manage projects and deployments

Vercel MCP is Vercel’s official Model Context Protocol (MCP) server. It lets you search and navigate documentation, manage projects and deployments, and analyze deployment logs, all in one place.

Tools

  • search_vercel_documentation
  • list_projects
  • get_project
  • list_deployments
  • get_deployment
  • get_deployment_events
  • list_teams

Only use plugins from developers you trust. Anthropic does not control which tools developers make available and cannot verify that they will work as intended or that they won’t change.

Supabase

Auto-connect

Manage databases, authentication, and storage

By Supabase

Datadog

Auto-connect

Debug and resolve issues using Datadog telemetry

By Datadog

Netlify

Create, deploy, manage, and secure websites on Netlify

By Netlify

Context7

Up-to-date docs for LLMs and AI code editors

By Context7

Cloudflare

Build websites and applications, and manage your Cloudflare account

By Cloudflare

Sentry

Search, query, and debug errors intelligently

By Sentry.io
