VeriActa

Official EU and national law for AI assistants: cited provisions as in force on any date.

What’s included

  • Veriacta: Connects to veriacta.ai

  • veriacta: Answer questions about the law of European countries and of the EU (today Poland, Spain, Germany, Denmark, the Netherlands, Ireland, Finland, France, Sweden, Italy, Czechia, Estonia, Slovakia, Luxembo…

Vercel

Auto-connect

Analyze, debug, and manage projects and deployments

Context7

Up-to-date docs for LLMs and AI code editors

Stripe

Payment processing and financial infrastructure tools

Litigation Legal

Manages the litigation portfolio (matters, deadlines, holds, demands, outside counsel) and does the work: claim charts (patent and civil), chronologies, depo prep, privilege logs, and brief drafting. Adapts to how you practice litigation: in-house, firm, or solo.

CoCounsel Legal

CoCounsel Legal delivers comprehensive Westlaw Deep Research reports with inline, linked citations to Westlaw and Practical Law sources.

Regulatory Legal

Watches regulatory feeds, diffs new rules against your policy library, tracks comment deadlines and open gaps, and writes the digest your team reads Monday morning.
