Verisk Underwriting Intelligence

Ask questions. Get underwriting insights from Verisk.

Verisk Underwriting Intelligence brings select Verisk underwriting content, insights, workflows, and functionality into Claude for authorized customers. Designed for underwriters, actuaries, product teams, and other insurance professionals, it lets users explore information, analyze risk, and support underwriting decisions through natural-language conversation.

Tools

  • iso_losscost_activity_get
  • iso_losscost_experienceindex_get
  • iso_losscost_indications_get
  • iso_visualizer_skill_include
  • iso_premium_audit_advisory_get

Only use plugins from developers you trust. Anthropic does not control which tools developers make available and cannot verify that they will work as intended or that they won’t change.

Intuit QuickBooks

Categorize bank transactions, reconcile accounts, send invoices, and run reports with QuickBooks in Claude.

By Intuit QuickBooks

Intuit Accountant Suite (Beta)

Categorize, reconcile, close, and report on QuickBooks client books. Built for accounting and bookkeeping firms.

By Intuit QuickBooks

Polywhaler

Whale trades, trade scores, and Smart Money rankings for Polymarket and Kalshi, so Claude can research prediction-market flow for you.

By Polywhaler

Pennylane

Ask Claude about your Pennylane data (read-only): invoices, bank transactions, ledger, financial statements, and VAT.

By Pennylane

AnythingMCP

Connect Claude to SAP, weclapp, DATEV, Odoo, Etsy, Shopware, Billbee, Sendcloud, Deutsche Bahn, Telegram, Bundesbank, and 180+ business APIs, or turn any REST, SOAP, GraphQL, or SQL API into MCP tools.

By helpcode.ai

Gemini

Connect AI assistants to live crypto markets, prediction markets, and your trading accounts, all through our secure, read-only plugin.

By Gemini Space Station, LLC
