Verisk XactRestore

Natural-language estimating for XactRestore

Connect Claude to Verisk’s XactRestore so restoration and remodeling professionals can build and refine estimates by describing the work to be done. Drawing on Xactware’s pricing and material data, Claude can create rooms, add and adjust line items, apply Quick Estimates, and surface pricing details inside trusted XactRestore workflows, while contractors stay in control of every change. Estimating becomes faster, more intuitive, and easier to review, so teams spend less time wrestling with software and more time helping homeowners.

Tools

  • SearchRemodRestorationRoofingJobs
  • GetRemodRestorationRoofingJobDetails
  • GetRemodRestorationRoofingOptionDetails
  • SearchRemodRestorationProjects
  • CreateRemodRestorationProject
  • SearchEstimateGroupsRoomsAreas
  • CreateEstimateRoomOrArea
  • UpdateEstimateRoomOrArea
  • DuplicateEstimateRoomOrArea
  • ArchiveEstimateRoomsOrAreas
  • SearchConstructionLineItemsCatalog
  • GetConstructionLineItemPricing
  • SearchConstructionLineItemsInGroup
  • AddConstructionLineItemsToEstimate
  • UpdateConstructionEstimateLineItems
  • ArchiveConstructionEstimateLineItems
  • GetConstructionLineItemAvailableActivities
  • GetCompany
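
Judging by their names, the tools fall into two groups: lookups (Search, Get) and changes (Create, Update, Duplicate, Archive, Add). The following is a minimal sketch of one way a client could use that split to keep a contractor in control of each change. The helpers `changes_data`, `approved_steps`, and `approve`, along with the order of the sample plan, are hypothetical. Only the tool names come from the list, and no real tool is called.

```python
from typing import Callable

# This sketch lets tools whose names start with these prefixes run without a prompt.
LOOKUP_PREFIXES = ("Search", "Get")


def changes_data(tool: str) -> bool:
    """Hypothetical helper: treat any tool without a lookup prefix as a change."""
    return not tool.startswith(LOOKUP_PREFIXES)


def approved_steps(plan: list[str], approve: Callable[[str], bool]) -> list[str]:
    """Hypothetical helper: return the steps that may run, stopping at the first rejected change."""
    allowed = []
    for tool in plan:
        # Lookups pass without a prompt; changes need explicit approval.
        if changes_data(tool) and not approve(tool):
            break  # later steps may depend on the rejected one, so stop here
        allowed.append(tool)
    return allowed


# Hypothetical plan for "add a room and price its line items" (order is assumed).
plan = [
    "SearchRemodRestorationProjects",
    "CreateEstimateRoomOrArea",
    "SearchConstructionLineItemsCatalog",
    "GetConstructionLineItemPricing",
    "AddConstructionLineItemsToEstimate",
]

# Stand-in for a contractor who approves the new room but not the line items.
steps = approved_steps(plan, approve=lambda tool: tool == "CreateEstimateRoomOrArea")
print(steps)
```

Treating every unrecognized prefix as a change is the cautious default: if a new tool appears later, it prompts for approval instead of running unreviewed.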

Only use plugins from developers you trust. Anthropic does not control which tools developers make available and cannot verify that they will work as intended or that they won’t change.

Other plugins

Trussi AI

Bring your Trussi roofing CRM into Claude: find projects and customers, track your pipeline and schedules, pull dashboards and reports, and log updates without leaving the chat.

By Trussi AI

Google Drive

Search, read, and upload files instantly

By Google

Gmail

Draft replies, summarize threads, and search your inbox

By Google

Google Calendar

Manage your schedule and coordinate meetings effortlessly

By Google

Microsoft 365

Access SharePoint, OneDrive, Outlook, and Teams directly in Claude

By Anthropic

Canva

Search, create, autofill, and export Canva designs

By Canva
