Verity by Codacy

A pair programmer for coding agents. Verity works alongside the agent, catches logic errors, intent gaps and security flaws before the code reaches Git, and hands the fix back. For logic where the order of events matters, such as payments and authentication, formal verification searches for the event sequence that breaks your rule, and a bug blocks the change only if Verity reproduces it on the real code. What it catches feeds a knowledge base that the next session builds on.
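
The "search for a breaking sequence, then reproduce it" idea can be sketched in a few lines. This is a minimal sketch that assumes a bounded breadth-first search over a small state model; the listing does not say which verification technique Verity uses. The payment events, the rule "never refund more than was captured", and every name in the block (Payment, model_step, counterexamples, blocking_bug) are hypothetical.

```python
from collections import deque

EVENTS = ("authorize", "capture", "refund")  # hypothetical event alphabet


def model_step(state, event):
    """Abstract model: return the next state, or None if the event is not enabled."""
    authorized, captures, refunds = state
    if event == "authorize":
        return (True, captures, refunds)
    if event == "capture" and authorized and captures == 0:
        return (authorized, 1, refunds)
    if event == "refund" and captures > 0:
        return (authorized, captures, refunds + 1)
    return None


def counterexamples(max_depth=6):
    """Yield event sequences that break the rule in the model, shortest first."""
    start = (False, 0, 0)
    queue, seen = deque([(start, [])]), {start}
    while queue:
        state, trace = queue.popleft()
        if state[2] > state[1]:  # rule broken: more refunds than captures
            yield trace
            continue
        if len(trace) == max_depth:
            continue  # bound reached, stop expanding this branch
        for event in EVENTS:
            nxt = model_step(state, event)
            if nxt is not None and nxt not in seen:
                seen.add(nxt)
                queue.append((nxt, trace + [event]))


class Payment:
    """Hypothetical stand-in for the real code under review."""

    def __init__(self):
        self.authorized, self.captured, self.refunded = False, 0, 0

    def authorize(self):
        self.authorized = True

    def capture(self):
        if self.authorized and self.captured == 0:
            self.captured = 100

    def refund(self):
        if self.captured > 0:  # deliberate bug: ignores earlier refunds
            self.refunded += self.captured


class FixedPayment(Payment):
    def refund(self):
        if self.captured > self.refunded:  # refund only what is outstanding
            self.refunded = self.captured


def blocking_bug(factory):
    """Return the first model counterexample that also fails on the real code."""
    for trace in counterexamples():
        payment = factory()
        for event in trace:
            getattr(payment, event)()  # replay the event on the implementation
        if payment.refunded > payment.captured:
            return trace
    return None


print(blocking_bug(Payment))       # ['authorize', 'capture', 'refund', 'refund']
print(blocking_bug(FixedPayment))  # None
```

The replay step filters out false alarms: the model allows a double refund in both cases, but only the implementation that actually performs one yields a blocking result.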

What’s included

  • analyze: Run an independent AI review of the current change on demand (a second opinion on quality, security, and whether the code matches its stated intent). Use when the user asks to review, check, or analyz…
  • feedback: Send the user's feedback about Verity to the Verity team, verbatim. Use only when the user explicitly asks to send feedback.
  • init: Set Verity up in this project: ask the setup questions in the session (sign in, and the Standard: use the team's, or write project rules from a repo profile), sign in, and run the install with those a…
  • insights: Report project quality metrics from accumulated run data, and manage the Standard's evolution suggestions. Use when the user asks for quality trends or metrics, or whether the Standard should change.
  • learn: View and manage the durable project knowledge Verity has accumulated (decisions, patterns, gotchas, and conventions extracted from past analysis runs). Use when the user asks what Verity has learned,…
  • memory: Browse, query, and extend the project knowledge graph at .verity/memory/ (typed nodes and edges covering decisions, patterns, security constraints, and gotchas). Use to pull prior context on files you…
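
To illustrate what a graph of typed nodes and edges can look like, here is a minimal in-memory sketch. The node types follow the memory entry above, but the extra "file" type, the "applies_to" edge, the sample entries and all class and method names are assumptions; the actual format stored in .verity/memory/ is not described here.

```python
from dataclasses import dataclass, field

# "file" is an assumed extra type so knowledge can be attached to paths.
NODE_TYPES = {"decision", "pattern", "security_constraint", "gotcha", "file"}


@dataclass(frozen=True)
class Node:
    id: str
    type: str
    text: str


@dataclass
class KnowledgeGraph:
    """Hypothetical structure, not Verity's on-disk schema."""

    nodes: dict = field(default_factory=dict)  # node id -> Node
    edges: list = field(default_factory=list)  # (source id, relation, target id)

    def add_node(self, node):
        if node.type not in NODE_TYPES:
            raise ValueError(f"unknown node type: {node.type}")
        self.nodes[node.id] = node

    def add_edge(self, source, relation, target):
        # Reject dangling edges so every query result resolves to a node.
        if source not in self.nodes or target not in self.nodes:
            raise KeyError("both endpoints must exist")
        self.edges.append((source, relation, target))

    def context_for(self, path):
        """Return the nodes linked to a file by an 'applies_to' edge."""
        return [
            self.nodes[source]
            for source, relation, target in self.edges
            if relation == "applies_to" and target == path
        ]


# Sample entries, invented for illustration only.
graph = KnowledgeGraph()
graph.add_node(Node("src/pay.py", "file", "payment handlers"))
graph.add_node(Node("c1", "security_constraint", "never refund more than was captured"))
graph.add_node(Node("g1", "gotcha", "webhooks can arrive twice"))
graph.add_edge("c1", "applies_to", "src/pay.py")
graph.add_edge("g1", "applies_to", "src/pay.py")

print([n.id for n in graph.context_for("src/pay.py")])  # ['c1', 'g1']
```

Typing the nodes lets a later session filter what it retrieves, for example only the security constraints for a file.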

Hooks, by event:

  • PostCompact: Runs after a conversation is compacted
  • PreToolUse: Runs before a tool call
  • SessionEnd: Runs when a session ends
  • SessionStart: Runs when a session starts
  • Stop: Runs when Claude finishes responding
  • UserPromptSubmit: Runs when a prompt is submitted
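
One way a PreToolUse hook could stop a flaw before it reaches Git is to intercept the commit command. This is a minimal sketch, assuming the Claude Code hook convention of a JSON payload on stdin (with tool_name and tool_input fields) and exit code 2 to block the call and return stderr to Claude. The listing does not say what Verity's own hooks do; run_hook, the review callback and the sample finding are hypothetical.

```python
import io
import json
import re

# Simplified match: it misses forms such as "git -C some/dir commit".
GIT_COMMIT = re.compile(r"\bgit\s+commit\b")


def run_hook(stdin, stderr, review):
    """Return 2 to block a commit that has findings, 0 to let the call proceed."""
    payload = json.load(stdin)  # assumed payload shape, see the note above
    if payload.get("tool_name") != "Bash":
        return 0
    command = payload.get("tool_input", {}).get("command", "")
    if not GIT_COMMIT.search(command):
        return 0
    findings = review()  # hypothetical reviewer returning a list of messages
    if not findings:
        return 0
    for finding in findings:
        print(finding, file=stderr)  # hand the findings back to the agent
    return 2


def bash_payload(command):
    """Build an in-memory stdin stream for a Bash tool call."""
    data = {"tool_name": "Bash", "tool_input": {"command": command}}
    return io.StringIO(json.dumps(data))


errors = io.StringIO()
code = run_hook(bash_payload("git commit -m fix"), errors, lambda: ["double refund"])
print(code, errors.getvalue().strip())  # 2 double refund
```

A real hook script would pass sys.stdin and sys.stderr and exit with the returned code. Taking the streams as parameters keeps the decision logic testable without a live session.
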