Versine

Send, request, and split money with friends from within Claude. You approve every payment in the Versine app.

Versine lets Claude handle everyday money with the people you know: settle up after dinner, ask a friend to pay you back, or set up a payment that repeats every month.

Claude can check your balance and recent activity, find a contact, and draft a payment or a request. Nothing leaves your account until you review it and approve it with your passkey in the Versine app. You choose what Claude may do through fine-grained permissions that you set in the app settings.
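This draft-then-approve flow can be pictured with a minimal sketch. It shows that drafting depends on a permission you grant and that the balance changes only after your approval. Every name in it (Account, Payment, draft_payment, approve, the "draft_payment" permission) is hypothetical and is not Versine's API, and a plain boolean stands in for the passkey check.

```python
from dataclasses import dataclass, field
from enum import Enum


class Status(Enum):
    DRAFT = "draft"
    SENT = "sent"


@dataclass
class Payment:  # hypothetical model, not Versine's API
    to: str
    cents: int  # integer cents avoid floating-point rounding
    status: Status = Status.DRAFT


@dataclass
class Account:  # hypothetical model, not Versine's API
    balance_cents: int
    permissions: set = field(default_factory=set)  # chosen by the user

    def draft_payment(self, to: str, cents: int) -> Payment:
        """Claude's side: create a draft without touching the balance."""
        if "draft_payment" not in self.permissions:  # assumed permission name
            raise PermissionError("drafting payments is not allowed")
        if cents <= 0:
            raise ValueError("amount must be positive")
        return Payment(to, cents)

    def approve(self, payment: Payment, passkey_ok: bool) -> None:
        """User's side: the only step that moves money."""
        if not passkey_ok:  # assumption: stand-in for real passkey verification
            raise PermissionError("passkey approval required")
        if payment.status is not Status.DRAFT:
            raise ValueError("payment was already sent")
        if payment.cents > self.balance_cents:
            raise ValueError("insufficient balance")
        self.balance_cents -= payment.cents
        payment.status = Status.SENT


account = Account(balance_cents=10_000, permissions={"draft_payment"})
payment = account.draft_payment("Sam", 2_500)
balance_after_draft = account.balance_cents  # still 10_000
account.approve(payment, passkey_ok=True)
balance_after_approval = account.balance_cents  # now 7_500
```

Keeping the two steps separate means that, in this sketch, a mistaken draft costs nothing: it stays a draft until you approve it.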

Tools

  • add_contact
  • ask_to_settle
  • ask_to_settle_group
  • cancel_request
  • find_contact
  • get_balance
  • get_gifts
  • get_permissions
  • get_request_approval
  • get_status
  • list_activity
  • list_contacts
  • list_my_actions
  • list_request_schedules
  • list_scheduled_settle_ups
  • pause_scheduled_settle_up
  • schedule_request
  • schedule_settle_up
  • settle_up
  • settle_up_group
  • stop_request_schedule
  • submit_feedback
  • update_contact

Only use plugins from developers you trust. Anthropic does not control which tools developers make available and cannot verify that they will work as intended or that they won’t change.

Other plugins

Wispr Flow

Auto-connect

Your meetings, notes, and tasks from Wispr Flow, now native context for Claude.

Notion

Auto-connect

Connect your Notion workspace to search, update, and power workflows across tools.

Atlassian

Auto-connect

Search, read and update Jira, Confluence, Bitbucket, Loom and other Atlassian apps with your existing Atlassian permissions.

HubSpot

Auto-connect

CRM context for every answer, insight, and action.

Linear

Auto-connect

Manage issues, projects, and team workflows in Linear.

Granola

Auto-connect

The AI notepad for meetings, now in Claude. Ask about your notes, transcripts and meeting context.
