Versori Skills

  • Made by Versori
  • Installs: 240

Skills for building data integrations with the Versori platform and the versori-run SDK. Claude can bootstrap projects, configure systems and connections, generate type-safe TypeScript workflows, validate them locally with Deno, and deploy to production. The approach is research-first: Claude gathers the relevant API documentation and grounds the code it generates in that material.
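
To give a rough sense of what a type-safe workflow grounded in API documentation can look like, here is a minimal sketch in plain TypeScript. It does not use the versori-run SDK and is not the code these skills generate. Every name in it (`SourceOrder`, `TargetInvoice`, `Step`, `chain`, the field names, and the sample payload) is hypothetical, standing in for shapes one might transcribe from two systems' API docs.

```typescript
// Hypothetical record shapes, as if transcribed from each system's API docs.
interface SourceOrder {
  id: string;
  total_cents: number;
  currency: string;
}

interface TargetInvoice {
  externalId: string;
  amount: number;
  currency: string;
}

// Hypothetical step abstraction (not the versori-run API).
type Step<I, O> = (input: I) => O;

// Composes two steps; the compiler rejects the call unless the first
// step's output type is accepted as the second step's input.
function chain<A, B, C>(first: Step<A, B>, second: Step<B, C>): Step<A, C> {
  return (input) => second(first(input));
}

// Checks an untrusted payload at runtime, since static types alone
// cannot guarantee what a remote API actually sends.
const parseOrder: Step<unknown, SourceOrder> = (raw) => {
  if (typeof raw !== "object" || raw === null) {
    throw new TypeError("expected an object payload");
  }
  const { id, total_cents, currency } = raw as Record<string, unknown>;
  if (
    typeof id !== "string" ||
    typeof total_cents !== "number" ||
    typeof currency !== "string"
  ) {
    throw new TypeError("payload does not match the documented order shape");
  }
  return { id, total_cents, currency };
};

// Maps the source shape to the target shape.
// Assumption: the currency has two decimal places (100 cents per unit).
const toInvoice: Step<SourceOrder, TargetInvoice> = (order) => ({
  externalId: order.id,
  amount: order.total_cents / 100,
  currency: order.currency.toUpperCase(),
});

const workflow = chain(parseOrder, toInvoice);

// Hypothetical sample payload for a local dry run.
const invoice = workflow({ id: "ord_1", total_cents: 1250, currency: "usd" });
console.log(JSON.stringify(invoice));
// prints {"externalId":"ord_1","amount":12.5,"currency":"USD"}
```

Assuming the file is saved as `workflow.ts` (a hypothetical name), `deno check workflow.ts` type-checks it and `deno run workflow.ts` executes the dry run. The type check catches mismatched steps before deployment, while the parsing step catches payloads that drift from the documented shape.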

Google Drive

Search, read, and upload files instantly

Gmail

Draft replies, summarize threads, and search your inbox

Google Calendar

Manage your schedule and coordinate meetings effortlessly

Microsoft 365

Access SharePoint, OneDrive, Outlook, and Teams directly in Claude

Canva

Auto-connect

Search, create, autofill, and export Canva designs

Slack

Auto-connect

Send messages, create canvases, and fetch Slack data
