Vertiso Memory

Portable, durable memory for every AI agent you use

Vertiso Memory is a portable, user-owned memory layer for AI agents. Connect it once, and your assistant can capture and recall durable facts, decisions, preferences, and project context across every tool you use, rather than starting from scratch in each new conversation.

It exposes a small, composable toolset over MCP: remember to capture a durable fact, recall for hybrid search with synthesized answers, search for a ranked hybrid record lookup, and get_memory to inspect specific memories. Session tools like hello, handoff, and wrap-up let work continue cleanly across sessions and devices.
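
The listing does not say how hybrid ranking works. As a minimal sketch, assuming "hybrid" means merging a keyword ranking with a semantic ranking, one common technique is reciprocal rank fusion (RRF). The function name, the memory IDs, and the constant k = 60 are illustrative assumptions, not Vertiso's implementation.

```python
from collections import defaultdict


def reciprocal_rank_fusion(rankings, k=60):
    """Merge several best-first lists of IDs into one ranked list.

    Hypothetical helper: RRF and k=60 are assumptions, not Vertiso's method.
    """
    scores = defaultdict(float)
    for ranking in rankings:
        for rank, memory_id in enumerate(ranking, start=1):
            # Each list adds 1 / (k + rank), so earlier positions count more.
            scores[memory_id] += 1.0 / (k + rank)
    # Highest score first; ties break on ID so the order is deterministic.
    return sorted(scores, key=lambda m: (-scores[m], m))


# Hypothetical result lists from two independent retrievers.
keyword_hits = ["mem-2", "mem-1", "mem-4"]
semantic_hits = ["mem-3", "mem-2", "mem-1"]

ranked = reciprocal_rank_fusion([keyword_hits, semantic_hits])
print(ranked)  # ['mem-2', 'mem-1', 'mem-3', 'mem-4']
```

RRF uses only rank positions, so keyword and semantic scores never need to share a scale. In this example, the memories found by both retrievers rank above those found by only one.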

Your data is yours. We do not train AI models on your content. Memories are sent to third-party LLM providers solely for retrieval and synthesis, under those providers' standard no-training API terms, and are deletable upon request.

Works with any OAuth-capable MCP client. Connect by adding the server URL; client registration and sign-in happen in the browser, with no API key to paste.
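
Your MCP client handles this flow for you. To show why no API key is needed, here is a minimal sketch using PKCE (RFC 7636). It builds the browser sign-in URL without making network calls. Every URL, the client ID, and the helper names are hypothetical placeholders; a real client discovers the endpoints from server metadata.

```python
import base64
import hashlib
import secrets
from urllib.parse import urlencode

# Hypothetical placeholders, not Vertiso's real endpoints.
SERVER_URL = "https://memory.example.com/mcp"
AUTHORIZE_URL = "https://memory.example.com/authorize"
REDIRECT_URI = "http://127.0.0.1:8765/callback"


def pkce_challenge(verifier):
    """S256 challenge: unpadded base64url of SHA-256(verifier)."""
    digest = hashlib.sha256(verifier.encode("ascii")).digest()
    return base64.urlsafe_b64encode(digest).rstrip(b"=").decode("ascii")


def authorization_url(client_id, verifier, state):
    """URL to open in the browser; it carries the challenge, not the verifier."""
    query = urlencode({
        "response_type": "code",
        "client_id": client_id,
        "redirect_uri": REDIRECT_URI,
        "code_challenge": pkce_challenge(verifier),
        "code_challenge_method": "S256",
        "state": state,
        "resource": SERVER_URL,  # RFC 8707: the server the token is meant for
    })
    return f"{AUTHORIZE_URL}?{query}"


verifier = secrets.token_urlsafe(32)  # 43 characters, the PKCE minimum
state = secrets.token_urlsafe(16)     # echoed back to guard against CSRF
# "client-123" stands in for the client ID.
url = authorization_url("client-123", verifier, state)
print(url)
```

After sign-in, the client exchanges the returned code and the verifier for an access token. An intercepted code is useless without the verifier, so the client needs no long-lived secret.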

Available worldwide except where prohibited by applicable law or unsupported by our service providers.

Tools

  • archive_memory
  • forget
  • get_memory
  • goodbye
  • handoff
  • handoff_resume
  • hello
  • list_recent
  • recall
  • remember
  • search
  • unarchive_memory
  • update_memory
  • whoami

Only use plugins from developers you trust. Anthropic does not control which tools developers make available and cannot verify that they will work as intended or that they won’t change.
