viaNexus vAST

Power AI workflows with viaNexus: a financial data marketplace delivering prices, news, fundamentals, and global macroeconomic data directly from trusted provider partners.

viaNexus is the leading financial data marketplace and fintech infrastructure for AI workflows, offering a single integration for agentic finance, global macro, corporate actions, and equity research. Access real-time and historical stock prices, dividends, stock splits, IPOs, other corporate actions, fundamentals, news, earnings transcripts, index data, estimates, and global macro data, all sourced directly from more than 30 premier institutional data partners (including EIU, MT Newswires, Aiera, BMLL, ExtractAlpha, and IndexOne).

Powered by vAST (viaNexus Agentic Service Technology), our Model Context Protocol (MCP) server delivers an agent-ready financial data layer for LLMs and autonomous AI agents in Claude, Cursor, ChatGPT, and custom Python/TypeScript environments.

Key Features & Capabilities:

Equities, Corporate Actions, Macro & Financial Data: Search and fetch bundled NexusCore reference data alongside premium NexusEdge partner datasets. Query real-time quotes, historical stock prices, corporate events (dividends, splits, spinoffs, IPOs), financial statements, analyst forecasts, news, and EIU global macroeconomic indicators.

Granular Entitlements & Compliance: vAST enforces row-level permissions server-side. Agents automatically discover and query only the datasets your subscription authorizes, which keeps data access within institutional license terms.
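To make server-side, row-level enforcement concrete, here is a minimal sketch, assuming entitlements map each subscriber to datasets and permitted regions. The `Row` fields, the `ENTITLEMENTS` table, the subscriber names, the sample values, and the `discover` and `query` functions are all hypothetical and do not describe vAST's internals.

```python
from dataclasses import dataclass


@dataclass(frozen=True)
class Row:
    """Hypothetical record shape, used only for illustration."""
    dataset: str
    region: str
    value: float


# Assumption: subscriber -> dataset -> regions that subscriber may read.
ENTITLEMENTS = {
    "acme": {"prices": {"US"}},
    "globex": {"prices": {"US", "EU"}, "macro": {"EU"}},
}

# Placeholder rows, not real market data.
ROWS = [
    Row("prices", "US", 1.0),
    Row("prices", "EU", 2.0),
    Row("macro", "EU", 3.0),
]


def discover(subscriber: str) -> list:
    """List only the datasets this subscriber is entitled to see."""
    return sorted(ENTITLEMENTS.get(subscriber, {}))


def query(subscriber: str, dataset: str) -> list:
    """Reject unlicensed datasets, then filter rows before returning them."""
    allowed = ENTITLEMENTS.get(subscriber, {}).get(dataset)
    if allowed is None:
        raise PermissionError(f"{subscriber} is not entitled to {dataset}")
    return [r for r in ROWS if r.dataset == dataset and r.region in allowed]


print(discover("acme"))              # ['prices']
print(len(query("acme", "prices")))  # 1
```

Because the filter runs on the server, unlicensed rows never reach the agent, so compliance does not depend on the prompt or the client behaving correctly.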

Fintech-Grade Machine Auth: Built on OAuth 2.0 (PKCE) with signed software statements, replacing static API keys with short-lived, scoped tokens to eliminate credential leaks in production AI workflows.
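PKCE in general can be sketched with the standard S256 method from RFC 7636: the client keeps a random verifier secret and sends only its SHA-256 challenge in the authorization request. The endpoint URL, client ID, redirect URI, and scope below are hypothetical placeholders, and signed software statements are not shown.

```python
import base64
import hashlib
import secrets
from urllib.parse import urlencode


def make_verifier() -> str:
    """Return a random 43-character URL-safe code verifier."""
    return secrets.token_urlsafe(32)


def s256_challenge(verifier: str) -> str:
    """Compute BASE64URL(SHA256(verifier)) without '=' padding."""
    digest = hashlib.sha256(verifier.encode("ascii")).digest()
    return base64.urlsafe_b64encode(digest).rstrip(b"=").decode("ascii")


def authorization_url(verifier: str, state: str) -> str:
    """Build the authorization request; only the challenge is sent here."""
    params = {
        "response_type": "code",
        "client_id": "example-client",                     # hypothetical
        "redirect_uri": "http://127.0.0.1:8080/callback",  # hypothetical
        "scope": "data.read",                              # hypothetical
        "state": state,
        "code_challenge": s256_challenge(verifier),
        "code_challenge_method": "S256",
    }
    # Hypothetical endpoint, not a viaNexus URL.
    return "https://auth.example.com/authorize?" + urlencode(params)


verifier = make_verifier()
url = authorization_url(verifier, state=secrets.token_urlsafe(16))
```

The client later sends the original verifier when it exchanges the authorization code for a token. An intercepted code cannot be redeemed without that verifier.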

Zero-Redeploy Dataset Upgrades: Connect once over standard MCP, then expand your stock market, corporate event, and macro data subscriptions from the viaNexus console with no client code changes.
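One way upgrades can avoid a redeploy is for the client to ask the server what is available at run time instead of hardcoding dataset names. A minimal sketch of that pattern follows; `FakeServer`, its methods, and the dataset names are hypothetical stand-ins, not the viaNexus API.

```python
class FakeServer:
    """Hypothetical stand-in for the server-side subscription state."""

    def __init__(self, datasets):
        self._datasets = set(datasets)

    def subscribe(self, dataset: str) -> None:
        """Model a subscription upgrade made in the console."""
        self._datasets.add(dataset)

    def list_datasets(self) -> list:
        return sorted(self._datasets)


def agent_context(server: FakeServer) -> str:
    """Client code: reads the dataset list on every call, hardcodes nothing."""
    return "Available datasets: " + ", ".join(server.list_datasets())


server = FakeServer(["prices"])
before = agent_context(server)
server.subscribe("macro")  # only server-side state changes
after = agent_context(server)

print(before)  # Available datasets: prices
print(after)   # Available datasets: macro, prices
```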

Deliver compliant, normalized stock, corporate action, and financial market data directly to your AI workflows.

Tools

  • current_date
  • get_rule
  • create_rule
  • delete_rule
  • search
  • fetch
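MCP clients discover and invoke tools like these with JSON-RPC 2.0 messages, using the standard `tools/list` and `tools/call` methods. The sketch below only builds the messages and leaves out the transport, authentication, and initialization handshake. The tool name comes from the list above; take each tool's arguments from the schemas returned by `tools/list`.

```python
import itertools
import json

_ids = itertools.count(1)  # unique request IDs within this session


def rpc(method: str, params: dict) -> str:
    """Serialize one JSON-RPC 2.0 request."""
    return json.dumps(
        {"jsonrpc": "2.0", "id": next(_ids), "method": method, "params": params}
    )


def call_tool(name: str, arguments: dict) -> str:
    """Wrap a tool invocation in an MCP tools/call request."""
    return rpc("tools/call", {"name": name, "arguments": arguments})


list_msg = rpc("tools/list", {})
search_args: dict = {}  # fill in from the schema that tools/list returns
search_msg = call_tool("search", search_args)
```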

Only use plugins from developers you trust. Anthropic does not control which tools developers make available and cannot verify that they will work as intended or that they won’t change.

Stripe

Payment processing and financial infrastructure tools

By Stripe

[Retiring] Intuit QuickBooks

Retiring January 2027. Send QuickBooks invoices, estimates, payment links; get reports, bills, customers, leads, payroll, benchmarks and loans. Move to Intuit QuickBooks to keep working in Claude.

By Intuit QuickBooks

Bigdata.com

Financial news, SEC filings, earnings call transcripts, fundamentals, sentiment, market data and stock research for AI, with every answer cited. The sources that move markets.

By RavenPack

PitchBook Premium

PitchBook data, embedded in the way you work.

By PitchBook

Financial Datasets

Access stock market data

By Financial Datasets, Inc.

Quartr

Financial data and AI infrastructure for company research.

By Quartr
