Viator

Book travel experiences around the world

Discover and book unforgettable things to do with the Viator app. Search Viator's catalog of tours, attractions, and experiences in natural language: just tell us where you're going and what interests you, and we will help you explore relevant options quickly. You can narrow results by destination, dates, price range, and category, which makes it easy to move from a broad idea ("things to do in Paris") to options that fit your plans and budget. Each result focuses on practical details, so you can compare experiences without jumping between pages or tabs.

Tools

  • get_experience_details
  • search_experiences

Only use plugins from developers you trust. Anthropic does not control which tools developers make available and cannot verify that they will work as intended or that they won’t change.

Other plugins

Booking.com

Find hotels, homes and more

By Booking BV

Expedia

Plan travel: search flights and hotels with real-time prices and maps

By Expedia Group

Kiwi.com

Search flights in Claude

By Kiwi.com

AccuWeather®

Hyper-local forecasts & alerts

By AccuWeather Inc.

lastminute.com

Search, compare and book flights, dynamic packages (flight + hotel) and hotels across global airlines and hotel suppliers.

By lastminute.com

SlickTrip

Search flights, hotels and seats, then get alerted the moment a price drops.

By SlickTrip
