Vibe AI

Transcripts, summaries, action items, and memos from your Vibe Bot and Vibe Dot meetings

Pull what was said, decided, and assigned in meetings and calls captured with Vibe Bot, Vibe Dot, or the Vibe AI app. Search transcripts across meetings, get the summary and outline for any meeting, find action items and their owners, and look up memos you captured on the go. Ask Claude "What did we decide in Thursday's client call?" and the answer comes from your Vibe AI record.

Tools

  • get_meeting
  • get_meeting_outline
  • get_memo
  • get_summary
  • list_meetings
  • list_memos
  • list_summaries
  • search_meeting_transcript
  • search_meetings
  • search_memos

Only use plugins from developers you trust. Anthropic does not control which tools developers make available and cannot verify that they will work as intended or that they won’t change.

Wispr Flow

Auto-connect

Your meetings, notes, and tasks from Wispr Flow, now available as native context for Claude.

By Wispr Flow

Notion

Auto-connect

Connect your Notion workspace to search, update, and power workflows across tools

By Notion

Atlassian

Auto-connect

Search, read, and update Jira, Confluence, Bitbucket, Loom, and other Atlassian apps with your existing Atlassian permissions.

By Atlassian

HubSpot

Auto-connect

CRM context for every answer, insight, and action

By HubSpot

Linear

Auto-connect

Manage issues, projects, and team workflows in Linear

By Linear (Linear Orbit, Inc.)

Granola

Auto-connect

The AI notepad for meetings, now in Claude. Ask about your notes, transcripts, and meeting context.

By Granola
