Vibe.co

Plan, launch, and measure TV ads wherever you use Claude

TV advertising used to take a big budget and weeks of back-and-forth. With Vibe.co and Claude, it takes a conversation.

Vibe.co is a self-serve streaming TV platform with 500+ premium channels. Connect it to Claude and you can plan, launch, and optimize TV campaigns the same way you'd ask a colleague for help.

Ask a question, get an answer:

"How did my campaigns do last week, and what's driving my CPA?"

"Which channels and creatives are bringing in the most purchases?"

"Which campaigns haven't spent in the last 7 days?"

Go from idea to campaign:

"Create a retargeting campaign for my California site visitors at $200/day, optimized for purchases."

Claude drafts the budget, schedule, audiences, and channels, then attaches your creatives. You review the draft and publish it when you're ready.

What you can do:

• See spend, reach, completion rate, conversions, and return on ad spend (ROAS), broken down by campaign, channel, creative, geography, or device

• Spot what changed so you can act quickly

• Build and edit campaigns and strategies

• Upload video creatives

• Target your own CRM lists, website visitors, lookalike audiences, B2B company lists, or Walmart Audiences

• Browse TV inventory and search locations

• Get answers from the Vibe help center
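
To show how a breakdown like the one in the first bullet can work, here is a minimal sketch that groups rows by one dimension and computes CPA, ROAS, and completion rate. It assumes the common definitions (CPA = spend / conversions, ROAS = revenue / spend, completion rate = completed views / impressions), and Vibe's own definitions may differ. The field names, the helper functions, and the numbers are hypothetical placeholders, not Vibe's schema or real results.

```python
from collections import defaultdict

# Hypothetical rows: field names and values are placeholders, not Vibe data.
rows = [
    {"channel": "channel_a", "device": "tv", "spend": 300.0, "impressions": 10000,
     "completed_views": 9500, "conversions": 10, "revenue": 900.0},
    {"channel": "channel_a", "device": "mobile", "spend": 100.0, "impressions": 10000,
     "completed_views": 8500, "conversions": 10, "revenue": 300.0},
    {"channel": "channel_b", "device": "tv", "spend": 200.0, "impressions": 5000,
     "completed_views": 4000, "conversions": 0, "revenue": 0.0},
]

ADDITIVE = ("spend", "impressions", "completed_views", "conversions", "revenue")


def ratio(numerator, denominator):
    """Return None when the ratio is undefined (zero denominator)."""
    return numerator / denominator if denominator else None


def breakdown(rows, dimension):
    """Sum the additive fields per group, then compute ratios from the totals."""
    totals = defaultdict(lambda: defaultdict(float))
    for row in rows:
        for field in ADDITIVE:
            totals[row[dimension]][field] += row[field]
    # Assumed definitions; the platform may define these metrics differently.
    return {
        group: {
            "spend": t["spend"],
            "cpa": ratio(t["spend"], t["conversions"]),
            "roas": ratio(t["revenue"], t["spend"]),
            "completion_rate": ratio(t["completed_views"], t["impressions"]),
        }
        for group, t in totals.items()
    }


by_channel = breakdown(rows, "channel")
for channel, metrics in by_channel.items():
    print(channel, metrics)
```

The ratios come from summed totals rather than from averaging per-row ratios, which would give small and large rows equal weight. Reach is left out because the same viewer can appear in several rows, so it can't simply be added up.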

You stay in control. Claude sees only the advertisers your Vibe login can access, and new campaigns are saved as drafts. Publishing a campaign, resuming it, or changing its budget always requires your approval before anything goes live or spends money.
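
Those rules amount to an access check plus an approval gate. The sketch below is a rough local model of them, not Vibe's or Claude's actual code: the Campaign class, the action and status names, the run_action function, and the approve callback are all hypothetical.

```python
from dataclasses import dataclass

# Hypothetical action names for the three steps that need approval.
NEEDS_APPROVAL = {"publish", "resume", "change_budget"}


@dataclass
class Campaign:
    """Hypothetical model; new campaigns start as drafts."""
    advertiser: str
    daily_budget: float
    status: str = "draft"


def run_action(campaign, action, accessible, approve, new_budget=None):
    """Apply the action and return True, or return False if the user declines."""
    # The login's advertiser access is checked first.
    if campaign.advertiser not in accessible:
        raise PermissionError(f"no access to {campaign.advertiser}")
    if action not in NEEDS_APPROVAL:
        raise ValueError(f"action not modeled here: {action}")
    if action == "change_budget" and new_budget is None:
        raise ValueError("change_budget needs new_budget")
    # Nothing is modified until the user says yes.
    if not approve(action, campaign):
        return False
    if action == "change_budget":
        campaign.daily_budget = new_budget
    else:
        campaign.status = "live"
    return True


# "example_advertiser" is a placeholder name.
accessible = {"example_advertiser"}
campaign = Campaign("example_advertiser", daily_budget=200.0)

declined = run_action(campaign, "publish", accessible, approve=lambda a, c: False)
status_after_decline = campaign.status  # still "draft"

accepted = run_action(campaign, "publish", accessible, approve=lambda a, c: True)
status_after_accept = campaign.status  # now "live"
```

Asking before any change is made means a declined request leaves the campaign exactly as it was.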

New to Vibe? Create a free account at vibe.co, then connect it to Claude.

Tools

  • create_or_update_campaign
  • get_activity_log
  • get_advertiser_details
  • get_business_rules
  • get_campaign_details
  • get_creative_details
  • get_strategy_details
  • list_advertisers
  • list_campaigns
  • list_company_list_audiences
  • list_creatives
  • list_crm_audiences
  • list_firmographic_audiences
  • list_lookalike_audiences
  • list_strategies
  • list_tv_inventory
  • list_url_matching_audiences
  • prepare_creative_upload
  • query_metrics
  • search_help_center
  • search_locations
  • upload_creative
  • list_public_audiences
  • publish_campaign

Only use plugins from developers you trust. Anthropic does not control which tools developers make available and cannot verify that they will work as intended or that they won’t change.
