Vibe Prospecting

Power your chat with business-to-business (B2B) data to create lead lists, research companies, personalize your outreach, and more.

Search for any company or professional to access emails, phone numbers, roles, growth signals, tech stack details, business events, website changes, and more. Use Vibe Prospecting to **find qualified leads**, **research prospects**, **create personalized outreach**, or **identify talent**, all directly within your chat. It provides fresh, compliant B2B data through a complete enrichment hub.

Google Drive

Search, read, and upload files instantly

Gmail

Draft replies, summarize threads, and search your inbox

Google Calendar

Manage your schedule and coordinate meetings effortlessly

Microsoft 365

Access SharePoint, OneDrive, Outlook, and Teams directly in Claude

Canva

Auto-connect

Search, create, autofill, and export Canva designs

Slack

Auto-connect

Send messages, create canvases, and fetch Slack data
