Viberate music data

Music industry data inside Claude: artists, tracks, festivals, and charts.

Real streaming numbers, social metrics, playlist placements, audience geography, and chart rankings for millions of artists and tracks across Spotify, YouTube, TikTok, Instagram, Deezer, Shazam, and radio.

Tools

  • buy_subscription
  • cancel_subscription
  • get_artist_audience
  • get_artist_chart
  • get_artist_details
  • get_artist_events
  • get_artist_metrics
  • get_artist_spotify_playlists
  • get_artist_top_tracks_by_channel
  • get_artist_tracks
  • get_festival_chart
  • get_festival_details
  • get_festival_lineup
  • get_reference_data
  • get_subscription_status
  • get_track_chart
  • get_track_details
  • get_track_metrics
  • get_track_spotify_playlists
  • manage_subscription
  • search_artists
  • search_festivals
  • search_tracks

Only use plugins from developers you trust. Anthropic does not control which tools developers make available and cannot verify that those tools will work as intended or that they won’t change.
