Video Creation Skills

Branded, narrated videos made by Claude, with word-synced captions: concept explainers; product demos recorded from your web app, macOS app, or terminal; tutorials; launch clips; and 9:16 reels. Builds your brand kit first, narrates with a free local voice by default (paid voices only after you approve the cost), reviews every video against automated quality gates, and exports MP4s.
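
The two checkpoints in that workflow, approving the cost of a paid voice and passing quality gates before export, can be pictured with a minimal sketch. All names here (Voice, Video, pick_voice, failed_gates) and both gates are hypothetical; the plugin's actual checks are not listed here and may differ.

```python
from dataclasses import dataclass
from typing import Callable, Dict, List, Optional


# Hypothetical types, not the plugin's own data model.
@dataclass(frozen=True)
class Voice:
    name: str
    cost_usd: float


@dataclass(frozen=True)
class Video:
    width: int
    height: int
    duration_s: float
    last_caption_end_s: float


FREE_LOCAL = Voice("local", 0.0)


def pick_voice(requested: Optional[Voice], approve: Callable[[float], bool]) -> Voice:
    """Return the requested voice if it is free or approved, else the local one."""
    if requested is None:
        return FREE_LOCAL
    if requested.cost_usd > 0 and not approve(requested.cost_usd):
        return FREE_LOCAL
    return requested


# Assumed example gates for a 9:16 reel; each returns True when the video passes.
REEL_GATES: Dict[str, Callable[[Video], bool]] = {
    "aspect_9_16": lambda v: v.width * 16 == v.height * 9,
    "captions_fit": lambda v: v.last_caption_end_s <= v.duration_s,
}


def failed_gates(video: Video) -> List[str]:
    """Return the names of the gates the video fails; empty means ready to export."""
    return [name for name, check in REEL_GATES.items() if not check(video)]


print(pick_voice(Voice("studio", 1.5), approve=lambda cost: False).name)  # local
print(failed_gates(Video(1080, 1920, 30.0, 29.5)))  # []
```

In this sketch, a declined approval falls back to the free voice, so no cost is incurred without an explicit yes.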

Other plugins

Frontend Design

Frontend design skill for UI/UX implementation

Superpowers

Core skills library for Claude Code: TDD, debugging, collaboration patterns, and proven techniques

Code Review

Automated code review for pull requests using multiple specialized agents with confidence-based scoring
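
With confidence-based scoring, each finding is scored on a 0 to 100 scale and only high-confidence ones are reported, with a default threshold of 80. A minimal sketch of that filter; the Finding type and the report function are this example's own, not the plugin's code.

```python
from dataclasses import dataclass
from typing import Iterable, List


# Example finding record; confidence is on the 0 to 100 scale.
@dataclass(frozen=True)
class Finding:
    agent: str
    path: str
    line: int
    confidence: int


def report(findings: Iterable[Finding], threshold: int = 80) -> List[Finding]:
    """Drop findings that score below the threshold."""
    kept = [f for f in findings if f.confidence >= threshold]
    # Most confident findings come first.
    return sorted(kept, key=lambda f: f.confidence, reverse=True)


sample = [
    Finding("bugs", "app.py", 10, 70),
    Finding("security", "app.py", 10, 90),
    Finding("style", "app.py", 22, 40),
]
print([f.agent for f in report(sample)])  # ['security']
```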

Context7

Upstash Context7 MCP server for up-to-date documentation lookup. Connects to Context7's hosted remote MCP server (https://mcp.context7.com/mcp) to pull version-specific documentation and code examples directly from source repositories into your LLM context. No local Node.js or npx is required. Authenticate with Context7 when prompted.
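
Because the server is remote, a client entry needs only a URL rather than a local command to launch. A minimal sketch that prints such an entry, assuming the mcpServers layout with an http type used by Claude Code's .mcp.json; the server name "context7" and the helper function are illustrative, and only the URL comes from the description.

```python
import json


def remote_server_config(name: str, url: str) -> dict:
    """Hypothetical helper: build an MCP client entry for an HTTP server."""
    # Assumed layout: no "command" key, since nothing is launched locally.
    return {"mcpServers": {name: {"type": "http", "url": url}}}


config = remote_server_config("context7", "https://mcp.context7.com/mcp")
print(json.dumps(config, indent=2))
```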

Code Simplifier

Agent that simplifies and refines code for clarity, consistency, and maintainability while preserving functionality

Playwright

Browser automation and end-to-end testing MCP server by Microsoft. Lets Claude interact with web pages, take screenshots, fill forms, click elements, and run automated browser tests.