Video Editor AI

Clip editing studio: trim and edit a video from your MegaScenes library with cuts, transitions, and effects, then save it as a finished MP4. The initial renderer does not use a generative media model.

What’s included

  • Video Editor AI Megascenes: Connects to megascenes.com

  • library-video-edit: Use when the person wants an edited MP4 made from their own video. Create the finished file with MegaScenes and give them its file link.
  • library-video-edit-megascenes: Use when the person wants an edited MP4 made from their own video. Create the finished file with MegaScenes and give them its file link.

Other plugins

Adobe

Design, combine, and edit with Adobe pro tools

Small Business

Pre-built workflows to help you run and grow your small business. Supports most of the tools you already use. You approve every step that touches money or customers. Install it, then ask Claude to help you get onboarded.

Miro

Access and create new content on Miro boards

Google Drive

Search, read, and upload files instantly

Microsoft 365

Access SharePoint, OneDrive, Outlook, and Teams directly in Claude

Canva

Search, create, autofill, and export Canva designs
