Video Game Studio

Tell Claude your game idea and play it minutes later: a finished browser game with levels, sound and a real ending.

What’s included

video-game-studio (Skill)

Use when someone wants a 2D or 3D game made or improved: a platformer, racing, shooting, puzzle, quiz, card or arcade game, including one meant as a present or for a website. Makes the game look finished.

Other plugins

Figma (Auto-connect)

Generate diagrams and better code from Figma context

Adobe

Design, combine, and edit with Adobe pro tools

Design

Accelerate design workflows from exploration to pixel-perfect specs: critique, design system management, UX writing, accessibility audits, research synthesis, and dev handoff.

Small Business

Pre-built workflows to help you run and grow your small business. Supports most of the tools you already use. You approve every step that touches money or customers. Install it, then ask Claude to help you get onboarded.

Miro

Access and create new content on Miro boards

Google Drive

Search, read, and upload files instantly
