Video Generator

Motion card studio: turn ordered text cards into a finished MP4 with animated titles, accent shapes, and transitions, saved in your MegaScenes library. Cards are rendered locally, without a generative media model.

  • Developer tier: Verified (verified plugins come from developers whose identity Anthropic has verified)
  • Made by MegaScenes

What’s included

  • Video Generator MegascenesappConnects to megascenes.com

  • motion-title-cards: Use when the person wants animated text cards as a finished MP4. Render their supplied titles and supporting sentences with MegaScenes and give them the file link.

Other plugins

Canva

Auto-connect

Search, create, autofill, and export Canva designs

Figma

Auto-connect

Generate diagrams and better code from Figma context

Frontend Design

Frontend design skill for UI/UX implementation

vidIQ

Research and create for YouTube, Instagram & TikTok

Adobe

Design, combine, and edit with Adobe pro tools

Design

Accelerate design workflows: critique, design system management, UX writing, accessibility audits, research synthesis, and dev handoff. From exploration to pixel-perfect specs.
