Video Merger

Video Merger joins 2 to 10 videos from your MegaScenes library into a single MP4, in the order you choose and with optional trimming for each video. It saves the result back to your library and gives you a download link. It can also list the videos in your library and show your account details and credit balance.
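
A minimal sketch of how those merge rules (2 to 10 videos, chosen order, optional trim per video) might be checked before a request is made. `Clip`, its fields, `plan_merge`, the video IDs, and the use of seconds for trim points are all hypothetical. This is not the plugin's or MegaScenes' actual API.

```python
from dataclasses import dataclass
from typing import List, Optional, Tuple

MIN_CLIPS, MAX_CLIPS = 2, 10  # limits stated in the plugin description


@dataclass(frozen=True)
class Clip:
    """Hypothetical description of one library video; times are assumed to be seconds."""
    video_id: str
    duration: float
    start: float = 0.0
    end: Optional[float] = None  # None means "keep until the end of the video"

    def trimmed_length(self) -> float:
        end = self.duration if self.end is None else self.end
        # The trim window must be non-empty and lie inside the video.
        if not 0 <= self.start < end <= self.duration:
            raise ValueError(f"invalid trim range for {self.video_id}")
        return end - self.start


def plan_merge(clips: List[Clip]) -> Tuple[List[str], float]:
    """Hypothetical helper: return the merge order and the total trimmed length."""
    if not MIN_CLIPS <= len(clips) <= MAX_CLIPS:
        raise ValueError(f"need {MIN_CLIPS} to {MAX_CLIPS} videos, got {len(clips)}")
    order = [clip.video_id for clip in clips]  # list order is the merge order
    total = sum(clip.trimmed_length() for clip in clips)
    return order, total


# Hypothetical IDs: a full 10 s clip followed by seconds 5 to 20 of a 30 s clip.
plan = plan_merge([Clip("intro", 10.0), Clip("scene", 30.0, start=5.0, end=20.0)])
print(plan)  # (['intro', 'scene'], 25.0)
```

Keeping the clips in a list preserves the chosen order without needing a separate position field.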

Other plugins

Frontend Design

Frontend design skill for UI/UX implementation

Superpowers

Core skills library for Claude Code: TDD, debugging, collaboration patterns, and proven techniques

Code Review

Automated code review for pull requests, using multiple specialized agents and confidence-based scoring
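
A sketch of confidence-based scoring: each finding is scored on a 0 to 100 confidence scale, and only findings at or above a cutoff are kept. The plugin's default threshold is 80. The `Finding` type and the agent names are hypothetical and are not taken from the plugin.

```python
from dataclasses import dataclass
from typing import List


@dataclass(frozen=True)
class Finding:
    """Hypothetical report from one review agent."""
    agent: str
    path: str
    line: int
    confidence: int  # scale: 0 to 100


def filter_findings(findings: List[Finding], threshold: int = 80) -> List[Finding]:
    """Keep the findings that score at or above the threshold."""
    kept = [f for f in findings if f.confidence >= threshold]
    # Most confident findings come first.
    return sorted(kept, key=lambda f: f.confidence, reverse=True)


# Hypothetical agent names, paths, and scores.
reports = [
    Finding("bugs", "app.py", 12, 85),
    Finding("style", "app.py", 12, 60),
    Finding("style", "util.py", 3, 40),
    Finding("security", "db.py", 7, 95),
]
result = [(f.agent, f.path) for f in filter_findings(reports)]
print(result)  # [('security', 'db.py'), ('bugs', 'app.py')]
```

A higher cutoff surfaces fewer findings, at the cost of possibly hiding real issues that scored low.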

Context7

Upstash Context7 MCP server for up-to-date documentation lookup. Connects to Context7's hosted remote MCP server (https://mcp.context7.com/mcp) to pull version-specific documentation and code examples directly from source repositories into your LLM context. No local Node.js or npx is required. Authenticate with Context7 when prompted.
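
A minimal sketch of what a client entry for a remote MCP server might look like, showing why no local runtime is involved: the entry holds a URL rather than a command to launch. Only the URL comes from the listing. The `mcpServers`, `type`, and `url` keys and the `context7` entry name are assumptions about the client's config format, so check them against your client's documentation.

```python
import json

CONTEXT7_URL = "https://mcp.context7.com/mcp"  # hosted endpoint from the listing

# Assumed schema: key names and the "context7" entry name may differ by client.
config = {
    "mcpServers": {
        "context7": {
            "type": "http",       # assumed label for a remote HTTP transport
            "url": CONTEXT7_URL,  # no local command, so nothing for Node.js or npx to run
        }
    }
}

# Serialize to JSON so the entry can be pasted into a config file.
config_json = json.dumps(config, indent=2)
print(config_json)
```

The sketch stores no credentials, on the assumption that authentication happens through the prompt the listing mentions.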

Code Simplifier

Agent that simplifies and refines code for clarity, consistency, and maintainability while preserving functionality

Playwright

Browser automation and end-to-end testing MCP server by Microsoft. Lets Claude interact with web pages, take screenshots, fill forms, click elements, and run automated browser tests.