Video to Text

Transcribe a video to text and get a clean, readable transcript with times and speakers, in the chat or as a file. Subtitles too, if you ask for them. Attach the video or link to the file.

  • Developer tier: Verified. Verified plugins come from developers whose identity Anthropic has verified.
  • Made by Pagespool

What’s included

  • Pagespool for Video Transcription: Connects to api.pagespool.com

  • video-to-text: Transcribe a video to text, either as a clean transcript with times and speakers or as subtitles (SRT). Use when somebody wants the words of a recording as text, from an attached or linked video or audio file, in…
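
To show how a transcript with times and speakers relates to SRT subtitles, here is a minimal sketch that converts one into the other. It is not Pagespool's code: the Segment type, the helper names, the "Speaker: text" labeling, and the sample lines are all hypothetical.

```python
from dataclasses import dataclass


@dataclass
class Segment:
    """Hypothetical transcript segment (an assumption, not a Pagespool type)."""
    start_ms: int
    end_ms: int
    speaker: str
    text: str


def srt_time(ms: int) -> str:
    """Format milliseconds as an SRT timestamp, HH:MM:SS,mmm."""
    hours, ms = divmod(ms, 3_600_000)
    minutes, ms = divmod(ms, 60_000)
    seconds, ms = divmod(ms, 1_000)
    return f"{hours:02}:{minutes:02}:{seconds:02},{ms:03}"


def to_srt(segments: list) -> str:
    """Render segments as numbered SRT cues separated by blank lines."""
    cues = []
    for index, seg in enumerate(segments, start=1):
        timing = f"{srt_time(seg.start_ms)} --> {srt_time(seg.end_ms)}"
        # Assumption: the speaker is shown as a prefix on the cue text.
        cues.append(f"{index}\n{timing}\n{seg.speaker}: {seg.text}\n")
    return "\n".join(cues)


# Made-up sample transcript, for illustration only.
sample = [
    Segment(0, 2500, "Speaker 1", "Welcome to the show."),
    Segment(2500, 4000, "Speaker 2", "Thanks for having me."),
]
print(to_srt(sample))
```

SRT has no dedicated speaker field, so this sketch folds the speaker name into the cue text.
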

Other plugins

Canva

Auto-connect

Search, create, autofill, and export Canva designs

Figma

Auto-connect

Generate diagrams and better code from Figma context

Frontend Design

Frontend design skill for UI/UX implementation

vidIQ

Research and create for YouTube, Instagram & TikTok

Adobe

Design, combine, and edit with Adobe pro tools

Design

Accelerate design workflows: critique, design system management, UX writing, accessibility audits, research synthesis, and dev handoff. From exploration to pixel-perfect specs.
