VideoDB

Video editing, transcripts, summaries, clips, highlights, Shorts and Reels, subtitles and video search. Answers, summaries and translations come from VideoDB's hosted AI models. The VideoDB server uploads media, creates shareable playback and download links, switches collections between public and private, and sends webhook alerts and feedback. It can also permanently delete media, collections and analysis data. Processing and GPU sandbox compute use account credits. Desktop screen/audio capture requires a…

What’s included

  • screen-recorder: Screen recording and live video with prior notice and consent from affected people. Connect cameras or live streams (RTSP, RTMP, HLS), monitor events and send webhook alerts, search or play back strea…
  • transcribe-video: Transcribe a video or audio file to text. Use when the user wants the transcript of a YouTube video, podcast, interview, lecture, meeting or call recording, voice note or their own file ("transcribe t…
  • vertical-shorts-and-reels: Turn a long video into vertical Shorts, Reels or TikToks, with the moments picked for the user. Use when the user wants the best parts, highlights, funniest moments or strongest hooks found in a podca…
  • video-clips: Cut clips from a video. Use when the user wants a clip of a time range ("cut 1:10 to 1:40", "trim the first 30 seconds"), a highlight reel or supercut of the moments that match what they name ("every…
  • video-editor: Video editing on a timeline. Use when the user wants to edit a video or put one together from their clips, photos and audio ("edit this into a Reel", "merge these clips", "add music and a title", "mak…
  • video-search: Find a moment in a video or ask a question about it. Use when the user wants to search inside a video, a library, or a meeting recording ("find where they talk about pricing", "which scenes show a pho…

  • /clip: Cut a clip or highlight reel from a video. Usage: /videodb:clip <YouTube link, URL or m- id> <mm:ss-mm:ss | "highlights of ...">
  • /find: Find a moment in a video or ask a question about it. Usage: /videodb:find <YouTube link, URL or m- id> <what to look for, or a question>
  • /setup: Set up VideoDB in this project (SDK, API key and the hosted MCP server), then verify the connection.
  • /shorts: Pick the best moments of a long video for vertical Shorts, Reels or TikToks. Usage: /videodb:shorts <YouTube link, URL or m- id> [how many, how long, what kind of moments]
  • /subtitles: Burn subtitles into a video. Usage: /videodb:subtitles <YouTube link, URL or m- id> [style, e.g. "white on black box" or "translate to Spanish"]. For the transcript as text, use /videodb:transcript…
  • /summarize: Summarize or analyze a video. Usage: /videodb:summarize <YouTube link, URL or m- id> [key points | chapters | action items | "scene by scene" | "editing breakdown"]
  • /transcript: Get the transcript of a video or audio file. Usage: /videodb:transcript <YouTube link, URL or m- id> [timestamps | speakers | srt | vtt | "translate to Spanish"]
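
The /clip command above takes either a time range or a quoted description as its second argument. Here is a minimal sketch that builds both forms as text, based only on the usage line. The helper clip_command, the id m-example and the start-before-end check are assumptions for illustration, not part of the plugin.

```python
import re

# Matches the mm:ss-mm:ss form from the usage line.
TIME_RANGE = re.compile(r"(\d{2}):([0-5]\d)-(\d{2}):([0-5]\d)")


def clip_command(source: str, selection: str) -> str:
    """Hypothetical helper: build a /videodb:clip command string."""
    match = TIME_RANGE.fullmatch(selection)
    if match is None:
        # Not a time range, so quote it as a free-text description.
        return f'/videodb:clip {source} "{selection}"'

    start_min, start_sec, end_min, end_sec = map(int, match.groups())
    # Assumed sanity check: the clip must start before it ends.
    if start_min * 60 + start_sec >= end_min * 60 + end_sec:
        raise ValueError(f"start must come before end: {selection}")
    return f"/videodb:clip {source} {selection}"


# "m-example" is a placeholder for a YouTube link, URL or m- id.
print(clip_command("m-example", "01:10-01:40"))
# /videodb:clip m-example 01:10-01:40
print(clip_command("m-example", "highlights of the demo"))
# /videodb:clip m-example "highlights of the demo"
```

The sketch only formats the command text; it does not call VideoDB or use account credits.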