VideoDB

Watch, search, and edit videos with Claude. Find moments by what’s said or shown, then turn them into shareable clips.

VideoDB lets Claude understand what’s said and shown in videos, find matching moments, and turn them into playable clips. Start with a public video link or a video in your VideoDB library. Get answers and summaries backed by playable clips of the relevant moments, ready to watch and share.

Key capabilities:

• **Watch and understand videos:** Get answers and summaries backed by playable clips showing the relevant moments. Analyze scenes, actions, and on-screen text shot by shot, including videos without speech.

• **Find moments and make clips:** Search within a video or across a searchable library by what’s said or shown, cut the matching segments, and combine them into highlight reels, montages, or compilations.

• **Organize footage:** Create shot lists with fields such as location, shot size, subjects, and activities, and find relevant footage across your library.

• **Transcribe and add captions:** Transcribe speech into timestamped text, retrieve transcripts, and add burned-in subtitles.

• **Edit and reframe videos:** Trim footage; add text, images, or existing audio tracks; and reframe for Shorts and Reels. Stream the results or request an MP4 export.

• **Monitor and search live video:** Connect RTSP feeds for continuous analysis and indexing, search recorded moments, and send event alerts to a webhook you configure.

Try asking:

• "Break down this video shot by shot: framing, on-screen text, and pacing."

• "Find where they discuss pricing in this video and combine those moments into one clip."

• "Transcribe this video and add in captions."
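
The pricing request boils down to two steps: find the matching moments, then join them into a list of time ranges to cut. This rough sketch illustrates the idea on a timestamped transcript. It swaps in a plain keyword match for VideoDB’s search, and `Segment`, `find_moments`, the one-second padding, and the sample transcript are all hypothetical rather than part of the connector.

```python
from dataclasses import dataclass


@dataclass(frozen=True)
class Segment:
    """Hypothetical transcript line; times are in seconds."""
    start: float
    end: float
    text: str


def find_moments(segments, keyword, pad=1.0):
    """Return merged (start, end) ranges whose text mentions the keyword."""
    # ASSUMPTION: case-insensitive substring match stands in for real search.
    needle = keyword.lower()
    ranges = sorted(
        (max(0.0, s.start - pad), s.end + pad)  # pad so speech isn't clipped
        for s in segments
        if needle in s.text.lower()
    )
    merged = []
    for start, end in ranges:
        if merged and start <= merged[-1][1]:
            # Overlaps or touches the previous range: extend it.
            merged[-1] = (merged[-1][0], max(merged[-1][1], end))
        else:
            merged.append((start, end))
    return merged


# Made-up transcript, for illustration only.
transcript = [
    Segment(0.0, 4.0, "Welcome to the demo."),
    Segment(4.0, 9.0, "Let's start with pricing."),
    Segment(9.0, 15.0, "Pricing depends on the plan."),
    Segment(40.0, 46.0, "Any questions on pricing?"),
]
print(find_moments(transcript, "pricing"))
# [(3.0, 16.0), (39.0, 47.0)]
```

Merging overlapping ranges before cutting keeps back-to-back mentions in one continuous shot and avoids repeating the same seconds in the combined clip.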

Getting started

Connect your VideoDB account, then share a public video link or ask, "What’s in my VideoDB library?" For files on your computer, upload them at console.videodb.io first. The connector uses browser sign-in; no API key is needed in chat. Processing uses your VideoDB credits.

Tools

  • add_subtitles
  • aggregate_index
  • ask_collection
  • ask_video
  • compile_clips
  • connect_rtstream
  • create_collection
  • create_event
  • create_highlight_clip
  • create_index
  • create_rtstream_alert
  • create_rtstream_index
  • delete_audio
  • delete_collection
  • delete_image
  • delete_index
  • delete_scene_index
  • delete_understanding
  • delete_video
  • download_stream
  • download_timeline_render
  • export_rtstream_recording
  • generate_clip
  • generate_thumbnail

Only use plugins from developers you trust. Anthropic does not control which tools developers make available and cannot verify that they will work as intended or that they won’t change.
