VideoRecompress Studio

Use VideoRecompress Studio on your Windows PC from your AI agent to shrink video files with H.265/AV1 and GPU encoding, either one file or a whole folder at a time. It runs locally on your files.
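
To illustrate what re-encoding one file or a whole folder involves, here is a minimal sketch that uses ffmpeg as a stand-in. It is not the videorecompress CLI and does not show how VideoRecompress Studio works internally. It assumes an ffmpeg build on the PATH that includes the listed encoders, and an NVIDIA card for the GPU path (NVENC, with AV1 only on newer cards). The function names, file names, extension list, and quality values are hypothetical.

```python
import subprocess
from pathlib import Path

# Assumption: ffmpeg stands in for the plugin's own CLI.
# Quality values are illustrative; a lower number means higher quality and larger files.
ENCODERS = {
    ("h265", False): ["-c:v", "libx265", "-crf", "28"],
    ("h265", True): ["-c:v", "hevc_nvenc", "-rc", "vbr", "-cq", "28", "-b:v", "0"],
    ("av1", False): ["-c:v", "libsvtav1", "-crf", "35"],
    ("av1", True): ["-c:v", "av1_nvenc", "-rc", "vbr", "-cq", "35", "-b:v", "0"],
}
VIDEO_SUFFIXES = {".mp4", ".mov", ".mkv", ".avi"}  # hypothetical list


def build_command(src, out_dir, codec="h265", gpu=False):
    """Hypothetical helper: return the ffmpeg arguments for one file."""
    # Keeping the full source name stops clip.mp4 and clip.mov from colliding.
    dst = out_dir / f"{src.name}.{codec}.mkv"
    # -n refuses to overwrite existing output; audio is copied without re-encoding.
    return ["ffmpeg", "-n", "-i", str(src), *ENCODERS[(codec, gpu)],
            "-c:a", "copy", str(dst)]


def plan(source, out_dir, codec="h265", gpu=False):
    """Hypothetical helper: one command for a file, or one per video in a folder."""
    if source.is_dir():
        files = sorted(p for p in source.iterdir()
                       if p.is_file() and p.suffix.lower() in VIDEO_SUFFIXES)
    else:
        files = [source]
    return [build_command(f, out_dir, codec, gpu) for f in files]


def run(commands, out_dir):
    """Hypothetical helper: run each command locally, stopping at the first failure."""
    out_dir.mkdir(parents=True, exist_ok=True)
    for cmd in commands:
        subprocess.run(cmd, check=True)


if __name__ == "__main__":
    # Dry run: print the planned command instead of invoking ffmpeg.
    for cmd in plan(Path("holiday.mp4"), Path("out"), codec="h265", gpu=True):
        print(" ".join(cmd))
```

Separating plan from run lets you review the commands before any encoding starts, and writing to a separate output folder leaves the originals untouched.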

What’s included

  • VideoRecompress Studio: Runs on your computer.

  • contenta-video: Compress and re-encode video files with the VideoRecompress Studio CLI (videorecompress). Use when the user asks to shrink videos, convert to H.265/HEVC, AV1 or VP9, prepare videos for WhatsApp, Disco…