vidIQ

Use live vidIQ creator intelligence to research YouTube and short-form video, analyze performance, and make stronger content decisions.

What’s included

  • vidiq-channel-audit: Audit an authorized YouTube channel over 30, 60, or 90 days. Compare performance, formats, and portfolio patterns; recommend evidence-led actions without generating content or changing state.
  • vidiq-comment-insights: Find deidentified viewer phrases, questions, objections, and desired outcomes in YouTube comments, with transcripts as creator context. Use for audience research, hooks, titles, scripts, or offers.
  • vidiq-competitor-watchlist: Audit an authorized YouTube channel's competitor watchlist, identify direct competitors and format references, discover emerging channels, and propose or execute explicitly approved follow/unfollow ch…
  • vidiq-get-started: Connect vidIQ MCP, check channels and credits, troubleshoot errors, recover jobs, and choose a workflow. Use for setup, connection or capability checks, and account or job problems.
  • vidiq-new-upload-review: Assess a new YouTube upload against its channel's performance at the same publication age. Recommend whether to wait, inspect packaging, or reassess during its first hours or days.
  • vidiq-next-video-planner: Rank original next-video opportunities for an authorized YouTube channel using channel fit, competitors, outliers, search demand, and trend timing. Use for topic selection and evidence-based briefs, w…

  • vidiq-mcp-specialist: Researches creator opportunities and channel performance with vidIQ MCP, routes requests to the right workflow, and handles media jobs and authorized account changes.

Canva

Auto-connect

Search, create, autofill, and export Canva designs

Figma

Auto-connect

Generate diagrams and better code from Figma context

Shopify

Build, manage, and analyze your Shopify store

Frontend Design

Frontend design skill for UI/UX implementation

vidIQ

Research and create for YouTube, Instagram & TikTok

HubSpot

Auto-connect

CRM context for every answer, insight, and action
