vidIQ

Research and create for YouTube, Instagram & TikTok

vidIQ gives Claude access to creator intelligence and content workflows across YouTube, Instagram, and TikTok. Research YouTube keywords, trends, outlier videos, channels, competitors, transcripts, comments, and performance data. Analyze connected channels with YouTube Analytics; generate titles, scripts, clips, and comment-reply drafts; find stock B-roll; compose and edit media; render motion graphics; and manage competitor watchlists. Discover public Instagram profiles and reels, and search for outlier content and creators on Instagram and TikTok.

Data for Instagram and TikTok comes from a mix of third-party sources and vidIQ’s own first-party collection. Instagram data is not sourced through Meta’s official API.

Tools

  • vidiq_keyword_research
  • vidiq_outliers
  • vidiq_similar_thumbnails
  • vidiq_channel_stats
  • vidiq_trending_videos
  • vidiq_channel_search
  • vidiq_video_earnings_estimate
  • vidiq_earnings_calculate
  • vidiq_video_stats
  • vidiq_get_videos_by_ids
  • vidiq_youtube_search
  • vidiq_get_channels_by_ids
  • vidiq_balance
  • vidiq_user_channels
  • vidiq_channel_videos
  • vidiq_video_transcript
  • vidiq_video_comments
  • vidiq_channel_performance_trends
  • vidiq_channel_analytics
  • vidiq_subscriber_insights
  • vidiq_trend_categories
  • vidiq_similar_channels
  • vidiq_similar_videos
  • vidiq_submit_feedback
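
To show what a request to one of the tools above could look like, here is a minimal sketch using the Model Context Protocol (MCP), which carries JSON-RPC 2.0 messages. The listing does not state any tool parameters, so the arguments are left empty, and the helpers `mcp_request` and `tool_call` are hypothetical. The sketch only builds messages; it does not open a connection, authenticate, or send anything.

```python
import json
from itertools import count

# JSON-RPC request ids, incremented once per message.
_ids = count(1)


def mcp_request(method, params=None):
    """Hypothetical helper: wrap a method and optional params in a JSON-RPC 2.0 request."""
    message = {"jsonrpc": "2.0", "id": next(_ids), "method": method}
    if params is not None:
        message["params"] = params
    return message


def tool_call(name, arguments):
    """Hypothetical helper: build an MCP tools/call request for a named tool."""
    return mcp_request("tools/call", {"name": name, "arguments": arguments})


# tools/list asks the server for its tools
# and their input schemas.
list_request = mcp_request("tools/list")

# The tool name is from the listing; fill in the arguments from the tool's input schema.
call_request = tool_call("vidiq_keyword_research", {})

print(json.dumps(list_request))
print(json.dumps(call_request))
```

The real argument names should come from each tool's input schema in the `tools/list` response rather than from guesswork, which is why the sketch builds the discovery request first.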

Only use plugins from developers you trust. Anthropic does not control which tools developers make available and cannot verify that they will work as intended or that they won’t change.
