Visier

Find insights on people, productivity, and business impact

Ask Vee, Visier's AI assistant, questions about your people and work data in Visier. Get insights on work performance, employee satisfaction, predicted attrition, and retention of key team members. Requires a Vee subscription.

Tools

  • search_metrics
  • search_analytic_objects
  • search_dimensions_for_metric
  • search_dimensions_for_analytic_object
  • search_filter_dimension_members
  • search_analytic_object_properties
  • aggregate_metric_values
  • list_analytic_object_property_values

Only use plugins from developers you trust. Anthropic does not control which tools developers make available and cannot verify that those tools will work as intended or that they won’t change.

Other plugins

Gusto

Query and analyze your Gusto data

By Gusto

Ashby

Search, analyze, and act on your recruiting data

By Ashby

Lattice

Lattice, wherever you work.

By Lattice

BambooHR

Look up employees, check time off, run reports, and manage goals and hiring

By BambooHR LLC

Deel

Manage your global workforce, right in Claude.

By Deel

Metaview

The AI platform for recruiting.

By Metaview
