VistaPrint

Create custom printed products

VistaPrint helps small businesses turn their ideas into custom printed products. Its easy-to-use digital tools and expert design support make it simple to create everything your business needs, from custom t-shirts and storefront signs to premium packaging and marketing materials.

Whether your business is in food and beverage; health, wellness, and beauty; retail; or another industry, VistaPrint can help you prepare for an event with eye-catching signage and displays, create gifts and giveaways for your employees and customers, and outfit your team with custom apparel such as branded t-shirts, polos, sweatshirts, and jackets.

Tools

  • add_to_cart
  • configure_product
  • create_document
  • edit_document
  • get_document
  • get_price
  • list_projects
  • product_details
  • refine_product_selections
  • remove_asset_background
  • render_preview
  • request_product_selection
  • search_assets
  • search_products
  • search_templates
  • upload_asset

Only use plugins from developers you trust. Anthropic does not control which tools developers make available and cannot verify that they will work as intended or that they won’t change.

Other plugins

Wispr Flow

Auto-connect

Your meetings, notes, and tasks from Wispr Flow, now available as native context for Claude.

By Wispr Flow

Notion

Auto-connect

Connect your Notion workspace to search it, update it, and power workflows across tools

By Notion

Atlassian

Auto-connect

Search, read, and update Jira, Confluence, Bitbucket, Loom, and other Atlassian apps with your existing Atlassian permissions.

By Atlassian

Shopify

Build, manage, and analyze your Shopify store

By Shopify

HubSpot

Auto-connect

CRM context for every answer, insight, and action

By HubSpot

Linear

Auto-connect

Manage issues, projects, and team workflows in Linear

By Linear (Linear Orbit, Inc.)
