Vital Care Finder

Find and compare US doctors by specialty, medical need, location, and insurance plan.

Vital Care Finder helps people find primary and specialist care across the United States. Describe the type of doctor you need or your medical issue, provide either a ZIP code or a city and state, and optionally add an insurance carrier or plan to filter the results.

Compare nearby providers using distance, ratings, areas of clinical focus, insurance match, relative cost indicators, experience, and location details. Open a provider’s profile, view locations on a map, and call the practice directly.

Vital Care Finder does not book appointments or guarantee insurance coverage. Confirm availability, network status, and benefits with the provider and insurer.

Tools

  • find_doctor
  • find_insurance_plan

Only use plugins from developers you trust. Anthropic does not control which tools developers make available and cannot verify that they will work as intended or that they won’t change.

Other plugins

PubMed

Search biomedical literature from PubMed.

Strava

Analyze, summarize, and explore your Strava data.

athletedata

Connect Garmin, WHOOP, Oura, Apple Health, and 40+ apps so Claude can analyze your training, sleep, and heart rate variability (HRV), and send workouts straight to your watch.

Hevy

Hevy is a mobile app for tracking gym workouts. Analyze your workouts, build programs, and save them to Hevy.

Flexpa

All your health records in one place, from your doctor's office to your health insurer.

Levels

Use your Levels glucose, meal, and lab data in Claude, and log new entries from the chat.
