VM Disk Cleanup

Prevent and recover from disk-full errors in Cowork session VMs and Claude Code environments. Clears caches, temp files, build artifacts, and node_modules in a phased cleanup.

What’s included

vm-cleanup (Skill)

Other plugins

Supabase

Auto-connect

Manage databases, authentication, and storage

Vercel

Auto-connect

Analyze, debug, and manage projects and deployments

Datadog

Auto-connect

Debug and resolve issues using Datadog telemetry

Cloudflare

Build websites and applications, and manage your Cloudflare account

Netlify

Create, deploy, manage, and secure websites on Netlify

Sentry

Search, query, and debug errors intelligently
