Vocal Remover

Split a song from your MegaScenes library into two files, the instrumental and the vocals, for karaoke, covers, practice and remixes, or split it into six stems.

  • Developer tier: Verified (verified plugins come from developers whose identity Anthropic has verified)
  • Made by MegaScenes

What’s included

  • Megascenes Vocal Remover: Connects to megascenes.com

  • vocal-remover: Use whenever the person asks for the vocals to be removed from a song, a karaoke or instrumental version, an a cappella, or a song split into stems. Delivers it as a finished file with Vocal Remover b…

Canva

Auto-connect

Search, create, autofill, and export Canva designs

Figma

Auto-connect

Generate diagrams and better code from Figma context

Frontend Design

Frontend design skill for UI/UX implementation

vidIQ

Research and create for YouTube, Instagram & TikTok

Adobe

Design, combine, and edit with Adobe pro tools

Spotify

Music and podcast recommendations, just for you.
