Voice Cleaner

Voice Cleaner removes background noise from the speech in an audio or video file in your MegaScenes library and saves the cleaned copy back to the library. For a video, the picture stays exactly the same and only the soundtrack is replaced.
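
The listing does not say how the plugin does this internally. As a minimal sketch of the same idea (filter the audio, leave the picture untouched), the function below builds an FFmpeg command line. Using FFmpeg and its `afftdn` noise filter is an assumption made for illustration, and the function and file names are hypothetical.

```python
import shlex


def build_denoise_command(src: str, dst: str, has_video: bool) -> list:
    """Hypothetical helper: build an FFmpeg command that denoises the audio.

    Assumption: FFmpeg stands in for whatever Voice Cleaner actually uses.
    """
    # -n makes FFmpeg refuse to overwrite an existing output file.
    cmd = ["ffmpeg", "-n", "-i", src]
    if has_video:
        # Stream copy passes the video through without re-encoding it.
        cmd += ["-c:v", "copy"]
    # afftdn is FFmpeg's FFT-based denoise filter, applied to audio only.
    cmd += ["-af", "afftdn", dst]
    return cmd


if __name__ == "__main__":
    # Hypothetical file names; this prints the command without running it.
    command = build_denoise_command("interview.mp4", "interview_clean.mp4", True)
    print(shlex.join(command))
    # ffmpeg -n -i interview.mp4 -c:v copy -af afftdn interview_clean.mp4
```

Copying the video stream instead of re-encoding it is one way to keep the picture identical, since only the audio passes through a filter and an encoder.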

Other plugins

Frontend Design

Frontend design skill for UI/UX implementation.

Superpowers

Core skills library for Claude Code: test-driven development (TDD), debugging, collaboration patterns, and proven techniques.

Code Review

Automated code review for pull requests, using multiple specialized agents and confidence-based scoring.
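
To make "confidence-based scoring" concrete, here is a minimal sketch. Each finding is scored from 0 to 100, and only high-confidence findings (default threshold: 80) are reported. The `Finding` type is hypothetical.

```python
from dataclasses import dataclass


@dataclass(frozen=True)
class Finding:
    """Hypothetical record of one issue reported by one review agent."""
    agent: str
    file: str
    line: int
    message: str
    confidence: int  # range: 0 to 100


def select_findings(findings, threshold=80):
    """Drop low scores, sort high to low."""
    # The plugin's default threshold is 80.
    kept = [f for f in findings if f.confidence >= threshold]
    return sorted(kept, key=lambda f: f.confidence, reverse=True)


if __name__ == "__main__":
    sample = [
        Finding("bugs", "app.py", 10, "possible None dereference", 90),
        Finding("style", "app.py", 10, "check for None first", 70),
        Finding("style", "util.py", 3, "rename variable", 40),
    ]
    for item in select_findings(sample):
        print(item.file, item.line, item.message)
    # app.py 10 possible None dereference
```

A higher threshold trades missed issues for fewer false positives.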

Context7

Upstash Context7 MCP server for up-to-date documentation lookup. Connects to Context7's hosted remote MCP server (https://mcp.context7.com/mcp) to pull version-specific documentation and code examples directly from source repositories into your LLM context. No local Node.js or npx is required. Authenticate with Context7 when prompted.
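
Because the server is hosted, a client needs only a URL rather than a command to launch. The sketch below generates such a client entry. The URL comes from the description; the `mcpServers`, `type`, and `url` keys are an assumption about the client's config layout, and the helper and the entry name `context7` are hypothetical, so check your client's documentation for the exact schema.

```python
import json

CONTEXT7_URL = "https://mcp.context7.com/mcp"


def remote_server_config(name: str, url: str) -> dict:
    """Hypothetical helper: describe one remote MCP server reached over HTTP."""
    # Assumed schema. There is no launch command because nothing runs locally.
    return {"mcpServers": {name: {"type": "http", "url": url}}}


if __name__ == "__main__":
    # Print the entry as JSON; no credentials are stored in it.
    print(json.dumps(remote_server_config("context7", CONTEXT7_URL), indent=2))
```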

Code Simplifier

Agent that simplifies and refines code for clarity, consistency, and maintainability while preserving functionality.

Playwright

Microsoft's MCP server for browser automation and end-to-end testing. Lets Claude interact with web pages, take screenshots, fill forms, click elements, and run automated browser testing workflows.
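
MCP clients invoke server tools with JSON-RPC 2.0 `tools/call` requests, so each browser action reaches the server as one such message. The minimal sketch below only builds the messages for a "navigate, then screenshot" sequence and does not send them. The tool names, their arguments, the URL, and the helper are assumptions for illustration; a real client would discover the available tools with `tools/list`.

```python
import json


def tool_call(request_id: int, tool: str, arguments: dict) -> dict:
    """Hypothetical helper: build one MCP tools/call request."""
    return {
        "jsonrpc": "2.0",
        "id": request_id,  # lets the client match a response to its request
        "method": "tools/call",
        "params": {"name": tool, "arguments": arguments},
    }


# Assumed tool names and arguments; confirm them against the server's tool list.
steps = [
    ("browser_navigate", {"url": "https://example.com"}),
    ("browser_take_screenshot", {}),
]

# Number the requests from 1 so every id is unique.
requests = [
    tool_call(i, tool, args) for i, (tool, args) in enumerate(steps, start=1)
]

if __name__ == "__main__":
    for request in requests:
        print(json.dumps(request))
```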