Voiceflow

Connect to Voiceflow, then build and improve agents with shared product guidance.

What’s included

  • Voiceflow: Connects to mcp.voiceflow.com
  • Voiceflow Knowledge: Connects to www.voiceflow.com

  • voiceflow: Answer Voiceflow product and how-to questions, or build, customize, deploy, inspect, and debug agents and website widgets. Routes tasks to focused skills and cites current documentation for facts.
  • voiceflow-build: Build or extend Voiceflow agents and playbooks, choose the right architecture, and connect routing and tools. Use after the user describes what they want to build.
  • voiceflow-debug: Diagnose broken Voiceflow behavior from configuration, traces, and transcripts. Use for wrong routing, failed tools, empty values, or unexpected answers.
  • voiceflow-environments: Resolve Voiceflow environment aliases and drafts, clone environments, compare changes, and merge or publish only after the user confirms each action.
  • voiceflow-evaluations: Create or run Voiceflow saved tests and evaluations, define quality criteria, and interpret test results without overstating coverage.
  • voiceflow-functions: Create or debug Voiceflow function code, sandbox behavior, fetch parsing, outputs, and exit paths. Use when logic cannot be handled by an existing integration or one API request.
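
The voiceflow-environments rule of merging or publishing only after the user confirms each action can be pictured as a per-action confirmation gate. This is a minimal sketch, not the skill's implementation: `EnvAction`, `runConfirmed`, `askUser`, `execute`, and the choice to stop at the first refusal are all hypothetical.

```typescript
// Hypothetical description of one environment change (not a Voiceflow type).
interface EnvAction {
  kind: "merge" | "publish";
  target: string;
}

// Asks for confirmation before every action and runs only approved ones.
// Assumption: later actions may depend on earlier ones, so the first
// refusal ends the run. Returns the actions that were executed.
function runConfirmed(
  actions: EnvAction[],
  askUser: (action: EnvAction) => boolean, // hypothetical user prompt
  execute: (action: EnvAction) => void, // hypothetical call that applies the change
): EnvAction[] {
  const executed: EnvAction[] = [];
  for (const action of actions) {
    if (!askUser(action)) {
      break;
    }
    execute(action);
    executed.push(action);
  }
  return executed;
}
```

Asking inside the loop means that approving a merge never implies approval of the publish that follows it.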
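
The concerns listed for voiceflow-functions (fetch parsing, outputs, and exit paths) can be illustrated by a small function that turns an HTTP response into outputs plus a path name. This is a sketch under stated assumptions, not Voiceflow's function API: `StepResult`, `parseOrderResponse`, the `orderStatus` output, the response's `status` field, and the three path names are hypothetical.

```typescript
// Hypothetical result shape (not Voiceflow's API): outputs plus an exit path.
interface StepResult {
  outputs: { orderStatus: string };
  path: "success" | "not_found" | "error";
}

// Maps an HTTP status code and raw response body to outputs and an exit path.
function parseOrderResponse(httpStatus: number, body: string): StepResult {
  const fail = (path: "not_found" | "error"): StepResult => ({
    outputs: { orderStatus: "" },
    path,
  });

  if (httpStatus === 404) return fail("not_found");
  if (httpStatus < 200 || httpStatus >= 300) return fail("error");

  let data: unknown;
  try {
    data = JSON.parse(body);
  } catch {
    return fail("error"); // the body was not valid JSON
  }

  // Assumption: the API returns an object with a string "status" field.
  const value =
    typeof data === "object" && data !== null
      ? (data as Record<string, unknown>)["status"]
      : undefined;
  if (typeof value !== "string" || value.trim() === "") return fail("error");

  return { outputs: { orderStatus: value.trim() }, path: "success" };
}
```

Sending malformed or blank responses down an explicit failure path keeps an empty value from being passed along as a success.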

Other plugins

Superpowers

Core skills library for Claude Code: TDD, debugging, collaboration patterns, and proven techniques

Notion

Auto-connect

Connect your Notion workspace to search, update, and power workflows across tools

Atlassian

Auto-connect

Search, read and update Jira, Confluence, Bitbucket, Loom and other Atlassian apps with your existing Atlassian permissions.

Supabase

Auto-connect

Manage databases, authentication, and storage

Linear

Auto-connect

Manage issues, projects, and team workflows in Linear

Zoom for Claude

Auto-connect

Search, recap, and act on your Zoom meetings
