Voila API

Voila API: shipment creation, tracking, history, manifesting, webhooks, Sorted/Peoplevox/Mintsoft/Veeqo/JD integration

A definitive integration guide for the Voila API by The Despatch Company. This plugin gives Claude detailed knowledge of Voila's REST API schemas, shipment workflows, and courier management capabilities, covering shipment creation, real-time tracking, manifesting, collections, webhooks, and pricing. It supports three shipping workflows: Smart Shipping (automatic courier selection), Manual Selection, and Bulk Asynchronous processing.
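
As a rough illustration of how the three workflows differ, here is a minimal sketch of how an integration might pick one for a given job. Only the workflow names come from the description above. The `Workflow` enum, the `choose_workflow` helper, the bulk threshold of 50 shipments, the "ExampleCourier" name, and the selection rules themselves are all hypothetical assumptions, not part of the Voila API.

```python
from enum import Enum
from typing import Optional


class Workflow(Enum):
    """Hypothetical enum naming the three shipping workflows."""
    SMART_SHIPPING = "Smart Shipping"
    MANUAL_SELECTION = "Manual Selection"
    BULK_ASYNC = "Bulk Asynchronous"


# Assumption: an arbitrary cut-off for "large" batches, not a Voila limit.
BULK_THRESHOLD = 50


def choose_workflow(shipment_count: int, courier: Optional[str] = None) -> Workflow:
    """Hypothetical helper that picks a workflow for a batch of shipments."""
    if shipment_count < 1:
        raise ValueError("shipment_count must be at least 1")
    # Large batches go through asynchronous processing.
    if shipment_count >= BULK_THRESHOLD:
        return Workflow.BULK_ASYNC
    # The caller named a courier, so automatic selection is not needed.
    if courier:
        return Workflow.MANUAL_SELECTION
    # Otherwise, let Smart Shipping select the courier automatically.
    return Workflow.SMART_SHIPPING


print(choose_workflow(1).value)                    # Smart Shipping
print(choose_workflow(1, "ExampleCourier").value)  # Manual Selection (hypothetical courier name)
print(choose_workflow(200).value)                  # Bulk Asynchronous
```

This sketch checks batch size first on the assumption that volume matters more than courier preference; your own rules may order these checks differently.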

The plugin includes detailed endpoint documentation across nine categories: authentication, couriers, labeling, tracking, smart shipping, pricing and services, webhooks, utilities, and third-party integrations (with platforms such as Sorted, Peoplevox, Mintsoft, Veeqo, and JD). Bundled Node.js and Python scripts let you query live courier data and field requirements directly.
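
One way you might use a courier's field requirements is to check a draft shipment locally before submitting it. The following is a minimal sketch, assuming the requirements have already been reduced to a list of dotted field paths. The `missing_fields` helper, the path format, and every field name shown are hypothetical and do not reflect Voila's actual schema or the output of the bundled scripts.

```python
from typing import Any, Dict, List


def missing_fields(shipment: Dict[str, Any], required_paths: List[str]) -> List[str]:
    """Hypothetical helper: list required paths that are absent or empty."""
    missing = []
    for path in required_paths:
        value: Any = shipment
        # Walk the nested dictionaries one key at a time; a dead end yields None.
        for key in path.split("."):
            value = value.get(key) if isinstance(value, dict) else None
        # Treat None and empty strings as missing, but accept values such as 0.
        if value is None or value == "":
            missing.append(path)
    return missing


# Assumption: illustrative field names only, not Voila's real schema.
required = ["recipient.name", "recipient.postcode", "parcel.weight_kg"]
draft = {
    "recipient": {"name": "A. Customer", "postcode": ""},
    "parcel": {"weight_kg": 1.2},
}

print(missing_fields(draft, required))  # ['recipient.postcode']
```

A local check like this can catch incomplete data early, though the API's own validation remains the authority on what a courier accepts.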

How to use: Once the plugin is installed, ask Claude about any Voila API operation. Try prompts such as "Create a shipment using Smart Shipping to a UK address", "How do I set up webhooks for tracking updates?", "Show me how to authenticate with the Voila API", "List available courier services and pricing for my parcel", or "Help me integrate Voila with Mintsoft". You can also use /voila-api to invoke the skill directly.

Other plugins

Frontend Design

Frontend design skill for UI/UX implementation

Superpowers

Core skills library for Claude Code: TDD, debugging, collaboration patterns, and proven techniques

Code Review

Automated code review for pull requests using multiple specialized agents with confidence-based scoring

Context7

Upstash Context7 MCP server for up-to-date documentation lookup. Connects to Context7's hosted remote MCP server (https://mcp.context7.com/mcp) to pull version-specific documentation and code examples directly from source repositories into your LLM context, with no local Node.js or npx required. Authenticate with Context7 when prompted.

Code Simplifier

Agent that simplifies and refines code for clarity, consistency, and maintainability while preserving functionality

Playwright

Browser automation and end-to-end testing MCP server by Microsoft. Enables Claude to interact with web pages, take screenshots, fill forms, click elements, and perform automated browser testing workflows.