Voltn

Search, read, organize and share your Voltn files from Claude, with each user's own permissions and a full audit trail.

Voltn is a European file-sharing and collaboration platform. This connector gives Claude secure access to your Voltn space, so you can work with your documents in natural language.

What you can do:

- Find documents: search by name, full text or meaning, and filter by date ("the contracts updated last month").

- Read and summarize files: Word, PDF and text documents, including earlier versions.

- Organize content: create folders, upload notes written by Claude, rename, move and copy files.

- Share securely: create share links with precise permissions (preview only or download, password protection, expiration date), send files by email, or request files from third parties through deposit links.

- Stay in control: see who viewed or downloaded a share, review the full activity of a file or folder, and check version history; extend or revoke links at any time.

Security by design:

- Each user signs in with their own Voltn account through OAuth, and every action runs with that user's existing permissions.

- The Voltn access token stays on the server and is never exposed to Claude.

- Every action is recorded in Voltn's audit trail, including the connector's identity and the originating IP address.

- The connector never deletes files or folders.

Tools

  • browse_folder
  • copy
  • create_deposit_link
  • create_folder
  • create_upload_link
  • download_file
  • file_activity
  • file_info
  • folder_activity
  • get_download_url
  • get_path
  • list_deposit_links
  • list_roots
  • list_shares
  • list_versions
  • move
  • read_file
  • recent_files
  • rename
  • request_files_by_email
  • resolve_path
  • revoke_deposit_link
  • revoke_share
  • search

Only use plugins from developers you trust. Anthropic does not control which tools developers make available and cannot verify that they will work as intended or that they won’t change.
