Voluum

Manage and analyze your Voluum ad-tracking campaigns directly from Claude.

Connect Claude to Voluum, the performance-marketing tracking and analytics platform. Query campaigns, offers, landers, and traffic sources; run and break down reports; manage automation rules; and optimize paid-traffic campaigns, all in natural language. The plugin uses your own Voluum OAuth login and acts on your behalf against the live Voluum API.

Tools

  • any_affiliate_network_created
  • any_campaign_created
  • any_flow_created
  • any_lander_created
  • any_offer_created
  • any_traffic_source_created
  • archive_affiliate_networks
  • archive_campaigns
  • archive_flows
  • archive_landers
  • archive_offers
  • archive_traffic_sources
  • bulk_create_landers_csv
  • bulk_create_offers_csv
  • bulk_update_campaigns_csv
  • bulk_update_landers_csv
  • bulk_update_offers_csv
  • clear_integration_mappings
  • create_affiliate_network
  • create_campaign
  • create_custom_column
  • create_flow
  • create_integration
  • create_lander
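The tool names follow a consistent prefix pattern. The minimal sketch below groups the listed names by prefix. The helpers action_of and group_by_action are hypothetical and are not part of the plugin or the Voluum API.

```python
from collections import defaultdict

# Tool names copied from the list above.
TOOLS = [
    "any_affiliate_network_created", "any_campaign_created",
    "any_flow_created", "any_lander_created", "any_offer_created",
    "any_traffic_source_created",
    "archive_affiliate_networks", "archive_campaigns", "archive_flows",
    "archive_landers", "archive_offers", "archive_traffic_sources",
    "bulk_create_landers_csv", "bulk_create_offers_csv",
    "bulk_update_campaigns_csv", "bulk_update_landers_csv",
    "bulk_update_offers_csv",
    "clear_integration_mappings",
    "create_affiliate_network", "create_campaign", "create_custom_column",
    "create_flow", "create_integration", "create_lander",
]

# Prefixes observed in the names above.
PREFIXES = ("any", "archive", "bulk_create", "bulk_update", "clear", "create")


def action_of(tool):
    """Hypothetical helper: return the tool's prefix, or "unknown"."""
    for prefix in PREFIXES:
        if tool.startswith(prefix + "_"):
            return prefix
    return "unknown"


def group_by_action(tools):
    """Hypothetical helper: map each prefix to the tools that use it."""
    groups = defaultdict(list)
    for tool in tools:
        groups[action_of(tool)].append(tool)
    return dict(groups)


counts = {action: len(names) for action, names in group_by_action(TOOLS).items()}
print(counts)
# {'any': 6, 'archive': 6, 'bulk_create': 2, 'bulk_update': 3, 'clear': 1, 'create': 6}
```

Names with an unrecognized prefix are grouped under "unknown".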

Only use plugins from developers you trust. Anthropic does not control which tools developers make available and cannot verify that they will work as intended or that they won’t change.

Other plugins

Metricool Social Media Management

Schedule posts, analyze, and manage social media with AI.

By Metricool

Windsor.ai

Report on Instagram, Meta Ads, Google Ads, Google Analytics, Google Search Console, Google Business Profile, YouTube, TikTok, LinkedIn, and 350+ sources, and manage ads and posts.

By Windsor.ai

Windsor.ai for Social Media

Analyze and post organic social content across Instagram, Facebook, TikTok, YouTube, LinkedIn, Threads, and Google Business Profile. Reply to comments and reviews, and update videos and listings.

By Windsor.ai

Supermetrics Marketing Analytics

Analyze and manage ad campaigns and social media, with PPC, SEO, ecommerce, and social media analytics. Covers Google Ads, Meta Ads, Facebook Ads, TikTok Ads, LinkedIn Ads, Instagram, Google Analytics, Search Console, and more.

By Supermetrics

Buffer

Plan, schedule, and analyze your social media posts.

By Buffer

Klaviyo

Report, strategize, and create with real-time Klaviyo data.

By Klaviyo
