Vouch

**Stage. Verify. Promote.**

  • Developer tier: Verified. Verified plugins come from developers whose identity Anthropic has verified.

What’s included

  • vouch-init: Scaffold a new vouch pipeline project, interview-style. Produces a pipeline.md describing the stages, an optional budget.json wallet, an optional checklist.md witness template, and an initial state file. Use thi…
  • vouch-promote: Tournament-gate ANY change to a Claude Code artifact. Candidates can be prompts, SKILL.md files, subagent definitions, MCP/settings configs, hooks, agent flows, full pipeline.md files, or anything you'd…
  • vouch-resume: Resume a failed or interrupted vouch run. Re-runs phases in the failed or skipped state without disturbing completed phases. Useful after a crash, after topping up the budget, or after fixing whatev…
  • vouch-run: Execute a vouch pipeline by running stages sequentially, debiting the budget per stage, spawning the vouch-stage subagent for the work, and optionally calling vouch-adversary on any Claim objects in t…
  • vouch-status: Print a compact status dashboard for a vouch project: current run progress, phase breakdown, last-N runs, budget balance, and latest adversary survival rate. Useful at any point during or after a run.
  • vouch-verify: Run the vouch adversary against a list of Claims and write verified verdicts. Use this standalone (without /vouch-run) when you already have a JSON file of claims and want survival scores attached. In…
  • vouch-witness: Evaluate a target document against a markdown checklist. Produces a witness report with per-section pass/fail, a severity-weighted score, and follow-up questions sourced from the markdown, not from cod…
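
The interplay between vouch-run and vouch-resume (sequential stages, a per-stage budget debit, and re-running only failed or skipped phases) can be illustrated with a minimal sketch. This is not the plugin's code: the names `Stage`, `Run`, `execute`, and `resume` and the integer costs are the sketch's own. A plain function stands in for the vouch-stage subagent.

```python
from dataclasses import dataclass, field
from typing import Callable

# States that a resume re-runs, per the vouch-resume description.
RETRYABLE = {"failed", "skipped"}


@dataclass
class Stage:  # hypothetical stand-in for one pipeline.md stage
    name: str
    cost: int
    work: Callable[[], object]  # stands in for the vouch-stage subagent


@dataclass
class Run:  # hypothetical stand-in for the budget wallet plus state file
    balance: int
    state: dict = field(default_factory=dict)
    results: dict = field(default_factory=dict)


def execute(run: Run, stages: list) -> Run:
    """Run stages in order, debiting the budget per stage."""
    for stage in stages:
        if stage.cost > run.balance:
            run.state[stage.name] = "skipped"
            continue
        run.balance -= stage.cost
        try:
            run.results[stage.name] = stage.work()
            run.state[stage.name] = "completed"
        except Exception:
            run.state[stage.name] = "failed"
    return run


def resume(run: Run, stages: list) -> Run:
    """Re-run only failed or skipped stages; completed ones are untouched."""
    pending = [s for s in stages if run.state.get(s.name) in RETRYABLE]
    return execute(run, pending)


# Hypothetical two-stage pipeline with too little budget for the second stage.
stages = [Stage("draft", 3, lambda: "text"), Stage("review", 4, lambda: "ok")]
run = execute(Run(balance=5), stages)
print(run.state, run.balance)  # {'draft': 'completed', 'review': 'skipped'} 2

run.balance += 10  # top up the budget, then resume
resume(run, stages)
print(run.state, run.balance)  # {'draft': 'completed', 'review': 'completed'} 8
```

Because `resume` filters on recorded state, the completed stage is neither repeated nor charged a second time.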

  • vouch-adversary: Verify a list of claim objects against one or more verification modes (source / contradiction / cross_reference / temporal). Returns the same claim list with verdicts, confidence_delta, and quotes att…
  • vouch-judge: Compare two candidates under a named judging criterion and return a winner verdict. Candidates can be prompts, SKILL.md files, subagent definitions, settings/MCP configs, hooks, pipeline.md files, or…
  • vouch-stage: Execute one stage of a vouch pipeline. Reads the stage description from pipeline.md, runs whatever the stage requires (LLM call, tool invocation, computation), and writes the result as JSON to the pat…