Voyado Customer Engagement

Access, analyze, and build with your Voyado Customer Engagement data

Ask questions about your Voyado Customer Engagement data, analyze performance, and build dashboards, summaries, and briefs. Includes an optional tool for sending improvement suggestions to Voyado.

Tools

  • FindDataTool
  • RunDataTool
  • SuggestImprovementTool

Only use plugins from developers you trust. Anthropic does not control which tools developers make available and cannot verify that those tools will work as intended or that they won’t change.

Small Business

Pre-built workflows to help you run and grow your small business. Supports most of the tools you already use. You approve every step that touches money or customers. Install it, then ask Claude to help you get onboarded.

Gmail

Draft replies, summarize threads, and search your inbox

Microsoft 365

Access SharePoint, OneDrive, Outlook, and Teams directly in Claude

Slack

Auto-connect

Send messages, create canvases, and fetch Slack data

Notion

Auto-connect

Connect your Notion workspace to search it, update it, and power workflows across tools

Supabase

Auto-connect

Manage databases, authentication, and storage
