VillageSQL Skills

Skills for VillageSQL (MySQL with extensions): build extensions end-to-end (including porting PostgreSQL extensions to MySQL) and install VillageSQL Server.

The vsql-extension-builder skill builds production-quality VillageSQL (MySQL) extensions end-to-end through a structured 7-phase, persona-driven workflow. Five specialized personas (Product Strategist, Architect, Team Lead, CTO, and End-User) each own distinct phases with strict quality gates. Before delivery, every extension goes through feasibility analysis, incremental implementation with parallel code review, a CTO quality audit, and live user acceptance testing.
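
The gating idea can be sketched as a loop in which a phase's gate must pass before the next phase starts. This is a minimal illustration, not the plugin's implementation: the Phase type, run_workflow, and the gate checks are all hypothetical, and only three phases are shown.

```python
from dataclasses import dataclass
from typing import Callable


@dataclass
class Phase:
    """One gated phase (hypothetical structure, for illustration only)."""
    number: int
    run: Callable[[dict], None]    # does the work and records artifacts
    gate: Callable[[dict], bool]   # inspects artifacts; True means "proceed"


def run_workflow(phases: list, artifacts: dict) -> list:
    """Run phases in order, stopping at the first failed gate.

    Returns the numbers of the phases whose gates passed.
    """
    passed = []
    for phase in sorted(phases, key=lambda p: p.number):
        phase.run(artifacts)
        if not phase.gate(artifacts):
            break  # later phases never start
        passed.append(phase.number)
    return passed


demo_phases = [
    Phase(0,
          lambda a: a.update(criteria=["matches a JSON path"]),
          lambda a: bool(a.get("criteria"))),
    Phase(1,
          lambda a: a.update(feasible=False),
          lambda a: a["feasible"]),
    Phase(2,
          lambda a: a.update(implemented=True),
          lambda a: a["implemented"]),
]

artifacts = {}
passed = run_workflow(demo_phases, artifacts)
print(passed)  # [0]
```

Because the feasibility gate fails in this run, no implementation work is started.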

The skill discovers the current VillageSQL Extension Framework (VEF) API by reading the live SDK headers rather than relying on hardcoded references, so it stays compatible across SDK updates. It supports both C++ (default) and Rust extensions, and is commonly used to port PostgreSQL extensions to MySQL with a dedicated porting guide. Each phase produces tracked artifacts (architecture docs, limitation logs, acceptance criteria, and test output), so nothing is lost between steps.
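
To make header-driven discovery concrete, here is a rough sketch that lists the functions declared in a directory of headers. It is an assumption about how such a scan could work, not the skill's actual method. The demo_ prefix, the header file, and the function names are hypothetical placeholders and are not part of the VEF API.

```python
import re
import tempfile
from pathlib import Path

# Matches // line comments and /* block */ comments.
COMMENT = re.compile(r"//[^\n]*|/\*.*?\*/", re.DOTALL)


def discover_functions(include_dir: Path, prefix: str) -> list:
    """Return sorted names of prefixed functions declared in *.h files."""
    # name, parenthesized parameter list, terminating semicolon
    decl = re.compile(r"\b(" + re.escape(prefix) + r"\w+)\s*\([^;{}]*\)\s*;")
    names = set()
    for header in include_dir.rglob("*.h"):
        # Strip comments first so commented-out declarations are ignored.
        text = COMMENT.sub("", header.read_text(encoding="utf-8"))
        names.update(decl.findall(text))
    return sorted(names)


# Hypothetical header contents; these are NOT real VEF functions.
SAMPLE_HEADER = """
int demo_register(const char *name);
// int demo_removed(void);
void demo_log(int level,
              const char *msg);
"""

with tempfile.TemporaryDirectory() as tmp:
    (Path(tmp) / "sdk.h").write_text(SAMPLE_HEADER, encoding="utf-8")
    found = discover_functions(Path(tmp), "demo_")

print(found)  # ['demo_log', 'demo_register']
```

A regex scan like this is only approximate: it ignores macros and templates and can mistake a call inside an inline function for a declaration. A real C or C++ parser would be more reliable.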

How to use: Install the plugin and invoke the skill to start building an extension. The workflow begins automatically at Phase 0, where you describe your extension and confirm your environment. Example prompts:

  • /vsql-extension-builder Build a JSON path query extension for MySQL
    Starts the full 7-phase workflow from scratch.
  • /vsql-extension-builder Port the pg_trgm trigram extension from PostgreSQL to MySQL
    Activates the PostgreSQL porting guide and walks through the adaptation.
  • resume
    After a session interruption, picks up from the last completed gate; you can say it at any point.

The workflow handles scaffold generation from GitHub templates, CMake build configuration, automated test execution, code review by three parallel agents (Reuse, Quality, Efficiency), and a CTO critic checklist audit. It finishes by generating documentation: a README, a TESTING guide, a list of known limitations with upstream issue drafts, and a structured closing summary.
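
The sketch below swaps in plain functions on a thread pool for the three parallel review agents; the checks and function names are hypothetical stand-ins, and only the three reviewer names come from the description above.

```python
from concurrent.futures import ThreadPoolExecutor


# Hypothetical toy checks standing in for the real review agents.
def review_reuse(source: str) -> list:
    return ["hand-rolled strlen"] if "my_strlen" in source else []


def review_quality(source: str) -> list:
    return ["unresolved TODO"] if "TODO" in source else []


def review_efficiency(source: str) -> list:
    return ["blocking sleep call"] if "sleep(" in source else []


REVIEWERS = {
    "Reuse": review_reuse,
    "Quality": review_quality,
    "Efficiency": review_efficiency,
}


def review(source: str) -> dict:
    """Run all reviewers concurrently and collect findings by reviewer."""
    with ThreadPoolExecutor(max_workers=len(REVIEWERS)) as pool:
        futures = {name: pool.submit(fn, source)
                   for name, fn in REVIEWERS.items()}
        # result() blocks until that reviewer finishes and re-raises errors.
        return {name: future.result() for name, future in futures.items()}


findings = review("// TODO: handle NULL\nint my_strlen(const char *s);\n")
review_passed = not any(findings.values())
print(review_passed)  # False
```

Since the functions in this sketch only read the source and never share state, they can run in any order without changing the merged result.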

What’s included

  • VillageSQL Docs: Connects to villagesql.com

  • vsql-docs: Answer a VillageSQL question from the published documentation at villagesql.com/docs. Use when the user asks how a VillageSQL feature, extension, SQL statement, system variable, or error message works…
  • vsql-extension-builder: Build a VillageSQL extension (custom SQL functions or custom types) in C++ or Rust, including a port of an existing PostgreSQL extension. Use when the user wants to create, scaffold, test, or port a…
  • vsql-install-server: Get a working VillageSQL server on this machine and prove it works: choose an install path (installer, Docker, or source), start the server, connect, load a bundled extension, and call one of its fun…