Vuetify MCP

Official Vuetify docs, APIs, and bins for AI agents

Vuetify MCP is the official hosted Model Context Protocol (MCP) server for the Vuetify ecosystem. It gives Claude, Cursor, Grok, and other MCP clients live, queryable access to the Vuetify 3 and 4 component and directive APIs, installation and feature guides, FAQs, release notes, v3→v4 upgrade guidance, and the headless Vuetify0 composables and components.

The public documentation tools work without an account. Creating or updating Vuetify Bins, Playground demos, and vtfy.link short URLs requires signing in through Vuetify One OAuth rather than pasting an API key.
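
The split between anonymous and signed-in tools can be sketched on the client side. This is a minimal sketch, assuming the OAuth flow has already produced an access token, which is sent as a standard Bearer header. The code checks the three create tools for Bins, Playground demos, and short URLs. The request_headers helper is hypothetical.

```python
from typing import Dict, Optional

# Tools that create Bins, Playground demos, or short URLs.
# Creating these uses Vuetify One OAuth.
SIGN_IN_TOOLS = {
    "create_vuetify_bin",
    "create_vuetify_link",
    "create_vuetify_playground",
}


def request_headers(tool: str, access_token: Optional[str] = None) -> Dict[str, str]:
    """Hypothetical helper: build HTTP headers for one tool call."""
    headers = {
        "Content-Type": "application/json",
        "Accept": "application/json, text/event-stream",
    }
    if access_token is not None:
        # The OAuth access token travels as a Bearer token.
        headers["Authorization"] = f"Bearer {access_token}"
    elif tool in SIGN_IN_TOOLS:
        # Fail early instead of sending a request the server would reject.
        raise PermissionError(f"{tool} needs a Vuetify One sign-in")
    return headers
```

An MCP client with OAuth support would normally run the sign-in flow and attach the token itself, so the server's response, not a hard-coded set, should be treated as the final word on which tools need it.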

Use it when an agent needs the current Vuetify APIs rather than guesses from its training data: to install Vuetify in a Vite or Nuxt app the documented way, look up VBtn props, migrate a v3 project to v4, or pull in an existing Vuetify0 (v0) selection or form primitive before inventing one.

Hosted endpoint: https://mcp.vuetifyjs.com/mcp (streamable HTTP).
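
With streamable HTTP, a client POSTs JSON-RPC messages to this one URL, and the reply arrives either as plain JSON or as a server-sent event stream. A minimal sketch of a tools/list request in the format of MCP protocol version 2026-07-28; the client name, client version, and all three helper functions are hypothetical.

```python
import json
import urllib.request
from typing import Any, List

ENDPOINT = "https://mcp.vuetifyjs.com/mcp"


def tools_list_request(endpoint: str = ENDPOINT) -> urllib.request.Request:
    """Hypothetical helper: build the POST that lists the server's tools."""
    message = {
        "jsonrpc": "2.0",
        "id": 1,
        "method": "tools/list",
        "params": {
            "_meta": {
                "io.modelcontextprotocol/protocolVersion": "2026-07-28",
                # Hypothetical client identity.
                "io.modelcontextprotocol/clientInfo": {
                    "name": "example-client",
                    "version": "0.1.0",
                },
                "io.modelcontextprotocol/clientCapabilities": {},
            },
        },
    }
    return urllib.request.Request(
        endpoint,
        data=json.dumps(message).encode("utf-8"),
        headers={
            "Content-Type": "application/json",
            # The client must accept both reply formats.
            "Accept": "application/json, text/event-stream",
            "MCP-Protocol-Version": "2026-07-28",
            "Mcp-Method": "tools/list",
        },
        method="POST",
    )


def parse_messages(content_type: str, body: str) -> List[Any]:
    """Hypothetical helper: decode a JSON or event-stream reply body."""
    if not content_type.startswith("text/event-stream"):
        return [json.loads(body)]
    messages = []
    # Events are separated by blank lines; their data lines hold the JSON.
    for event in body.replace("\r\n", "\n").split("\n\n"):
        lines = [ln[5:] for ln in event.split("\n") if ln.startswith("data:")]
        payload = "\n".join(lines).strip()
        if payload:
            messages.append(json.loads(payload))
    return messages


def list_tools() -> List[Any]:
    """Hypothetical helper: send tools/list and return the reply messages."""
    with urllib.request.urlopen(tools_list_request(), timeout=30) as resp:
        body = resp.read().decode("utf-8")
        content_type = resp.headers.get("Content-Type", "")
        return parse_messages(content_type, body)
```

The protocol version, client info, and client capabilities travel in params._meta, and the version and method are repeated in the MCP-Protocol-Version and Mcp-Method headers.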

Tools

  • create_bug_report
  • create_vuetify_bin
  • create_vuetify_link
  • create_vuetify_playground
  • get_all_bins
  • get_all_links
  • get_all_playgrounds
  • get_bin
  • get_component_api_by_version
  • get_directive_api_by_version
  • get_exposed_exports
  • get_feature_guide
  • get_feature_guides
  • get_frequently_asked_questions
  • get_installation_guide
  • get_playground
  • get_release_notes_by_version
  • get_upgrade_guide
  • get_v4_breaking_changes
  • get_vuetify0_component_guide
  • get_vuetify0_component_list
  • get_vuetify0_composable_guide
  • get_vuetify0_composable_list
  • get_vuetify0_exports_list
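
The list gives tool names only; their arguments come from the inputSchema that each entry in an MCP tools/list result carries. A small sketch of checking a planned call against that schema, where the sample tool and its argument are placeholders and the missing_arguments helper is hypothetical.

```python
from typing import Any, Dict, List


def missing_arguments(
    tools_result: Dict[str, Any], name: str, arguments: Dict[str, Any]
) -> List[str]:
    """Hypothetical helper: list required arguments the call has not supplied."""
    for tool in tools_result["tools"]:
        if tool["name"] == name:
            # "required" is optional in JSON Schema, so default to empty.
            required = tool["inputSchema"].get("required", [])
            return [arg for arg in required if arg not in arguments]
    raise KeyError(f"server does not list a tool named {name}")


# Sample tools/list result with a placeholder tool and argument.
sample_result = {
    "tools": [
        {
            "name": "example_tool",
            "inputSchema": {
                "type": "object",
                "properties": {"example_arg": {"type": "string"}},
                "required": ["example_arg"],
            },
        }
    ]
}

print(missing_arguments(sample_result, "example_tool", {}))
```

Reading the schema at run time, rather than hard-coding arguments, keeps a client working if the developer renames a parameter or drops a tool.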

Only use plugins from developers you trust. Anthropic does not control which tools developers make available and cannot verify that they will work as intended or that they won’t change.

Vercel

Auto-connect

Analyze, debug, and manage projects and deployments

By Vercel

Context7

Up-to-date docs for LLMs and AI code editors

By Context7

Microsoft Learn

Search trusted Microsoft docs to power your development

By Microsoft

Atlassian

Auto-connect

Search, read and update Jira, Confluence, Bitbucket, Loom and other Atlassian apps with your existing Atlassian permissions.

By Atlassian

Supabase

Auto-connect

Manage databases, authentication, and storage

By Supabase

Linear

Auto-connect

Manage issues, projects & team workflows in Linear

By Linear (Linear Orbit, Inc.)
