Vybit Notifications

Send push notifications with personalized sounds via the Vybit platform

This plugin integrates Claude with the Vybit notification platform. Use it to create and manage notification endpoints (vybits), trigger push notifications with custom sounds, browse and subscribe to public vybits, manage access permissions, view notification logs, and monitor API usage.

Tools

  • vybit_list
  • vybit_get
  • vybit_create
  • vybit_update
  • vybit_delete
  • vybit_trigger
  • sounds_list
  • sound_get
  • meter_get
  • get_current_time
  • vybits_browse_public
  • vybit_get_public
  • subscription_create
  • subscriptions_list
  • subscription_get
  • subscription_update
  • subscription_delete
  • logs_list
  • log_get
  • vybit_logs
  • subscription_logs
  • peeps_list
  • peep_get
  • peep_create

Only use plugins from developers you trust. Anthropic does not control which tools developers make available and cannot verify that they will work as intended or that they won’t change.

Other plugins

Google Drive

Search, read, and upload files instantly

By Google

Gmail

Draft replies, summarize threads, and search your inbox

By Google

Google Calendar

Manage your schedule and coordinate meetings effortlessly

By Google

Microsoft 365

Access SharePoint, OneDrive, Outlook, and Teams directly in Claude

By Anthropic

Canva

Auto-connect

Search, create, autofill, and export Canva designs

By Canva

Slack

Auto-connect

Send messages, create canvases, and fetch Slack data

By Slack
