Vylo

Your meeting memory

Vylo records your meetings in 18+ Indian languages and writes clean notes in English. Connect it to Claude to ask about your own conversations: what was said, what you agreed to, and what you still owe someone. Access is read-only: Claude can see your meetings, summaries, and transcripts, but cannot change anything.

Tools

  • get_call_summaries
  • get_capabilities
  • get_transcript
  • list_calls
  • list_commitments
  • list_folders
  • list_team
  • list_people
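
To illustrate how a client might invoke one of these tools, here is a minimal sketch that builds a request and rejects any name not in the list above. It assumes the tools are exposed over the Model Context Protocol (MCP), where a tool is invoked with a JSON-RPC 2.0 "tools/call" message; this page does not state the protocol. Only the tool names come from the listing. The helper build_tool_call is hypothetical, and the example passes no arguments, since the tool parameters are not documented here.

```python
import json

# Tool names copied from the listing.
VYLO_TOOLS = frozenset({
    "get_call_summaries",
    "get_capabilities",
    "get_transcript",
    "list_calls",
    "list_commitments",
    "list_folders",
    "list_team",
    "list_people",
})


def build_tool_call(request_id, name, arguments=None):
    """Hypothetical helper: serialize a request for one listed tool.

    Assumption: the server speaks MCP, so the message is a JSON-RPC 2.0
    "tools/call" request. This only builds the string; nothing is sent.
    """
    # Reject any name that does not appear in the listing.
    if name not in VYLO_TOOLS:
        raise ValueError(f"unknown tool: {name}")
    return json.dumps({
        "jsonrpc": "2.0",
        "id": request_id,
        "method": "tools/call",
        "params": {"name": name, "arguments": arguments or {}},
    })


request = build_tool_call(1, "get_capabilities")
print(request)
```

Every listed name starts with get_ or list_, which is consistent with read-only access. The allowlist also means a tool added later would be refused until you review it and add its name.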

Only use plugins from developers you trust. Anthropic does not control which tools developers make available and cannot verify that they will work as intended or that they won’t change.

Other plugins

Notion

Auto-connect

Connect your Notion workspace to search, update, and power workflows across tools.

By Notion

Granola

Auto-connect

The AI notepad for meetings, now in Claude. Ask about your notes, transcripts and meeting context.

By Granola

Zoom for Claude

Auto-connect

Search, recap, and act on your Zoom meetings.

By Zoom

Wispr Flow

Auto-connect

Your meetings, notes, and tasks from Wispr Flow, now native context for Claude.

By Wispr Flow

Fathom – Your Meeting Intelligence Layer

Your meeting notes, transcripts, and context, now part of every Claude conversation.

By Fathom

Plaud

Search and extract insights from your Plaud recordings.

By Plaud