Wander.md

Search, read, create and edit notes in Wander.

What’s included

  • Wander: Connects to mcp.wander.md

  • wander-notes: Searches, reads, creates, edits and organizes Wander notes, keeps images and files in a vault, shows history, undoes changes, and publishes or deletes a note when asked. Use when the person asks what…
  • wander-onboarding: Starts a person on Wander: lists the vaults this connection can see, offers a new vault when there is none, and says how writes and undo work. Use when the person first asks about Wander or their note…

Other plugins

Notion

Auto-connect

Connect your Notion workspace to search, update, and power workflows across tools

Zoom for Claude

Auto-connect

Search, recap, and act on your Zoom meetings

Google Drive

Search, read, and upload files instantly

Microsoft 365

Access SharePoint, OneDrive, Outlook, and Teams directly in Claude

Slack

Auto-connect

Send messages, create canvases, and fetch Slack data

Atlassian

Auto-connect

Search, read and update Jira, Confluence, Bitbucket, Loom and other Atlassian apps with your existing Atlassian permissions.
