Waybill.ge

Connect Claude to your company's financial systems in Georgia and work with them in plain language. Issue and track RS.GE e-waybills and e-invoices. View petroleum special invoices, and confirm or reject the ones you receive. Ask read-only questions about your Balance.ge or 1C (OneSoft) accounting, QuickShipper deliveries, GeoNav vehicles, and accounts at Bank of Georgia, TBC Bank, and ProCredit Bank. Look up companies in the public registry (NAPR) and check official National Bank of Georgia (NBG) exchange rates.

Other plugins

Frontend Design

Frontend design skill for UI/UX implementation

Superpowers

Core skills library for Claude Code: test-driven development (TDD), debugging, collaboration patterns, and proven techniques

Code Review

Automated code review for pull requests using multiple specialized agents with confidence-based scoring
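
As a rough picture of what confidence-based scoring across several agents can look like, here is a minimal sketch. It is not the plugin's actual logic: the 0 to 100 scale and the default threshold of 80 match the plugin's documentation, but the Finding fields, the deduplication rule, and the sample findings are all hypothetical.

```python
from dataclasses import dataclass


@dataclass(frozen=True)
class Finding:
    """Hypothetical shape of one issue reported by a review agent."""
    agent: str
    location: str
    message: str
    confidence: int  # scale: 0 to 100


def filter_findings(findings, threshold=80):
    """Merge duplicate findings, then drop low-confidence ones.

    The default threshold of 80 matches the plugin's default.
    """
    best = {}
    for finding in findings:
        # Assumed rule: same location and message means the same issue.
        key = (finding.location, finding.message)
        if key not in best or finding.confidence > best[key].confidence:
            best[key] = finding
    kept = [f for f in best.values() if f.confidence >= threshold]
    # Highest confidence first.
    return sorted(kept, key=lambda f: f.confidence, reverse=True)


# Hypothetical reports from three agents reviewing one pull request.
reports = [
    Finding("bugs", "app.py:10", "possible None dereference", 85),
    Finding("security", "app.py:10", "possible None dereference", 92),
    Finding("style", "app.py:30", "variable name is unclear", 40),
]

for f in filter_findings(reports):
    print(f.location, f.message, f.confidence)
# prints: app.py:10 possible None dereference 92
```

Raising the threshold trades fewer false positives for a higher chance of missing a real issue.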

Context7

Upstash Context7 MCP server for up-to-date documentation lookup. Connects to Context7's hosted remote MCP server (https://mcp.context7.com/mcp) to pull version-specific documentation and code examples directly from source repositories into your LLM context. No local Node.js or npx is required. Authenticate with Context7 when prompted.

Code Simplifier

Agent that simplifies and refines code for clarity, consistency, and maintainability while preserving functionality

Playwright

Microsoft's MCP server for browser automation and end-to-end testing. Lets Claude interact with web pages, take screenshots, fill forms, click elements, and run automated browser testing workflows.
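
Context7 and Playwright are both MCP servers, but a hosted server is reached by URL while a local one is launched as a process. The sketch below builds one client config entry of each kind. Only the Context7 URL comes from this listing. The mcpServers layout, the entry names, the needs_local_runtime helper, and launching Playwright through npx with the @playwright/mcp package are assumptions, so check your client's documentation.

```python
import json

# Assumed layout: the common "mcpServers" client config shape.
config = {
    "mcpServers": {
        # Remote server: the client only needs the URL.
        "context7": {
            "type": "http",
            "url": "https://mcp.context7.com/mcp",
        },
        # Local server (assumed launch command): the client starts a process.
        "playwright": {
            "command": "npx",
            "args": ["@playwright/mcp@latest"],
        },
    }
}


def needs_local_runtime(entry):
    """Hypothetical helper: True if the entry launches a local command."""
    return "command" in entry


# Emit the config as JSON for pasting into a client settings file.
print(json.dumps(config, indent=2))
```

The Context7 entry has no launch command, which is why it needs no local Node.js or npx.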