Wealth.com

Bring your clients' estate plans, tax returns, and documents into Claude, with instant snapshots, risk analysis, and advisor-ready summaries.

Wealth.com brings estate-planning intelligence into Claude for financial advisors and their teams.

Look up any client in your book and pull a complete picture of their estate in seconds, without switching tabs or digging through PDFs. Ask Claude to walk you through a client's estate snapshot, flag planning risks and gaps, or draft an executive summary you can bring straight into a client meeting.

Key capabilities:

  • Client lookup
  • Estate snapshots
  • Risk analysis
  • Executive summaries
  • Annual Tax Lookback reports
  • Document intelligence (wills, trusts, tax returns, statements)

Built for the advisor workflow: ask in plain language and get answers grounded in your clients' actual documents and estate data, all within your firm's authenticated Wealth.com access.

Tools

  • find_client
  • get_clients
  • get_estate_risks
  • get_estate_snapshot
  • get_executive_summary
  • get_extraction_result
  • get_lookback_report
  • list_documents
  • upload_extract_document

Only use plugins from developers you trust. Anthropic does not control which tools developers make available and cannot verify that they will work as intended or that they won’t change.

Other plugins

monday.com

Auto-connect

monday.com project management & CRM for projects, tasks, portfolios, boards, workflows, milestones, dependencies, forms, dashboards, cross-project portfolio status, and critical paths.

By monday.com

[Retiring] Intuit QuickBooks

Retiring January 2027. Send QuickBooks invoices, estimates, and payment links; get reports, bills, customers, leads, payroll, benchmarks, and loans. Move to Intuit QuickBooks to keep working in Claude.

By Intuit QuickBooks

Google Drive

Search, read, and upload files instantly

By Google

Microsoft 365

Access SharePoint, OneDrive, Outlook, and Teams directly in Claude

By Anthropic

Slack

Auto-connect

Send messages, create canvases, and fetch Slack data

By Slack

Notion

Auto-connect

Connect your Notion workspace to search, update, and power workflows across tools

By Notion
