Wealthbox

Advisor workflows for Wealthbox CRM: onboarding data orchestration, client service request tracking, recommendation and suitability records, client meeting preparation, and identifying clients affected by external changes.

What’s included

  • document-recommendation-suitability: Combine interaction evidence and current financial data into a complete record of the client context, recommendation, targeted risk, supporting rationale, and resulting work.
  • identify-clients-affected-by-change: Read an external change and determine which Wealthbox clients or prospects are likely to be affected and what follow-up should occur.
  • manage-client-service-request: Convert a client request into a tracked, multi-step Wealthbox service process informed by the complete client relationship.
  • orchestrate-onboarding-data: Build a verified onboarding data set from uploaded materials and connected systems, reconcile conflicting sources, and route the resulting information and work to Wealthbox and the appropriate special…
  • prepare-client-meeting: Create a concise, decision-ready briefing for an upcoming client or prospect meeting by synthesizing the complete client relationship across connected systems.
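
The "reconcile conflicting sources" step in orchestrate-onboarding-data is easier to picture with a small example. This is a minimal sketch, assuming each source reports simple field and value pairs: values that agree are accepted, and values that disagree are held for advisor review. The source names, their priority order, the FieldValue type, the reconcile function, and the sample data are all hypothetical. They are not part of the plugin or the Wealthbox API.

```python
from dataclasses import dataclass

# Hypothetical trust order, most trusted first (an assumption, not plugin behavior).
SOURCE_PRIORITY = ["custodian", "signed_form", "crm"]


@dataclass(frozen=True)
class FieldValue:
    """Hypothetical record: one source's value for one onboarding field."""
    field: str
    value: str
    source: str


def source_rank(item: FieldValue) -> int:
    """Return a sort key where lower is more trusted; unlisted sources sort last."""
    if item.source in SOURCE_PRIORITY:
        return SOURCE_PRIORITY.index(item.source)
    return len(SOURCE_PRIORITY)


def reconcile(values: list[FieldValue]):
    """Split fields into agreed values and conflicts that need human review."""
    by_field: dict[str, list[FieldValue]] = {}
    for item in values:
        by_field.setdefault(item.field, []).append(item)

    agreed: dict[str, str] = {}
    needs_review: dict[str, list[FieldValue]] = {}
    for name, candidates in by_field.items():
        ranked = sorted(candidates, key=source_rank)
        # Ignore case and surrounding whitespace when comparing values.
        distinct = {c.value.strip().casefold() for c in candidates}
        if len(distinct) == 1:
            # No conflict: keep the spelling from the most trusted source.
            agreed[name] = ranked[0].value.strip()
        else:
            # Conflict: keep every candidate, most trusted first.
            needs_review[name] = ranked
    return agreed, needs_review


# Hypothetical sample data: the emails agree, the states do not.
sample = [
    FieldValue("email", "Ann@example.com", "crm"),
    FieldValue("email", "ann@example.com", "signed_form"),
    FieldValue("state", "WA", "crm"),
    FieldValue("state", "OR", "custodian"),
]
agreed, needs_review = reconcile(sample)
```

In this sketch the priority order only sorts the candidates and never settles a real conflict on its own, so a mismatch such as the two state values stays visible until someone resolves it.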

Small Business

Pre-built small business workflows to help you run and grow your business. Supports most of the tools you already use. You approve every step that touches money or customers. Install it, then ask Claude to help you get onboarded.

HubSpot

Auto-connect

CRM context for every answer, insight, and action.

monday.com

Auto-connect

monday.com project management and CRM for projects, tasks, portfolios, boards, workflows, milestones, dependencies, forms, dashboards, cross-project portfolio status, and critical paths.

Atlassian

Auto-connect

Search, read, and update Jira, Confluence, Bitbucket, Loom, and other Atlassian apps with your existing Atlassian permissions.

Linear

Auto-connect

Manage issues, projects, and team workflows in Linear.

ClickUp

Auto-connect

Project management and collaboration for teams and agents.
