Wealthbox

Search, update, and manage Wealthbox data from inside Claude

Wealthbox is a CRM built for financial advisors and wealth management firms. This connector brings your Wealthbox data directly into Claude.

Search and update contacts, review and add notes, and track opportunities across your pipeline. Manage projects and workflow templates, and look up or create tasks. Check calendar events and meetings tied to any client. Work with the custom objects and custom fields specific to your firm, add comments and tags to keep records organized, link related contacts together, and look up users, teams, and workspaces across your organization.

The connector is built for financial advisors, enterprise RIA firms, and broker-dealers that already manage client relationships in Wealthbox. Ask Claude to prep for a client meeting, follow up on a deal, or update a record, and Claude works directly against your live CRM data.

Tools

  • AddRelatedContact
  • AddTag
  • CreateComment
  • CreateContact
  • CreateCustomObject
  • CreateEvent
  • CreateNote
  • CreateOpportunity
  • CreateProject
  • CreateTag
  • CreateTask
  • CreateWorkflow
  • GetContact
  • GetCustomFieldValue
  • GetCustomObject
  • GetCustomObjectType
  • GetEvent
  • GetMeeting
  • GetNote
  • GetOpportunity
  • GetOpportunityPipeline
  • GetOpportunityStage
  • GetProject
  • GetRepeatingTask
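
The minimal sketch below groups the listed tool names by their leading verb. The helpers `split_tool_name` and `group_by_verb` are hypothetical and are not part of the connector.

```python
import re
from collections import defaultdict

# Tool names copied from the list above.
TOOLS = [
    "AddRelatedContact", "AddTag", "CreateComment", "CreateContact",
    "CreateCustomObject", "CreateEvent", "CreateNote", "CreateOpportunity",
    "CreateProject", "CreateTag", "CreateTask", "CreateWorkflow",
    "GetContact", "GetCustomFieldValue", "GetCustomObject",
    "GetCustomObjectType", "GetEvent", "GetMeeting", "GetNote",
    "GetOpportunity", "GetOpportunityPipeline", "GetOpportunityStage",
    "GetProject", "GetRepeatingTask",
]


def split_tool_name(name):
    """Hypothetical helper: split a PascalCase name into (verb, record type)."""
    verb, *rest = re.findall(r"[A-Z][a-z]*", name)
    return verb, "".join(rest)


def group_by_verb(names):
    """Hypothetical helper: map each leading verb to its record types."""
    groups = defaultdict(list)
    for name in names:
        verb, record_type = split_tool_name(name)
        groups[verb].append(record_type)
    return dict(groups)


for verb, record_types in group_by_verb(TOOLS).items():
    print(verb, len(record_types))
# Add 2
# Create 10
# Get 12
```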

Only use plugins from developers you trust. Anthropic does not control which tools developers make available and cannot verify that they will work as intended or that they won’t change.

Wispr Flow

Auto-connect

Your meetings, notes, and tasks from Wispr Flow, now available as native context for Claude.

HubSpot

Auto-connect

CRM context for every answer, insight, and action

monday.com

Auto-connect

monday.com project management & CRM for projects, tasks, portfolios, boards, workflows, milestones, dependencies, forms, dashboards, cross-project portfolio status, and critical paths.

Small Business

Pre-built workflows to help you run and grow your small business. Supports most of the tools you already use. You approve every step that touches money or customers. Install it, then ask Claude to help you get onboarded.

Google Calendar

Manage your schedule and coordinate meetings effortlessly

Microsoft 365

Access SharePoint, OneDrive, Outlook, and Teams directly in Claude
