Webex Meetings

AI-powered workflows for Webex meetings

Streamline meeting management with automated scheduling, access to recordings and transcripts, and meeting recaps.

Tools

  • webex-list-meetings
  • webex-create-meeting
  • webex-update-meeting
  • webex-delete-meeting
  • webex-get-meeting-status
  • webex-get-meeting-summary
  • webex-list-recordings
  • webex-list-transcripts

Only use plugins from developers you trust. Anthropic does not control which tools developers make available and cannot verify that they will work as intended or that they won’t change.

ClickUp

Auto-connect

Project management and collaboration for teams and agents

By ClickUp

Wispr Flow

Auto-connect

Your meetings, notes, and tasks from Wispr Flow, now available as native context for Claude

By Wispr Flow

Gmail

Draft replies, summarize threads, and search your inbox

By Google

Microsoft 365

Access SharePoint, OneDrive, Outlook, and Teams directly in Claude

By Anthropic

Slack

Auto-connect

Send messages, create canvases, and fetch Slack data

By Slack

Notion

Auto-connect

Connect your Notion workspace to search it, update it, and power workflows across tools

By Notion
