Webex for Claude

Access your Webex meetings, messaging, and Vidcast content securely in Claude.

Webex Suite MCP gives you secure access to your Webex meetings, messages, and Vidcast content right inside Claude, so everything you need is available where you work.

Meetings - View your upcoming and past meetings, check who attended and their status, create or update a meeting, get meeting summaries, and access recordings and transcripts, all with a simple request.

"What meetings do I have this week?"

"Summarise my last team meeting."

"Schedule a 30-min call with my team on Friday at 2pm."

"Show me the transcripts from yesterday's product review."

Messaging - Search across all your Webex spaces and messages, read or send messages, create and manage spaces, and share or download files without opening Webex.

"Find all my unread messages for today."

"Create a new space called 'FY27 Planning'."

"What's the latest update in the launch-readiness space?"

Vidcast - Browse your own videos, find content shared with you, search across org-wide Vidcasts, and get transcripts or highlights to catch the key moments from any video.

"Show me videos that were shared with me this week."

"Get the highlights from yesterday's all-hands video."

"Find Vidcast videos about the new product onboarding."

All of this works securely through your existing Webex account, with no new logins and no extra setup required.

Tools

  • vidcast-get-video-highlights
  • vidcast-get-video-transcript
  • vidcast-list-my-videos
  • vidcast-list-shared-with-me
  • vidcast-search-videos
  • webex-download-file
  • webex-get-meeting-status
  • webex-get-meeting-summary
  • webex-get-message
  • webex-get-space
  • webex-list-meetings
  • webex-list-recordings
  • webex-list-transcripts
  • webex-manage-meeting
  • webex-manage-membership
  • webex-manage-space
  • webex-manage-webhook
  • webex-search-messages
  • webex-search-spaces
  • webex-share-file
  • webex-upload-file
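
To give a sense of how an MCP client such as Claude reaches these tools, here is a minimal sketch of the JSON-RPC 2.0 messages that MCP uses to discover and invoke a tool. It only builds the messages and does not connect to Webex. The tool name comes from the list above; the make_request helper is hypothetical, and the arguments are left empty, since the real argument names are defined by the server's own input schema.

```python
import json
from typing import Any, Dict, Optional


def make_request(request_id: int, method: str,
                 params: Optional[Dict[str, Any]] = None) -> str:
    """Hypothetical helper: serialize one JSON-RPC 2.0 request as a string."""
    message: Dict[str, Any] = {"jsonrpc": "2.0", "id": request_id, "method": method}
    if params is not None:
        message["params"] = params
    return json.dumps(message)


# Step 1: ask the server which tools it offers and what inputs each accepts.
list_request = make_request(1, "tools/list")

# Step 2: invoke one tool by name.
# Fill in "arguments" with the field names from the tool's inputSchema.
call_request = make_request(2, "tools/call", {
    "name": "webex-search-messages",
    "arguments": {},
})

print(list_request)
print(call_request)
```

A client would typically send tools/list first and read each tool's inputSchema from the response, then use those field names when filling in the arguments for tools/call.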

Only use plugins from developers you trust. Anthropic does not control which tools developers make available and cannot verify that they will work as intended or that they won’t change.
