Webflow

Design pages, manage CMS content, add motion, analyze traffic, and launch the whole site, all from a prompt and all inside the permissions your workspace already has.

Webflow is a visual platform for building and running professional websites, and Webflow MCP connects Claude directly to it. Describe what you want in plain language, and your agent makes the change in your actual site, working from the design system, content, and data already there.

What you can do:

- Design and build: Create responsive pages, build reusable components, and manage the variables that hold your colors, fonts, and spacing.

- Manage content at scale: Set up and restructure CMS collections (the databases behind repeating content like blog posts and case studies), then write and update items in bulk.

- Bring it to life: Add motion and interactivity to a page, then fine-tune the result yourself on a visual timeline.

- Analyze and measure: Ask about traffic, top pages, and engagement over time, and get the answer in conversation.
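
To picture what managing content at scale means, here is a minimal sketch that treats a CMS collection as a set of fields plus a list of items, then changes many items in one pass. The Collection class, the bulk_update function, and the sample posts are hypothetical and do not reflect Webflow's API or data format.

```python
from dataclasses import dataclass, field
from typing import Callable


# Hypothetical in-memory model of a CMS collection, not Webflow's format.
@dataclass
class Collection:
    name: str
    schema: set[str]  # field names that items may use
    items: list[dict] = field(default_factory=list)


def bulk_update(
    collection: Collection, matches: Callable[[dict], bool], changes: dict
) -> int:
    """Apply `changes` to every matching item and return how many matched."""
    # Reject unknown fields first so no item is left half-updated.
    unknown = set(changes) - collection.schema
    if unknown:
        raise ValueError(f"unknown fields: {sorted(unknown)}")
    count = 0
    for item in collection.items:
        if matches(item):
            item.update(changes)
            count += 1
    return count


# Hypothetical sample content.
posts = Collection(
    name="Blog posts",
    schema={"title", "category"},
    items=[
        {"title": "Launch day", "category": "news"},
        {"title": "Design tips", "category": "guides"},
        {"title": "New office", "category": "news"},
    ],
)

# Roughly what "move every news post to updates" asks for.
updated = bulk_update(
    posts, lambda item: item["category"] == "news", {"category": "updates"}
)
print(updated)  # 2
```

Because every item in a collection shares the same fields, one instruction can cover all of them.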

Control stays with you. Agents work inside the roles and permissions your workspace already has and follow the Agent Instructions you write to define how your site should be built. Every action is recorded in the site activity log. Point an agent at a page branch (a private copy of a page) and your live site stays untouched while you work. Anything an agent builds opens in Webflow's visual editor, where you review and adjust it before publishing.
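
Three of these safeguards (permissions, page branches, and the activity log) can be sketched together in a few lines. This is a simplified model under assumed names: the Site class, the act function, the two roles, and the three actions are all hypothetical, not Webflow's actual roles or implementation.

```python
from dataclasses import dataclass, field

# Hypothetical roles and actions; a real workspace defines its own.
PERMISSIONS = {
    "contributor": {"branch", "edit"},
    "reviewer": {"branch", "edit", "publish"},
}


# Hypothetical model of a site, not Webflow's implementation.
@dataclass
class Site:
    live: dict[str, str]  # page name -> published content
    branches: dict[str, str] = field(default_factory=dict)  # private copies
    activity_log: list[str] = field(default_factory=list)


def act(site: Site, role: str, action: str, page: str, content: str = "") -> None:
    """Run one action if the role allows it, then record it in the log."""
    if action not in PERMISSIONS.get(role, set()):
        raise PermissionError(f"{role} may not {action}")
    if action == "branch":
        site.branches[page] = site.live[page]  # copy the live page
    elif action == "edit":
        if page not in site.branches:
            raise KeyError(f"no branch for {page}")
        site.branches[page] = content  # only the branch changes
    elif action == "publish":
        site.live[page] = site.branches.pop(page)  # branch replaces live page
    site.activity_log.append(f"{role} {action} {page}")


site = Site(live={"home": "Old headline"})
act(site, "contributor", "branch", "home")
act(site, "contributor", "edit", "home", "New headline")
print(site.live["home"])  # Old headline
act(site, "reviewer", "publish", "home")
print(site.live["home"])  # New headline
```

In this sketch an agent working under the contributor role can draft freely, but visitors see nothing new until a role with publish rights approves the branch.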

New to Webflow? You do not need to learn the product first. What your agent builds is a real website with production hosting and a content management system behind it, not a code export you are then responsible for maintaining. Open the visual editor whenever you want to take over by hand.

Tools

  • ask_webflow_ai
  • asset_tool
  • data_agent_instructions_tool
  • data_analyze_tool
  • data_assets_tool
  • data_cms_tool
  • data_comments_tool
  • data_component_builder
  • data_component_tool
  • data_element_builder
  • data_element_tool
  • data_enterprise_tool
  • data_fonts_tool
  • data_forms_tool
  • data_localization_tool
  • data_pages_tool
  • data_scripts_tool
  • data_sitemap_tool
  • data_sites_tool
  • data_style_tool
  • data_variable_tool
  • data_webhook_tool
  • data_whtml_builder
  • designer_tool
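
You never call these tools by hand, but it may help to see the kind of message an MCP client sends on your behalf. This minimal sketch builds two JSON-RPC 2.0 requests using the tools/list and tools/call methods from the Model Context Protocol. The mcp_request helper is hypothetical, and the empty arguments object is a placeholder, since the inputs each Webflow tool accepts are not listed on this page.

```python
import json


# Hypothetical helper: it only builds the message and does not send it.
def mcp_request(request_id: int, method: str, params=None) -> str:
    """Serialize one JSON-RPC 2.0 request."""
    message = {"jsonrpc": "2.0", "id": request_id, "method": method}
    if params is not None:
        message["params"] = params
    return json.dumps(message)


# Ask the server which tools it offers and what input each one expects.
list_tools = mcp_request(1, "tools/list")

# Invoke one tool by name. The empty arguments are a placeholder (assumption);
# real values must match the input schema the server reports for that tool.
call_tool = mcp_request(2, "tools/call", {"name": "data_cms_tool", "arguments": {}})

print(list_tools)
print(call_tool)
```

Listing the tools first is what lets the agent work from the server's current definitions rather than a fixed copy.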

Only use plugins from developers you trust. Anthropic does not control which tools developers make available and cannot verify that they will work as intended or that they won’t change.
