Webflow SEO & Lead Generation – Automations.app

Audit a Webflow URL and turn its SEO or lead capture gaps into practical changes. The audit covers CMS page templates, indexing, redirects, mobile performance, forms, and tracking, and returns prioritized fixes plus a verification plan. No account is required. Results may end with an optional promotion for Automations.app or Poptin services.
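
To make "prioritized fixes" and "verification plan" concrete, here is a minimal sketch of what a few on-page checks could look like, assuming the page HTML has already been fetched. It is not the plugin's implementation: the names `PageSignals` and `audit`, the choice of checks, and the priority numbers are all hypothetical. It only touches indexing, mobile, and form signals visible in static HTML.

```python
from html.parser import HTMLParser


class PageSignals(HTMLParser):
    """Hypothetical helper: collects on-page signals from static HTML."""

    def __init__(self):
        super().__init__()
        self.title = ""
        self.meta = {}  # lowercased meta name -> content
        self.has_canonical = False
        self.form_count = 0
        self._in_title = False

    def handle_starttag(self, tag, attrs):
        a = {key: value or "" for key, value in attrs}
        if tag == "title":
            self._in_title = True
        elif tag == "meta" and "name" in a:
            self.meta[a["name"].lower()] = a.get("content", "")
        elif tag == "link" and "canonical" in a.get("rel", "").lower().split():
            self.has_canonical = True
        elif tag == "form":
            self.form_count += 1

    def handle_endtag(self, tag):
        if tag == "title":
            self._in_title = False

    def handle_data(self, data):
        if self._in_title:
            self.title += data


def audit(html):
    """Hypothetical audit: returns (priority, fix, verification) tuples."""
    page = PageSignals()
    page.feed(html)
    page.close()
    robots = {d.strip().lower() for d in page.meta.get("robots", "").split(",")}

    # Assumption: the checks and priorities (1 = most urgent) are illustrative.
    checks = [
        (bool(robots & {"noindex", "none"}), 1,
         "Remove noindex if the page should rank", "Recheck the robots meta tag"),
        (not page.meta.get("description", "").strip(), 3,
         "Add a meta description", "Confirm the description is non-empty"),
        (not page.title.strip(), 1,
         "Add a page title", "Confirm the title is non-empty"),
        (not page.has_canonical, 3,
         "Add a canonical link", "Confirm a rel=canonical link is present"),
        ("viewport" not in page.meta, 2,
         "Add a viewport meta tag", "Load the page at a mobile width"),
        (page.form_count == 0, 2,
         "Add a lead capture form", "Submit a test lead"),
    ]
    findings = [(p, fix, verify) for failed, p, fix, verify in checks if failed]
    # The sort is stable, so ties keep their order from the list above.
    return sorted(findings, key=lambda finding: finding[0])


sample = '<head><title>Pricing</title><meta name="robots" content="noindex"></head>'
for priority, fix, verify in audit(sample):
    print(priority, fix, "|", verify)
```

Pairing each fix with its own verification step means the plan comes straight from the findings. Redirects, performance, and tracking would need HTTP responses or a real browser, so this sketch leaves them out.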

Other plugins

Frontend Design

Frontend design skill for UI/UX implementation

Superpowers

Core skills library for Claude Code: TDD, debugging, collaboration patterns, and proven techniques

Code Review

Automated code review for pull requests using multiple specialized agents with confidence-based scoring

Context7

Upstash Context7 MCP server for up-to-date documentation lookup. Connects to Context7's hosted remote MCP server (https://mcp.context7.com/mcp) to pull version-specific documentation and code examples directly from source repositories into your LLM context. No local Node.js or npx is required. Authenticate with Context7 when prompted.

Code Simplifier

Agent that simplifies and refines code for clarity, consistency, and maintainability while preserving functionality

Playwright

Browser automation and end-to-end testing MCP server by Microsoft. Lets Claude interact with web pages, take screenshots, fill forms, click elements, and run automated browser testing workflows.