WebMCP Evaluator

Get a detailed, actionable review and build plan for making any public page ready for AI agents, based on your content rather than generic advice.

WebMCP Evaluator reviews one public HTTPS page and gives you an actionable, detailed build plan based on that page's own content:

- Registered tools: the WebMCP tools the page already registers, each with a recommendation to keep it, rename it, or fix its description.

- Recommended tools: tools to add, each tied to a link, form, or registered tool on the page.

- Do-not-expose list: actions agents must not be given, such as payment, ordering, or anything irreversible.
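
One way to picture the three parts of the plan is as a single data structure you can check for consistency before building anything. This is a minimal sketch, not the plugin's actual output format: the `Plan` shape, its field names, `findProblems`, and the sample tool names are all hypothetical.

```typescript
// Hypothetical shape for the three-part plan; not the plugin's real schema.
type Verdict = "keep" | "rename" | "fix-description";

interface Plan {
  registered: { name: string; verdict: Verdict }[];
  // Each recommended tool points at the link, form, or tool it is tied to.
  recommended: {
    name: string;
    anchor: { kind: "link" | "form" | "tool"; ref: string };
  }[];
  doNotExpose: string[];
}

// Hypothetical helper: reports recommended tools that contradict the plan.
function findProblems(plan: Plan): string[] {
  const problems: string[] = [];
  for (const tool of plan.recommended) {
    // A recommended tool must not match a blocked action by name.
    if (plan.doNotExpose.some((action) => action === tool.name)) {
      problems.push(`${tool.name}: on the do-not-expose list`);
    }
    // A tool anchor must name a tool the page already registers.
    if (
      tool.anchor.kind === "tool" &&
      !plan.registered.some((r) => r.name === tool.anchor.ref)
    ) {
      problems.push(`${tool.name}: tied to an unregistered tool`);
    }
  }
  return problems;
}

// Hypothetical sample plan containing one conflict.
const samplePlan: Plan = {
  registered: [{ name: "search", verdict: "rename" }],
  recommended: [
    { name: "filter_results", anchor: { kind: "tool", ref: "search" } },
    { name: "place_order", anchor: { kind: "form", ref: "#checkout" } },
  ],
  doNotExpose: ["place_order", "make_payment"],
};

console.log(findProblems(samplePlan));
// prints one problem: "place_order: on the do-not-expose list"
```

Matching by name catches only exact collisions, so a person should still check that no recommended tool triggers a blocked action indirectly.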

Where a free scan gives you only a score, this plan gives you a list of what to build. Ask Claude to summarize the plan for the site owner, or to turn the recommended tools into WebMCP registration code.
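
As a rough idea of what that registration code could look like, here is a minimal sketch for one read-only tool tied to a search form. The `registerTool` method and the `name`, `description`, `inputSchema`, and `execute` fields are assumptions about the WebMCP interface and should be checked against the current draft; `search_articles`, the helper functions, and the sample titles are hypothetical.

```typescript
// Assumed shape of a WebMCP tool definition; verify against the current draft.
interface ToolDefinition {
  name: string;
  description: string;
  inputSchema: object;
  execute(input: { query: string }): unknown;
}

// Assumed registration interface, passed in so it can be swapped or faked.
interface ToolRegistry {
  registerTool(tool: ToolDefinition): void;
}

// Hypothetical page content backing the search form.
const articleTitles = ["Shipping policy", "Return policy", "Size guide"];

// Case-insensitive substring match over the titles.
function searchArticles(query: string): string[] {
  const needle = query.toLowerCase();
  return articleTitles.filter((t) => t.toLowerCase().indexOf(needle) !== -1);
}

// Registers the tool and returns true, or returns false if no registry exists.
function registerSearchTool(registry: ToolRegistry | undefined): boolean {
  if (!registry) return false;
  registry.registerTool({
    name: "search_articles", // hypothetical tool name
    description: "Search help articles by title. Read-only.",
    // JSON Schema describing the single required argument.
    inputSchema: {
      type: "object",
      properties: { query: { type: "string" } },
      required: ["query"],
    },
    execute: ({ query }) => searchArticles(query),
  });
  return true;
}
```

On a live page, the registry argument would be whatever WebMCP entry point the browser exposes. Returning false when it is missing lets the page keep working in browsers without WebMCP support.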

Tools

- evaluate_webmcp
- get_credits
- reload_credits

Only use plugins from developers you trust. Anthropic does not control which tools developers make available and cannot verify that they will work as intended or that they won’t change.

Other plugins

Notion

Auto-connect

Connect your Notion workspace to search, update, and power workflows across tools

Atlassian

Auto-connect

Search, read and update Jira, Confluence, Bitbucket, Loom and other Atlassian apps with your existing Atlassian permissions.

Supabase

Auto-connect

Manage databases, authentication, and storage

HubSpot

Auto-connect

CRM context for every answer, insight, and action

Linear

Auto-connect

Manage issues, projects & team workflows in Linear

Small Business

Pre-built small business workflows to help you run and grow your business. Supports a majority of the tools you already use. You approve every step that touches money or customers. Install and then ask Claude to help you get onboarded.
