Website Auditor

AI visibility + site audits: see if ChatGPT, Perplexity, Claude & Gemini recommend a website.

Website Auditor checks and monitors how a website shows up in AI assistants (ChatGPT, Perplexity, Claude, Gemini) and runs a standard technical audit (SEO, security headers, broken links, performance). It returns an AI-visibility score, changes over time, competitor comparisons, and specific fixes.

You can try it with no API key and no setup: get_sample_audit returns a complete sample report in the exact shape of a real audit.

Auditing your own site requires a Website Auditor subscription ($10/month). Eligible new customers get a 7-day free trial; a payment method is required, but there is no charge until the trial ends. With any valid key, check_upgrade_status reports your standing.
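
The access and trial rules described above can be written out as a minimal sketch. The helpers can_call and first_charge_date are hypothetical and are not part of the plugin. The listing only spells out the rules for get_sample_audit, check_upgrade_status, and auditing your own site, so the sketch covers only those.

```python
from datetime import date, timedelta

TRIAL_DAYS = 7  # trial length stated in the listing


def can_call(tool: str, has_valid_key: bool, has_subscription: bool) -> bool:
    """Hypothetical helper: report whether a tool should be usable."""
    if tool == "get_sample_audit":
        return True  # works with no API key
    if tool == "check_upgrade_status":
        return has_valid_key  # any valid key is enough
    if tool == "run_audit":
        return has_subscription  # auditing your own site needs a subscription
    raise ValueError(f"The listing gives no access rule for {tool}")


def first_charge_date(trial_start: date) -> date:
    """Hypothetical helper: estimate the earliest date of the first charge."""
    # No charge until the trial ends.
    return trial_start + timedelta(days=TRIAL_DAYS)


print(can_call("get_sample_audit", False, False))  # True
print(can_call("run_audit", True, False))          # False
print(first_charge_date(date(2025, 1, 1)))         # 2025-01-08
```

In practice, check_upgrade_status is the place to confirm your standing rather than inferring it locally.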

Tools

  • get_sample_audit
  • get_ai_visibility
  • run_audit
  • get_changes
  • compare_competitors
  • track_site
  • untrack_site
  • list_tracked_sites
  • get_monitoring_status
  • get_benchmark
  • get_recommendations
  • generate_schema
  • get_report
  • check_upgrade_status

Only use plugins from developers you trust. Anthropic does not control which tools developers make available and cannot verify that they will work as intended or that they won’t change.
