Website Generator by B12

Build a website or web app in minutes! Generate and design your website, write its code, and create its copy. Powered by B12. Contact: hello@b12.io

The Website Generator MCP (Model Context Protocol) server uses AI to create a professional, engaging, and user-friendly website or web app in seconds. To start, provide the name of your project or business and a description of what to build (goals, structure, etc.).

Tools

  • generate_website

Only use plugins from developers you trust. Anthropic does not control which tools developers make available and cannot verify that they will work as intended or that they won’t change.

Other plugins

Shopify

Build, manage, and analyze your Shopify store

By Shopify

HubSpot

Auto-connect

CRM context for every answer, insight, and action

By HubSpot

Firecrawl

Search and extract web data

By Firecrawl

Netlify

Create, deploy, manage, and secure websites on Netlify

By Netlify

Lovable

Auto-connect

Build, iterate, inspect, and deploy Lovable apps

By Lovable

Gamma

Create presentations, docs, socials, and sites with AI

By Gamma
