Website Redesign & Landing Page Design

Website redesign and landing page design from a link. Claude looks at your page in a real browser and builds a new version as a finished HTML page, using your own photos, prices and colors. For a Shopify shop, you also get a section file. No site yet? Link to a page you like.

What’s included

  • Pagespool for Website Screenshots: Connects to api.pagespool.com

  • website-redesign: Website redesign and landing page design. A new version of someone's homepage or online shop, a landing page for a business, or a website like one they link. Use for every request to make, redo or imp…

Other plugins

Adobe

Design, combine, and edit with Adobe pro tools

Small Business

Pre-built workflows to help you run and grow your small business. Supports most of the tools you already use. You approve every step that touches money or customers. Install it, then ask Claude to help you get onboarded.

Miro

Access and create new content on Miro boards

Google Drive

Search, read, and upload files instantly

Microsoft 365

Access SharePoint, OneDrive, Outlook, and Teams directly in Claude

Canva

Auto-connect

Search, create, autofill, and export Canva designs
