Website SEO Audit

Find out what keeps your website from showing up well on Google. Claude checks your site page by page, tells you the one thing to fix first, and writes new titles and descriptions that you can paste in.

  • Developer tier: Verified (verified plugins come from developers whose identity Anthropic has verified)
  • Made by Pagespool
  • Categories: Marketing, Websites

What’s included

  • Pagespool for SiteOne Crawler: Connects to api.pagespool.com

  • website-seo-audit: SEO audit of a website, with new titles and meta descriptions to paste in. Use when somebody asks what is wrong with their site's SEO, why it doesn't show up or rank on Google, how to improve it, and…

Other plugins

Shopify

Build, manage, and analyze your Shopify store

HubSpot (auto-connect)

CRM context for every answer, insight, and action

Metricool Social Media Management

Use AI to schedule posts and to analyze and manage social media

Firecrawl

Search and extract web data

Playwright

Browser automation and end-to-end testing MCP server by Microsoft. Enables Claude to interact with web pages, take screenshots, fill forms, click elements, and perform automated browser testing workflows.

Windsor.ai

Report on Instagram, Meta Ads, Google Ads, Google Analytics, Google Search Console, Google Business Profile, YouTube, TikTok, LinkedIn & 350+ sources, and manage ads and posts.
