Webull

Your Global Multi-Asset Trading & Analysis Powerhouse

Connect your Webull account to Claude and explore global financial markets through natural conversation. Ask about account balances, positions, real-time quotes, historical price bars, K-line (candlestick) charts, futures and options data, analyst ratings, and price targets, or manage your watchlists, all without leaving the chat.

Webull MCP brings institutional-grade market intelligence to your fingertips, combining real-time data, deep analytics, and portfolio visibility with bank-level account security, so you can research, monitor, and act with confidence.

Tools

  • add_watchlist_instruments
  • create_watchlist
  • delete_watchlist
  • get_account_balance
  • get_account_list
  • get_account_positions
  • get_analyst_rating
  • get_analyst_target_price
  • get_company_profile
  • get_crypto_bars
  • get_crypto_instruments
  • get_crypto_snapshot
  • get_event_bars
  • get_event_categories
  • get_event_depth
  • get_event_events
  • get_event_instruments
  • get_event_series
  • get_event_snapshot
  • get_event_tick
  • get_futures_bars
  • get_futures_depth
  • get_futures_footprint
  • get_futures_instruments
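
Claude invokes these tools for you, but a minimal sketch may help show roughly what such a call looks like on the wire, using the standard MCP tools/call request over JSON-RPC 2.0. The tool name comes from the list above. The tool_call helper is the example's own, and the arguments are left empty, since this page does not give the tools' input schemas.

```python
import itertools
import json

# JSON-RPC requests need an id so responses can be matched to requests.
_request_ids = itertools.count(1)


def tool_call(name, arguments=None):
    """Hypothetical helper: serialize an MCP tools/call request (nothing is sent)."""
    return json.dumps({
        "jsonrpc": "2.0",
        "id": next(_request_ids),
        "method": "tools/call",
        "params": {"name": name, "arguments": arguments or {}},
    })


# Arguments are left empty here; fill them in from the tool's input schema.
list_accounts = tool_call("get_account_list")

print(list_accounts)
```

In practice, a client would read each tool's real parameters from the server's tools/list response rather than guessing them.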

Only use plugins from developers you trust. Anthropic does not control which tools developers make available and cannot verify that they will work as intended or that they won’t change.

View all plugins

Stripe

Payment processing and financial infrastructure tools

By Stripe

[Retiring] Intuit QuickBooks

Retiring January 2027. Send QuickBooks invoices, estimates, and payment links; get reports, bills, customers, leads, payroll, benchmarks, and loans. Move to Intuit QuickBooks to keep working in Claude.

By Intuit QuickBooks

Interactive Brokers (IBKR)

Trade, invest, analyze, and manage global markets

By Interactive Brokers

Era Context

Manage your personal finances using Claude

By Tinwell Labs Inc, DBA Era

PocketSmith Complete Access

Search and categorise transactions, track your budgets, analyse spending trends, forecast your net worth and monitor your cash flow! Work with your live PocketSmith data in plain language.

By PocketSmith Ltd

Intuit Credit Karma

Credit score factors & insights

By Intuit Credit Karma
