WeInc

A live website with its own link in seconds, right from Claude. Describe your business or paste a page from the chat, and WeInc puts it online. You can also check and connect your own domain.

  • Developer tier: Verified (verified plugins come from developers whose identity Anthropic has verified)
  • Made by: WeInc
  • Categories: Websites

What’s included

  • make-website: Use when the user asks for a website, for example "make me a website", "build a site for my business", "I need a landing page", "a page for my event". Builds a live-ready WeInc site in seconds from wh…
  • own-domain: Use when the user wants their site on its own address, for example "get a domain", "is this name available", "use my own domain", "put my site on mybusiness.com", "I want a proper link". Checks a doma…
  • put-page-online: Use when the user has a page, artifact or HTML in the chat and says things like "put this online", "publish this page", "host this", "give me a link to share this". Saves that exact page as a WeInc we…

Shopify

Build, manage, and analyze your Shopify store

HubSpot

Auto-connect

CRM context for every answer, insight, and action

Firecrawl

Search and extract web data

Playwright

Browser automation and end-to-end testing MCP server by Microsoft. Enables Claude to interact with web pages, take screenshots, fill forms, click elements, and perform automated browser testing workflows.

Netlify

Create, deploy, manage, and secure websites on Netlify.

Lovable

Auto-connect

Build, iterate, inspect, and deploy Lovable apps
