WeInc

Make and publish a real website from your Claude chat, with your own domain, a contact form, online booking and changes by chat.

WeInc puts real websites on the internet from your Claude chat, for any kind of business or project. Your sites appear right in the chat as picture cards.

Put the page Claude made online. Say "put this page online" and WeInc hosts that exact page as a real website, with its own web address and a contact form whose messages reach you. There are no files to download and no hosting to set up.

Or make a site from a description. It can be for a restaurant, salon, plumber, law firm, clinic, gym, church, school, charity, consultant or shop, or it can be an online store, a blog, a portfolio, a landing page, or a wedding or event page with RSVPs. For example, say "Make a website for Rivera Plumbing in Austin, we do drain cleaning from $120, open Mon-Sat 7am-6pm" and a finished draft is in your WeInc account in seconds, with your services, prices and hours on it.

Use your own domain. Ask whether a domain name is available and what it costs per year, or connect a domain you already own: Claude gives you the one setting to change with the company you bought it from, then checks when your site is live on that domain. Nothing is bought in the chat.

Let customers book online. Add a booking section with your services and opening hours; you get an email about each booking, and visitors get a confirmation and a reminder. No payment is taken.

Change it by chat. Reword a headline, update your hours, rename a service or translate the site; add a service, product or question; or add a WhatsApp or Call button. Every change stores an undo point. Bigger design changes open in the WeInc editor with your request ready to confirm.

Afterwards, ask "any new enquiries?" to read what visitors sent through your contact form, ask "is my site on Google?" to see whether search engines can read it, or ask for a printable QR code that opens your site.

You need a WeInc account, free to create at my.we.inc; you sign in once. Making and changing sites is free, and Claude asks before anything goes live.

Tools

  • add_item
  • browse_styles
  • check_domain
  • contact_button
  • create_website
  • edit_website
  • import_page
  • add_booking
  • connect_domain
  • my_websites
  • publish_website
  • read_website
  • request_change
  • search_check
  • site_qr
  • start_website
  • website_details
  • website_enquiries

Only use plugins from developers you trust. Anthropic does not control which tools developers make available and cannot verify that they will work as intended or that they won’t change.
