Copy Any Design by WeInc

Share a link to or a screenshot of a site you like, and get your own live website in that design, with your name and words. You get a preview link in under a minute, and going live is free.

Copy Any Design turns a website you like into your own. Share a link to any public page, or a screenshot or mock-up, and WeInc rebuilds that design for your business: same sections, grid, spacing, type, colours, corners, shadows and phone layout, with your name and words. A preview link comes back in the chat, usually within half a minute.

Ask Claude:

  • "Copy this website's design for my bakery"
  • "Screenshot to website"
  • "Make it closer to the original"
  • "Use my own photos"
  • "Rebuild my website on WeInc" (your own words and pictures are kept once WeInc confirms the site is yours)

Only the design is copied. The other site's words, photos, logos, names, sign-in or payment forms and tracking code are never taken; every page is checked before it is saved.

Nothing goes public until you say yes. Claude can publish your site to a free weinc.app address and connect your own domain. Designs made in Claude Design can also be imported from their shared link.

You need a WeInc account; you can create one for free when Claude asks you to sign in. Making the copy and publishing it on its weinc.app address is free. Connecting your own domain and removing the WeInc badge require a paid WeInc plan.

Tools

  • check_domain
  • connect_domain
  • copy_design
  • design_from_screenshot
  • import_design
  • my_websites
  • publish_website
  • read_design
  • refine_design
  • website_details

Only use plugins from developers you trust. Anthropic does not control which tools developers make available and cannot verify that they will work as intended or that they won’t change.
