Domain for Anything by WeInc

Point a domain you own at anything: your Notion page, Linktree, Shopify store, booking page, Google Doc or a page made in Claude. You get HTTPS with one DNS change, set up right from the chat.

Domain for Anything by WeInc puts your own domain on whatever you already use. Say "point acme.com to my Linktree" and Claude sets it up in seconds: WeInc issues the HTTPS certificate and gives you the one DNS record to add with the provider where you bought the domain. Email on the domain keeps working.

What you can do:

- Point a domain at any HTTPS page: a Notion page, Linktree, Shopify store, booking page, Google Doc or anything else.

- Put a page made in Claude, or a WeInc website, on your own domain.

- Move an old domain to a new site while preserving every URL path.

- Ask "is this domain free?" or "is my domain working?"

- Change where a domain points, or disconnect it, at any time.
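
Moving an old domain without losing its paths can be sketched as a path-preserving forward. This is one plausible reading, not WeInc's implementation: the forward_url function and the example.com target are placeholders.

```python
from urllib.parse import urlsplit, urlunsplit


def forward_url(request_url: str, target: str) -> str:
    """Hypothetical helper: map a URL on the old domain to the new site."""
    request = urlsplit(request_url)
    dest = urlsplit(target)
    # Append the requested path to the target's base path, avoiding "//".
    path = dest.path.rstrip("/") + (request.path or "/")
    return urlunsplit((dest.scheme, dest.netloc, path, "", ""))


print(forward_url("https://acme.com/blog/post", "https://example.com"))
# prints https://example.com/blog/post
```

Keeping the path means old bookmarks and links land on the matching page, provided the new site uses the same paths.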

Safe by design: shortened links, downloads, non-HTTPS addresses and fake sign-in pages are refused, and no purchases are made in the chat.
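
A rough sketch of how the first three refusals could be checked from the URL alone. The refusal_reason function, the shortener list and the file-extension list are assumptions, not WeInc's actual rules.

```python
from pathlib import PurePosixPath
from typing import Optional
from urllib.parse import urlsplit

# Assumed, deliberately short example lists.
SHORTENER_HOSTS = {"bit.ly", "tinyurl.com", "t.co"}
DOWNLOAD_SUFFIXES = {".exe", ".zip", ".dmg", ".apk"}


def refusal_reason(url: str) -> Optional[str]:
    """Hypothetical check: return why a link is refused, or None if it passes."""
    parts = urlsplit(url)
    # Require an https scheme and a host name.
    if parts.scheme != "https" or not parts.hostname:
        return "not https"
    # hostname is already lowercased; ignore a leading "www.".
    if parts.hostname.removeprefix("www.") in SHORTENER_HOSTS:
        return "shortened link"
    # Guess at downloads from the file extension in the path.
    if PurePosixPath(parts.path).suffix.lower() in DOWNLOAD_SUFFIXES:
        return "download"
    return None
```

Fake sign-in pages are left out because a URL check like this cannot reliably spot them; that would likely take inspecting the page itself.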

Starter prompts: "Connect my domain", "Point my domain to my Notion page", "Use my own domain", "Is this domain free?", "Is my domain working?"

Requires a WeInc account; you can create one for free when Claude asks you to sign in. Forwarding your domain to any link is free. Putting your WeInc website on your own domain is part of the Starter plan.

Tools

  • connect_my_domain
  • disconnect_my_domain
  • import_page
  • is_my_domain_working
  • is_this_domain_free
  • my_domains
  • my_websites
  • point_my_domain
  • publish_website

Only use plugins from developers you trust. Anthropic does not control which tools developers make available and cannot verify that they will work as intended or that they won’t change.
