Instant Website by WeInc

Say "make me a website" and see a real one in about a second. Say yes and it goes live on its own link within seconds, with a contact form that sends messages to you.

Instant Website turns a sentence about your business into a real website on the internet: a live link anyone can visit, not a mock-up or a code file.

Tell Claude what you do. Claude writes the words from what you said, and the site is made in about a second, with:

  • colours and fonts suited to your kind of business (or the colour you ask for)
  • photos of businesses like yours
  • your services, prices and opening hours in their own sections
  • your name and town in the heading and the page title

You see a private preview straight away in the chat. Nothing goes public until you say yes; then the site is live on its own weinc.app address in under 9 seconds, and Claude tells you how long it took.

Every site has a contact form, plus Call and WhatsApp buttons when you give your numbers. Messages visitors send are emailed to you and kept in your WeInc account.

The page shows only what you told Claude. Nothing is made up to fill gaps: no invented reviews, prices, phone numbers or opening hours.
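
The rule "show only what the owner supplied" can be sketched in a few lines. This is an illustration, not WeInc's code: the build_page helper, the field names and the sample business are all hypothetical.

```python
# Assumption: these field names and this helper are made up for illustration.
SECTIONS = ("services", "prices", "hours")
BUTTONS = (("phone", "Call"), ("whatsapp", "WhatsApp"))


def build_page(details: dict) -> dict:
    """Return page parts built only from details the owner supplied."""
    heading = [details[k] for k in ("name", "town") if details.get(k)]
    # A missing or empty field drops its section; no placeholder is filled in.
    sections = {k: details[k] for k in SECTIONS if details.get(k)}
    # A button appears only when its number was given.
    buttons = [label for key, label in BUTTONS if details.get(key)]
    return {
        "heading": ", ".join(heading),
        "sections": sections,
        "buttons": buttons,
        "contact_form": True,  # every site gets a contact form
    }


# Hypothetical business: no prices, hours or WhatsApp number were given.
page = build_page({
    "name": "Example Bakery",
    "town": "Exampleton",
    "services": ["bread", "cakes"],
    "phone": "000 0000",
})
print(list(page["sections"]))  # ['services']
print(page["buttons"])         # ['Call']
```

Leaving a section out is the safer default here: a missing price list is easy to add later, while an invented one misleads visitors.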

Change it by asking: new hours, a new service, a different headline. Claude edits the words in the chat and publishes the change when you say so. When you want your own web address, Claude checks whether a domain name is available or connects a domain you already own.

Tools: instant_website (make the site), publish_website (put it live), read_website and edit_website (read and change the words), check_domain (check whether a name is available), connect_domain (use a domain you own), my_websites and website_details.

Starter prompts: "Make me a website", "Website in seconds", "Put my business online", "Change my website".

You need a WeInc account; you can create one for free when Claude asks you to sign in. Making a site and putting it live on its weinc.app address is free. Using your own domain requires a paid WeInc plan.

Tools

  • check_domain
  • connect_domain
  • edit_website
  • instant_website
  • my_websites
  • publish_website
  • read_website
  • website_details

Only use plugins from developers you trust. Anthropic does not control which tools developers make available and cannot verify that they will work as intended or that they won’t change.
