WeTransfer

Send files from your chat using your own WeTransfer account: get a shareable link or email the files to recipients.

Send files straight from your conversation with WeTransfer.

Connect your WeTransfer account and share any file from your chat (documents, images, exports, generated assets) without leaving the conversation. Just ask, and the connector uploads the files to WeTransfer and returns a clean, shareable download link. Prefer to send them directly? Add recipients and WeTransfer will email the transfer for you from your own account.

What you can do

- Share one or many files at once and get a ready-to-share download link

- Email a transfer to one or more recipients, with an optional title and message

- Send large files without bloating the conversation

How it works

Every transfer is created in your own WeTransfer account, so it appears in your transfer history and follows your plan's limits and expiry rules. You sign in securely with your WeTransfer account. The assistant only gets permission to send files on your behalf and never sees your WeTransfer password. You can disconnect at any time to revoke access.
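
One way to picture this permission model is as a narrow, revocable grant. The minimal sketch below assumes the assistant holds a grant limited to a single action rather than your credentials. The `Grant` class, its methods, and the action names are hypothetical and are not WeTransfer's actual authorization API.

```python
from dataclasses import dataclass


@dataclass
class Grant:
    """Hypothetical delegated permission. Note that it stores no password."""

    account: str
    allowed_actions: frozenset
    revoked: bool = False

    def allows(self, action: str) -> bool:
        # An action passes only if the grant is active and covers that action.
        return not self.revoked and action in self.allowed_actions

    def disconnect(self) -> None:
        # Disconnecting revokes the grant, so later checks fail.
        self.revoked = True


# Assumption: "send_files" is the only action the grant covers.
grant = Grant(account="you@example.com", allowed_actions=frozenset({"send_files"}))

can_send = grant.allows("send_files")            # True
can_edit = grant.allows("change_account_email")  # False (hypothetical action, not granted)

grant.disconnect()
can_send_after = grant.allows("send_files")      # False
```

Because the grant is separate from your password, revoking it cuts off the assistant without changing how you sign in yourself.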

Tools

- send_files

Only use plugins from developers you trust. Anthropic does not control which tools developers make available and cannot verify that they will work as intended or that they won’t change.
