WeWeb

Build your WeWeb projects using Claude

WeWeb MCP lets you use all the features of WeWeb's no-code editor through Claude.

Tools

  • activateIconSet
  • addElements
  • addRowToWeWebTable
  • addSection
  • addWeWebTableColumn
  • addWeWebTableConstraint
  • changeDefaultTheme
  • checkIconNames
  • createApiBackendWorkflow
  • createAppWorkflow
  • createClass
  • createDesignSystemClass
  • createDesignSystemTokens
  • createElementWorkflow
  • createEnvVariable
  • createEventTriggerBackendWorkflow
  • createFunctionWorkflow
  • createInternalBackendWorkflow
  • createMiddlewareBackendWorkflow
  • createPage
  • createPageWorkflow
  • createTableIntegration
  • createTableView
  • createTableViewIntegration
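
Claude invokes these tools for you, but a minimal sketch of the underlying message may help show what a tool call looks like. It assumes the server follows the standard MCP JSON-RPC 2.0 methods tools/list and tools/call. The tool names come from the list above. The helper functions are hypothetical, and the arguments passed to createPage are left empty, since this page does not give the argument schemas.

```python
import json

# A few tool names taken from the list above.
KNOWN_TOOLS = {"createPage", "addSection", "addElements"}


def build_list_request(request_id):
    """Hypothetical helper: ask the server for its tools and their input schemas."""
    return json.dumps({"jsonrpc": "2.0", "id": request_id, "method": "tools/list"})


def build_tool_call(request_id, tool, arguments):
    """Hypothetical helper: serialize an MCP tools/call request for one tool."""
    if tool not in KNOWN_TOOLS:
        # Reject names outside the local set before building a request.
        raise ValueError(f"unknown tool: {tool}")
    return json.dumps({
        "jsonrpc": "2.0",
        "id": request_id,
        "method": "tools/call",
        "params": {"name": tool, "arguments": arguments},
    })


list_request = build_list_request(1)
# Arguments are left empty; fill them in from the tool's inputSchema.
call_request = build_tool_call(2, "createPage", {})
print(list_request)
print(call_request)
```

The sketch only builds the messages and does not send them. A real client would read each tool's inputSchema from the tools/list response rather than guess at argument names.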

Only use plugins from developers you trust. Anthropic does not control which tools developers make available and cannot verify that they will work as intended or that they won’t change.

Other plugins

Lovable

Auto-connect

Build, iterate, inspect, and deploy Lovable apps

By Lovable

Notion

Auto-connect

Connect your Notion workspace to search, update, and power workflows across tools

By Notion

Supabase

Auto-connect

Manage databases, authentication, and storage

By Supabase

Shopify

Build, manage, and analyze your Shopify store

By Shopify

HubSpot

Auto-connect

CRM context for every answer, insight, and action

By HubSpot

Firecrawl

Search and extract web data

By Firecrawl
