Wflow

Agent skills for wflow.com document approval workflows. Requires the wflow MCP server.

What’s included

  • Wflow: Connects to mcp.wflow.com

  • approval-paths: Design, review, export, bulk-edit, create and copy approval paths (approval templates) in wflow.com through the wflow MCP. Four branches: (A) guided design from scratch ending in an Excel file of paths and…
  • audit-trail: Generate an audit-trail PDF (event history) for wflow.com documents in the "Sent to ERP" (SentToERP) state through the wflow MCP and attach it to each document as a regular attachment. Use for: "gener…
  • issued-invoices-import: Import issued (outgoing) invoices that were created in another system (invoicing tool, e-shop, ERP, a hand-kept Excel file) from any xls / xlsx / csv file into wflow.com through the wflow MCP, optionally with…
  • missing-recurring-invoices: For accountants. Find recurring received invoices (rent, energy, licences, services) that are missing in wflow.com for a given month and prepare an Excel file as the basis for accruals, with amount, cost centre, contract, activity…
  • user-management: Manage users and roles in wflow.com through the wflow MCP: user onboarding (manually or from a template user, including across multiple organizations), creating / editing / auditing a role, delegation (starting…
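
The listing does not say how missing-recurring-invoices decides that an invoice is missing, so here is a minimal sketch of one way such a check could work. It assumes that a supplier and cost centre pair counts as recurring if it was invoiced in each of the previous three months, and that the accrual estimate is the average of those months. The Invoice fields, function names, lookback rule and sample data are all hypothetical; none of them come from the skill or the wflow MCP.

```python
from collections import defaultdict
from dataclasses import dataclass
from decimal import Decimal


# Hypothetical record shape, not the wflow.com data model.
@dataclass(frozen=True)
class Invoice:
    supplier: str
    cost_centre: str
    month: tuple  # (year, month)
    amount: Decimal


def previous_months(year, month, count):
    """Return the `count` months before (year, month), newest first."""
    index = year * 12 + (month - 1)
    return [((index - k) // 12, (index - k) % 12 + 1) for k in range(1, count + 1)]


def missing_recurring(invoices, year, month, lookback=3):
    """List (supplier, cost centre, estimate) rows with no invoice in the target month."""
    window = previous_months(year, month, lookback)

    # Sum amounts per (supplier, cost centre) pair and per month.
    totals = defaultdict(lambda: defaultdict(Decimal))
    for inv in invoices:
        totals[(inv.supplier, inv.cost_centre)][inv.month] += inv.amount

    rows = []
    for (supplier, centre), by_month in sorted(totals.items()):
        # Assumption: "recurring" means invoiced in every month of the window.
        recurring = all(m in by_month for m in window)
        if recurring and (year, month) not in by_month:
            # Assumption: the accrual estimate is the mean over the window.
            mean = sum(by_month[m] for m in window) / lookback
            rows.append((supplier, centre, mean.quantize(Decimal("0.01"))))
    return rows


# Made-up sample data: rent arrived for February, energy did not.
sample = [
    Invoice("Landlord", "Office", (2024, 11), Decimal("1000")),
    Invoice("Landlord", "Office", (2024, 12), Decimal("1000")),
    Invoice("Landlord", "Office", (2025, 1), Decimal("1000")),
    Invoice("Landlord", "Office", (2025, 2), Decimal("1000")),
    Invoice("Energy supplier", "Office", (2024, 11), Decimal("300")),
    Invoice("Energy supplier", "Office", (2024, 12), Decimal("330")),
    Invoice("Energy supplier", "Office", (2025, 1), Decimal("360")),
    Invoice("Consultant", "Sales", (2025, 1), Decimal("500")),  # one-off, ignored
]

accruals = missing_recurring(sample, 2025, 2)
print(accruals)  # [('Energy supplier', 'Office', Decimal('330.00'))]
```

Each returned row could become one line of the accruals spreadsheet. This simple rule only catches monthly invoices; quarterly or yearly ones would need a different window.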

Other plugins

Small Business

Pre-built small business workflows to help you run and grow your business. Supports a majority of the tools you already use. You approve every step that touches money or customers. Install and then ask Claude to help you get onboarded.

Atlassian

Auto-connect

Search, read and update Jira, Confluence, Bitbucket, Loom and other Atlassian apps with your existing Atlassian permissions.

Linear

Auto-connect

Manage issues, projects & team workflows in Linear

ClickUp

Auto-connect

Project management & collaboration for teams & agents

monday.com

Auto-connect

monday.com project management & CRM for projects, tasks, portfolios, boards, workflows, milestones, dependencies, forms, dashboards, cross-project portfolio status, and critical paths.

Stripe

Payment processing and financial infrastructure tools
