What If Explorer
Anthropic verified
Discover possibilities you haven't considered: what-if questions and niche assumptions grounded in real-world events.
- Made by Lumin
Other plugins
Frontend Design
Anthropic verified
Frontend design skill for UI/UX implementation.
Superpowers
Anthropic verified
Core skills library for Claude Code: test-driven development (TDD), debugging, collaboration patterns, and proven techniques.
Code Review
Anthropic verified
Automated code review for pull requests using multiple specialized agents with confidence-based scoring.
Context7
Anthropic verified
Upstash Context7 MCP server for up-to-date documentation lookup. Connects to Context7's hosted remote MCP server (https://mcp.context7.com/mcp) to pull version-specific documentation and code examples directly from source repositories into your LLM context. No local Node.js or npx is required. Authenticate with Context7 when prompted.
Code Simplifier
Anthropic verified
Agent that simplifies and refines code for clarity, consistency, and maintainability while preserving functionality.
Playwright
Anthropic verified
Browser automation and end-to-end testing MCP server by Microsoft. Enables Claude to interact with web pages, take screenshots, fill forms, click elements, and perform automated browser testing workflows.
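
The Context7 entry above needs no local Node.js or npx because the client only has to know where the hosted server lives. A minimal sketch of such a remote server entry follows. Only the URL comes from the listing; the "mcpServers" / "type" / "url" layout, the server name "context7", and the helper remote_mcp_entry are assumptions for illustration, not the plugin's actual configuration.

```python
import json

# URL taken from the Context7 listing.
CONTEXT7_URL = "https://mcp.context7.com/mcp"


def remote_mcp_entry(name: str, url: str) -> dict:
    """Hypothetical helper: describe a remote MCP server by its URL."""
    # Assumed layout: check your MCP client's docs for the exact keys.
    # There is no command to launch, since the server runs remotely.
    return {"mcpServers": {name: {"type": "http", "url": url}}}


# "context7" is an assumed server name chosen for this example.
config = remote_mcp_entry("context7", CONTEXT7_URL)
print(json.dumps(config, indent=2))
```

The sketch stores no credentials, since the listing says authentication happens when Context7 prompts for it.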