What If the Detective Built This

Find out what actually happened before anyone acts. When you ask to have the Detective take a look, you get a review with a plain verdict. The review rebuilds the evidence chain from your own records and checks every party that could cause or hide the problem (your own monitors, dashboards and vendors included) against a record that party does not control. It uses plain methods you can inspect and undo instead of a black box, prepares one small check per known threat, and holds to the standing rules even under a deadline.

By Lex from
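
The rule that each party is checked against a record it does not control can be sketched in a few lines. This is a minimal illustration, not the plugin's own code: the `Check` type, the `unchecked_parties` helper, and all party and record names are hypothetical, and it assumes each record has a single controller.

```python
from dataclasses import dataclass


@dataclass(frozen=True)
class Check:
    """Hypothetical: one comparison of a party's claim against a record."""
    party: str       # who could cause or hide the problem
    record: str      # what the claim was compared against
    controller: str  # assumption: the single party able to edit that record


def unchecked_parties(parties, checks):
    """Return parties with no check against a record someone else controls."""
    independent = {c.party for c in checks if c.controller != c.party}
    return sorted(set(parties) - independent)


# Hypothetical example data.
parties = ["partner", "dashboard", "payment-vendor"]
checks = [
    Check("partner", "login log", controller="app-server"),
    Check("dashboard", "dashboard export", controller="dashboard"),
    Check("payment-vendor", "bank statement", controller="bank"),
]

print(unchecked_parties(parties, checks))  # ['dashboard']
```

The dashboard is flagged because it was only compared with its own export, so a fault in the dashboard would appear on both sides of the comparison.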

What’s included

what-if-the-detective-built-this (Skill)

Use to investigate suspicious results before approving a payment or acting on a claim. Load this skill when a partner reports a jump in signups, sales or traffic but your own activity records disagree…
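
As a rough sketch of the signup case, one plain and inspectable check is a set comparison between the IDs a partner claims and the IDs in your own records. This is an illustration, not the skill's implementation: the `reconcile` function, the sample IDs, and the 80% threshold are all assumptions, as is the premise that both sides share the same user IDs.

```python
def reconcile(claimed_ids, account_ids, active_ids, min_share=0.8):
    """Hypothetical check of a partner's claimed signups against own records.

    min_share is an assumed threshold, not a recommended value.
    """
    claimed = set(claimed_ids)
    accounts = set(account_ids)
    active = set(active_ids)

    no_account = claimed - accounts             # claimed but never created
    inactive = (claimed & accounts) - active    # created but never used
    confirmed = claimed & accounts & active     # backed by both records

    # An empty claim has nothing to confirm, so it counts as a share of zero.
    share = len(confirmed) / len(claimed) if claimed else 0.0
    return {
        "no_account": sorted(no_account),
        "inactive": sorted(inactive),
        "confirmed_share": share,
        "verdict": "approve" if share >= min_share else "hold",
    }


# Hypothetical example data.
result = reconcile(
    claimed_ids=["u1", "u2", "u3", "u4", "u5"],
    account_ids=["u1", "u2", "u3", "u4"],
    active_ids=["u1", "u2"],
)
print(result["verdict"], result["confirmed_share"])  # hold 0.4
```

Returning the unmatched IDs alongside the verdict lets a reviewer trace each discrepancy back to a specific record before any payment is approved.
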

Other plugins

Supabase

Auto-connect

Manage databases, authentication, and storage

Small Business

Pre-built workflows to help you run and grow your small business. Supports most of the tools you already use. You approve every step that touches money or customers. Install it, then ask Claude to help you get onboarded.

Notion

Auto-connect

Connect your Notion workspace to search, update, and power workflows across tools

Atlassian

Auto-connect

Search, read and update Jira, Confluence, Bitbucket, Loom and other Atlassian apps with your existing Atlassian permissions.

Vercel

Auto-connect

Analyze, debug, and manage projects and deployments

HubSpot

Auto-connect

CRM context for every answer, insight, and action
