What If the Lookout Built This

Find the early-warning signal before the damage lands, and get a plain-verdict review when you ask to have the Lookout take a look. The review covers five things: the leading indicator, with its lead time and a trigger that reaches a named person; the cheapest working version that can be built from what is already at hand; the first version shipped to one real person nearby; the harm of shipping carelessly weighed against the harm of waiting; and the work fitted to one person's hours. By Lex from SigmaStudioz.

What’s included

what-if-the-lookout-built-this (Skill): Find the early-warning signal before the damage lands, build the cheapest working version from what is already at hand, ship it first to one real person nearby, weigh who gets hurt by shipping careles…

Supabase

Auto-connect

Manage databases, authentication, and storage

Vercel

Auto-connect

Analyze, debug, and manage projects and deployments

Zapier

Automate workflows across 10k+ apps. Run one-off actions, or build automations with triggers and actions for Facebook Lead Ads, Typeform, LinkedIn, Instagram, YouTube, Google Ads, Telegram, and webhooks.

Netlify

Create, deploy, manage, and secure websites on Netlify.

Datadog

Auto-connect

Debug and resolve issues using Datadog telemetry

Lovable

Auto-connect

Build, iterate, inspect, and deploy Lovable apps
