What If the Odds-Maker Built This

Run the numbers before forming an opinion: expected value, break-even, how much the sample can tell you, and the one variable that flips the decision. By Lex from SigmaStudioz.

  • Developer tier: Verified. Verified plugins come from developers whose identity Anthropic has verified.
  • Made by Lex from SigmaStudioz
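
The expected value and break-even checks named in the tagline can be sketched for the simplest case, a bet with two outcomes. This is a minimal sketch of the standard arithmetic, not the plugin's own code; the function names and payoff figures are hypothetical.

```python
# Hypothetical helpers for a two-outcome bet; not the plugin's implementation.

def expected_value(p_win: float, gain: float, loss: float) -> float:
    """Average payoff: win `gain` with probability p_win, otherwise lose `loss`."""
    return p_win * gain - (1 - p_win) * loss


def break_even_probability(gain: float, loss: float) -> float:
    """Solve p * gain - (1 - p) * loss = 0 for p."""
    return loss / (gain + loss)


# Illustrative payoffs (assumed): win 300 or lose 100.
gain, loss = 300, 100
print(break_even_probability(gain, loss))          # 0.25
print(f"{expected_value(0.2, gain, loss):+.2f}")   # -20.00
print(f"{expected_value(0.3, gain, loss):+.2f}")   # +20.00
```

With the payoffs held fixed, the win probability is the variable that flips the decision: the bet loses on average below 0.25 and gains above it.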

What’s included

what-if-the-odds-maker-built-this (Skill): Load for decisions based on a comparison of two sampled groups, including raw counts such as purchases per visit, signups per visitor or failures per attempt. When asked whether one variant did better…
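
One common way to compare two groups from raw counts is a normal-approximation (Wald) confidence interval on the difference in rates. The listing does not say which method the skill uses, so this is only a sketch under that assumption; `compare_rates` and the signup counts are hypothetical.

```python
from math import sqrt
from statistics import NormalDist


# Hypothetical helper; the Wald interval is an assumed method, not the skill's.
def compare_rates(hits_a: int, n_a: int, hits_b: int, n_b: int,
                  level: float = 0.95) -> tuple[float, float, float]:
    """Return (rate_b - rate_a, lower bound, upper bound)."""
    p_a, p_b = hits_a / n_a, hits_b / n_b
    diff = p_b - p_a
    # Unpooled standard error of the difference between two proportions.
    se = sqrt(p_a * (1 - p_a) / n_a + p_b * (1 - p_b) / n_b)
    # Two-sided critical value, about 1.96 for a 95% interval.
    z = NormalDist().inv_cdf(0.5 + level / 2)
    return diff, diff - z * se, diff + z * se


# Made-up signups per visitor: same rates, two sample sizes.
for counts in [(50, 1000, 62, 1000), (500, 10000, 620, 10000)]:
    diff, low, high = compare_rates(*counts)
    print(f"{diff:.4f} [{low:.4f}, {high:.4f}]")
# 0.0120 [-0.0081, 0.0321]
# 0.0120 [0.0056, 0.0184]
```

The observed lift is identical in both runs, but only the larger sample gives an interval that excludes zero. The approximation becomes unreliable when either group has very few hits or very few misses.
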

Other plugins

Math Olympiad

Solve competition math (IMO, Putnam, USAMO) with adversarial verification that catches what self-verification misses. Fresh-context verifiers attack proofs with specific failure patterns. Calibrated abstention over bluffing.

Eedi

Access Eedi's high-quality math questions.

Graphing Calculator

Type a formula and get its graph, with zeros, high and low points and crossings calculated and marked. Several formulas can share one graph, and a formula in x and y can be drawn as a surface in 3D.

Wolfram

Inject precise, real-time computation and knowledge.

Coteach

Create classroom-ready K-12 math diagrams in Claude.

What If Explorer

Discover possibilities you haven't considered: what-if questions and niche assumptions grounded in real-world events.
