What If the Refiner Built This

Take something that already works and make it quicker, clearer, and harder to get wrong for the person who uses it. Ask to have the Refiner take a look and you get a plain-verdict review: the clunky path priced in your own numbers against the better option; fewer steps, with a sensible default and clear feedback; each old check kept or dropped on its track record; scattered tools folded into one; and a short trial with the real user. By Lex from SigmaStudioz.

What’s included

what-if-the-refiner-built-this (Skill): Take something that already works and make it quicker, clearer, and harder to get wrong for the person who uses it, and give a plain-verdict review when asked to have the Refiner take a look, say what the Refiner…

Google Drive

Search, read, and upload files instantly

Microsoft 365

Access SharePoint, OneDrive, Outlook, and Teams directly in Claude

Slack

Auto-connect

Send messages, create canvases, and fetch Slack data

Notion

Auto-connect

Connect your Notion workspace to search, update, and power workflows across tools

Atlassian

Auto-connect

Search, read, and update Jira, Confluence, Bitbucket, Loom, and other Atlassian apps with your existing Atlassian permissions

Linear

Auto-connect

Manage issues, projects, and team workflows in Linear
