What If the Scaler Built This

Change the scale before committing: run the smallest real test, find the multiple at which the plan breaks, roll out isolated parts in waves, and put a runaway check on automation that acts alone. By Lex from SigmaStudioz.

What’s included

what-if-the-scaler-built-this (Skill): Change the scale before committing to it (the smallest real test that can fail, the multiple at which the plan breaks, isolated parts rolled out in waves, and a runaway check with blast radius, hard l…
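
The ideas in the skill description can be sketched in a few lines of Python. This is a minimal illustration, not the skill's own logic: the function names, parameters, load figures, and host names are all hypothetical, and it assumes "blast radius" can be modeled as a cap on how many targets one unattended run may touch.

```python
from typing import Callable, Optional, Sequence


def breaking_multiple(
    holds: Callable[[int], bool],
    multiples: Sequence[int] = (1, 2, 5, 10, 100),  # hypothetical probe points
) -> Optional[int]:
    """Return the smallest probed multiple at which the plan fails, or None."""
    for multiple in sorted(multiples):
        if not holds(multiple):
            return multiple
    return None


def roll_out_in_waves(
    targets: Sequence[str],
    apply_change: Callable[[str], bool],
    wave_sizes: Sequence[int],
    max_failures: int,
    blast_radius: int,
) -> tuple[list[str], str]:
    """Apply a change wave by wave; return the touched targets and a status."""
    touched: list[str] = []
    failures = 0
    start = 0
    for size in wave_sizes:
        for target in targets[start:start + size]:
            # Assumption: blast radius is a cap on targets touched per run.
            if len(touched) >= blast_radius:
                return touched, "blast radius reached"
            touched.append(target)
            if not apply_change(target):
                failures += 1
                # Runaway check: halt once failures exceed the allowance.
                if failures > max_failures:
                    return touched, "too many failures"
        start += size
    return touched, "complete"


# Hypothetical load: 80 requests/s today against a capacity of 500.
breaks_at = breaking_multiple(lambda m: 80 * m <= 500)

# Hypothetical fleet: the one-host first wave is the smallest real test.
hosts = [f"host-{i}" for i in range(20)]
touched, status = roll_out_in_waves(
    hosts,
    apply_change=lambda host: host != "host-3",  # simulate one bad host
    wave_sizes=(1, 4, 15),
    max_failures=0,
    blast_radius=10,
)
print(breaks_at)             # 10
print(len(touched), status)  # 4 too many failures
```

In this sketch both stop conditions are checked per target rather than per wave, so a bad change halts partway through the second wave instead of finishing it.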

Supabase

Auto-connect

Manage databases, authentication, and storage.

Vercel

Auto-connect

Analyze, debug, and manage projects and deployments.

Netlify

Create, deploy, manage, and secure websites on Netlify.

Cloudflare

Build websites and applications, and manage your Cloudflare account.

Datadog

Auto-connect

Debug and resolve issues using Datadog telemetry.

Atlassian

Auto-connect

Search, read, and update Jira, Confluence, Bitbucket, Loom, and other Atlassian apps with your existing Atlassian permissions.
