What If the Steward Built This

Build on what only the team has, guard the core, and make the work outlive any one person, vendor or copy. Ask to have the Steward take a look and you get a review with a plain verdict, covering five things: the asset with its numbers, what stays protected and who may touch it, the team's own past rule, a runbook a second person has performed, and a fallback for every single point of failure. By Lex from SigmaStudioz.
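
The five review items can be pictured as a checklist that yields a verdict. This is a minimal sketch, not the plugin's actual logic: the `Review` class, its fields, the `find_gaps` and `verdict` helpers, the pass rule and the sample values are all hypothetical.

```python
from dataclasses import dataclass
from typing import Optional


@dataclass
class Review:
    """Hypothetical record of the five review items (all names are assumptions)."""
    asset_numbers: dict[str, float]         # the asset, described by its numbers
    protected_access: dict[str, list[str]]  # protected item -> who may touch it
    past_rule: str                          # the team's own past rule
    runbook_author: str
    runbook_performed_by: list[str]
    fallbacks: dict[str, Optional[str]]     # single point of failure -> fallback


def find_gaps(review: Review) -> list[str]:
    """Return one message per unmet check (hypothetical helper)."""
    gaps = []
    if not review.asset_numbers:
        gaps.append("asset has no numbers")
    if not review.protected_access:
        gaps.append("nothing is marked as protected")
    if not review.past_rule.strip():
        gaps.append("no past rule cited")
    # The runbook counts only if someone other than its author has run it.
    if not set(review.runbook_performed_by) - {review.runbook_author}:
        gaps.append("runbook not performed by a second person")
    # Each single point of failure needs its own fallback.
    for point, fallback in review.fallbacks.items():
        if not fallback:
            gaps.append(f"no fallback for {point}")
    return gaps


def verdict(review: Review) -> str:
    """Assumed pass rule: any gap at all means the work is not ready."""
    gaps = find_gaps(review)
    return "not ready: " + "; ".join(gaps) if gaps else "ready"


# Placeholder values, for illustration only.
sample = Review(
    asset_numbers={"records": 100},
    protected_access={"source data": ["owner"]},
    past_rule="no vendor holds the only copy",
    runbook_author="owner",
    runbook_performed_by=["owner"],
    fallbacks={"vendor": None, "owner": "deputy"},
)
print(verdict(sample))
```

In the sample, only the author has run the runbook and the vendor has no fallback, so the verdict names both gaps.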

What’s included

what-if-the-steward-built-this (Skill)

Use for succession or vendor access decisions that could leave a team unable to run a critical process itself. Load this skill when the only person who knows a workflow is leaving, or an outside provi…

Other plugins

Notion

Auto-connect

Connect your Notion workspace to search, update, and power workflows across tools

Vercel

Auto-connect

Analyze, debug, and manage projects and deployments

Granola

Auto-connect

The AI notepad for meetings, now in Claude. Ask about your notes, transcripts and meeting context.

Context7

Up-to-date docs for LLMs and AI code editors

Zoom for Claude

Auto-connect

Search, recap, and act on your Zoom meetings

Small Business

Pre-built small business workflows to help you run and grow your business. Supports a majority of the tools you already use. You approve every step that touches money or customers. Install and then ask Claude to help you get onboarded.
