What If the Stress-Tester Built This

Run the worst day before trusting a plan. When asked to have the Stress-Tester take a look, the skill gives a plain-verdict review: the damage in numbers, the feedback loop that grows it, a circuit breaker with a trip point, bad-day rules written while calm, the plain, honest check that comes first, and who holds the stop. By Lex from SigmaStudioz.
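
A minimal sketch of what "a circuit breaker with a trip point" and "who holds the stop" could look like in code. It assumes the trip point counts consecutive failures and that only one named owner may reset the breaker by hand. The names (CircuitBreaker, BreakerOpen, trip_point, stop_owner) and values are hypothetical, not taken from the plugin.

```python
class BreakerOpen(Exception):
    """Raised when the breaker refuses to run the action."""


class CircuitBreaker:
    """Hypothetical manual-reset breaker, for illustration only."""

    def __init__(self, trip_point: int, stop_owner: str):
        self.trip_point = trip_point  # assumption: counts consecutive failures
        self.stop_owner = stop_owner  # the one person allowed to resume
        self.failures = 0
        self.is_open = False

    def call(self, action):
        if self.is_open:
            # Once tripped, the action is not attempted at all.
            raise BreakerOpen(f"halted; ask {self.stop_owner} to reset")
        try:
            result = action()
        except Exception:
            self.failures += 1
            if self.failures >= self.trip_point:
                self.is_open = True
            raise  # the caller still sees the original error
        self.failures = 0  # a success ends the failure streak
        return result

    def reset(self, who: str) -> None:
        if who != self.stop_owner:
            raise PermissionError(f"only {self.stop_owner} may reset")
        self.failures = 0
        self.is_open = False


def failing_send():
    """Hypothetical action that always times out, as in an outage."""
    raise TimeoutError("no acknowledgement")


breaker = CircuitBreaker(trip_point=3, stop_owner="on-call lead")
attempts = 0
for _ in range(10):
    try:
        breaker.call(failing_send)
    except TimeoutError:
        attempts += 1  # the action really ran
    except BreakerOpen:
        break  # stop the loop instead of repeating the action
print(attempts)  # 3
```

Many breakers probe again automatically after a timeout. This sketch skips that on purpose: when the action is irreversible, the probe itself can repeat the damage, so a person decides when to resume.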

What’s included

what-if-the-stress-tester-built-this (Skill): Use for pre-launch reviews of changes that can repeat an irreversible action during an outage. Load this skill before enabling automatic payment retries, repeated sends or similar feedback loops acros…
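
A rough sketch of how automatic payment retries can repeat an irreversible action, put in numbers. It assumes a worst case in which every charge goes through but its acknowledgement is lost for the whole outage, the client retries once per minute, and nothing deduplicates the requests. The function name, rates, and amounts are hypothetical, not figures from the plugin.

```python
def duplicate_charges(per_minute: int, outage_minutes: int, max_retries: int) -> int:
    """Hypothetical worst-day model: count charges beyond the intended one.

    Assumptions: each attempt charges the customer, no attempt is acknowledged
    during the outage, and retries run once per minute with no deduplication.
    """
    total = 0
    for minute in range(outage_minutes):
        # A payment first sent in this minute is retried until the outage ends
        # or its retries run out. The first retry after recovery is acknowledged
        # but is still a duplicate, so it is counted.
        retries = min(max_retries, outage_minutes - minute)
        total += per_minute * retries
    return total


# Hypothetical inputs: 100 payments/minute, 30-minute outage, 3 retries, $40 each.
duplicates = duplicate_charges(per_minute=100, outage_minutes=30, max_retries=3)
print(duplicates, duplicates * 40)  # 8700 348000
```

Under these assumptions, 3,000 intended payments produce 8,700 extra charges. Setting max_retries to 0 brings the count to zero, which shows that the retry policy, not the outage alone, creates the duplicates.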

Supabase

Auto-connect

Manage databases, authentication, and storage

Vercel

Auto-connect

Analyze, debug, and manage projects and deployments

Netlify

Create, deploy, manage, and secure websites on Netlify.

Atlassian

Auto-connect

Search, read and update Jira, Confluence, Bitbucket, Loom and other Atlassian apps with your existing Atlassian permissions.

Superpowers

Core skills library for Claude Code: TDD, debugging, collaboration patterns, and proven techniques

Linear

Auto-connect

Manage issues, projects & team workflows in Linear
