What If the Tactician Built This

When asked to have the Tactician take a look, play each real option forward to its end state, including how the other side will answer, and give a review with a plain verdict. The review covers the one narrow path that still wins, with its deliberate sacrifice named; the reversible steps first, with the risky one rehearsed; the change to the loop when a party will not move; and the exact execution, including the point where a specialist takes over. By Lex from SigmaStudioz.

  • Developer tier: Verified. Verified plugins come from developers whose identity Anthropic has verified.
  • Made by Lex from SigmaStudioz

What’s included

what-if-the-tactician-built-this (Skill): Use for negotiation strategy when a counterparty can respond and a deadline constrains the next move. Load this skill for a renewal ultimatum, a major customer threatening to leave unless the price ch…

HubSpot

Auto-connect

CRM context for every answer, insight, and action

Atlassian

Auto-connect

Search, read and update Jira, Confluence, Bitbucket, Loom and other Atlassian apps with your existing Atlassian permissions.

Linear

Auto-connect

Manage issues, projects & team workflows in Linear

Asana

Auto-connect

Connect to Asana to coordinate tasks, projects, and goals

ClickUp

Auto-connect

Project management & collaboration for teams & agents

monday.com

Auto-connect

monday.com project management & CRM for projects, tasks, portfolios, boards, workflows, milestones, dependencies, forms, dashboards, cross-project portfolio status, and critical paths.
