What If the Theorist Built This

Find the rule behind a family of results, predict the next case before building, and pick where the rule says success is possible. By Lex from SigmaStudioz.

What’s included

what-if-the-theorist-built-this (Skill)

Find the one rule behind a family of related results, predict the new case from it before anything is built, aim the cheapest test at the rule, and give a plain-verdict review when asked to have th…
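
A minimal sketch of the rule, predict, test loop, assuming the results are numeric pairs and the rule is a power law y = a * x^b. This is an illustration rather than the skill's own method: the power-law form, the rival rule, the function names, and all numbers are hypothetical.

```python
import math


def fit_power_law(cases):
    """Fit y = a * x**b by least squares in log-log space (assumed rule form)."""
    xs = [math.log(x) for x, _ in cases]
    ys = [math.log(y) for _, y in cases]
    mx, my = sum(xs) / len(xs), sum(ys) / len(ys)
    b = sum((u - mx) * (v - my) for u, v in zip(xs, ys)) / sum((u - mx) ** 2 for u in xs)
    return math.exp(my - b * mx), b


def cheapest_test(candidates, rule, rival, min_gap):
    """Return the lowest-cost x where rule and rival differ by at least min_gap."""
    usable = [(cost, x) for x, cost in candidates if abs(rule(x) - rival(x)) >= min_gap]
    return min(usable)[1] if usable else None


# Hypothetical family of results (made-up values that follow y = 2 * x**2).
family = [(1, 2.0), (2, 8.0), (3, 18.0)]
a, b = fit_power_law(family)


def rule(x):
    return a * x ** b


def rival(x):
    # Hypothetical competing rule: the straight line through the last two results.
    return 10 * x - 12


# Hypothetical untested cases as (x, cost of testing it).
candidates = [(4, 1.0), (6, 3.0), (10, 9.0)]

# Predict before building, and keep cases that clear an assumed target of 50.
feasible = [x for x, _ in candidates if rule(x) >= 50]

# Aim the test at the rule: the cheapest case that separates it from the rival.
test_x = cheapest_test(candidates, rule, rival, min_gap=10)
print(feasible, test_x)  # prints [6, 10] 6
```

The cheapest candidate overall (x = 4) is skipped because the two rules predict 32 and 28 there, a gap too small under the assumed threshold to tell them apart.
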

Other plugins

SciSpace

Search 280M+ research papers for literature reviews, then build evidence tables with AI columns for methods, results, limitations and datasets

bioRxiv

Access bioRxiv and medRxiv preprint data

Bio Research

Connect to preclinical research tools and databases (literature search, genomics analysis, target prioritization) to accelerate early-stage life sciences R&D

Elicit

Search and analyze scientific papers

Scite

Evidence-based answers grounded in research

ChEMBL

Access the ChEMBL Database
