Whatagraph Marketing

Marketing playbooks that run on your Whatagraph data: daily checks, budget pacing, weekly reports, tracking checks, a sweep across every client, live shareable reports, scheduled checks and approved campaign edits for Google Ads, Meta, GA4, LinkedIn, TikTok and more.

What’s included

  • Whatagraph: Connects to mcp.whatagraph.com

  • account-changes: What changed in the ad accounts: campaigns, ad sets, ad groups and ads that started, stopped or moved spend sharply, by client, ranked by how much spend is at stake. Use for "what changed in our campa…
  • add-missing-data: Bring spend, revenue, leads or plans that live outside the connected ad platforms into Whatagraph so totals cover the whole budget: TV, radio, print, influencer, affiliate and retail media spend, reve…
  • budget-pacing: Budget pacing across clients, channels and campaigns: spend to date against plan, projected month-end or flight-end spend, and the daily spend needed to land on budget. Works with monthly budgets and…
  • client-setup: Set up one view of a client's marketing in Whatagraph so every answer uses the same numbers: roll many ad accounts into one source, put spend next to revenue or leads, define ROAS, CPA or CPL once, gi…
  • creative-review: Review ad creatives on Meta, Google, TikTok, LinkedIn and other channels by looking at the actual images next to their results: winners, losers, what the best ones share, fatigue, and ads that take mo…
  • daily-check: Morning check of every client's ad accounts: yesterday against the recent average, spend moving without results, campaigns that stopped delivering, cost per result outside range, and possible tracking…
  • portfolio-check: Read-only health sweep across every client and ad account in Whatagraph in one pass, returning one table with the accounts that need attention first. Use when the user manages several clients or many…
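
The budget-pacing and daily-check entries describe figures that come down to simple arithmetic. Here is a minimal sketch of that arithmetic, assuming the plan spreads the budget evenly across the days of the month or flight, the projection extends the average daily spend so far, and "recent average" means a plain mean. The names pace, Pacing and change_vs_recent, their parameters and the sample numbers are all hypothetical; the listing does not say how the plugin actually computes these values.

```python
from dataclasses import dataclass
from statistics import fmean
from typing import Optional, Sequence


# Hypothetical result type, not part of any Whatagraph API.
@dataclass(frozen=True)
class Pacing:
    planned_to_date: float  # what an even plan would have spent by now
    variance: float         # positive means spending ahead of plan
    projected_spend: float  # end-of-period spend at the current run rate
    daily_needed: float     # daily spend that lands exactly on budget


def pace(budget: float, spent: float, days_elapsed: int, days_total: int) -> Pacing:
    """Hypothetical helper. Assumes an even (linear) daily plan."""
    if not 0 < days_elapsed < days_total:
        raise ValueError("days_elapsed must fall inside the period")
    planned = budget * days_elapsed / days_total
    # Assumption: the average daily spend so far continues unchanged.
    projected = spent / days_elapsed * days_total
    # Clamp at zero once the budget is already used up.
    needed = max(budget - spent, 0) / (days_total - days_elapsed)
    return Pacing(planned, spent - planned, projected, needed)


def change_vs_recent(yesterday: float, recent: Sequence[float]) -> Optional[float]:
    """Hypothetical helper: relative change against the mean of recent days."""
    average = fmean(recent)
    # A zero baseline has no meaningful relative change.
    if average == 0:
        return None
    return (yesterday - average) / average


# Illustrative numbers only: 12,000 of a 30,000 budget spent after 10 of 30 days.
example = pace(30_000, 12_000, 10, 30)
print(example.projected_spend, example.daily_needed)  # 36000.0 900.0
print(change_vs_recent(150, [100, 110, 90]))          # 0.5
```

In this example the account is 2,000 ahead of an even plan, so daily spend would need to fall from 1,200 to 900 to finish on budget.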

Small Business

Pre-built small business workflows to help you run and grow your business. Supports most of the tools you already use. You approve every step that touches money or customers. Install it, then ask Claude to help you get onboarded.

Notion

Auto-connect

Connect your Notion workspace to search, update, and power workflows across tools.

Google Drive

Search, read, and upload files instantly.

Microsoft 365

Access SharePoint, OneDrive, Outlook, and Teams directly in Claude.

Slack

Auto-connect

Send messages, create canvases, and fetch Slack data.

Atlassian

Auto-connect

Search, read and update Jira, Confluence, Bitbucket, Loom and other Atlassian apps with your existing Atlassian permissions.
