WhatsApp Business Skills - Automations.app

Plan and optimize WhatsApp Business messaging with skills for Cloud API readiness, templates, opt-in, customer support, WhatsApp Flows, click-to-WhatsApp ads, ecommerce, reporting, and deliverability.

What’s included

  • whatsapp-campaign-reporting: Analyze WhatsApp Business messaging campaigns using exports, dashboard metrics, conversions, and cost data.
  • whatsapp-click-to-whatsapp-ads: Plan and audit Click-to-WhatsApp ads, ad copy, conversation starters, and attribution from spend to qualified chats.
  • whatsapp-cloud-api-readiness: Review WhatsApp Cloud API setup, permissions, webhook design, status handling, and staging readiness.
  • whatsapp-commerce-journeys: Draft consent-aware WhatsApp Business ecommerce workflows for order updates, support, and post-purchase follow-up.
  • whatsapp-deliverability-and-quality: Diagnose WhatsApp message failures, quality issues, status gaps, templates, and sender-health changes.
  • whatsapp-flows-design: Design WhatsApp Flows for appointments, lead qualification, and structured customer intake.
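
To make "attribution from spend to qualified chats" concrete, here is a minimal sketch of the arithmetic such an audit might involve. It is not taken from the skills themselves: the names AdCampaign, ratio, and summarize, the fields spend, clicks, chats, and qualified_chats, and the sample numbers are all hypothetical.

```python
from dataclasses import dataclass
from typing import Optional


@dataclass
class AdCampaign:
    # Hypothetical fields; a real export may name or define these differently.
    name: str
    spend: float          # total ad spend for the period
    clicks: int           # ad clicks
    chats: int            # conversations started from those clicks
    qualified_chats: int  # conversations that met your own qualification rule


def ratio(numerator: float, denominator: float) -> Optional[float]:
    """Divide, returning None when the denominator is zero."""
    return numerator / denominator if denominator else None


def summarize(campaign: AdCampaign) -> dict:
    """Compute funnel rates and unit costs from spend to qualified chats."""
    return {
        "click_to_chat_rate": ratio(campaign.chats, campaign.clicks),
        "qualification_rate": ratio(campaign.qualified_chats, campaign.chats),
        "cost_per_chat": ratio(campaign.spend, campaign.chats),
        "cost_per_qualified_chat": ratio(campaign.spend, campaign.qualified_chats),
    }


# Made-up numbers, for illustration only.
sample = AdCampaign("sample", spend=200.0, clicks=400, chats=100, qualified_chats=25)
print(summarize(sample)["cost_per_qualified_chat"])  # 8.0
```

Returning None for an empty funnel stage keeps a campaign with no qualified chats from being reported as having zero cost per qualified chat.
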

Small Business

Pre-built small business workflows to help you run and grow your business. Supports most of the tools you already use. You approve every step that touches money or customers. Install it, then ask Claude to help you get onboarded.

HubSpot

Auto-connect

CRM context for every answer, insight, and action.

ClickUp

Auto-connect

Project management and collaboration for teams and agents.

monday.com

Auto-connect

monday.com project management and CRM, covering projects, tasks, portfolios, boards, workflows, milestones, dependencies, forms, dashboards, cross-project portfolio status, and critical paths.

Gmail

Draft replies, summarize threads, and search your inbox.

Microsoft 365

Access SharePoint, OneDrive, Outlook, and Teams directly in Claude.
