Whenever

Build and manage Whenever workflow automations from Claude.

What’s included

Whenever (Connector): connects to mcp.whenever.dev

Other plugins

Supabase

Auto-connect

Manage databases, authentication, and storage.

Vercel

Auto-connect

Analyze, debug, and manage projects and deployments.

Zapier

Automate workflows across 10k+ apps. Run one-off actions, or build automations with triggers and actions for Facebook Lead Ads, Typeform, LinkedIn, Instagram, YouTube, Google Ads, Telegram, and webhooks.

Netlify

Create, deploy, manage, and secure websites on Netlify.

Lovable

Auto-connect

Build, iterate on, inspect, and deploy Lovable apps.

Hostinger Connector

Manage your Hostinger services via Claude: deploy websites, launch eCommerce stores, configure domains and DNS, control VPS servers, run email marketing campaigns, and manage your subscriptions.
