Whimsical

Create and edit flowcharts, mind maps, wireframes, and other diagrams and docs

Turn ideas, conversations, and code into visual explanations, editable diagrams, and shared documents in Whimsical.

Create flowcharts, sequence diagrams, architecture diagrams, mind maps, wireframes, and interactive UI designs. Brainstorm with sticky notes, map team processes, or turn a technical discussion into an implementation plan with diagrams embedded directly in the document.

Search your workspace, read existing boards and docs, make changes, and respond to comments without leaving your conversation with Claude.

Everything you create is saved in your Whimsical workspace, where you and your team can continue editing and collaborating.

Connect with your Whimsical account. Free accounts are supported.

Tools

  • search
  • fetch
  • get_resources
  • how_to
  • create_resource
  • add_board_content
  • edit_board
  • edit_doc
  • edit_mindmap
  • edit_sequence_diagram
  • edit_flowchart
  • edit_wireframe
  • layout_flowchart
  • arrange_objects
  • copy_resource
  • move_resource
  • update_resource
  • delete_resource
  • get_comments
  • edit_comment
  • get_history
  • get_user_view
  • send_feedback
  • upload_attachments

Only use plugins from developers you trust. Anthropic does not control which tools developers make available and cannot verify that they will work as intended or that they won’t change.
