Wiley Scholar Gateway

Wiley's Scholar Gateway Model Context Protocol (MCP) server for accessing academic research and publications

What’s included

Consensus

Explore scientific research

Vercel (Auto-connect)

Analyze, debug, and manage projects and deployments

PubMed

Search biomedical literature from PubMed

Firecrawl

Search and extract web data

Context7

Up-to-date docs for LLMs and AI code editors

Stripe

Payment processing and financial infrastructure tools
