Windmill HR

Draft performance reviews, manage 1:1s, send pulses, and collect feedback in Windmill, without ever leaving Claude.

Windmill is the AI-powered performance review platform for People Ops teams, and this connector brings your whole review workflow into Claude. Instead of clicking through dashboards, just ask.

Key features:

• Performance reviews: Track review cycles, see who's done and who still needs a nudge, and pull full context (feedback, AI recaps, 1:1 notes) when drafting a review.

• Feedback: Give feedback and shoutouts, request feedback about anyone on your team, and query everything that's been shared.

• 1:1s: Create recurring 1:1s, prep and update shared agendas, and check upcoming meetings.

• Pulse surveys: Create and schedule pulses, send them instantly, nudge non-responders, and analyze results.

• People data: Query and update employees, manage groups, and invite workspace members.

• AI recaps: Pull weekly AI-generated summaries of each employee's work, surfaced automatically from connected work tools.

• Private notes: Keep running notes about colleagues that only you can see, ready when review season arrives.

• Workforce insights: Query aggregated stats and surface each person's top collaborators through organizational network analysis.
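
To give a rough sense of what "top collaborators" can mean in organizational network analysis, here is a minimal sketch. It assumes collaboration is modeled as a weighted, undirected graph in which each interaction adds weight to the link between two people. The function name, input format, and sample data are hypothetical, and Windmill's actual scoring may work differently.

```python
from collections import Counter, defaultdict


def top_collaborators(interactions, k=3):
    """Hypothetical helper: rank each person's k strongest links.

    Assumption: `interactions` holds (person_a, person_b, weight) tuples.
    This is an illustration, not Windmill's data model or scoring.
    """
    links = defaultdict(Counter)
    for a, b, weight in interactions:
        if a == b:
            continue  # ignore self-links
        # Undirected graph: the weight counts for both people.
        links[a][b] += weight
        links[b][a] += weight

    # Heaviest link first; ties broken alphabetically for stable output.
    return {
        person: sorted(peers.items(), key=lambda item: (-item[1], item[0]))[:k]
        for person, peers in links.items()
    }


# Made-up sample data, for illustration only.
sample = [
    ("Marcus", "Sarah", 3),
    ("Marcus", "Priya", 1),
    ("Sarah", "Marcus", 2),
    ("Priya", "Sarah", 4),
]

print(top_collaborators(sample, k=1)["Marcus"])  # [('Sarah', 5)]
```

Because links are undirected in this sketch, the two Marcus and Sarah entries add up to a single link of weight 5.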

All access respects your Windmill role and permissions.

Try asking:

• "Who hasn't finished their reviews in the Q3 cycle?"

• "Send the engagement pulse to the engineering team now."

• "What did Marcus ship last week?"

• "Summarize the feedback Sarah received this quarter."

Tools

  • employees_count
  • employees_groups_load
  • employees_query
  • employees_update
  • feedback_create
  • feedback_delete
  • feedback_edit
  • feedback_load_visibility_setting
  • feedback_query
  • feedback_requests_cancel
  • feedback_requests_create
  • feedback_requests_query
  • feedback_shoutouts_load_config
  • help_center_page_load
  • help_center_search
  • load_resources
  • members_count
  • members_invite
  • members_query
  • ona_collaborators_top_query
  • one-on-one-events_next
  • one-on-one-events_query
  • one-on-ones_calendar_query
  • one-on-ones_create
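
Most of these tool names pair a resource (such as feedback) with a verb (such as query or create). As a minimal sketch, assuming the verb reflects what a tool does, the names can be sorted into likely lookups and likely changes. The helper and both verb sets are hypothetical and inferred from the names alone, not from Windmill's documentation.

```python
# Assumption: verbs are inferred from the tool names and are not an
# official Windmill classification.
READ_VERBS = {"count", "load", "next", "query", "search"}
WRITE_VERBS = {"cancel", "create", "delete", "edit", "invite", "update"}


def likely_changes_data(tool_name):
    """Hypothetical helper: guess whether a tool modifies data."""
    words = set(tool_name.split("_"))
    if words & WRITE_VERBS:
        return True
    # A name with no recognized read verb is treated as a possible change.
    return not (words & READ_VERBS)


print(likely_changes_data("feedback_delete"))  # True
print(likely_changes_data("employees_query"))  # False
```

Treating unrecognized names as possible changes is the cautious default, since a name alone cannot confirm what a tool does.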

Only use plugins from developers you trust. Anthropic does not control which tools developers make available and cannot verify that they will work as intended or that they won’t change.
