Windows-MCP

An MCP server that enables Claude to interact with the Windows OS

Windows-MCP is an open-source project that connects AI agents to the Windows operating system. Acting as a Model Context Protocol (MCP) server, it exposes Windows functionality as tools that large language models (LLMs) can call, allowing agents to perform tasks such as **file navigation, application control, UI interaction, QA testing, and more**.
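
To make the bridge concrete, here is a minimal sketch of the kind of message an MCP client sends when an agent invokes a tool. MCP uses JSON-RPC 2.0, and its stdio transport sends one message per line. The `tool_call` helper is hypothetical, and `<argument_name>` is a placeholder: the real argument names come from the input schema the server reports.

```python
import json


def tool_call(request_id: int, name: str, arguments: dict) -> str:
    """Hypothetical helper: encode an MCP `tools/call` request as one line."""
    message = {
        "jsonrpc": "2.0",
        "id": request_id,
        "method": "tools/call",
        "params": {"name": name, "arguments": arguments},
    }
    # json.dumps escapes embedded newlines, so the message stays on one line.
    return json.dumps(message) + "\n"


# Placeholder: replace <argument_name> with a name from the tool's input schema.
line = tool_call(1, "Type", {"<argument_name>": "hello"})
print(line, end="")
```

In practice the client (such as Claude) builds these messages for you.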

**KEY FEATURES**

- **Seamless Windows Integration**: Interacts natively with Windows UI elements, opens applications, controls windows, simulates user input, and more.

- **Use Any LLM (Vision Optional)**: Works with any LLM because it does not rely on traditional computer vision techniques or fine-tuned models, which reduces complexity and setup time.

- **Rich Toolset for UI Automation**: Includes tools for keyboard and mouse control, window management, and capturing window or UI state.

- **Lightweight & Open-Source**: Has minimal dependencies, and the full source code is available under the MIT license.

- **Customizable & Extendable**: Lets you adapt or extend tools to suit custom automation workflows or AI integrations.

- **Real-Time Interaction**: Typical latency between actions ranges from `0.2` to `0.9` seconds, depending on system load, active applications, and LLM inference speed.
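
The latency range can be turned into a rough time budget for a multi-step workflow. This sketch assumes actions run sequentially and that every gap between two actions falls within the typical range; `latency_bounds` is a hypothetical helper, not part of Windows-MCP.

```python
MIN_LATENCY_S = 0.2  # lower end of the typical range
MAX_LATENCY_S = 0.9  # upper end of the typical range


def latency_bounds(actions: int) -> tuple:
    """Hypothetical helper: low and high totals for time between actions."""
    # Assumption: n sequential actions have n - 1 gaps between them.
    gaps = max(actions - 1, 0)
    return gaps * MIN_LATENCY_S, gaps * MAX_LATENCY_S


low, high = latency_bounds(11)
print(f"{low:.1f} s to {high:.1f} s")  # prints "2.0 s to 9.0 s"
```

Treat the result as an estimate, since heavy system load or slow inference can push individual gaps outside the range.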

**MINIMUM REQUIREMENTS**

- **Python 3.13+**

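- **uv Package Manager**: on Windows, install it with `powershell -ExecutionPolicy ByPass -c "irm https://astral.sh/uv/install.ps1 | iex"` (the shell installer, `curl -LsSf https://astral.sh/uv/install.sh | sh`, is intended for macOS and Linux).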
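
A quick way to check both requirements is a small script like the sketch below. It assumes the interpreter running it is the one the server will use and that `uv` is on your `PATH`; `missing_requirements` is a hypothetical helper.

```python
from __future__ import annotations

import shutil
import sys


def missing_requirements(version: tuple, uv_path: str | None) -> list[str]:
    """Hypothetical helper: list the unmet minimum requirements."""
    missing = []
    if tuple(version[:2]) < (3, 13):
        missing.append("Python 3.13+")
    if uv_path is None:
        missing.append("uv")
    return missing


# Assumption: this interpreter and this PATH are the ones the server will use.
problems = missing_requirements(sys.version_info, shutil.which("uv"))
print("Missing: " + ", ".join(problems) if problems else "All requirements met")
```

If only Python is missing, `uv python install 3.13` can install it.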

**TOOLS**

- App
- PowerShell
- FileSystem
- Screenshot
- Snapshot
- Click
- Type
- Scroll
- Move
- Shortcut
- Wait
- Scrape
- MultiSelect
- MultiEdit
- Clipboard
- Process
- Notification
- Registry
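
An MCP server reports its current tools in response to a `tools/list` request, so a client can compare that answer against the list above. A minimal sketch, assuming the server reports the same names as this listing; the `tool_drift` helper and the sample result (including `ExampleTool`) are hypothetical.

```python
LISTED_TOOLS = {
    "App", "PowerShell", "FileSystem", "Screenshot", "Snapshot", "Click",
    "Type", "Scroll", "Move", "Shortcut", "Wait", "Scrape", "MultiSelect",
    "MultiEdit", "Clipboard", "Process", "Notification", "Registry",
}


def tool_drift(result: dict) -> tuple:
    """Hypothetical helper: return (added, removed) names versus the listing."""
    # Assumption: `result` holds every tool, i.e. pagination is already resolved.
    reported = {tool["name"] for tool in result["tools"]}
    return sorted(reported - LISTED_TOOLS), sorted(LISTED_TOOLS - reported)


# Hypothetical result: one listed tool dropped, one unknown tool added.
names = (LISTED_TOOLS - {"Registry"}) | {"ExampleTool"}
sample = {"tools": [{"name": name} for name in names]}

added, removed = tool_drift(sample)
print(added, removed)  # prints "['ExampleTool'] ['Registry']"
```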

Only use plugins from developers you trust. Anthropic does not control which tools developers make available and cannot verify that they will work as intended or that they won’t change.
