Windsor.ai Ads and Marketing Data

Analyze data from Instagram, Meta Ads (Facebook Ads), Google Ads, Google Analytics 4, YouTube, Search Console, TikTok, Google Business Profile and Facebook Pages in Claude, Cowork and Claude Code through Windsor.ai. The plugin also covers LinkedIn, Shopify, Google Merchant Center, Amazon, Threads, Microsoft Ads, GoHighLevel, HubSpot, Salesforce, Stripe and the rest of Windsor.ai's 350+ sources, and it can make changes on many of them. Report on campaigns, keywords, search terms, quality score, impression share and ROAS.

  • Installs: 1,773

Connect Claude Code to 325+ business data sources via Windsor.ai. Query marketing, sales, CRM, ecommerce, finance, and analytics data from Google Ads, Meta, HubSpot, Salesforce, Shopify, Stripe, and hundreds more, directly from your terminal.
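
ROAS (return on ad spend), one of the metrics the plugin reports on, is commonly calculated as revenue divided by ad spend. Here is a minimal sketch of computing it per source once rows have been queried. The field names (source, spend, revenue), the source labels, the roas_by_source helper and the numbers are hypothetical; they are not Windsor.ai's schema, API or data.

```python
from collections import defaultdict

# Hypothetical rows: field names, labels and values are made up for illustration.
rows = [
    {"source": "google_ads", "spend": 200.0, "revenue": 800.0},
    {"source": "google_ads", "spend": 100.0, "revenue": 100.0},
    {"source": "meta_ads", "spend": 150.0, "revenue": 300.0},
]


def roas_by_source(rows):
    """Hypothetical helper: total revenue divided by total spend, per source."""
    totals = defaultdict(lambda: [0.0, 0.0])  # source -> [revenue, spend]
    for row in rows:
        totals[row["source"]][0] += row["revenue"]
        totals[row["source"]][1] += row["spend"]
    # ROAS is undefined without spend, so those sources map to None.
    return {
        source: (revenue / spend if spend else None)
        for source, (revenue, spend) in totals.items()
    }


print(roas_by_source(rows))  # {'google_ads': 3.0, 'meta_ads': 2.0}
```

The sketch sums revenue and spend before dividing. Averaging the per-row ratios for google_ads (4.0 and 1.0) would give 2.5 instead of 3.0, because it ignores how much was spent on each row.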

Other plugins

Frontend Design

Frontend design skill for UI/UX implementation

Superpowers

Core skills library for Claude Code: TDD, debugging, collaboration patterns, and proven techniques

Code Review

Automated code review for pull requests using multiple specialized agents with confidence-based scoring

Context7

Upstash Context7 MCP server for up-to-date documentation lookup. Connects to Context7's hosted remote MCP server (https://mcp.context7.com/mcp) to pull version-specific documentation and code examples directly from source repositories into your LLM context, with no local Node.js or npx required. Authenticate with Context7 when prompted.

Code Simplifier

Agent that simplifies and refines code for clarity, consistency, and maintainability while preserving functionality

Playwright

Browser automation and end-to-end testing MCP server by Microsoft. Enables Claude to interact with web pages, take screenshots, fill forms, click elements, and perform automated browser testing workflows.