Windsor.ai

Report on 350+ sources, including Instagram, Meta Ads, Google Ads, Google Analytics, Google Search Console, Google Business Profile, YouTube, TikTok and LinkedIn, and manage your ads and posts.

Ask Claude about your data from 350+ sources in one chat, then make changes to campaigns, posts and listings. A single question can compare Meta Ads and Google Ads spend with Google Analytics 4 (GA4) sessions and Shopify or HubSpot revenue. Use it for cross-channel reports, SEO, social media, PPC, CRM and ecommerce, across one ad account or several.
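
To show what such a cross-channel comparison involves, here is a minimal sketch that joins spend, sessions and revenue by date. The field names, the `blended_report` helper and all figures are hypothetical placeholders, not Windsor.ai output or its API, and it assumes every source uses the same currency and time zone.

```python
from collections import defaultdict

# Hypothetical rows: field names and numbers are placeholders, not real data.
ad_spend = [
    {"date": "day-1", "channel": "meta_ads", "spend": 100.0},
    {"date": "day-1", "channel": "google_ads", "spend": 150.0},
    {"date": "day-2", "channel": "meta_ads", "spend": 80.0},
    {"date": "day-2", "channel": "google_ads", "spend": 120.0},
]
sessions = {"day-1": 500, "day-2": 800}        # stands in for GA4 sessions
revenue = {"day-1": 1000.0, "day-2": 500.0}    # stands in for Shopify or HubSpot revenue


def blended_report(spend_rows, sessions_by_date, revenue_by_date):
    """Hypothetical helper: combine ad spend with sessions and revenue per date."""
    # Sum spend across all ad channels for each date.
    spend_by_date = defaultdict(float)
    for row in spend_rows:
        spend_by_date[row["date"]] += row["spend"]

    report = {}
    for date, spend in sorted(spend_by_date.items()):
        visits = sessions_by_date.get(date, 0)
        report[date] = {
            "spend": spend,
            # None marks a ratio that is undefined because the divisor is zero.
            "cost_per_session": spend / visits if visits else None,
            "blended_roas": revenue_by_date.get(date, 0.0) / spend if spend else None,
        }
    return report


report = blended_report(ad_spend, sessions, revenue)
print(report["day-1"]["blended_roas"])  # prints 4.0
```

The ratio is "blended" because it divides total revenue by total ad spend; it does not attribute revenue to a specific channel.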

Data you can query: Instagram, Meta Ads (Facebook Ads), Google Ads, Google Analytics 4, Google Search Console, Google Business Profile, Facebook Pages, YouTube, TikTok, TikTok Ads, LinkedIn Ads, LinkedIn Pages, Google Merchant Center, Microsoft Ads (Bing), Amazon Ads, Pinterest, Snapchat, Shopify, Amazon Seller Central, Klaviyo, HubSpot, Salesforce, GoHighLevel, Stripe, QuickBooks, BigQuery and more.

Claude asks you to confirm each change before it runs, and new campaigns, ad sets and ads are created paused. You can make these changes:

- Google Ads: create Search and Display campaigns, ad groups and responsive search ads; pause or enable them; set budgets, bidding strategies, target CPA or ROAS, geo and language targeting, ad schedules, keywords, negative keywords and Customer Match lists

- Meta Ads: create campaigns, ad sets and image or video ads; duplicate ad sets; edit targeting, bids and creative; set budgets; pause or enable; boost posts

- LinkedIn Ads, TikTok Ads, Microsoft Ads, Amazon Ads and ChatGPT Ads: pause or enable; set budgets (LinkedIn Ads also supports targeting, schedules and ads built from existing posts)

- Instagram: publish image, carousel, video and story posts; reply to, hide or delete comments

- Facebook Pages, LinkedIn Pages and Threads: publish posts

- Google Business Profile: publish posts; reply to reviews; update hours and listing details

- Other platforms: make changes to Klaviyo flows, Salesforce records, GoHighLevel contacts and invoices, and Amazon Seller Central listings
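
The two safeguards described above (confirm each change, create new items paused) can be pictured with a minimal sketch. `Campaign`, `create_campaign`, `enable_campaign` and the `confirm` callback are hypothetical names chosen for illustration; this is not how Windsor.ai or Claude implements the behavior.

```python
from dataclasses import dataclass
from typing import Callable, List, Optional


@dataclass
class Campaign:
    """Hypothetical campaign record, for illustration only."""
    name: str
    daily_budget: float
    status: str = "PAUSED"  # new campaigns start paused


def create_campaign(account: List[Campaign], name: str, daily_budget: float,
                    confirm: Callable[[str], bool]) -> Optional[Campaign]:
    """Hypothetical helper: add a paused campaign only if the user approves."""
    if not confirm(f"Create campaign '{name}' with a daily budget of {daily_budget}?"):
        return None  # declined: the account is left unchanged
    campaign = Campaign(name, daily_budget)
    account.append(campaign)
    return campaign


def enable_campaign(campaign: Campaign, confirm: Callable[[str], bool]) -> bool:
    """Hypothetical helper: enabling is a separate change with its own confirmation."""
    if not confirm(f"Enable campaign '{campaign.name}'?"):
        return False
    campaign.status = "ENABLED"
    return True


account: List[Campaign] = []
# The lambda stands in for a user answering "yes" in the chat.
created = create_campaign(account, "example", 20.0, confirm=lambda prompt: True)
print(created.status)  # prints PAUSED
```

In this sketch, a new campaign goes live only after two approvals: one to create it and one to enable it.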

To add a source, ask Claude for the sign-in link. The free forever plan covers 1 data source and needs no credit card. More sources need a paid plan, starting at $19/month (billed annually) for 3 sources.

Tools

  • get_current_user
  • get_connectors
  • get_options
  • get_fields
  • get_data
  • get_custom_fields
  • create_custom_field
  • list_actions
  • execute_action
  • upload_files
  • get_connector_authorization_url
  • get_connector_connect_info
  • get_destinations
  • get_destination_setup_info
  • get_destination_tasks
  • create_destination_task
  • get_windsor_login_url
  • get_subscription_url
  • contact_windsor

Only use plugins from developers you trust. Anthropic does not control which tools developers make available and cannot verify that they will work as intended or that they won’t change.
