Windsor.ai for CRM

Report on and update your CRM from Claude through Windsor.ai: HubSpot, Salesforce, Pipedrive, GoHighLevel, Zoho CRM and ActiveCampaign.

Ask about new leads, leads by source, pipeline by stage, won and lost deals, leads without follow-up, recent appointments and duplicate contacts.

Create, update and upsert HubSpot contacts, create companies, tasks and notes, and create and update deals; create, update and delete Salesforce records, update or upsert them in bulk and convert leads; create…

What’s included

  • Windsor CRM: Connects to mcp.windsor.ai

  • crm-get-started: Set up Windsor.ai for CRM and get to a first answer: sign in to the Windsor.ai CRM MCP server, connect or reconnect HubSpot, Salesforce, Pipedrive, GoHighLevel, Zoho CRM or ActiveCampaign, resolve whi…
  • crm-insights: Report, rank, compare, and trend CRM performance across HubSpot, Salesforce, Pipedrive, GoHighLevel, Zoho CRM, and ActiveCampaign through Windsor.ai. Use when the user asks about contacts, companies,…
  • crm-manage: Make confirmed changes in HubSpot, Salesforce, Pipedrive and GoHighLevel through Windsor.ai - create and update HubSpot contacts, companies, deals, tasks and notes, associate records and manage list m…
  • gohighlevel: Analyze GoHighLevel CRM data through Windsor.ai. Use when the user asks about their GoHighLevel account - contacts, opportunities and pipeline stages, deal value, appointments, campaigns, lead sources…
  • hubspot: Analyze HubSpot CRM and marketing data through Windsor.ai. Use when the user asks about their HubSpot contacts, companies, deals, pipeline stages, deal value, owners, lead sources, or marketing email…
  • pipedrive: Analyze and update Pipedrive through Windsor.ai. Use when the user asks about Pipedrive deals, pipelines, stages, deal value, won and lost deals, people, organizations, activities or owners, or wants…
  • salesforce: Analyze and update Salesforce through Windsor.ai. Use when the user asks about Salesforce leads, contacts, accounts, opportunities, stages, amounts, owners, campaigns, tasks or custom objects, or want…

  • /duplicate-contacts: Contacts that share an email or a phone number, and contacts with no email, for CRM cleanup
  • /new-leads: New leads and contacts of the last 7 days with source, owner and stage, and the leads with no follow-up yet
  • /pipeline-report: CRM pipeline report by stage, value and owner from HubSpot, Salesforce, Pipedrive, GoHighLevel, Zoho or ActiveCampaign
  • /weekly-crm-summary: The last 7 days in the CRM against the 7 days before - new contacts, new deals, won deals, won revenue and open pipeline

  • crm-analyst: CRM analyst for Windsor.ai. Use for multi-step work across HubSpot, Salesforce, Pipedrive, GoHighLevel, Zoho CRM and ActiveCampaign, such as diagnosing why the pipeline shrank, finding which lead sour…
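
The kind of check /duplicate-contacts describes can be pictured with a minimal sketch: group contacts by email and by phone, keep the groups with more than one member, and list the contacts with no email. This is an illustration, not the plugin's code. The function name find_duplicates, the fields id, email and phone, the sample contacts and the normalization rules (lowercased email, digits-only phone) are all assumptions.

```python
import re
from collections import defaultdict


def find_duplicates(contacts):
    """Hypothetical helper: report shared emails, shared phones and missing emails."""
    by_email = defaultdict(list)
    by_phone = defaultdict(list)
    no_email = []

    for contact in contacts:
        # Assumed normalization: trim and lowercase emails, keep only digits in phones.
        email = (contact.get("email") or "").strip().lower()
        phone = re.sub(r"\D", "", contact.get("phone") or "")

        if email:
            by_email[email].append(contact["id"])
        else:
            no_email.append(contact["id"])
        if phone:
            by_phone[phone].append(contact["id"])

    # A value counts as shared only when two or more contacts have it.
    return {
        "shared_email": {k: ids for k, ids in by_email.items() if len(ids) > 1},
        "shared_phone": {k: ids for k, ids in by_phone.items() if len(ids) > 1},
        "no_email": no_email,
    }


# Made-up contacts; the field names are assumptions.
sample = [
    {"id": 1, "email": "Ana@example.com", "phone": "+1 555 0100"},
    {"id": 2, "email": "ana@example.com ", "phone": None},
    {"id": 3, "email": None, "phone": "1-555-0100"},
]
report = find_duplicates(sample)
print(report["shared_email"])  # {'ana@example.com': [1, 2]}
print(report["shared_phone"])  # {'15550100': [1, 3]}
print(report["no_email"])      # [3]
```

With these rules, a number stored with a country code will not match the same number stored without one, so real cleanup may need stricter phone formatting first.
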

HubSpot

Auto-connect

CRM context for every answer, insight, and action

monday.com

Auto-connect

monday.com project management & CRM for projects, tasks, portfolios, boards, workflows, milestones, dependencies, forms, dashboards, cross-project portfolio status, and critical paths.

Small Business

Pre-built small business workflows to help you run and grow your business. Supports most of the tools you already use. You approve every step that touches money or customers. Install it, then ask Claude to help you get onboarded.

Atlassian

Auto-connect

Search, read and update Jira, Confluence, Bitbucket, Loom and other Atlassian apps with your existing Atlassian permissions.

Shopify

Build, manage, and analyze your Shopify store

Linear

Auto-connect

Manage issues, projects & team workflows in Linear
