Windsor.ai for CRM & Pipeline

Connect your CRM, your ad accounts and Google Analytics 4 from Claude through Windsor.ai, and see which campaigns your deals came from. Report cost per lead, cost per opportunity and cost per won deal by campaign, closed-won revenue against ad spend per channel, the funnel from impressions to won deals, pipeline by stage and win rate by source. Works with Meta Ads, GA4, Google Ads, TikTok Ads, LinkedIn Ads, Microsoft Ads, GoHighLevel, HubSpot, Salesforce, Pipedrive, Zoho CRM and ActiveCampaign.
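
Two of these reports, pipeline by stage and win rate by source, reduce to simple grouping over CRM deals. Here is a minimal sketch, assuming a hypothetical Deal record with source, stage and value fields, and assuming win rate means won deals divided by closed (won plus lost) deals. The field names, stage labels and sample rows are made up for illustration and are not the Windsor.ai schema.

```python
from collections import Counter, defaultdict
from typing import NamedTuple


class Deal(NamedTuple):
    """Hypothetical deal record; these fields are assumptions, not a CRM schema."""
    source: str
    stage: str
    value: float


# Assumption: a deal is closed when its stage is "won" or "lost".
CLOSED_STAGES = {"won", "lost"}


def pipeline_by_stage(deals):
    """Sum the value of open deals per stage."""
    totals = defaultdict(float)
    for deal in deals:
        if deal.stage not in CLOSED_STAGES:
            totals[deal.stage] += deal.value
    return dict(totals)


def win_rate_by_source(deals):
    """Won deals divided by closed deals, per source; open deals are ignored."""
    won, closed = Counter(), Counter()
    for deal in deals:
        if deal.stage in CLOSED_STAGES:
            closed[deal.source] += 1
            if deal.stage == "won":
                won[deal.source] += 1
    return {source: won[source] / count for source, count in closed.items()}


# Made-up sample rows.
deals = [
    Deal("google", "won", 5000.0),
    Deal("google", "lost", 2000.0),
    Deal("google", "proposal", 3000.0),
    Deal("meta", "won", 1000.0),
    Deal("meta", "qualified", 1500.0),
    Deal("meta", "proposal", 500.0),
]

print(pipeline_by_stage(deals))   # {'proposal': 3500.0, 'qualified': 1500.0}
print(win_rate_by_source(deals))  # {'google': 0.5, 'meta': 1.0}
```

Leaving open deals out of the denominator keeps a source with many recent, undecided deals from looking worse than it is.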

What’s included

  • Windsor Pipeline: Connects to mcp.windsor.ai

  • crm-insights: Report, rank, compare, and trend CRM performance across HubSpot, Salesforce, Pipedrive, GoHighLevel, Zoho CRM, and ActiveCampaign through Windsor.ai. Use when the user asks about contacts, companies,…
  • crm-manage: Make confirmed changes in HubSpot, Salesforce, Pipedrive and GoHighLevel through Windsor.ai - create and update HubSpot contacts and deals, create companies, tasks and notes, upsert contacts, associat…
  • facebook-ads: Analyze and manage Meta Ads (Facebook & Instagram ad placements) through Windsor.ai. Use when the user asks about their Facebook Ads / Meta Ads performance (campaign, ad set, or ad metrics such as spe…
  • gohighlevel: Analyze GoHighLevel CRM data through Windsor.ai. Use when the user asks about their GoHighLevel account, such as contacts, opportunities and pipeline stages, deal value, appointments, campaigns, lead…
  • google-ads: Analyze and manage Google Ads through Windsor.ai. Use when the user asks about their Google Ads performance, such as pulling campaign, ad group, or keyword metrics (cost, impressions, clicks, conversi…
  • google-analytics-4: Analyze Google Analytics 4 (GA4) data through Windsor.ai. Use when the user asks about their GA4 website or app analytics, such as sessions, users, new users, engagement, conversions/key events, bounce/engag…

  • /ad-spend-to-revenue: Ad spend per platform next to the leads, deals and won revenue the CRM attributes to it, with cost per lead and return on ad spend
  • /cost-per-lead: Cost per lead, per opportunity and per won deal for each ad campaign, matched to CRM contacts by UTM campaign
  • /full-funnel: The funnel from ad impressions to won deals - impressions, clicks, GA4 sessions, leads, deals and won deals, with the conversion rate between each step
  • /new-leads: New leads and contacts from the last 7 days with source, owner and stage, plus the leads with no follow-up yet
  • /pipeline-report: CRM pipeline report by stage, value and owner from HubSpot, Salesforce, Pipedrive, GoHighLevel, Zoho or ActiveCampaign
  • /weekly-marketing-sales-summary: The last 7 days compared with the 7 days before - ad spend, leads, new deals, won deals and won revenue
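
The arithmetic behind /cost-per-lead, /full-funnel and /weekly-marketing-sales-summary can be sketched as follows. This is an illustration under stated assumptions, not the plugin's code: it assumes the UTM campaign value matches the ad campaign name apart from case and surrounding spaces, that each contact carries hypothetical opportunity and won flags, and that "the last 7 days" ends yesterday. All function names, field names and sample numbers are made up.

```python
from collections import Counter
from datetime import date, timedelta


def safe_div(numerator, denominator):
    """Return None instead of dividing by zero (e.g. a campaign with no wins)."""
    return numerator / denominator if denominator else None


def normalize(name):
    # Assumption: UTM values differ from campaign names only in case and spacing.
    return name.strip().lower()


def cost_per_outcome(spend, contacts):
    """Cost per lead, opportunity and won deal, matched by UTM campaign."""
    leads, opportunities, wins = Counter(), Counter(), Counter()
    for contact in contacts:  # field names below are hypothetical
        key = normalize(contact["utm_campaign"])
        leads[key] += 1
        opportunities[key] += int(contact["opportunity"])
        wins[key] += int(contact["won"])
    report = {}
    for campaign, cost in spend.items():
        key = normalize(campaign)
        report[campaign] = {
            "per_lead": safe_div(cost, leads[key]),
            "per_opportunity": safe_div(cost, opportunities[key]),
            "per_won_deal": safe_div(cost, wins[key]),
        }
    return report


def funnel_rates(steps):
    """Rate from each (name, count) step to the next one."""
    return {
        f"{prev_name}->{name}": safe_div(count, prev_count)
        for (prev_name, prev_count), (name, count) in zip(steps, steps[1:])
    }


def week_windows(today):
    """Inclusive (start, end) dates for the last 7 days and the 7 days before."""
    end = today - timedelta(days=1)  # assumption: today is excluded
    start = end - timedelta(days=6)
    shift = timedelta(days=7)
    return (start, end), (start - shift, end - shift)


# Made-up sample inputs.
spend = {"Spring Sale": 600.0, "Brand": 200.0}
contacts = [
    {"utm_campaign": "spring sale", "opportunity": True, "won": True},
    {"utm_campaign": "Spring Sale ", "opportunity": True, "won": False},
    {"utm_campaign": "spring sale", "opportunity": False, "won": False},
    {"utm_campaign": "brand", "opportunity": False, "won": False},
]
steps = [("impressions", 100_000), ("clicks", 2_000), ("sessions", 1_800),
         ("leads", 90), ("deals", 18), ("won", 6)]

print(cost_per_outcome(spend, contacts))
print(funnel_rates(steps))
print(week_windows(date(2024, 3, 15)))
```

Matching by UTM campaign only works when contacts carry the tag: in this sketch, a contact whose UTM value matches no ad campaign is left out of every per-campaign cost.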

  • blended-revenue-analyst: Joins ad spend with GA4 and CRM data through Windsor.ai to show which channels and campaigns produce leads, deals and won revenue - cost per lead, cost per opportunity, cost per won deal, return on ad…
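
One way to picture this join is a full outer join of the three sources on a shared channel key. Here is a minimal sketch, assuming ad spend, GA4 sessions and CRM won revenue have already been mapped to the same hypothetical channel names, and assuming return on ad spend means won revenue divided by spend. The blend helper, channel names and numbers are made up and do not describe how the agent works internally.

```python
def blend(spend, sessions, won_revenue):
    """Hypothetical full outer join of three {channel: value} mappings."""
    # Union of keys keeps channels that appear in only one source.
    channels = sorted(spend.keys() | sessions.keys() | won_revenue.keys())
    rows = {}
    for channel in channels:
        cost = spend.get(channel, 0.0)
        revenue = won_revenue.get(channel, 0.0)
        rows[channel] = {
            "spend": cost,
            "sessions": sessions.get(channel, 0),
            "won_revenue": revenue,
            # Assumption: ROAS = won revenue / spend, undefined without spend.
            "roas": revenue / cost if cost else None,
        }
    return rows


# Made-up sample inputs, already keyed by the same channel names.
spend = {"google_ads": 1000.0, "meta_ads": 500.0}
sessions = {"google_ads": 4000, "meta_ads": 2500, "organic": 3000}
won_revenue = {"google_ads": 3000.0, "organic": 1200.0}

rows = blend(spend, sessions, won_revenue)
for channel, row in rows.items():
    print(channel, row["roas"])
# google_ads 3.0
# meta_ads 0.0
# organic None
```

An outer join keeps both kinds of gap visible: a channel that spends but wins nothing, and revenue that arrives with no ad spend behind it.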