Windsor.ai for E-commerce

Report on and update your stores, marketplaces and shopping feeds from Claude through Windsor.ai: Shopify, Amazon Seller Central, WooCommerce, BigCommerce, Klaviyo and Google Merchant Center.

Ask about sales, orders, average order value, top products, stock, Amazon sales by ASIN, Merchant Center product issues and Klaviyo revenue.

Update Shopify products and inventory, fulfill orders, create and end discounts, manage collections and tags, update Amazon listings and prices, update WooCommerce…

What’s included

  • Windsor Ecommerce: Connects to mcp.windsor.ai

  • amazon-seller-central: Analyze Amazon Seller Central sales and update listings through Windsor.ai. Use when the user asks about Amazon sales, orders, units, revenue, sessions or conversion by ASIN or SKU, inventory, or list…
  • ecommerce-get-started: Set up Windsor.ai for E-commerce and get to a first answer: sign in to the Windsor.ai e-commerce MCP server, connect or reconnect Shopify, Amazon Seller Central, WooCommerce, BigCommerce, Klaviyo or G…
  • ecommerce-insights: Report, rank, compare, and trend e-commerce performance across Shopify, Amazon Seller Central, WooCommerce, BigCommerce, Klaviyo, and Google Merchant Center through Windsor.ai. Use when the user asks…
  • ecommerce-manage: Make confirmed changes on Shopify, Amazon Seller Central, WooCommerce, Klaviyo and Google Merchant Center through Windsor.ai - update Shopify products and inventory, fulfill orders, create, end and de…
  • google-merchant-center: Analyze and update Google Merchant Center products through Windsor.ai. Use when the user asks about their Merchant Center product feed or Shopping results (clicks, impressions and CTR by product, cate…
  • klaviyo: Analyze Klaviyo email and SMS performance and manage flows through Windsor.ai. Use when the user asks about their Klaviyo campaigns, flows, lists, or metrics: opens, clicks, conversions, revenue, unsu…
  • shopify: Analyze and update a Shopify store through Windsor.ai. Use when the user asks about Shopify orders, sales, revenue, average order value, refunds, products, variants, inventory, customers or discounts,…
  • woocommerce: Analyze and update a WooCommerce store through Windsor.ai. Use when the user asks about WooCommerce orders, revenue, products, stock or coupons, or wants to update a product, change an order status, a…

  • /compare-store-periods: This period against the previous one for every connected store - orders, revenue, average order value and units, with what moved most
  • /low-stock: Products running low on stock, with days of stock left at the current sales rate
  • /merchant-center-issues: Google Merchant Center products with errors or disapprovals, grouped by issue, with the fix for each
  • /store-sales: Orders, revenue and average order value over time across connected stores, with the best-selling products
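
The "days of stock left" figure behind /low-stock can be sketched as stock on hand divided by average daily sales. This is a minimal sketch, not the plugin's own code: the Product record, the low_stock function, the 30-day sales window, the 14-day threshold and the sample data are all hypothetical.

```python
from dataclasses import dataclass


@dataclass
class Product:
    # Hypothetical record; field names are assumptions, not Windsor.ai's schema.
    sku: str
    stock: int       # units on hand now
    units_sold: int  # units sold during the sales window


def low_stock(products, window_days=30, threshold_days=14):
    """Return (sku, days_left) pairs at or under the threshold, most urgent first.

    The default window and threshold are illustrative assumptions.
    """
    results = []
    for p in products:
        if p.units_sold <= 0:
            continue  # no recent sales, so no run-out date can be estimated
        daily_rate = p.units_sold / window_days
        days_left = p.stock / daily_rate
        if days_left <= threshold_days:
            results.append((p.sku, days_left))
    return sorted(results, key=lambda item: item[1])


# Made-up sample data.
catalog = [
    Product("A", stock=20, units_sold=60),   # 2 per day
    Product("B", stock=300, units_sold=30),  # 1 per day
    Product("C", stock=6, units_sold=90),    # 3 per day
    Product("D", stock=5, units_sold=0),     # no sales
]
print(low_stock(catalog))  # [('C', 2.0), ('A', 10.0)]
```

Ranking by days left rather than by unit count puts fast sellers first, even when a slower product has fewer units on hand.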

  • ecommerce-analyst: E-commerce analyst for Windsor.ai. Use for multi-step work across Shopify, Amazon Seller Central, WooCommerce, BigCommerce, Klaviyo and Google Merchant Center, such as diagnosing a drop in sales, find…
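
One possible first step in diagnosing a drop in sales is to split the revenue change between order count and average order value (AOV), since revenue equals orders times AOV. The sketch below assumes a simple sequential decomposition and is not necessarily how the analyst works; the function name, its parameters and the sample figures are hypothetical.

```python
def explain_revenue_change(prev_orders, prev_revenue, cur_orders, cur_revenue):
    """Split a revenue change into an order-count effect and an AOV effect.

    Hypothetical helper; assumes both periods have at least one order.
    """
    prev_aov = prev_revenue / prev_orders
    cur_aov = cur_revenue / cur_orders
    # Change in order count, valued at the previous period's AOV.
    orders_effect = (cur_orders - prev_orders) * prev_aov
    # Change in AOV, applied to the current period's order count.
    aov_effect = cur_orders * (cur_aov - prev_aov)
    return {"orders": orders_effect, "aov": aov_effect}


# Made-up figures: 200 orders at an AOV of 50, then 160 orders at an AOV of 45.
effects = explain_revenue_change(200, 10000, 160, 7200)
print(effects)  # {'orders': -2000.0, 'aov': -800.0}
```

The two effects sum to the total change in revenue (here -2800), so the larger one suggests where to look first.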