Windsor.ai for Finance

Report on payments, subscriptions and accounting from Claude through Windsor.ai, using data from Stripe, QuickBooks, PayPal, Xero, Chargebee and Braintree. Ask about revenue, refunds, fees, payouts, monthly recurring revenue (MRR) and churn, unpaid and overdue invoices, and expenses by category. You can also create Stripe customers and subscriptions, and create, import, update, recategorize, void and delete QuickBooks transactions.

  • Developer tier: Verified (verified plugins come from developers whose identity Anthropic has verified)
  • Made by: Windsor.ai
  • Categories: Finance, APIs, Finances

What’s included

  • Windsor Finance: Connects to mcp.windsor.ai

  • finance-get-started: Set up Windsor.ai for Finance and get to a first answer: sign in to the Windsor.ai finance MCP server, connect or reconnect Stripe, QuickBooks, PayPal, Xero, Chargebee or Braintree, resolve which acco…
  • finance-insights: Report, rank, compare and trend finance performance across Stripe, QuickBooks, PayPal, Xero, Chargebee and Braintree through Windsor.ai. Use when the user asks about revenue, charges, refunds, payou…
  • finance-manage: Make confirmed changes in Stripe and QuickBooks Online through Windsor.ai: create Stripe customers and subscriptions; create, import, update, recategorize, void and delete QuickBooks transactions, an…
  • quickbooks: Analyze and update QuickBooks Online through Windsor.ai. Use when the user asks about QuickBooks income, expenses, profit and loss, invoices, bills, payments, accounts or vendors, or wants to create a…
  • stripe: Analyze Stripe payments and subscriptions through Windsor.ai, and create customers and subscriptions. Use when the user asks about Stripe charges, revenue, refunds, fees, payouts, balance, invoices, p…

  • /mrr-report: Monthly recurring revenue (MRR); new, expansion, contraction and churned MRR; and active subscriptions, from Stripe or Chargebee
  • /overdue-invoices: Unpaid and overdue invoices from QuickBooks or Xero, by customer and age
  • /revenue-report: Weekly gross revenue, refunds and net revenue from Stripe, PayPal, Braintree, Chargebee, QuickBooks or Xero, compared with the previous period
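
The figures these three commands report can be sketched roughly as follows. This is a minimal illustration using common definitions, not the plugin's implementation: the function names, data shapes, 30-day aging buckets and the definition of net revenue as gross minus refunds are all assumptions, and amounts are assumed to be integer cents in a single currency.

```python
from collections import defaultdict
from datetime import date

# Assumption: every name and data shape here is hypothetical, not the
# Windsor.ai API. Amounts are integer cents in one currency.


def mrr_movements(prev, curr):
    """Split the change between two {customer: MRR} snapshots into four parts."""
    out = {"new": 0, "expansion": 0, "contraction": 0, "churned": 0}
    for customer in prev.keys() | curr.keys():
        before, after = prev.get(customer, 0), curr.get(customer, 0)
        if before == 0:
            out["new"] += after  # assumption: reactivations count as new
        elif after == 0:
            out["churned"] += before
        elif after > before:
            out["expansion"] += after - before
        else:
            out["contraction"] += before - after
    return out


def age_invoices(invoices, today):
    """Total open balances per (customer, age bucket)."""
    aging = defaultdict(int)
    for customer, due, balance in invoices:
        if balance <= 0:
            continue  # skip invoices with nothing left to pay
        days = (today - due).days
        # Assumption: 30-day buckets measured from the due date.
        if days <= 0:
            bucket = "not overdue"
        elif days <= 30:
            bucket = "1-30"
        elif days <= 60:
            bucket = "31-60"
        elif days <= 90:
            bucket = "61-90"
        else:
            bucket = "over 90"
        aging[customer, bucket] += balance
    return dict(aging)


def revenue_summary(gross, refunds, prev_net):
    """Return net revenue and its relative change against the previous period."""
    net = gross - refunds  # assumption: fees are not deducted
    change = None if prev_net == 0 else (net - prev_net) / prev_net
    return net, change


# Illustrative inputs only.
moves = mrr_movements(
    {"a": 10000, "b": 5000, "c": 2000},
    {"a": 12000, "b": 4000, "d": 3000},
)
aging = age_invoices(
    [("a", date(2025, 3, 1), 2500), ("b", date(2025, 1, 15), 8000)],
    today=date(2025, 3, 31),
)
summary = revenue_summary(gross=100000, refunds=10000, prev_net=75000)
print(moves, aging, summary, sep="\n")
```

A useful check on the MRR split is that starting MRR plus new and expansion, minus contraction and churned, equals ending MRR: here 17000 + 3000 + 2000 - 1000 - 2000 = 19000.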

  • finance-analyst: Finance analyst for Windsor.ai. Use for multi-step work across Stripe, QuickBooks, PayPal, Xero, Chargebee and Braintree, such as reconciling payouts with accounting, explaining a change in revenue or…
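
Reconciling payouts with accounting might look something like the sketch below, which greedily pairs each payout with a recorded deposit of the same amount and the closest date. It is not how finance-analyst is documented to work: the `reconcile` function, the data shapes, the exact-amount rule and the three-day window are all assumptions.

```python
from datetime import date

# Assumption: hypothetical helper and data shapes, not the Windsor.ai API.
# Both inputs map an id to (date, amount in integer cents).


def reconcile(payouts, deposits, window_days=3):
    """Return matched (payout, deposit) pairs and the leftover ids on each side."""
    remaining = dict(deposits)  # copy so the caller's data is not modified
    matched, unmatched = [], []
    # Process payouts oldest first.
    for pid, (paid_on, amount) in sorted(payouts.items(), key=lambda kv: kv[1][0]):
        # Candidates have the same amount and fall inside the date window.
        candidates = [
            (abs((booked_on - paid_on).days), did)
            for did, (booked_on, booked) in remaining.items()
            if booked == amount and abs((booked_on - paid_on).days) <= window_days
        ]
        if candidates:
            _, did = min(candidates)  # closest date wins
            del remaining[did]  # each deposit is used at most once
            matched.append((pid, did))
        else:
            unmatched.append(pid)
    return matched, unmatched, sorted(remaining)


# Illustrative inputs only.
payouts = {"p1": (date(2025, 3, 3), 97100), "p2": (date(2025, 3, 10), 48500)}
deposits = {"d1": (date(2025, 3, 4), 97100), "d2": (date(2025, 3, 11), 50000)}
result = reconcile(payouts, deposits)
print(result)  # ([('p1', 'd1')], ['p2'], ['d2'])
```

The leftovers are the items to review: a pair such as p2 and d2 could, for example, mean a deposit was booked before fees were deducted.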

Other plugins

Small Business

Pre-built small business workflows to help you run and grow your business. Supports most of the tools you already use. You approve every step that touches money or customers. Install it, then ask Claude to help you get onboarded.

Stripe

Payment processing and financial infrastructure tools.

[Retiring] Intuit QuickBooks

Retiring January 2027. Send QuickBooks invoices, estimates and payment links; get reports, bills, customers, leads, payroll, benchmarks and loans. Move to Intuit QuickBooks to keep working in Claude.

LSEG

Price bonds, analyze yield curves, evaluate FX carry trades, value options, and build macro dashboards using LSEG financial data and analytics.

Xero

Access your Xero financials from any conversation.

NetSuite

Connect Claude to NetSuite data for analysis and insights.
