Windsor.ai for Local Business

Run the online presence of a local business, or of every location an agency manages, from Claude through Windsor.ai. Report on Google Business Profile views on Search and Maps, calls, direction requests, website clicks, bookings and the search keywords people use to find each location, along with reviews, ratings and reply rates. Answer Google reviews, publish local posts, and keep hours, holiday hours, services and photos current; each change goes out after you approve it. Add Instagram, TikTok, Facebook Pages, YouTube, LinkedIn Pages

What’s included

  • Windsor Local Business
    Connects to mcp.windsor.ai

  • facebook-organic
    Facebook Pages (organic) through Windsor.ai: Page and post insights (views, reach, engagement, reactions, follows, video and Reels plays), post comments, replying to, hiding or unhiding comments, publ…
  • google-business-profile
    Google Business Profile through Windsor.ai: location views, clicks, calls, direction requests and search keywords, reviews and ratings, local posts and photos, and confirmed changes; publish, update o…
  • instagram
    Instagram (organic) through Windsor.ai: account and post insights (reach, views, likes, comments, saves, shares, follower growth), comments, and publishing image, carousel, Reel and story posts, plus…
  • linkedin-pages
    LinkedIn company pages (organic) through Windsor.ai: follower growth, page views, post impressions, clicks, reactions, comments, shares and engagement rate, follower and visitor breakdowns by industry…
  • local-business-get-started
    Set up Windsor.ai for Local Business and get to a first answer: sign in to the Windsor.ai MCP server, connect Google Business Profile locations and the business's Instagram, TikTok, Facebook Page and…
  • local-business-insights
    Report on local businesses and multi-location brands through Windsor.ai: Google Business Profile views on Search and Maps, calls, direction requests, website clicks, bookings and food orders per locat…
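
To show what per-location review reporting can look like, here is a minimal sketch that computes review count, average rating and reply rate for each location. The Review record, its field names, the review_summary helper and the sample rows are all hypothetical, not Windsor.ai's schema. It also assumes that reply rate means the share of reviews with an owner reply.

```python
from collections import defaultdict
from dataclasses import dataclass
from typing import Optional


@dataclass(frozen=True)
class Review:
    """Hypothetical review record; not the Windsor.ai schema."""
    location: str
    rating: int                        # star rating
    owner_reply: Optional[str] = None  # None means unanswered


def review_summary(reviews):
    """Return review count, average rating and reply rate per location."""
    grouped = defaultdict(list)
    for review in reviews:
        grouped[review.location].append(review)

    summary = {}
    for location, items in grouped.items():
        replied = sum(1 for r in items if r.owner_reply is not None)
        summary[location] = {
            "reviews": len(items),
            "average_rating": sum(r.rating for r in items) / len(items),
            # Assumption: reply rate = replied reviews / all reviews
            "reply_rate": replied / len(items),
        }
    return summary


# Made-up sample rows, for illustration only
sample = [
    Review("Downtown", 5, "Thank you!"),
    Review("Downtown", 3),
    Review("Airport", 4, "Glad you stopped by."),
]
summary = review_summary(sample)
print(summary["Downtown"]["reply_rate"])  # 0.5
```

Grouping by location first keeps one busy location from masking a low reply rate at another.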

  • /comment-inbox
    Instagram, TikTok, YouTube, Facebook Page and LinkedIn Page comments and Threads replies that have no answer from the account, with drafted replies, posted or hidden after you approve
  • /local-report
    Location report for the last 30 days: Google Business Profile views on Search and Maps, calls, direction requests, website clicks, top search keywords, new reviews and unanswered reviews per location,…
  • /publish-post
    Draft one post and publish it to Instagram, Facebook Pages, LinkedIn Pages, Threads, TikTok, YouTube or Google Business Profile, or cross-post it to several, after you approve every version
  • /review-replies
    Find Google Business Profile reviews without an owner reply, draft replies, and publish them after you approve
  • /social-report
    Organic social report across Instagram, Facebook Pages, LinkedIn Pages, Threads, TikTok and YouTube for the last 30 days, with the best posts per platform
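
The /review-replies command follows a find, draft, approve, publish pattern, and /comment-inbox works in a similar way. A minimal sketch of that pattern, assuming a hypothetical Review record and hypothetical draft, approve and publish callbacks (none of these names come from Windsor.ai, and the plugin's internals may differ):

```python
from dataclasses import dataclass
from typing import Optional


@dataclass(frozen=True)
class Review:
    """Hypothetical review record; not the Windsor.ai schema."""
    review_id: str
    text: str
    owner_reply: Optional[str] = None  # None means unanswered


def reply_to_unanswered(reviews, draft, approve, publish):
    """Draft replies to unanswered reviews; publish only approved drafts.

    draft, approve and publish are hypothetical callbacks.
    Returns the IDs of the reviews that received a reply.
    """
    published = []
    for review in reviews:
        if review.owner_reply is not None:
            continue                  # find: skip reviews already answered
        reply = draft(review)         # draft: propose the reply text
        if approve(review, reply):    # approve: nothing is sent without a yes
            publish(review, reply)    # publish: send the approved reply
            published.append(review.review_id)
    return published


# Made-up sample data and stand-in callbacks, for illustration only
reviews = [
    Review("r1", "Great service", owner_reply="Thanks!"),
    Review("r2", "Friendly staff"),
    Review("r3", "Long wait"),
]
outbox = []
published = reply_to_unanswered(
    reviews,
    draft=lambda r: "Thank you for your feedback.",
    approve=lambda r, reply: r.review_id == "r2",  # stands in for a person
    publish=lambda r, reply: outbox.append((r.review_id, reply)),
)
print(published)  # ['r2']
```

Because publish is only reachable through the approval check, a rejected draft (r3 here) is never sent and that review stays unanswered.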

  • local-business-analyst
    Local business analyst for Windsor.ai. Use for multi-step work on one local business or every location of a brand or agency client: diagnosing a drop in calls, direction requests or views on Google Ma…