Windsor.ai for Organic Traffic

Report on organic search and website traffic from Claude through Windsor.ai. See:

  • Google Search Console clicks, impressions, CTR and position by query and page, branded and non-branded queries, and clicks from Google's generative AI features (AI Overviews, AI Mode and Discover)
  • GA4 sessions, engagement and key events from organic search and AI assistants by landing page
  • Bing search performance from Bing Webmaster Tools
  • Keyword rankings and backlinks from Semrush, Ahrefs, SE Ranking and…

What’s included

  • Windsor Organic Traffic: Connects to mcp.windsor.ai

  • google-analytics-4: Analyze Google Analytics 4 (GA4) data through Windsor.ai. Use when the user asks about their GA4 website or app analytics: sessions, users, new users, engagement, conversions/key events, bounce/engag…
  • google-business-profile: Google Business Profile through Windsor.ai: location views, clicks, calls, direction requests and search keywords, reviews and ratings, local posts and photos, and confirmed changes; publish, update o…
  • google-search-console: Analyze Google Search Console (organic search) data through Windsor.ai. Use when the user asks about their site's organic Google Search performance: clicks, impressions, CTR, or average position, bro…
  • organic-traffic-get-started: Set up Windsor.ai for Organic Traffic and get to a first answer: sign in to the Windsor.ai organic traffic MCP server, connect or reconnect Google Search Console, GA4, Google Business Profile, Bing We…
  • organic-traffic-insights: Report, rank, compare, and trend organic search and website traffic through Windsor.ai across Google Search Console, GA4, Google Business Profile, Bing Webmaster Tools, PageSpeed Insights, Semrush, Ah…
  • seo-tools: Read SEO tool and webmaster data through Windsor.ai - Semrush, Ahrefs, SE Ranking and Serpstat rankings, keywords, backlinks and competitors, Bing Webmaster Tools search performance, and PageSpeed Ins…

  • /find-traffic-drop: Find the pages, queries or channel behind a drop in organic clicks or sessions
  • /index-check: Check how Google indexes a list of URLs, and the state of the property's sitemaps, with Search Console URL inspection
  • /page-speed-check: Core Web Vitals and performance score for the site's top organic landing pages from PageSpeed Insights
  • /review-replies: Find Google Business Profile reviews without an owner reply, draft replies, and publish them after you approve
  • /seo-report: Organic search report from Google Search Console - top queries and pages, movers, branded share, and pages with high impressions and low CTR

  • organic-traffic-analyst: Organic search and SEO analyst for Windsor.ai. Use for multi-step work across Google Search Console, GA4, Google Business Profile, Bing Webmaster Tools, PageSpeed Insights and the SEO tools, such as d…
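
To make the /seo-report and /find-traffic-drop metrics concrete, here is a minimal sketch of how branded share, high-impression low-CTR pages, and click drops could be computed from Search Console style rows. It is not Windsor.ai's implementation: the row fields, function names, thresholds, substring matching for brand terms, and sample numbers are all assumptions made for illustration.

```python
from collections import defaultdict

# Assumption: each row is a dict with query, page, clicks and impressions.
# All function names, thresholds and sample data below are hypothetical.


def branded_share(rows, brand_terms):
    """Fraction of clicks from queries containing any brand term."""
    total = sum(r["clicks"] for r in rows)
    if total == 0:
        return 0.0
    terms = [t.lower() for t in brand_terms]
    branded = sum(
        r["clicks"] for r in rows if any(t in r["query"].lower() for t in terms)
    )
    return branded / total


def low_ctr_pages(rows, min_impressions=1000, max_ctr=0.02):
    """Pages with many impressions but a low CTR, most impressions first."""
    clicks, impressions = defaultdict(int), defaultdict(int)
    for r in rows:
        clicks[r["page"]] += r["clicks"]
        impressions[r["page"]] += r["impressions"]
    # clicks < max_ctr * impressions is CTR < max_ctr without a division.
    hits = [
        page
        for page, shown in impressions.items()
        if shown >= min_impressions and clicks[page] < max_ctr * shown
    ]
    return sorted(hits, key=impressions.get, reverse=True)


def click_drops(previous, current, key="page"):
    """(page or query, click change) pairs that lost clicks, largest loss first."""
    delta = defaultdict(int)
    for r in previous:
        delta[r[key]] -= r["clicks"]
    for r in current:
        delta[r[key]] += r["clicks"]
    return sorted(((k, d) for k, d in delta.items() if d < 0), key=lambda kv: kv[1])


# Made-up sample periods for a hypothetical brand "acme".
previous = [
    {"query": "acme shoes", "page": "/", "clicks": 120, "impressions": 900},
    {"query": "running shoes", "page": "/running", "clicks": 80, "impressions": 4000},
]
current = [
    {"query": "acme shoes", "page": "/", "clicks": 110, "impressions": 850},
    {"query": "running shoes", "page": "/running", "clicks": 30, "impressions": 3000},
    {"query": "trail shoes", "page": "/running", "clicks": 10, "impressions": 2000},
]

print(round(branded_share(current, ["acme"]), 2))  # 0.73
print(low_ctr_pages(current))  # ['/running']
print(click_drops(previous, current))  # [('/running', -40), ('/', -10)]
```

The sketch compares each page's total clicks with its total impressions rather than averaging per-query CTRs, so low-volume queries do not skew the result. Passing key="query" ranks the drops by query instead of by page.
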