Windsor.ai for Paid Media

Create and manage Google Ads and Meta Ads (Facebook) campaigns, find wasted spend, manage TikTok, LinkedIn, Microsoft (Bing) and Amazon Ads, and report on all your PPC and paid social advertising.

Create, manage and report on ad campaigns in Google Ads, Meta Ads (Facebook, Instagram), TikTok Ads, LinkedIn Ads, Microsoft Ads (Bing) and Amazon Ads from one chat.

What people use it for:

- Build Google Ads Search campaigns, from keywords to ads and sitelinks

- Launch Meta Ads campaigns for sales, leads, traffic or messages

- Find search terms that waste spend and add them as negative keywords

- See why a campaign is limited by budget or an ad is not running

- Spot tired creatives by checking ad frequency
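
To make the wasted-spend and tired-creative checks concrete, here is a minimal sketch of one way they could work. The row shapes, function names, thresholds and sample data are all hypothetical, not the plugin's actual logic or output. It assumes "wasted" means spend with no conversions, and it computes frequency as impressions divided by reach.

```python
from dataclasses import dataclass


@dataclass(frozen=True)
class SearchTerm:
    # Hypothetical row shape, not the plugin's real schema.
    term: str
    spend: float
    conversions: float


@dataclass(frozen=True)
class Creative:
    # Hypothetical row shape, not the plugin's real schema.
    name: str
    impressions: int
    reach: int


def negative_keyword_candidates(rows: list[SearchTerm], min_spend: float) -> list[str]:
    """Return terms that spent at least min_spend with no conversions, costliest first."""
    # Assumption: zero conversions at or above a spend floor counts as waste.
    wasted = [r for r in rows if r.conversions == 0 and r.spend >= min_spend]
    return [r.term for r in sorted(wasted, key=lambda r: r.spend, reverse=True)]


def tired_creatives(rows: list[Creative], max_frequency: float) -> list[str]:
    """Return creatives whose frequency (impressions / reach) exceeds max_frequency."""
    # Rows with zero reach are skipped to avoid dividing by zero.
    return [r.name for r in rows if r.reach > 0 and r.impressions / r.reach > max_frequency]


# Made-up sample data and thresholds, for illustration only.
terms = [
    SearchTerm("free running shoes", 60.0, 0),
    SearchTerm("buy running shoes", 90.0, 4),
    SearchTerm("shoe repair", 120.0, 0),
    SearchTerm("shoe size chart", 5.0, 0),
]
creatives = [Creative("video_a", 50_000, 10_000), Creative("image_b", 12_000, 8_000)]

print(negative_keyword_candidates(terms, min_spend=50.0))  # ['shoe repair', 'free running shoes']
print(tired_creatives(creatives, max_frequency=4.0))  # ['video_a']
```

The spend floor keeps low-volume terms off the list until they have had a fair chance to convert.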

Changes (Claude asks you to confirm each one; new campaigns, ad sets and ads start paused or as drafts):

- Google Ads: create Search campaigns, ad groups, responsive search ads, sitelinks and callouts. Pause or enable campaigns, ad groups and ads. Add, pause or remove keywords. Add or remove negative keywords. Set budgets, bidding strategies, target CPA and ROAS, max CPC, locations, languages and ad schedules. Build Customer Match lists

- Meta Ads: create campaigns, ad sets and image, video and click-to-message ads. Duplicate ad sets. Edit targeting, bids, schedules, ad copy, images and buttons. Set budgets and spend caps. Pause or enable. Boost posts

- LinkedIn Ads: pause or enable campaigns and ads, set budgets, schedules and targeting, create ads from existing posts

- TikTok Ads and Microsoft Ads: pause or enable campaigns and ad groups (and ads on TikTok Ads), set budgets

- Amazon Ads: pause or enable Sponsored Products campaigns, set daily budgets
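
The two safeguards on these changes (confirm each one, start new items paused) can be pictured with a small sketch. The `Account` class, the function names and the status strings are hypothetical stand-ins, not the plugin's API, and the sketch models only the paused case, not drafts.

```python
from dataclasses import dataclass, field
from typing import Callable


@dataclass
class Account:
    # Hypothetical in-memory stand-in for an ad account: campaign name -> status.
    campaigns: dict[str, str] = field(default_factory=dict)


def create_campaign(account: Account, name: str, confirm: Callable[[str], bool]) -> bool:
    """Create a campaign only after confirmation; it always starts paused."""
    if not confirm(f"Create campaign '{name}' (paused)?"):
        return False
    account.campaigns[name] = "PAUSED"  # Assumed status label.
    return True


def enable_campaign(account: Account, name: str, confirm: Callable[[str], bool]) -> bool:
    """Enable an existing campaign, which needs its own confirmation."""
    if name not in account.campaigns or not confirm(f"Enable campaign '{name}'?"):
        return False
    account.campaigns[name] = "ENABLED"  # Assumed status label.
    return True


account = Account()
create_campaign(account, "Spring Search", confirm=lambda question: True)  # user approves
enable_campaign(account, "Spring Search", confirm=lambda question: False)  # user declines
print(account.campaigns)  # {'Spring Search': 'PAUSED'}
```

In this model, creating and enabling are separate confirmed steps, so a new campaign stays paused until it has been approved twice.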

Reports:

- Spend, clicks and conversions by platform, campaign, ad set and ad, plus CPA and ROAS where reported

- Google Ads and Microsoft Ads: search terms, keywords, impression share and Quality Score

- Meta Ads: results by age, gender, country and placement, with creative and lead metrics

- LinkedIn Ads: leads by company, job title, seniority and industry

- Amazon Ads: ACoS, ROAS, search terms and products
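
For reference, a minimal sketch of how CPA, ROAS and ACoS relate to spend, conversions and revenue under their common definitions. The function name and figures are hypothetical, and each platform's attribution rules may lead to different reported values.

```python
from typing import Optional


def efficiency_metrics(
    spend: float, conversions: float, revenue: float
) -> dict[str, Optional[float]]:
    """Hypothetical helper; a ratio is None when its denominator is zero."""
    return {
        # CPA: spend per conversion.
        "cpa": spend / conversions if conversions else None,
        # ROAS: attributed revenue per unit of spend.
        "roas": revenue / spend if spend else None,
        # ACoS: spend as a percentage of attributed revenue.
        "acos_pct": 100 * spend / revenue if revenue else None,
    }


# Made-up figures, for illustration only.
print(efficiency_metrics(spend=200.0, conversions=5, revenue=1000.0))
# {'cpa': 40.0, 'roas': 5.0, 'acos_pct': 20.0}
```

ACoS is the inverse of ROAS expressed as a percentage, so a ROAS of 5 corresponds to an ACoS of 20%.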

Tools

  • contact_windsor
  • create_custom_field
  • create_destination_task
  • execute_action
  • get_connector_authorization_url
  • get_connector_connect_info
  • get_connectors
  • get_current_user
  • get_custom_fields
  • get_data
  • get_destination_setup_info
  • get_destination_tasks
  • get_destinations
  • get_fields
  • get_options
  • get_subscription_url
  • get_windsor_login_url
  • list_actions
  • upload_files

Only use plugins from developers you trust. Anthropic does not control which tools developers make available and cannot verify that they will work as intended or that they won’t change.
