Windsor.ai for Paid Media

Create, change and report on ad campaigns in Google Ads, Meta Ads (Facebook and Instagram), TikTok Ads, LinkedIn Ads, Microsoft Ads (Bing), Amazon Ads and ChatGPT Ads from Claude through Windsor.ai. Create Google Ads Search, Display and Performance Max campaigns; Meta Ads campaigns, ad sets, ads and lead forms; TikTok Ads and ChatGPT Ads campaigns, ad groups and ads; and Microsoft Ads ad groups, keywords and responsive search ads. Set budgets and bids, add negative keywords on Google Ads…

  • Developer tier: Verified (verified plugins come from developers whose identity Anthropic has verified)
  • Made by: Windsor.ai
  • Categories: Marketing, APIs

What’s included

  • Windsor Paid Media: Connects to mcp.windsor.ai

  • amazon-ads: Analyze and manage Amazon Ads (Sponsored Products, Sponsored Brands, Sponsored Display) through Windsor.ai. Use when the user asks about their Amazon Ads performance (spend, clicks, impressions, sales…
  • chatgpt-ads: Analyze and manage ChatGPT Ads (OpenAI Ads) through Windsor.ai. Use when the user asks about their ads in ChatGPT, such as spend, impressions, clicks, CTR, CPC, CPM, conversions, CPA, attributed sales…
  • facebook-ads: Analyze and manage Meta Ads (Facebook & Instagram ad placements) through Windsor.ai. Use when the user asks about their Facebook Ads / Meta Ads performance (campaign, ad set, or ad metrics such as spe…
  • google-ads: Analyze and manage Google Ads through Windsor.ai. Use when the user asks about their Google Ads performance, such as pulling campaign, ad group, or keyword metrics (cost, impressions, clicks, conversi…
  • linkedin-ads: Analyze and manage LinkedIn Ads through Windsor.ai. Use when the user asks about their LinkedIn Ads performance, such as spend, impressions, clicks, CTR, CPC, conversions, or leads at campaign, campaign-grou…
  • microsoft-ads: Analyze and manage Microsoft Advertising (Bing Ads) through Windsor.ai. Use when the user asks about their Microsoft Ads performance, such as pulling live campaign, ad group, keyword, or ad metrics (spend, i…

  • /campaign-report: Campaign performance report across every connected ad account (Google Ads, Meta Ads, TikTok Ads, LinkedIn Ads, Microsoft Ads, Amazon Ads and ChatGPT Ads)
  • /compare-channels: Compare spend, conversions, cost per conversion and ROAS by ad platform for this period against the previous one
  • /optimization-review: Read-only review of every connected ad account that ends in a numbered list of proposed changes; safe to run as a scheduled task because it never applies anything
  • /pacing: Month-to-date ad spend against budget for every connected account, client or brand, with the ones projected to over- or under-spend
  • /search-terms: Find Google Ads search terms that spend without converting and push them as negative keywords after you confirm
  • /wasted-spend: Find ad spend that is not converting across all connected ad platforms and fix it after you approve
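
The arithmetic behind a /compare-channels style report can be sketched as below, assuming the common definitions cost per conversion = spend / conversions and ROAS = revenue / spend. The `Totals` type, the function names and the sample figures are hypothetical; the plugin's own calculations may differ.

```python
from dataclasses import dataclass
from typing import Dict, Optional, Tuple


@dataclass(frozen=True)
class Totals:
    """Hypothetical per-platform totals for one period (not a Windsor.ai type)."""
    spend: float
    conversions: float
    revenue: float


def ratio(numerator: float, denominator: float) -> Optional[float]:
    """Divide, returning None when the denominator is zero."""
    return numerator / denominator if denominator else None


def metrics(t: Totals) -> Dict[str, Optional[float]]:
    # Assumed definitions: spend / conversions and revenue / spend.
    return {
        "spend": t.spend,
        "conversions": t.conversions,
        "cost_per_conversion": ratio(t.spend, t.conversions),
        "roas": ratio(t.revenue, t.spend),
    }


def relative_change(now: Optional[float], before: Optional[float]) -> Optional[float]:
    """Fractional change from `before` to `now`; None if there is no usable baseline."""
    if now is None or not before:
        return None
    return (now - before) / before


def compare_channels(
    current: Dict[str, Totals], previous: Dict[str, Totals]
) -> Dict[str, Dict[str, Tuple[Optional[float], Optional[float]]]]:
    """Map platform -> metric -> (current value, change against the previous period)."""
    report = {}
    for platform, totals in current.items():
        before = metrics(previous[platform]) if platform in previous else {}
        report[platform] = {
            name: (value, relative_change(value, before.get(name)))
            for name, value in metrics(totals).items()
        }
    return report


# Made-up figures, for illustration only.
report = compare_channels(
    current={
        "Google Ads": Totals(1200.0, 60.0, 4800.0),
        "TikTok Ads": Totals(300.0, 0.0, 0.0),
    },
    previous={"Google Ads": Totals(1000.0, 40.0, 3000.0)},
)
print(report["Google Ads"]["cost_per_conversion"])  # (20.0, -0.2)
print(report["TikTok Ads"]["cost_per_conversion"])  # (None, None)
```

Returning None keeps a platform with no conversions, or with no previous period, from showing up as a misleading zero.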
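
The find-then-confirm pattern that /search-terms describes might look like this minimal sketch. It assumes rows of (search term, cost, conversions) and a minimum-spend cutoff; the cutoff, the function names, the `confirm` and `push` callbacks and the sample rows are all hypothetical and do not call Google Ads or Windsor.ai.

```python
from collections import defaultdict
from typing import Callable, Dict, Iterable, List, Tuple


def wasted_terms(
    rows: Iterable[Tuple[str, float, float]], min_spend: float
) -> List[Tuple[str, float]]:
    """Return (term, total cost) for terms with zero conversions, costliest first."""
    cost: Dict[str, float] = defaultdict(float)
    conversions: Dict[str, float] = defaultdict(float)
    for term, row_cost, row_conversions in rows:
        key = term.strip().lower()  # assumption: merge case and padding variants
        cost[key] += row_cost
        conversions[key] += row_conversions
    flagged = [
        (term, total)
        for term, total in cost.items()
        if conversions[term] == 0 and total >= min_spend  # assumed cutoff
    ]
    return sorted(flagged, key=lambda item: item[1], reverse=True)


def apply_negatives(
    candidates: List[Tuple[str, float]],
    confirm: Callable[[str, float], bool],  # hypothetical approval step
    push: Callable[[str], None],  # hypothetical write to the ad account
) -> List[str]:
    """Push only the terms that `confirm` approves, and return them."""
    approved = [term for term, total in candidates if confirm(term, total)]
    for term in approved:
        push(term)
    return approved


# Made-up rows, for illustration only.
rows = [
    ("free crm", 30.0, 0.0),
    ("Free CRM", 25.0, 0.0),
    ("crm pricing", 80.0, 4.0),
    ("crm jobs", 60.0, 0.0),
    ("crm meaning", 5.0, 0.0),
]
candidates = wasted_terms(rows, min_spend=50.0)
pushed: List[str] = []
apply_negatives(candidates, lambda term, total: term == "crm jobs", pushed.append)
print(candidates)  # [('crm jobs', 60.0), ('free crm', 55.0)]
print(pushed)  # ['crm jobs']
```

Keeping detection separate from the write step means the first function can run unattended while nothing changes until a term is approved.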

  • paid-media-analyst: Paid media analyst for one business or one client in Windsor.ai. Use for multi-step performance work across that business's Google Ads, Meta Ads, TikTok Ads, LinkedIn Ads, Microsoft Ads, Amazon Ads an…
  • portfolio-analyst: Runs the same Windsor.ai review across many accounts at once (every client of an agency, or every brand, site, location or market of one business) and returns one row per client or brand with flags…

Other plugins

Metricool Social Media Management

Schedule posts, analyze, and manage social media with AI.

Windsor.ai

Instagram, Meta Ads, Google Ads, Google Analytics, Google Search Console, Google Business Profile, YouTube, TikTok, LinkedIn & 350+ sources. Report on them and manage ads and posts.

Small Business

Pre-built small business workflows to help you run and grow your business. Supports a majority of the tools you already use. You approve every step that touches money or customers. Install and then ask Claude to help you get onboarded.

Windsor.ai for Social Media

Analyze and post organic social content across Instagram, Facebook, TikTok, YouTube, LinkedIn, Threads and Google Business Profile. Reply to comments and reviews, update videos and listings.

Windsor.ai Ads and Marketing Data

Analyze Instagram, Meta Ads (Facebook Ads), Google Ads, Google Analytics 4, YouTube, Search Console, TikTok, Google Business Profile and Facebook Pages in Claude, Cowork and Claude Code through Windsor.ai, along with LinkedIn, Shopify, Google Merchant Center, Amazon, Threads, Microsoft Ads, GoHighLevel, HubSpot, Salesforce, Stripe and the rest of Windsor.ai's 350+ sources, and make changes on many of them. Report on campaigns, keywords, search terms, quality score, impression share, ROAS and…

Adspirer

Cross-platform ad management for Google Ads, Meta Ads, TikTok Ads, and LinkedIn Ads. 91 tools for keyword research, campaign creation, performance analysis, and budget optimization.
