Windsor.ai for Search Ads

Report on and manage search ads in Google Ads, Microsoft Ads (Bing Ads) and Yahoo! JAPAN Ads from Claude through Windsor.ai, with tools built for search ads: per-platform reports, a search terms report and a wasted spend report. Find search terms and ad groups that spend without converting, check Quality Score, impression share and budget pacing, and compare campaigns. In Google Ads and Microsoft Ads, add and remove keywords and negative keywords, set budgets, bids and bidding strategies, and pause or enable campaigns, ad groups, ads and assets.

  • Developer tier: Verified (verified plugins come from developers whose identity Anthropic has verified)
  • Made by: Windsor.ai
  • Categories: Marketing, APIs

What’s included

  • Windsor Search Ads: Connects to mcp.windsor.ai

  • google-ads: Analyze and manage Google Ads through Windsor.ai. Use when the user asks about their Google Ads performance, such as pulling campaign, ad group, or keyword metrics (cost, impressions, clicks, conversi…
  • microsoft-ads: Analyze and manage Microsoft Advertising (Bing Ads) through Windsor.ai. Use when the user asks about their Microsoft Ads performance - pulling live campaign, ad group, keyword, or ad metrics (spend, i…
  • search-ads-get-started: Set up Windsor.ai for Search Ads and get to a first answer - sign in to the Windsor.ai search ads MCP server, connect or reconnect Google Ads, Microsoft Ads (Bing Ads) or Yahoo! JAPAN Ads accounts, re…
  • search-ads-insights: Report, rank, compare and trend search ads performance in Google Ads, Microsoft Ads (Bing Ads) and Yahoo! JAPAN Ads through Windsor.ai - spend, clicks, impressions, CTR, CPC, conversions, CPA, ROAS, Q…
  • search-ads-manage: Make confirmed changes on Google Ads and Microsoft Ads (Bing Ads) through Windsor.ai: pause or enable campaigns, ad groups, ads and assets; set budgets, bids, max CPC, target CPA and ROAS and bidding…

  • /campaign-report: Campaign performance report across every connected Google Ads, Microsoft Ads (Bing Ads) and Yahoo! JAPAN Ads account
  • /pacing: Month-to-date ad spend against budget for every connected account, client or brand, with the ones projected to over- or under-spend
  • /search-terms: Search terms that spend without converting on Google Ads or Microsoft Ads (Bing Ads), added as negative keywords after you approve
  • /wasted-spend: Ad groups on Google Ads, Microsoft Ads and Yahoo! JAPAN Ads that spend without converting, or at more than twice the account's cost per conversion, fixed after you approve

  • search-ads-analyst: Search ads analyst for Windsor.ai. Use for multi-step work across Google Ads, Microsoft Ads (Bing Ads) and Yahoo! JAPAN Ads, such as diagnosing a drop in conversions or a rise in CPA, finding search t…
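
The check behind /wasted-spend can be sketched in a few lines. This is a minimal sketch of the rule as described, not the plugin's own code. The names (AdGroup, wasted_spend) and the sample figures are hypothetical. The account's cost per conversion is total spend divided by total conversions.

```python
from dataclasses import dataclass


@dataclass(frozen=True)
class AdGroup:
    """Hypothetical record of one ad group's totals for a reporting period."""
    name: str
    spend: float
    conversions: float


def wasted_spend(groups: list[AdGroup], multiple: float = 2.0) -> list[str]:
    """Name ad groups that spend without converting, or at more than
    `multiple` times the account's cost per conversion (CPA)."""
    total_spend = sum(g.spend for g in groups)
    total_conversions = sum(g.conversions for g in groups)
    # Account CPA = total spend / total conversions.
    account_cpa = total_spend / total_conversions if total_conversions else float("inf")

    flagged = []
    for g in groups:
        if g.spend <= 0:
            continue  # nothing spent, so nothing wasted
        if g.conversions == 0 or g.spend / g.conversions > multiple * account_cpa:
            flagged.append(g.name)
    return flagged


if __name__ == "__main__":
    # Hypothetical data: account CPA is 1100 / 40 = 27.5, so the cutoff is 55.
    sample = [
        AdGroup("brand", 300, 30),       # CPA 10, not flagged
        AdGroup("generic", 200, 0),      # spend with no conversions
        AdGroup("competitor", 600, 10),  # CPA 60, above the cutoff
    ]
    print(wasted_spend(sample))                  # ['generic', 'competitor']
```

The function only reports and changes nothing, which mirrors how /wasted-spend applies fixes only after you approve.
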

Other plugins

Metricool Social Media Management

Schedule posts, analyze, and manage social media with AI.

Windsor.ai

Instagram, Meta Ads, Google Ads, Google Analytics, Google Search Console, Google Business Profile, YouTube, TikTok, LinkedIn & 350+ sources. Report on them and manage ads and posts.

Small Business

Pre-built small business workflows to help you run and grow your business. Supports a majority of the tools you already use. You approve every step that touches money or customers. Install and then ask Claude to help you get onboarded.

Windsor.ai for Social Media

Analyze and post organic social content across Instagram, Facebook, TikTok, YouTube, LinkedIn, Threads and Google Business Profile. Reply to comments and reviews, update videos and listings.

Windsor.ai Ads and Marketing Data

Analyze Instagram, Meta Ads (Facebook Ads), Google Ads, Google Analytics 4, YouTube, Search Console, TikTok, Google Business Profile and Facebook Pages in Claude, Cowork and Claude Code through Windsor.ai, along with LinkedIn, Shopify, Google Merchant Center, Amazon, Threads, Microsoft Ads, GoHighLevel, HubSpot, Salesforce, Stripe and the rest of Windsor.ai's 350+ sources, and make changes on many of them. Report on campaigns, keywords, search terms, quality score, impression share, ROAS and

Adspirer

Cross-platform ad management for Google Ads, Meta Ads, TikTok Ads, and LinkedIn Ads. 91 tools for keyword research, campaign creation, performance analysis, and budget optimization.
