Windsor.ai for Shopping Feeds

Find and fix product feed and Shopping ads problems from Claude through Windsor.ai, which puts Meta Ads, Google Ads, Google Analytics 4, Google Search Console, Google Merchant Center, Shopify, Microsoft Ads (Bing Ads) and WooCommerce on one server. See which products are disapproved or demoted and why, and check product status by country and destination. Compare spend, revenue and return on ad spend (ROAS) per product in Google Shopping and Performance Max, Microsoft Shopping and Meta catalog ads, next to free listing clicks and…

What’s included

  • Windsor Shopping: Connects to mcp.windsor.ai

  • facebook-ads: Analyze and manage Meta Ads (Facebook & Instagram ad placements) through Windsor.ai. Use when the user asks about their Facebook Ads / Meta Ads performance (campaign, ad set, or ad metrics such as spe…
  • google-ads: Analyze and manage Google Ads through Windsor.ai. Use when the user asks about their Google Ads performance, such as pulling campaign, ad group, or keyword metrics (cost, impressions, clicks, conversi…
  • google-analytics-4: Analyze Google Analytics 4 (GA4) data through Windsor.ai. Use when the user asks about their GA4 website or app analytics: sessions, users, new users, engagement, conversions/key events, bounce/engag…
  • google-merchant-center: Analyze and update Google Merchant Center products through Windsor.ai. Use when the user asks about their Merchant Center product feed or Shopping results (clicks, impressions and CTR by product, cate…
  • google-search-console: Analyze Google Search Console (organic search) data through Windsor.ai. Use when the user asks about their site's organic Google Search performance: clicks, impressions, CTR, or average position, bro…
  • microsoft-ads: Analyze and manage Microsoft Advertising (Bing Ads) through Windsor.ai. Use when the user asks about their Microsoft Ads performance, such as pulling campaign, ad group, keyword, or ad metrics (spend,…

  • /feed-issues: Google Merchant Center products that are disapproved, demoted or pending, grouped by issue with the number of products affected and the fix for each
  • /product-performance: Spend, clicks, conversion value and ROAS per product for the last 30 days across Google Ads Shopping and Performance Max, Microsoft Ads Shopping and Meta Ads catalog ads, with free listing clicks from…
  • /wasted-product-spend: Products in Google Ads, Microsoft Ads and Meta Ads catalog ads that spend without converting, with fixes that run after you approve them
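
The grouping and arithmetic these three commands describe can be sketched roughly as follows. This is a minimal illustration, not Windsor.ai's implementation: the row layouts, field names, function names and sample values are all hypothetical. It assumes the ad rows are already limited to the last 30 days, use one currency and share product IDs across channels, and it takes ROAS as conversion value divided by spend.

```python
from collections import defaultdict
from dataclasses import dataclass


@dataclass(frozen=True)
class AdRow:
    """Hypothetical layout: one product's totals on one ad channel."""
    product_id: str
    channel: str
    spend: float
    clicks: int
    conversions: float
    conversion_value: float


# The three statuses listed for /feed-issues.
PROBLEM_STATUSES = {"disapproved", "demoted", "pending"}


def feed_issues(rows):
    """Hypothetical helper: count distinct affected products per issue.

    rows are (product_id, status, issue) tuples, an assumed layout.
    """
    affected = defaultdict(set)  # a set counts a product once per issue
    for product_id, status, issue in rows:
        if status in PROBLEM_STATUSES:
            affected[issue].add(product_id)
    counts = [(issue, len(ids)) for issue, ids in affected.items()]
    return sorted(counts, key=lambda pair: pair[1], reverse=True)


def product_performance(rows):
    """Hypothetical helper: sum metrics per product and derive ROAS."""
    totals = defaultdict(lambda: {"spend": 0.0, "clicks": 0,
                                  "conversions": 0.0, "value": 0.0})
    for row in rows:
        t = totals[row.product_id]
        t["spend"] += row.spend
        t["clicks"] += row.clicks
        t["conversions"] += row.conversions
        t["value"] += row.conversion_value
    for t in totals.values():
        # ROAS is undefined without spend, so it is reported as None.
        t["roas"] = t["value"] / t["spend"] if t["spend"] > 0 else None
    return dict(totals)


def wasted_spend(performance):
    """Hypothetical helper: products with spend but no conversions, costliest first."""
    wasted = [pid for pid, t in performance.items()
              if t["spend"] > 0 and t["conversions"] == 0]
    return sorted(wasted, key=lambda pid: performance[pid]["spend"], reverse=True)


# Made-up sample values, for illustration only.
feed_rows = [
    ("sku-1", "approved", None),
    ("sku-2", "disapproved", "missing GTIN"),
    ("sku-2", "disapproved", "missing GTIN"),  # same product, second country
    ("sku-3", "demoted", "missing GTIN"),
    ("sku-4", "pending", "price mismatch"),
]
ad_rows = [
    AdRow("sku-1", "google", 40.0, 80, 3, 120.0),
    AdRow("sku-1", "meta", 10.0, 20, 1, 30.0),
    AdRow("sku-2", "microsoft", 25.0, 50, 0, 0.0),
]

issues = feed_issues(feed_rows)
performance = product_performance(ad_rows)
print(issues)                        # [('missing GTIN', 2), ('price mismatch', 1)]
print(performance["sku-1"]["roas"])  # 3.0
print(wasted_spend(performance))     # ['sku-2']
```

Spend and value are summed before dividing, so the combined ROAS is weighted by spend rather than being a plain average of per-channel ratios. Each ad platform attributes conversions on its own terms, so summed conversion value may count one sale more than once.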

  • shopping-analyst: Shopping feeds analyst for Windsor.ai. Use for multi-step work across Google Merchant Center, Google Ads, Meta Ads, Microsoft Ads (Bing Ads), Google Analytics 4, Google Search Console, Shopify and Woo…