Windsor.ai for Social Ads

Create, change and report on paid social campaigns in Meta Ads (Facebook and Instagram), TikTok Ads, LinkedIn Ads, Pinterest Ads and Snapchat Ads from Claude through Windsor.ai. In Meta Ads, create campaigns, ad sets, ads, lead forms and audiences (website, lookalike and customer list); in TikTok Ads, create campaigns, ad groups and ads; in LinkedIn Ads, create company list audiences and ads from existing posts. Set budgets, bids and targeting, and pause or enable campaigns, ad sets and ads. Report on spend, reach…

  • Developer tier: Verified (verified plugins come from developers whose identity Anthropic has verified)
  • Made by: Windsor.ai
  • Categories: Marketing, APIs

What’s included

  • Windsor Social Ads: Connects to mcp.windsor.ai

  • facebook-ads: Analyze and manage Meta Ads (Facebook & Instagram ad placements) through Windsor.ai. Use when the user asks about their Facebook Ads / Meta Ads performance (campaign, ad set, or ad metrics such as spe…
  • linkedin-ads: Analyze and manage LinkedIn Ads through Windsor.ai. Use when the user asks about their LinkedIn Ads performance: spend, impressions, clicks, CTR, CPC, conversions, or leads at campaign, campaign-grou…
  • pinterest-ads: Analyze and manage Pinterest Ads through Windsor.ai. Use when the user asks about their Pinterest Ads performance: spend, impressions, clicks, CTR, CPC, CPM, reach, frequency, conversions, checkouts,…
  • snapchat-ads: Analyze and manage Snapchat Ads through Windsor.ai. Use when the user asks about their Snapchat Ads performance: spend, impressions, swipes, swipe-up rate, CPC, CPM, frequency, video views, purchases…
  • social-ads-get-started: Set up Windsor.ai for Social Ads and get to a first answer: sign in to the Windsor.ai social ads MCP server, connect or reconnect Meta Ads, TikTok Ads, LinkedIn Ads, Pinterest Ads or Snapchat Ads acc…
  • social-ads-insights: Report, rank, compare, and trend paid social performance across Meta Ads, TikTok Ads, LinkedIn Ads, Pinterest Ads and Snapchat Ads through Windsor.ai: spend, impressions, reach, frequency, clicks, CTR…
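
Several of the metrics named above (CTR, CPC, CPM, frequency) are ratios of raw counts. Here is a minimal sketch using their common definitions; the AdRow shape, the function names and the sample numbers are hypothetical, not the Windsor.ai schema, and each platform may count clicks or reach in its own way.

```python
from dataclasses import dataclass
from typing import Dict, List, Optional


@dataclass
class AdRow:
    # Hypothetical row shape; not the Windsor.ai schema.
    platform: str
    spend: float
    impressions: int
    reach: int
    clicks: int


def ratio(numerator: float, denominator: float) -> Optional[float]:
    # Return None instead of dividing by zero (for example, no clicks yet).
    return numerator / denominator if denominator else None


def derived_metrics(row: AdRow) -> Dict[str, Optional[float]]:
    return {
        "ctr": ratio(row.clicks, row.impressions),        # clicks per impression
        "cpc": ratio(row.spend, row.clicks),              # cost per click
        "cpm": ratio(row.spend * 1000, row.impressions),  # cost per 1,000 impressions
        "frequency": ratio(row.impressions, row.reach),   # impressions per person reached
    }


def blended_ctr(rows: List[AdRow]) -> Optional[float]:
    # Sum the counts first, then divide, so each platform is weighted by volume.
    return ratio(sum(r.clicks for r in rows), sum(r.impressions for r in rows))


# Made-up sample values for illustration only.
rows = [
    AdRow("meta", 500.0, 100_000, 40_000, 2_000),
    AdRow("tiktok", 300.0, 50_000, 25_000, 250),
]
for row in rows:
    print(row.platform, derived_metrics(row))
print("blended CTR:", blended_ctr(rows))
```

Summing before dividing matters: the sample platforms have CTRs of 2% and 0.5%, whose plain average is 1.25%, while the blended CTR is 2,250 / 150,000 = 1.5%. Reach is left out of the blend because the same person can be reached on more than one platform.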

  • /campaign-report: Campaign performance report across every connected paid social account: Meta Ads, TikTok Ads, LinkedIn Ads, Pinterest Ads and Snapchat Ads
  • /compare-channels: Compare spend, conversions, cost per conversion and ROAS by social ad platform for this period against the previous one
  • /optimization-review: Read-only review of every connected ad account that ends in a numbered list of proposed changes; safe to run as a scheduled task because it never applies anything
  • /pacing: Month-to-date ad spend against budget for every connected account, client or brand, with the ones projected to over- or under-spend
  • /wasted-spend: Find ad spend that is not converting across all connected ad platforms and fix it after you approve
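
The arithmetic behind reports like /compare-channels and /pacing can be sketched as follows. The straight-line projection, the 5% tolerance band, the function names and the sample numbers are assumptions for illustration; the listing does not say how the plugin computes its projections.

```python
import calendar
from datetime import date
from typing import Dict, Optional


def channel_summary(spend: float, conversions: int,
                    revenue: float) -> Dict[str, Optional[float]]:
    # Hypothetical helper: cost per conversion and ROAS for one platform and period.
    return {
        "cost_per_conversion": spend / conversions if conversions else None,
        "roas": revenue / spend if spend else None,
    }


def pct_change(current: Optional[float],
               previous: Optional[float]) -> Optional[float]:
    # Relative change against the previous period; None when it is undefined.
    if current is None or not previous:
        return None
    return (current - previous) / previous


def project_month_end(spend_to_date: float, last_full_day: date) -> float:
    # Assumption: the average daily spend so far continues to month end.
    days_in_month = calendar.monthrange(last_full_day.year, last_full_day.month)[1]
    return spend_to_date / last_full_day.day * days_in_month


def pacing_status(spend_to_date: float, budget: float, last_full_day: date,
                  tolerance: float = 0.05) -> str:
    # Assumption: within 5% of budget counts as on pace.
    projected = project_month_end(spend_to_date, last_full_day)
    if projected > budget * (1 + tolerance):
        return "over"
    if projected < budget * (1 - tolerance):
        return "under"
    return "on pace"


# Made-up sample values for illustration only.
current = channel_summary(1200.0, 40, 4800.0)
previous = channel_summary(1000.0, 25, 3000.0)
print(pct_change(current["cost_per_conversion"], previous["cost_per_conversion"]))
print(pacing_status(4000.0, 10000.0, date(2025, 6, 10)))
```

In the sample, cost per conversion falls from 40 to 30 (a 25% drop), and 4,000 spent over the first 10 days of a 30-day month projects to 12,000 against a 10,000 budget. Counting only full days keeps a partial current day from pulling the projection down.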

  • portfolio-analyst: Runs the same Windsor.ai review across many accounts at once (every client of an agency, or every brand, site, location or market of one business) and returns one row per client or brand with flags…
  • social-ads-analyst: Paid social analyst for one business or one client in Windsor.ai. Use for multi-step performance work across that business's Meta Ads, TikTok Ads, LinkedIn Ads, Pinterest Ads and Snapchat Ads accounts…
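
A "one row per client with flags" roll-up of the kind portfolio-analyst describes might look like the sketch below. The account fields, the two flag rules, the threshold and the client names are hypothetical, and all spend is assumed to be in one currency.

```python
from collections import defaultdict
from typing import Dict, List


def portfolio_rows(accounts: List[Dict], max_cost_per_conversion: float) -> List[Dict]:
    # Hypothetical input: one dict per ad account with client, spend and conversions.
    totals = defaultdict(lambda: {"spend": 0.0, "conversions": 0})
    for account in accounts:
        totals[account["client"]]["spend"] += account["spend"]
        totals[account["client"]]["conversions"] += account["conversions"]

    result = []
    for client in sorted(totals):
        spend = totals[client]["spend"]
        conversions = totals[client]["conversions"]
        flags = []
        # Assumed flag rules, applied to the client's combined totals.
        if spend > 0 and conversions == 0:
            flags.append("spend without conversions")
        elif conversions > 0 and spend / conversions > max_cost_per_conversion:
            flags.append("high cost per conversion")
        result.append({"client": client, "spend": spend,
                       "conversions": conversions, "flags": flags})
    return result


# Made-up sample accounts for illustration only.
accounts = [
    {"client": "client-a", "spend": 600.0, "conversions": 20},
    {"client": "client-a", "spend": 400.0, "conversions": 0},
    {"client": "client-b", "spend": 250.0, "conversions": 0},
]
for line in portfolio_rows(accounts, max_cost_per_conversion=60.0):
    print(line)
```

Flagging on combined totals keeps the report short, but it can hide a weak account: client-a passes at 50 per conversion even though one of its accounts converted nothing.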

Other plugins

Metricool Social Media Management

Schedule posts, and analyze and manage social media with AI.

Windsor.ai

Instagram, Meta Ads, Google Ads, Google Analytics, Google Search Console, Google Business Profile, YouTube, TikTok, LinkedIn & 350+ sources. Report on them and manage ads and posts.

Small Business

Pre-built workflows to help you run and grow your small business. Supports most of the tools you already use. You approve every step that touches money or customers. Install it, then ask Claude to help you get onboarded.

Windsor.ai for Social Media

Analyze and post organic social content across Instagram, Facebook, TikTok, YouTube, LinkedIn, Threads and Google Business Profile. Reply to comments and reviews, update videos and listings.

Windsor.ai Ads and Marketing Data

Analyze Instagram, Meta Ads (Facebook Ads), Google Ads, Google Analytics 4, YouTube, Search Console, TikTok, Google Business Profile and Facebook Pages in Claude, Cowork and Claude Code through Windsor.ai. Also covers LinkedIn, Shopify, Google Merchant Center, Amazon, Threads, Microsoft Ads, GoHighLevel, HubSpot, Salesforce, Stripe and the rest of Windsor.ai's 350+ sources, and lets you make changes on many of them. Report on campaigns, keywords, search terms, quality score, impression share, ROAS and…

Adspirer

Cross-platform ad management for Google Ads, Meta Ads, TikTok Ads, and LinkedIn Ads. 91 tools for keyword research, campaign creation, performance analysis, and budget optimization.
