Windsor.ai for Social Media

Publish and manage organic social content from Claude through Windsor.ai. Publish Reels, image, carousel and story posts to Instagram; text and photo posts to Facebook Pages and LinkedIn company pages; text and image posts to Threads; and local posts to Google Business Profile. Reply to, hide or delete Instagram comments, answer Threads replies, reply to Google reviews, and update Google Business Profile hours and listing details. Report on reach, views, engagement, follower growth, Reels watch time and

Other plugins

Frontend Design

Frontend design skill for UI/UX implementation

Superpowers

Core skills library for Claude Code: TDD, debugging, collaboration patterns, and proven techniques

Code Review

Automated code review for pull requests using multiple specialized agents with confidence-based scoring
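
A minimal sketch of one way confidence-based scoring could work: several agents each report findings, each finding is scored independently, and only the high-scoring ones survive. The 0 to 100 scale and the default cutoff of 80 are the plugin's own. The Finding class and the agent names are placeholders for illustration.

```python
from dataclasses import dataclass


# Hypothetical record of one issue reported by one review agent.
@dataclass(frozen=True)
class Finding:
    agent: str
    location: str
    message: str
    confidence: int  # 0-100 scale


THRESHOLD = 80  # default cutoff


def filter_findings(findings, threshold=THRESHOLD):
    """Drop low-confidence findings."""
    kept = []
    for f in findings:
        if f.confidence < threshold:
            continue
        kept.append(f)
    # Report the most confident findings first.
    return sorted(kept, key=lambda f: f.confidence, reverse=True)


# Made-up sample findings from four hypothetical agents.
findings = [
    Finding("bugs", "app.py:10", "possible None dereference", 92),
    Finding("style", "app.py:10", "unclear variable name", 85),
    Finding("history", "db.py:4", "recently reverted pattern", 40),
    Finding("security", "auth.py:7", "token written to log", 88),
]
report = filter_findings(findings)
print([f.location for f in report])  # ['app.py:10', 'auth.py:7', 'app.py:10']
```

Raising the threshold cuts false positives at the risk of hiding real but uncertain issues.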

Context7

Upstash Context7 MCP server for up-to-date documentation lookup. Connects to Context7's hosted remote MCP server (https://mcp.context7.com/mcp) to pull version-specific documentation and code examples directly from source repositories into your LLM context, with no local Node.js or npx required. Authenticate with Context7 when prompted.
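
A rough sketch of what a remote server entry could look like, showing why nothing has to run locally: the client only needs a URL. The URL comes from the description above; the mcpServers layout, the "type" field, the server name "context7" and the remote_server helper are assumptions about a typical MCP client config, not the plugin's shipped configuration.

```python
import json


def remote_server(url):
    """Hypothetical helper: describe an MCP server reached over HTTP."""
    # No "command" key, so the client has no local process to launch.
    return {"type": "http", "url": url}


# Assumed config layout; check your MCP client's documentation.
config = {"mcpServers": {"context7": remote_server("https://mcp.context7.com/mcp")}}
print(json.dumps(config, indent=2))
```

The sketch stores no credentials, on the assumption that authentication happens at the prompt.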

Code Simplifier

Agent that simplifies and refines code for clarity, consistency, and maintainability while preserving functionality

Playwright

Browser automation and end-to-end testing MCP server by Microsoft. Enables Claude to interact with web pages, take screenshots, fill forms, click elements, and perform automated browser testing workflows.
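
A rough sketch of how a client might register a browser automation server that runs as a local process. The mcpServers layout, the server name "playwright", the npx launcher, the @playwright/mcp@latest package spec and the local_server helper are assumptions, not taken from this listing.

```python
import json


def local_server(command, *args):
    """Hypothetical helper: describe an MCP server the client launches itself."""
    return {"command": command, "args": list(args)}


# Assumed launcher and package spec; confirm against the server's own docs.
config = {"mcpServers": {"playwright": local_server("npx", "@playwright/mcp@latest")}}
print(json.dumps(config, indent=2))
```

Under these assumptions Node.js must be installed, since the client starts the server through npx.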