Windsor.ai for Social Media

Analyze and post organic social content across Instagram, Facebook, TikTok, YouTube, LinkedIn, Threads and Google Business Profile. Reply to comments and reviews, and update videos and listings.

Windsor.ai for Social Media is a focused workspace for organic social media. It connects your Instagram, Facebook, TikTok, YouTube, LinkedIn, Threads and Google Business Profile accounts so you can compare reach, engagement and follower growth across channels.

Reports you can ask for:

- Instagram: followers, reach, views, interactions, Reels average watch time and skip rate

- YouTube: views, watch time, subscribers, traffic sources, search terms, retention and comments

- TikTok: views, likes, comments, shares and follower changes

- Facebook Pages and LinkedIn Pages: impressions, reactions or likes, comments, shares and follower growth

- Threads: post views, likes, replies, reposts and quotes

- Google Business Profile: Search and Maps views, search keywords, calls, website clicks, direction requests and reviews
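
Each channel reports slightly different metrics, so a cross-channel comparison needs a common shape. Here is a minimal sketch of one way to do that, assuming you have already pulled the numbers from the reports above. `ChannelReport`, its fields, the two formulas and the sample figures are all hypothetical: they are not Windsor.ai field names, metric definitions or real data.

```python
from dataclasses import dataclass


@dataclass(frozen=True)
class ChannelReport:
    """Hypothetical per-channel summary; not a Windsor.ai schema."""
    channel: str
    exposure: int         # assumption: reach, views or impressions, whichever the channel reports
    interactions: int     # assumption: likes or reactions + comments + shares
    followers_start: int  # follower count at the start of the period
    followers_end: int    # follower count at the end of the period


def engagement_rate(report: ChannelReport) -> float:
    """Interactions per unit of exposure (assumed definition); 0.0 when there was no exposure."""
    return report.interactions / report.exposure if report.exposure else 0.0


def follower_growth(report: ChannelReport) -> float:
    """Relative follower change over the period; 0.0 when the account started with no followers."""
    if not report.followers_start:
        return 0.0
    return (report.followers_end - report.followers_start) / report.followers_start


def rank_by_engagement(reports: list) -> list:
    """Return the reports sorted from highest to lowest engagement rate."""
    return sorted(reports, key=engagement_rate, reverse=True)


# Made-up sample figures, for illustration only.
sample = [
    ChannelReport("Instagram", 20_000, 1_000, 5_000, 5_250),
    ChannelReport("TikTok", 50_000, 2_000, 8_000, 8_800),
    ChannelReport("LinkedIn", 4_000, 240, 1_200, 1_212),
]

for r in rank_by_engagement(sample):
    print(f"{r.channel}: engagement {engagement_rate(r):.1%}, growth {follower_growth(r):+.1%}")
# LinkedIn: engagement 6.0%, growth +1.0%
# Instagram: engagement 5.0%, growth +5.0%
# TikTok: engagement 4.0%, growth +10.0%
```

Reach, views and impressions count different things, so treat a ranking built this way as a rough guide rather than a like-for-like comparison.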

Claude asks you to confirm each change before it runs. Changes you can make:

- Instagram: publish image, Reel, carousel and story posts; reply to, hide, unhide or delete comments; delete published media

- Facebook Pages: publish text, link, photo, video and Reel posts; upload images; schedule posts up to 29 days ahead; list or cancel scheduled posts; edit or delete posts; reply to Messenger messages

- TikTok: reply to, hide or unhide comments; delete the account's own comments and replies

- YouTube: upload videos; reply to and moderate comments; edit titles, descriptions, tags and privacy; add or remove playlist videos

- LinkedIn Pages: publish text, link and image posts; upload images

- Threads: publish text and image posts and replies

- Google Business Profile: publish, edit or delete posts; reply to reviews; add or remove photos; update details, categories, services, service areas, attributes, address, hours and open status
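
The confirm-before-run rule and the 29-day scheduling limit for Facebook Pages can be sketched as a simple gate. This is a minimal illustration, not how Claude or Windsor.ai implements it: `Change`, `apply_change`, the `confirm` and `execute` callbacks and the status strings are hypothetical, and treating exactly 29 days as allowed is an assumption.

```python
from dataclasses import dataclass
from datetime import datetime, timedelta, timezone
from typing import Callable, Optional

# Limit stated for Facebook Pages; treating the boundary as inclusive is an assumption.
MAX_SCHEDULE_AHEAD = timedelta(days=29)


@dataclass(frozen=True)
class Change:
    """Hypothetical description of a pending change; not a Windsor.ai schema."""
    platform: str
    summary: str
    publish_at: Optional[datetime] = None  # None means the change is not scheduled


def apply_change(
    change: Change,
    confirm: Callable[[str], bool],     # hypothetical: asks the user for approval
    execute: Callable[[Change], None],  # hypothetical: performs the change
    now: datetime,
) -> str:
    """Validate the change, ask for confirmation, and run it only if approved."""
    if change.platform == "Facebook Pages" and change.publish_at is not None:
        # Reject times in the past or beyond the scheduling window before asking the user.
        if not now < change.publish_at <= now + MAX_SCHEDULE_AHEAD:
            return "rejected"
    if not confirm(f"{change.platform}: {change.summary}"):
        return "cancelled"
    execute(change)
    return "done"


now = datetime(2025, 1, 1, tzinfo=timezone.utc)  # arbitrary fixed time for the example
executed = []  # records the changes that actually ran

soon = Change("Facebook Pages", "schedule a photo post", now + timedelta(days=7))
late = Change("Facebook Pages", "schedule a photo post", now + timedelta(days=30))

print(apply_change(soon, lambda prompt: True, executed.append, now))   # done
print(apply_change(soon, lambda prompt: False, executed.append, now))  # cancelled
print(apply_change(late, lambda prompt: True, executed.append, now))   # rejected
```

Validating first means you are only asked to approve changes that fall within the stated limit.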

Windsor.ai for Social Media connects only your social sources, so its tools stay focused on organic social work. For paid ads, add Windsor.ai for Paid Media or the main Windsor.ai connector. Windsor.ai is independent and is not affiliated with or endorsed by the connected platforms.

Tools

  • contact_windsor
  • create_custom_field
  • create_destination_task
  • execute_action
  • get_connector_authorization_url
  • get_connector_connect_info
  • get_connectors
  • get_current_user
  • get_custom_fields
  • get_data
  • get_destination_setup_info
  • get_destination_tasks
  • get_destinations
  • get_fields
  • get_options
  • get_subscription_url
  • get_windsor_login_url
  • list_actions

Only use plugins from developers you trust. Anthropic does not control which tools developers make available and cannot verify that they will work as intended or that they won’t change.
