Windsor.ai for Web Analytics

Ask Claude about your website and organic search traffic through Windsor.ai. Report on Google Analytics 4 (GA4) sessions, users, engagement, key events and revenue by channel and landing page; Google Search Console clicks, impressions, click-through rate (CTR) and position by query and page; AI assistant referral traffic; traffic drops; Core Web Vitals; and keyword rankings and backlinks. Works with GA4, Search Console, Google Business Profile, Microsoft Clarity, Bing Webmaster Tools, Yandex Metrica and PageSpeed Insights.
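
CTR and position are ratios and averages, so they cannot simply be added up when grouping by query or page. Here is a minimal sketch of one way to roll them up, assuming rows already exported from Search Console. The field names, the `roll_up` helper and the sample numbers are hypothetical, and this is not Windsor.ai's schema or implementation.

```python
from collections import defaultdict

# Hypothetical rows with made-up values; field names are assumptions.
rows = [
    {"page": "/pricing", "query": "plan cost", "clicks": 30, "impressions": 1000, "position": 4.0},
    {"page": "/pricing", "query": "free tier", "clicks": 10, "impressions": 3000, "position": 8.0},
    {"page": "/blog", "query": "ga4 guide", "clicks": 50, "impressions": 500, "position": 2.0},
]


def roll_up(rows, key):
    """Hypothetical helper: group rows by `key` and recompute CTR and position."""
    totals = defaultdict(lambda: {"clicks": 0, "impressions": 0, "weighted": 0.0})
    for row in rows:
        group = totals[row[key]]
        group["clicks"] += row["clicks"]
        group["impressions"] += row["impressions"]
        # Weight each row's position by how often it was shown.
        group["weighted"] += row["position"] * row["impressions"]
    return {
        name: {
            "clicks": g["clicks"],
            "impressions": g["impressions"],
            "ctr": g["clicks"] / g["impressions"],  # total clicks / total impressions
            "position": g["weighted"] / g["impressions"],  # impression-weighted mean
        }
        for name, g in totals.items()
        if g["impressions"] > 0  # skip groups with no impressions
    }


by_page = roll_up(rows, "page")
print(by_page["/pricing"]["position"])  # 7.0
```

A plain average of the two /pricing positions would give 6.0 and overstate the rarely shown query. Totals built from query rows can also fall short of page totals, because Search Console omits anonymized queries.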

What’s included

  • Windsor Web Analytics: Connects to mcp.windsor.ai

  • google-analytics-4: Analyze Google Analytics 4 (GA4) data through Windsor.ai. Use when the user asks about their GA4 website or app analytics - sessions, users, new users, engagement, conversions/key events, bounce/engag…
  • google-business-profile: Google Business Profile through Windsor.ai - location views, clicks, calls, direction requests and search keywords, reviews and ratings, local posts and photos, and confirmed changes; publish, update o…
  • google-search-console: Analyze Google Search Console (organic search) data through Windsor.ai. Use when the user asks about their site's organic Google Search performance - clicks, impressions, CTR, or average position, bro…
  • product-analytics: Read web and product analytics data through Windsor.ai from Microsoft Clarity, Matomo, Plausible, Piwik PRO, Yandex Metrica, Adobe Analytics, Amplitude and Mixpanel - visits, pageviews, sources, event…
  • seo-tools: Read SEO tool and webmaster data through Windsor.ai - Semrush, Ahrefs, SE Ranking and Serpstat rankings, keywords, backlinks and competitors, Bing Webmaster Tools search performance, and PageSpeed Ins…
  • web-analytics-get-started: Set up Windsor.ai for Web Analytics and get to a first answer - sign in to the Windsor.ai web analytics MCP server, connect or reconnect Google Analytics 4, Google Search Console, Google Business Profi…
  • web-analytics-insights: Report, rank, compare, and trend website and search performance through Windsor.ai across Google Analytics 4, Google Search Console, Google Business Profile, Bing Webmaster Tools, PageSpeed Insights,…

  • /find-traffic-drop: Find the channel, source or landing page behind a drop in sessions or organic clicks
  • /page-speed-check: Core Web Vitals and performance score for the site's top landing pages from PageSpeed Insights
  • /seo-report: Organic search report from Google Search Console - top queries and pages, movers, and pages with high impressions and low CTR
  • /traffic-report: Website traffic by channel for the last 30 days against the 30 days before - sessions, users, engaged sessions and key events
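
The comparison that /traffic-report and /find-traffic-drop describe can be sketched as two adjacent 30-day windows, summed per channel and ranked by change. This is an illustration assuming daily (date, channel, sessions) rows. The function names and sample values are hypothetical, and the commands may work differently.

```python
from collections import Counter
from datetime import date, timedelta


def compare_periods(rows, end, days=30):
    """Hypothetical helper: return {channel: (previous, current, change)}."""
    current_start = end - timedelta(days=days - 1)  # window includes `end`
    previous_start = current_start - timedelta(days=days)
    current, previous = Counter(), Counter()
    for day, channel, sessions in rows:
        if current_start <= day <= end:
            current[channel] += sessions
        elif previous_start <= day < current_start:
            previous[channel] += sessions
        # Rows outside both windows are ignored.
    channels = sorted(previous.keys() | current.keys())
    return {c: (previous[c], current[c], current[c] - previous[c]) for c in channels}


def biggest_drop(comparison):
    """Hypothetical helper: channel that lost the most sessions, or None."""
    drops = {c: change for c, (_, _, change) in comparison.items() if change < 0}
    return min(drops, key=drops.get) if drops else None


# Made-up sample rows; the assumed shape is (date, channel, sessions).
sample = [
    (date(2024, 5, 1), "Direct", 999),  # before the previous window
    (date(2024, 5, 10), "Organic Search", 900),
    (date(2024, 5, 20), "Direct", 300),
    (date(2024, 6, 5), "Organic Search", 600),
    (date(2024, 6, 15), "Direct", 350),
]
result = compare_periods(sample, end=date(2024, 6, 30))
print(biggest_drop(result))  # Organic Search
```

Ranking by absolute change keeps a tiny channel with a large percentage swing from hiding the real loss. User counts should not be summed this way, since the same user can appear on several days.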

  • web-analytics-analyst: Web analytics and SEO analyst for Windsor.ai. Use for multi-step work across GA4, Search Console, Google Business Profile, Bing Webmaster Tools, PageSpeed Insights and the SEO and product analytics to…
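
As one example of multi-step work across sources, this sketch finds pages with high impressions and low CTR in Search Console data, then checks them against Core Web Vitals. The "good" limits (LCP 2.5 s, INP 200 ms, CLS 0.1) are Google's published thresholds. The impression and CTR cutoffs, field names, function name and sample values are assumptions, not the agent's actual logic.

```python
# Upper bounds of the "good" range for each Core Web Vital.
GOOD = {"lcp_s": 2.5, "inp_ms": 200, "cls": 0.1}


def low_ctr_slow_pages(search, vitals, min_impressions=1000, max_ctr=0.02):
    """Hypothetical helper; both cutoffs are assumed values to tune per site."""
    flagged = []
    for page, (clicks, impressions) in search.items():
        # Step 1: keep only pages that are shown often but rarely clicked.
        if impressions < min_impressions or clicks / impressions >= max_ctr:
            continue
        # Step 2: list the vitals above their limit; missing metrics are skipped.
        metrics = vitals.get(page, {})
        failing = [m for m, limit in GOOD.items() if m in metrics and metrics[m] > limit]
        if failing:
            flagged.append((page, failing))
    return flagged


# Made-up data: page -> (clicks, impressions), and page -> vitals.
search = {"/pricing": (40, 4000), "/blog": (50, 500), "/docs": (15, 1500)}
vitals = {
    "/pricing": {"lcp_s": 3.1, "inp_ms": 180, "cls": 0.05},
    "/docs": {"lcp_s": 1.9, "inp_ms": 120, "cls": 0.02},
}
print(low_ctr_slow_pages(search, vitals))  # [('/pricing', ['lcp_s'])]
```

The overlap is a way to prioritize pages for review. It does not show that page speed caused the low CTR.
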