Windsor.ai for YouTube & Video

YouTube channel analytics in Claude through Windsor.ai, with tools built for video:

  • daily views, watch time, average view duration, likes, comments, shares, and subscribers gained and lost
  • top videos by views, watch time or engagement
  • audience by age, gender, country, device and subscribed status
  • traffic sources and the YouTube search terms behind them
  • the retention curve of a video
  • a comparison of public competitor channels you follow

Read-only.

  • Developer tier: Verified (verified plugins come from developers whose identity Anthropic has verified)
  • Made by Windsor.ai

What’s included

  • Windsor Video: Connects to mcp.windsor.ai

  • video-get-started: Set up Windsor.ai for YouTube & Video and get to a first answer - sign in to the Windsor.ai video MCP server, connect a YouTube channel or follow public YouTube channels, resolve which channel a reque…
  • video-insights: Report on YouTube channels through Windsor.ai - daily views, watch time, average view duration, likes, comments, shares, and subscribers gained and lost; top videos by views, watch time or engagement;…

  • /channel-report: YouTube channel report with views, watch time, subscribers gained and lost, and the top videos of the last 30 days
  • /competitor-channels: Compare public YouTube channels you follow in Windsor.ai, such as competitors, by subscribers, total views and the videos they published recently

  • video-analyst: YouTube analyst for Windsor.ai. Use for multi-step work on the user's YouTube channels, such as diagnosing a drop in views or watch time, finding which topics, formats and traffic sources drive growth…
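
To show how daily metrics could roll up into a 30-day summary like the one /channel-report describes, here is a minimal sketch, not the plugin's own code. The DailyRow shape, its field names, the channel_report function and the sample numbers are all hypothetical. It also assumes one row per video per day, watch time in minutes, and average view duration defined as watch time divided by views.

```python
from collections import Counter
from dataclasses import dataclass
from datetime import date, timedelta


@dataclass
class DailyRow:
    """Hypothetical row shape: one video's metrics for one day."""
    day: date
    video_id: str
    views: int
    watch_minutes: float  # assumption: watch time is given in minutes
    subs_gained: int
    subs_lost: int


def channel_report(rows, end, days=30, top_n=3):
    """Hypothetical helper: summarize the `days` days ending on `end`, inclusive."""
    start = end - timedelta(days=days - 1)
    window = [r for r in rows if start <= r.day <= end]

    views = sum(r.views for r in window)
    watch = sum(r.watch_minutes for r in window)

    # Total each video's views across the window so videos can be ranked.
    views_by_video = Counter()
    for r in window:
        views_by_video[r.video_id] += r.views

    return {
        "views": views,
        "watch_minutes": watch,
        # Assumption: average view duration = watch time / views.
        "avg_view_minutes": watch / views if views else 0.0,
        "subs_gained": sum(r.subs_gained for r in window),
        "subs_lost": sum(r.subs_lost for r in window),
        "top_videos": views_by_video.most_common(top_n),
    }


# Made-up sample data; the May 31 row falls outside the 30-day window.
rows = [
    DailyRow(date(2024, 6, 30), "a", 100, 300.0, 5, 1),
    DailyRow(date(2024, 6, 15), "b", 300, 500.0, 2, 3),
    DailyRow(date(2024, 6, 1), "a", 250, 500.0, 1, 0),
    DailyRow(date(2024, 5, 31), "b", 900, 900.0, 9, 9),
]
report = channel_report(rows, end=date(2024, 6, 30))
print(report["top_videos"])  # [('a', 350), ('b', 300)]
```

The average is computed from the window totals rather than by averaging daily averages, so a low-traffic day does not count as much as a high-traffic one.
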

Other plugins

Canva

Auto-connect

Search, create, autofill, and export Canva designs

Figma

Auto-connect

Generate diagrams and better code from Figma context

Frontend Design

Frontend design skill for UI/UX implementation

vidIQ

Research and create for YouTube, Instagram & TikTok

Adobe

Design, combine, and edit with Adobe pro tools

Design

Accelerate design workflows: critique, design system management, UX writing, accessibility audits, research synthesis, and dev handoff. From exploration to pixel-perfect specs.
