Wingify

Optimize digital experiences directly from Claude and supercharge your conversion rate optimization (CRO) workflow.

Wingify helps teams analyze experiment performance, review behavioral insights, and manage testing campaigns and feature flags directly from Claude.

Tools

  • calculate_sample_size_tool
  • clone_wingify_campaign_tool
  • create_ab_campaign
  • create_split_url_campaign
  • fe_create_feature_flag_rules_tool
  • fe_create_feature_flag_tool
  • fe_create_feature_flag_with_defaults_tool
  • fe_delete_feature_flag_rule_tool
  • fe_delete_feature_flag_tool
  • fe_get_feature_flag_rule_tool
  • fe_get_feature_flag_tool
  • fe_get_fme_metrics_tool
  • fe_list_feature_flag_rules_tool
  • fe_list_feature_flags_tool
  • fe_list_projects_and_environments_tool
  • fe_toggle_feature_flag_rules_tool
  • fe_toggle_feature_flag_tool
  • fe_update_feature_flag_rule_tool
  • fe_update_feature_flag_tool
  • fetch_campaign_daywise_data_report_tool
  • fetch_campaign_report_tool
  • get_account_details_tool
  • get_campaign_variation_code_tool
  • get_campaigns_overview_tool
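
The list gives tool names only, not their parameters or methods. To illustrate the kind of question calculate_sample_size_tool appears to answer, here is a minimal sketch, assuming a fixed-horizon, two-sided test of two conversion rates using the normal approximation. The function name, its parameters, the default values, and the statistical method are all hypothetical; Wingify's tool may use a different approach and return different numbers.

```python
import math
from statistics import NormalDist


# Hypothetical helper, not Wingify's implementation or API.
# Assumption: fixed-horizon, two-sided, two-proportion test with an
# unpooled normal approximation and equal traffic per variation.
def sample_size_per_variation(
    baseline_rate: float,
    relative_lift: float,
    alpha: float = 0.05,  # assumed significance level
    power: float = 0.80,  # assumed statistical power
) -> int:
    """Return the approximate visitors needed in each variation."""
    p1 = baseline_rate
    p2 = baseline_rate * (1 + relative_lift)  # rate if the lift is real
    if not (0 < p1 < 1 and 0 < p2 < 1) or p1 == p2:
        raise ValueError("rates must be in (0, 1) and must differ")

    normal = NormalDist()
    z_alpha = normal.inv_cdf(1 - alpha / 2)  # two-sided critical value
    z_power = normal.inv_cdf(power)

    # Sum of the per-visitor Bernoulli variances of both variations.
    variance = p1 * (1 - p1) + p2 * (1 - p2)
    return math.ceil((z_alpha + z_power) ** 2 * variance / (p2 - p1) ** 2)


# Illustrative inputs: 5% baseline conversion, 10% relative lift.
print(sample_size_per_variation(0.05, 0.10))
```

Under these assumptions, the required traffic grows roughly with the inverse square of the lift, so halving the lift you want to detect takes about four times as many visitors.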

Only use plugins from developers you trust. Anthropic does not control which tools developers make available and cannot verify that they will work as intended or that they won’t change.

Other plugins

Shopify

Build, manage, and analyze your Shopify store

By Shopify

HubSpot

Auto-connect

CRM context for every answer, insight, and action

By HubSpot

Firecrawl

Search and extract web data

By Firecrawl

Netlify

Create, deploy, manage, and secure websites on Netlify

By Netlify

Lovable

Auto-connect

Build, iterate, inspect, and deploy Lovable apps

By Lovable

Gamma

Create presentations, docs, socials, and sites with AI

By Gamma
