Wingspan

Ask Claude about the contractors you pay through Wingspan, what you owe them, and what is holding up a payment. Then onboard contractors and log payments as drafts, with a preview before anything is written.

What’s included

  • Wingspan: Connects to api.wingspan.app

  • checking-payments: Look up what a company owes its contractors through Wingspan and what has happened to a particular payment. Use for "what do we owe", "what did we pay last month", "how much is outstanding", "what is…
  • connect: Check the Wingspan connection and report who it is signed in as. Run this after installing the plugin or after re-authorizing, or whenever you want to confirm Claude is reading the right Wingspan acco…
  • creating-draft-payables: Create draft payables (new payment obligations to contractors) in Wingspan. Nothing is paid. Use for "log a payment", "pay [name] $500 for [work]", "record these payments", "add these payments to th…
  • finding-contractors: Find, filter and inspect the contractors a company pays through Wingspan, including who still has onboarding paperwork outstanding and which licenses they share. Use for "who do we pay", "list our con…
  • onboarding-contractors: Add contractors to Wingspan, assign them to an existing engagement and send their invites. Use for "add these contractors", "onboard these people", "invite [name] to Wingspan", "create contractor reco…
  • outstanding: List the contractors who have one named onboarding requirement outstanding, such as a W-9, a certificate of insurance or a background check. Run it with the requirement's name. It reports who has not…
  • troubleshooting-connection: Diagnose Wingspan connection and permission problems. Use when a Wingspan tool returns an authentication or permission error, when the tools report nothing at all, when an answer looks like it came fr…
  • using-wingspan-tools: The shared rules every Wingspan tool call follows: ids, paging, previewing a write, and what the tools cannot do. Load this before any Wingspan tool call, and whenever someone asks about the people th…

Small Business

Pre-built small business workflows to help you run and grow your business. Supports most of the tools you already use. You approve every step that touches money or customers. Install it, then ask Claude to help you get onboarded.

Stripe

Payment processing and financial infrastructure tools

Shopify

Build, manage, and analyze your Shopify store

HubSpot

Auto-connect

CRM context for every answer, insight, and action

monday.com

Auto-connect

monday.com project management & CRM for projects, tasks, portfolios, boards, workflows, milestones, dependencies, forms, dashboards, cross-project portfolio status, and critical paths.

[Retiring] Intuit QuickBooks

Retiring January 2027. Send QuickBooks invoices, estimates, and payment links; get reports, bills, customers, leads, payroll, benchmarks, and loans. Move to Intuit QuickBooks to keep working in Claude.