WisdomAI

Trustworthy answers from your governed enterprise data

WisdomAI is the enterprise data harness inside Claude, built for complex analytical questions whose answers must be deterministic, traceable, and consistent.

Connectors provide access to data. Catalogs and semantic layers provide definitions. The WisdomAI harness applies both at runtime: it selects the right context for each question, enforces row- and column-level security for the person asking, optimizes execution for the underlying platform, verifies results, and repairs failed queries.
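
As a rough illustration of that runtime flow, here is a minimal sketch that picks a governed metric definition, applies column- and row-level rules, repairs one kind of failed query, and checks the result. It is not WisdomAI's implementation or API: every name (METRICS, RENAMED_TABLES, Policy, answer), the sample table, and its numbers are hypothetical, SQLite stands in for a real data platform, and platform-specific optimization is left out.

```python
import sqlite3
from dataclasses import dataclass

# Hypothetical governed definitions: metric -> (SQL expression, columns it reads).
METRICS = {
    "net_revenue": ("SUM(gross - refunds)", {"gross", "refunds"}),
    "total_cost": ("SUM(cost)", {"cost"}),
}
# Hypothetical catalog record of renamed tables, used to repair stale queries.
RENAMED_TABLES = {"sales_v1": "sales"}


@dataclass(frozen=True)
class Policy:
    """Hypothetical per-user access policy."""
    regions: tuple      # row-level rule: regions this user may see
    columns: frozenset  # column-level rule: columns this user may read


def answer(conn, metric, table, policy):
    # Select context: use the governed definition of the metric.
    expr, needed = METRICS[metric]

    # Column-level security: refuse before any query runs.
    if not needed <= policy.columns:
        raise PermissionError(f"{metric} needs columns this user cannot read")

    def run(name):
        # Row-level security: always filter to the user's regions.
        # Assumption: table names come from a trusted catalog, never user input.
        marks = ", ".join("?" for _ in policy.regions)
        sql = f"SELECT {expr} FROM {name} WHERE region IN ({marks})"
        return sql, conn.execute(sql, policy.regions).fetchone()[0]

    try:
        sql, value = run(table)
    except sqlite3.OperationalError:
        # Repair: retry once if the catalog knows a newer table name.
        if table not in RENAMED_TABLES:
            raise
        sql, value = run(RENAMED_TABLES[table])

    # Verify: SUM over zero rows is NULL, which is not a usable answer.
    if value is None:
        raise ValueError("no rows visible for this user")

    # Return the definition and SQL alongside the value for traceability.
    return {"value": value, "definition": expr, "sql": sql}


# Made-up sample data for illustration only.
conn = sqlite3.connect(":memory:")
conn.execute("CREATE TABLE sales (region TEXT, gross INT, refunds INT, cost INT)")
conn.executemany(
    "INSERT INTO sales VALUES (?, ?, ?, ?)",
    [("EMEA", 100, 10, 40), ("EMEA", 50, 5, 20), ("AMER", 200, 0, 90)],
)
emea_analyst = Policy(regions=("EMEA",), columns=frozenset({"gross", "refunds"}))
result = answer(conn, "net_revenue", "sales_v1", emea_analyst)
print(result["value"])  # 135: EMEA rows only, after repairing the table name
```

In this sketch the access rules live in the harness rather than in the question, so the same question returns only what the person asking is allowed to see.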

Business context improves continuously. WisdomAI learns from documents, query logs, catalogs, semantic layers, dbt, and BI metadata; proactively identifies where it lacked sufficient context; and routes proposed changes through expert review and versioning. Corrections become governed organizational knowledge rather than one-time fixes buried in individual conversations.
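
One way such a review-and-versioning loop might look is sketched here: missing terms are logged as gaps, and a proposed definition takes effect only after approval, as a new version. This is an assumption-based illustration, not WisdomAI's design. The names (Proposal, KnowledgeStore, lookup, review), the sample definitions, and the rule that authors cannot review their own proposals are all hypothetical.

```python
from dataclasses import dataclass


@dataclass
class Proposal:
    """Hypothetical proposed change to a business definition."""
    term: str
    definition: str
    author: str
    status: str = "pending"


class KnowledgeStore:
    """Hypothetical append-only store of approved definitions."""

    def __init__(self):
        self.versions = {}  # term -> approved definitions, oldest first
        self.gaps = []      # terms that were asked for but not yet defined

    def lookup(self, term):
        history = self.versions.get(term)
        if not history:
            self.gaps.append(term)  # record where context was insufficient
            return None
        return history[-1]          # the latest approved version wins

    def review(self, proposal, reviewer, approve):
        if proposal.status != "pending":
            raise ValueError("proposal was already reviewed")
        # Assumption: authors may not review their own proposals.
        if reviewer == proposal.author:
            raise PermissionError("a different expert must review this change")
        proposal.status = "approved" if approve else "rejected"
        if approve:
            # Append instead of overwriting so earlier versions stay traceable.
            self.versions.setdefault(proposal.term, []).append(proposal.definition)


store = KnowledgeStore()
store.lookup("net revenue")  # undefined so far, so it is logged as a gap
store.review(Proposal("net revenue", "gross - refunds", "ana"), "raj", True)
store.review(Proposal("net revenue", "gross", "ana"), "raj", False)
store.review(Proposal("net revenue", "gross - refunds - discounts", "li"), "raj", True)
print(store.lookup("net revenue"))  # gross - refunds - discounts
```

Because approved changes are appended and rejected ones are never stored as versions, an earlier answer can still be matched to the definition that was current when it was produced.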

WisdomAI works across data platforms, sources, and deployment environments, including fully on-premises deployments for regulated data that cannot leave your environment. The harness, the context, and query execution stay behind your firewall; only the answer crosses it.

Every answer is grounded in governed definitions, enterprise data, and visible sources, making it trustworthy enough to run your business on.

Use WisdomAI in Claude to:

- Ask questions of governed business data: "How did Q3 net revenue track against plan in EMEA?"

- Follow up in the same line of analysis: "Break that down by segment and show the last 4 quarters."

- Investigate an open-ended question end to end: "We missed plan in EMEA last quarter. What drove it, which segments and accounts moved most, and what should we watch going into Q4?"

- Trace an answer to its definitions and sources: "Which definition of net revenue was used, and what data did it come from?"

- See what's available to you: "What data do I have access to, and which metrics are defined for finance?"

Tools

  • cancel_chat
  • create_domain_draft
  • delete_domain_knowledge
  • delete_domain_metric
  • delete_domain_relationship
  • delete_domain_synonym_set
  • delete_reviewed_query
  • get_chat_result
  • get_domain_draft
  • get_domain_entity
  • get_domain_knowledge
  • get_domain_metric
  • get_domain_synonym_set
  • get_domain_table_descriptions
  • get_reviewed_query
  • list_domain_entities
  • list_domain_knowledge
  • list_domain_metrics
  • list_domain_relationships
  • list_domain_synonym_sets
  • list_domain_tables
  • list_domains_v2
  • list_reviewed_queries
  • new_chat

Only use plugins from developers you trust. Anthropic does not control which tools developers make available and cannot verify that they will work as intended or that they won’t change.
