Wispr Flow

Your Wispr Flow meetings, notes, and tasks, now available to Claude as native context.

Wispr Flow brings your meetings into Claude.

Connect Wispr Flow to let Claude work directly with everything you capture: recorded meetings, transcripts, scratchpad notes, calendar events, and action items. No copy-pasting, no switching tabs. Just ask.

What you can do:

- Search and recall meetings: Ask "What did we decide about pricing last week?" and Claude finds the meeting, reads the transcript, and answers.

- Summarize and extract: Pull action items, decisions, and open questions from any recording or meeting series.

- Stay on top of your calendar: Look up upcoming meetings, resolve calendar invites, and prep before you walk in.

- Capture and track tasks: Create, update, and search action items so follow-ups don't slip.

- Work across your notes: Search and reference scratchpad notes alongside your meeting history.

How it works:

Once Wispr Flow is connected, you ask in natural language and Claude queries your account, surfacing the right meeting, transcript, or note when you need it. Everything stays tied to your account and is accessed only when you ask.

Whether you're recapping a standup, prepping for a 1:1, or chasing down a decision from three weeks ago, Wispr Flow gives Claude the context to actually help.

Get started with Wispr Flow at wisprflow.ai.

Tools

  • add_task
  • get_account_info
  • get_calendar_event
  • get_meeting
  • get_meeting_by_calendar_id
  • get_scratchpad_note
  • get_task
  • get_upcoming_meeting
  • list_meeting_series
  • list_upcoming_meetings
  • resolve_calendar_link
  • search_calendar_events
  • search_meetings
  • search_scratchpad_notes
  • search_tasks
  • update_task

Only use plugins from developers you trust. Anthropic does not control which tools developers make available and cannot verify that they will work as intended or that they won’t change.

Other plugins

Google Calendar

Manage your schedule and coordinate meetings effortlessly

By Google

Microsoft 365

Access SharePoint, OneDrive, Outlook, and Teams directly in Claude

By Anthropic

Notion

Auto-connect

Connect your Notion workspace to search, update, and power workflows across tools

By Notion

Atlassian

Auto-connect

Search, read, and update Jira, Confluence, Bitbucket, Loom, and other Atlassian apps with your existing Atlassian permissions

By Atlassian

HubSpot

Auto-connect

CRM context for every answer, insight, and action

By HubSpot

Linear

Auto-connect

Manage issues, projects & team workflows in Linear

By Linear (Linear Orbit, Inc.)
