Within

Explore your org's processes

Bring your organization's processes and operational knowledge into your AI assistant. The Within MCP connects to your Within workspace so you can query those processes, explore the process index (a knowledge graph that links processes to systems and teams), and ground answers in how your business actually runs rather than in generic guesses.
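
To show the kind of question such a graph can answer, here is a minimal sketch that stores links as (process, relation, target) triples and walks from a system to the teams whose processes use it. The relation names (`uses_system`, `owned_by`), the sample data, and both helper functions are hypothetical; they are not Within's actual schema or implementation.

```python
from collections import defaultdict

# Assumption: hypothetical relations and sample data, not Within's schema.
EDGES = [
    ("invoice approval", "uses_system", "ERP"),
    ("invoice approval", "owned_by", "Finance"),
    ("vendor onboarding", "uses_system", "ERP"),
    ("vendor onboarding", "owned_by", "Procurement"),
    ("new hire setup", "uses_system", "HRIS"),
    ("new hire setup", "owned_by", "People Ops"),
]


def build_index(edges):
    """Hypothetical helper: index edges in both directions."""
    outgoing = defaultdict(set)  # (process, relation) -> targets
    incoming = defaultdict(set)  # (relation, target) -> processes
    for process, relation, target in edges:
        outgoing[(process, relation)].add(target)
        incoming[(relation, target)].add(process)
    return outgoing, incoming


def teams_depending_on(system, outgoing, incoming):
    """Hypothetical helper: two hops, system -> processes -> owning teams."""
    teams = set()
    for process in incoming.get(("uses_system", system), set()):
        teams |= outgoing.get((process, "owned_by"), set())
    return sorted(teams)


outgoing, incoming = build_index(EDGES)
print(teams_depending_on("ERP", outgoing, incoming))  # ['Finance', 'Procurement']
```

Indexing both directions lets the same edges answer "which systems does this process use?" and "which processes use this system?" without scanning the full edge list.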

Tools

  • fetch
  • get_agent_builder_instructions
  • get_agent_builder_resource
  • get_artifact_content
  • get_artifact_details
  • get_capture_stats
  • get_hierarchy_node_details
  • get_observation_citation
  • get_process_details
  • get_process_hierarchy
  • get_process_observations
  • get_recent_process_changes
  • list_accessible_workspaces
  • list_sessions
  • list_users
  • search
  • search_artifact_text
  • search_artifacts
  • search_processes
  • query_process_hierarchy
  • query_process_details
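
MCP clients discover and invoke tools like these with JSON-RPC 2.0 messages (`tools/list` and `tools/call`). The sketch here only builds those messages; it omits the transport, authentication, and the initialization handshake. The tool name `search_processes` comes from the list above, but its arguments are left as a placeholder, since this page does not document each tool's input schema. The helper functions are the example's own.

```python
import itertools
import json

# Each JSON-RPC request needs an id so its response can be matched to it.
_ids = itertools.count(1)


def jsonrpc_request(method, params=None):
    """Hypothetical helper: build a JSON-RPC 2.0 request object."""
    message = {"jsonrpc": "2.0", "id": next(_ids), "method": method}
    if params is not None:
        message["params"] = params
    return message


def call_tool(name, arguments):
    """Hypothetical helper: wrap a tool invocation in a tools/call request."""
    return jsonrpc_request("tools/call", {"name": name, "arguments": arguments})


# Ask the server which tools it offers and what inputs they accept.
list_msg = jsonrpc_request("tools/list")

# Placeholder: replace with the arguments from the tool's inputSchema.
search_msg = call_tool("search_processes", {"<argument_name>": "<value>"})

print(json.dumps(list_msg))
print(json.dumps(search_msg))
```

The `tools/list` response includes an `inputSchema` for each tool, which is the place to confirm the real argument names before calling one.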

Only use plugins from developers you trust. Anthropic does not control which tools developers make available and cannot verify that they will work as intended or that they won’t change.
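
Because a plugin's tools can change after you review them, one possible precaution is to pin a fingerprint of each tool definition and compare it on later connections. This is a minimal sketch under stated assumptions, not a feature of Claude or Within: the tool names come from this page, while the descriptions, schemas, and helper functions are hypothetical.

```python
import hashlib
import json


def fingerprint(tool):
    """Hypothetical helper: SHA-256 of a key-sorted JSON form of the definition."""
    canonical = json.dumps(tool, sort_keys=True, separators=(",", ":"))
    return hashlib.sha256(canonical.encode("utf-8")).hexdigest()


def diff_tools(pinned, current_tools):
    """Hypothetical helper: compare pinned fingerprints with the current tools."""
    current = {tool["name"]: fingerprint(tool) for tool in current_tools}
    shared = current.keys() & pinned.keys()
    return {
        "added": sorted(current.keys() - pinned.keys()),
        "removed": sorted(pinned.keys() - current.keys()),
        "changed": sorted(n for n in shared if current[n] != pinned[n]),
    }


# Assumption: descriptions and schemas below are made up for illustration.
reviewed = [
    {"name": "search", "description": "v1", "inputSchema": {"type": "object"}},
    {"name": "fetch", "description": "v1", "inputSchema": {"type": "object"}},
]
pinned = {tool["name"]: fingerprint(tool) for tool in reviewed}

# A later listing: one description edited, one tool added.
later = [
    {"name": "search", "description": "v2", "inputSchema": {"type": "object"}},
    {"name": "fetch", "description": "v1", "inputSchema": {"type": "object"}},
    {"name": "list_users", "description": "v1", "inputSchema": {"type": "object"}},
]
report = diff_tools(pinned, later)
print(report)  # {'added': ['list_users'], 'removed': [], 'changed': ['search']}
```

This catches changes only in what a tool declares. A server can still change what a tool does behind an identical definition, so it does not replace trusting the developer.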

Other plugins

Wispr Flow

Auto-connect

Your meetings, notes, and tasks from Wispr Flow, now available as native context for Claude.

By Wispr Flow

Notion

Auto-connect

Connect your Notion workspace to search it, update it, and power workflows across tools.

By Notion

Atlassian

Auto-connect

Search, read, and update Jira, Confluence, Bitbucket, Loom, and other Atlassian apps with your existing Atlassian permissions.

By Atlassian

HubSpot

Auto-connect

CRM context for every answer, insight, and action.

By HubSpot

Linear

Auto-connect

Manage issues, projects, and team workflows in Linear.

By Linear (Linear Orbit, Inc.)

Granola

Auto-connect

The AI notepad for meetings, now in Claude. Ask about your notes, transcripts, and meeting context.

By Granola
