Wix: AI website builder & custom domains

Build your entire site and buy a domain right from the chat. Describe the website you want, including the functionality you need, and Wix generates a complete, business-ready site in minutes. You can also connect a custom domain to your site and manage everything in one place. Keep editing with your AI agent, or switch to the Wix Harmony editor for more AI tools and drag-and-drop editing. For developers: build and deploy Wix apps.

  • Installs: 3,442

Build, manage, and deploy Wix sites and apps with AI-assisted development. This plugin provides 16 specialized skills covering the full Wix CLI development workflow, from dashboard extensions and backend APIs to site widgets, service plugins, and CMS data collections. An orchestrator skill determines the right extension type for your use case, spawns sub-agents to implement it, and validates the result.

The plugin includes deep knowledge of the Wix Design System (WDS) component library for building polished admin interfaces, reference-driven API discovery for Wix SDKs, and a built-in MCP server that connects to Wix's platform for direct site management, eCommerce, and CMS operations.
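
To show roughly what talking to an MCP server involves, here is a small sketch of the JSON-RPC 2.0 messages a client uses to discover a server's tools and call one. The tools/list and tools/call methods come from the Model Context Protocol; the tool name and its arguments are hypothetical and are not taken from Wix's server. Transport, authentication, and the initialization handshake are left out.

```typescript
// Shape of a JSON-RPC 2.0 request as used by MCP clients.
interface McpRequest {
  jsonrpc: "2.0";
  id: number;
  method: string;
  params?: Record<string, unknown>;
}

let nextRequestId = 1;

// Hypothetical helper: builds a request with a fresh id.
function mcpRequest(method: string, params?: Record<string, unknown>): McpRequest {
  return { jsonrpc: "2.0", id: nextRequestId++, method, params };
}

// Step 1: ask the server which tools it exposes.
const listTools = mcpRequest("tools/list");

// Step 2: call one of them. Assumption: this tool name and its arguments are
// placeholders; real ones come from the tools/list response.
const callTool = mcpRequest("tools/call", {
  name: "example_query_collection",
  arguments: { collection: "reviews" },
});

// JSON.stringify drops the undefined params field.
console.log(JSON.stringify(listTools)); // {"jsonrpc":"2.0","id":1,"method":"tools/list"}
console.log(JSON.stringify(callTool));
```

Listing tools first means the client can rely on what the server reports instead of hard-coding tool names.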

How to use: Ask Claude to build a feature for your Wix CLI app, and the orchestrator skill activates automatically. Try prompts like:

  • "Create a dashboard page for managing customer orders"
  • "Add a backend API endpoint for handling form submissions"
  • "Build a site widget that displays a product carousel"
  • "Add a service plugin for custom shipping rate calculations"
  • "Set up a data collection for storing user reviews"
  • "Create a dashboard modal for editing product details"

The plugin handles extension registration, TypeScript validation, and build checks automatically. At the end of each task, it lists any manual steps that remain, such as enabling capabilities in the Wix dashboard.
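
One way to picture the end of a task: run the automated steps and collect whatever still needs a human. This is a sketch with hypothetical names (TaskStep, finishTask) and stubbed steps.

```typescript
// Hypothetical types; not part of the Wix plugin or CLI.
interface StepResult {
  manualSteps?: string[];
}
interface TaskStep {
  label: string;
  run: () => StepResult;
}
interface TaskSummary {
  manualSteps: string[];
}

function finishTask(steps: TaskStep[]): TaskSummary {
  const manualSteps: string[] = [];
  for (const step of steps) {
    const result = step.run();
    manualSteps.push(...(result.manualSteps ?? []));
  }
  return { manualSteps };
}

// Stubbed steps standing in for the real registration and checks.
const summary = finishTask([
  {
    label: "extension registration",
    run: () => ({ manualSteps: ["Enable the capability in the Wix dashboard"] }),
  },
  { label: "TypeScript validation", run: () => ({}) },
  { label: "build check", run: () => ({}) },
]);
console.log(summary.manualSteps.join("\n")); // Enable the capability in the Wix dashboard
```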

Other plugins

Frontend Design

Frontend design skill for UI/UX implementation

Superpowers

Core skills library for Claude Code: TDD, debugging, collaboration patterns, and proven techniques

Code Review

Automated code review for pull requests using multiple specialized agents with confidence-based scoring

Context7

Upstash Context7 MCP server for up-to-date documentation lookup. Connects to Context7's hosted remote MCP server (https://mcp.context7.com/mcp) to pull version-specific documentation and code examples directly from source repositories into your LLM context. No local Node.js or npx is required. Authenticate with Context7 when prompted.
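
As a rough illustration of why no local runtime is needed, a client entry for a remote server holds a URL rather than a command to launch. Only the URL comes from the listing; the mcpServers, type, and url keys are assumed from a common MCP client config layout and may differ in your client.

```typescript
// Assumption: key names follow a common MCP client config layout.
interface RemoteServerEntry {
  type: "http";
  url: string;
}

const mcpConfig: { mcpServers: Record<string, RemoteServerEntry> } = {
  mcpServers: {
    // A URL only: there is no command to spawn, so nothing runs locally.
    context7: { type: "http", url: "https://mcp.context7.com/mcp" },
  },
};

// Print the entry as JSON, the form a client config file would usually hold.
console.log(JSON.stringify(mcpConfig, null, 2));
```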

Code Simplifier

Agent that simplifies and refines code for clarity, consistency, and maintainability while preserving functionality

Playwright

Browser automation and end-to-end testing MCP server by Microsoft. Enables Claude to interact with web pages, take screenshots, fill forms, click elements, and perform automated browser testing workflows.