Wix

Create a website or online store, get a domain, and manage it all on Wix

Create a professional website from a prompt, or bring a site you built with code or another AI tool and publish it with reliable hosting and your own domain. Then run your business from the same place: sell products and take payments, schedule appointments, manage events, keep track of your customers, and update your content and forms, all by asking in chat. Whether you need a landing page or a full online business, Wix gets you online in minutes and helps you grow.

Tools

  • WixREADME
  • SearchWixWDSDocumentation
  • SearchWixRESTDocumentation
  • SearchWixSDKDocumentation
  • SearchBuildAppsDocumentation
  • SearchWixHeadlessDocumentation
  • ReadFullDocsArticle
  • ReadFullDocsMethodSchema
  • CallWixSiteAPI
  • ListWixSites
  • ManageWixSite
  • SupportAndFeedback
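
Claude invokes these tools by name on your behalf. The following is a minimal sketch of what such a call might look like on the wire, assuming the plugin exposes its tools over the Model Context Protocol (MCP), where a call is a JSON-RPC 2.0 "tools/call" request. The tool names come from the list above. The helper build_tool_call is hypothetical, and the empty arguments object is an assumption, since the input schema of each tool is not given here.

```python
import json

# Tool names as listed for the Wix plugin.
WIX_TOOLS = frozenset({
    "WixREADME",
    "SearchWixWDSDocumentation",
    "SearchWixRESTDocumentation",
    "SearchWixSDKDocumentation",
    "SearchBuildAppsDocumentation",
    "SearchWixHeadlessDocumentation",
    "ReadFullDocsArticle",
    "ReadFullDocsMethodSchema",
    "CallWixSiteAPI",
    "ListWixSites",
    "ManageWixSite",
    "SupportAndFeedback",
})


def build_tool_call(request_id, name, arguments=None):
    """Hypothetical helper: serialize an MCP tools/call request.

    Assumption: the plugin speaks MCP (JSON-RPC 2.0). This only builds
    the message; it does not send it or validate the arguments.
    """
    # Reject names outside the advertised list before building anything.
    if name not in WIX_TOOLS:
        raise ValueError(f"unknown tool: {name}")
    return json.dumps({
        "jsonrpc": "2.0",
        "id": request_id,
        "method": "tools/call",
        "params": {"name": name, "arguments": arguments or {}},
    })


# Assumption: empty arguments are a placeholder; the real schema may need fields.
request = build_tool_call(1, "ListWixSites")
print(request)
```

Under the same MCP assumption, a client would normally get tool names and their input schemas from a "tools/list" request instead of hard-coding them.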

Only use plugins from developers you trust. Anthropic does not control which tools developers make available and cannot verify that they will work as intended or that they won’t change.

Other plugins

Shopify

Build, manage, and analyze your Shopify store

HubSpot

CRM context for every answer, insight, and action

Firecrawl

Search and extract web data

Playwright

Microsoft's MCP server for browser automation and end-to-end testing. Lets Claude interact with web pages, take screenshots, fill forms, click elements, and run automated browser tests.

Netlify

Create, deploy, manage, and secure websites on Netlify

Lovable

Build, iterate, inspect, and deploy Lovable apps
