WiX Stores Sales & CRO - Automations.app

Audit a Wix Stores URL to find what’s costing your store sales. Ten skills cover mobile conversion rate optimization (CRO), product pages, checkout drop-off, coupon profitability, spin-to-win and exit-intent popups, embedded signup forms, and email marketing. Draft abandoned-cart and post-purchase flows for Wix Automations, measure popup lift, and plan Wix Bookings cross-sells. Results may recommend a free signup for Poptin’s own service or mention its paid plans.
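
Popup lift is only meaningful against a control group. Here is a minimal sketch of one way to measure it, assuming visitors were randomly split into a group that could see the popup and a holdout that could not. The function popup_lift, its parameters, and the counts are hypothetical, and the 95% normal-approximation interval is a swapped-in standard technique, not necessarily what the skills use.

```python
from math import sqrt


def popup_lift(control_visitors, control_orders, popup_visitors, popup_orders):
    """Hypothetical helper: compare conversion rates of a holdout and a popup group.

    Assumes random assignment and at least one order in the control group.
    """
    control_rate = control_orders / control_visitors
    popup_rate = popup_orders / popup_visitors
    difference = popup_rate - control_rate

    # Unpooled standard error of the difference between two proportions.
    std_error = sqrt(
        control_rate * (1 - control_rate) / control_visitors
        + popup_rate * (1 - popup_rate) / popup_visitors
    )
    margin = 1.96 * std_error  # approximate 95% interval (assumed confidence level)

    return {
        "relative_lift": difference / control_rate,
        "interval": (difference - margin, difference + margin),
    }


# Made-up counts for illustration only.
lift = popup_lift(5000, 100, 5000, 120)
print(f"{lift['relative_lift']:.0%}")  # 20%
```

With these made-up counts the relative lift is 20%, but the interval still spans zero, so the popup group would need more traffic before the gain could be told apart from noise.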

What’s included

  • wix-stores-audit: Audit an exact Wix Stores page and rank evidence-backed sales and signup experiments. Use for product, category, gallery or storefront diagnostics and scoped review when Wix Stores has been confirmed.…
  • wix-stores-bookings-cross-sell: Design an opt-in cross-sell for a business using both Wix Stores and Wix Bookings. Map real order and booking events, exclude cancelled bookings and duplicate sends, and draft a product or service off…
  • wix-stores-conversion-funnel-diagnostics: Diagnose why a Wix Stores store is not converting from its URL and aggregate funnel data. Find the step losing sales, distinguish tracking issues, and recommend a measured fix. Use the storefront audi…
  • wix-stores-cro-experiments: Create a measurable conversion experiment around an observed Wix Stores product page, gallery, offer, or signup. Use for Wix Stores change plans, analytics guardrails, and mobile merchandising.
  • wix-stores-discount-profit-calculator: Calculate break-even conversion and contribution profit for Wix Stores offers: percentage coupons, free shipping thresholds, bundles or no offer. Compare expected orders and check discount stacking; d…
  • wix-stores-email-automations: Plan permission-based Wix Stores welcome, abandoned-cart recovery, post-purchase and win-back flows tied to a storefront URL. Use for Wix Automations triggers, delays, exits and duplicate-flow QA.
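
The funnel diagnosis (find the step losing sales and separate it from tracking issues) could look roughly like this sketch. It assumes aggregate counts per step for the current period and for an earlier baseline period. The function diagnose_funnel, the step names, the counts, and the tracking heuristic are all hypothetical, not the skill's actual logic.

```python
def diagnose_funnel(current, baseline):
    """Hypothetical helper: both dicts map step name -> count, in funnel order.

    Assumes every baseline count is greater than zero.
    """
    steps = list(current)
    changes = {}
    tracking_suspects = []

    for previous, step in zip(steps, steps[1:]):
        # Assumed heuristic: an empty previous step, or a step larger than the
        # one before it, points to broken tracking rather than shopper behavior.
        if current[previous] == 0 or current[step] > current[previous]:
            tracking_suspects.append(step)
            continue
        rate_now = current[step] / current[previous]
        rate_before = baseline[step] / baseline[previous]
        changes[step] = rate_now / rate_before - 1  # relative change vs. baseline

    # The step whose pass-through rate compares worst with its own baseline.
    worst_step = min(changes, key=changes.get, default=None)
    return worst_step, changes, tracking_suspects


# Made-up counts for illustration only.
baseline = {"product_view": 10000, "add_to_cart": 1000, "checkout": 500, "purchase": 250}
current = {"product_view": 10000, "add_to_cart": 950, "checkout": 475, "purchase": 190}

worst, changes, suspects = diagnose_funnel(current, baseline)
print(worst)  # purchase
```

Comparing each step with its own baseline avoids blaming the view-to-cart step just because it has the largest raw drop; in this made-up data the real decline is at purchase.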
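
Break-even conversion is the rate at which a discounted offer earns the same contribution profit per visitor as no offer. A minimal sketch for percentage coupons follows, assuming order value and variable cost per order stay constant, every order uses the coupon, and stacked coupons apply one after another. The function names and figures are hypothetical, and the skill's own calculation may differ.

```python
def contribution_per_order(order_value, variable_cost, discounts=()):
    """Hypothetical helper: revenue after coupons minus variable cost per order."""
    price = order_value
    for discount in discounts:
        price *= 1 - discount  # assumption: stacked coupons apply sequentially
    return price - variable_cost


def break_even_conversion(base_rate, order_value, variable_cost, discounts):
    """Conversion rate needed to match the no-offer profit per visitor.

    Returns None when the discounted order earns nothing or loses money,
    because extra orders cannot make up the difference.
    """
    base_margin = contribution_per_order(order_value, variable_cost)
    offer_margin = contribution_per_order(order_value, variable_cost, discounts)
    if offer_margin <= 0:
        return None
    # Solve rate * offer_margin = base_rate * base_margin for rate.
    return base_rate * base_margin / offer_margin


# Made-up figures: 2% conversion, 60 order value, 36 variable cost.
single = break_even_conversion(0.02, 60, 36, [0.10])
stacked = break_even_conversion(0.02, 60, 36, [0.10, 0.10])
print(f"{single:.2%} {stacked:.2%}")  # 2.67% 3.81%
```

In this example a 10% coupon cuts contribution from 24 to 18 per order, so conversion has to rise by a third just to break even, and a second stacked coupon nearly doubles the original 2% requirement.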

Shopify

Build, manage, and analyze your Shopify store

HubSpot

CRM context for every answer, insight, and action

Small Business

Pre-built small business workflows to help you run and grow your business. Supports a majority of the tools you already use. You approve every step that touches money or customers. Install and then ask Claude to help you get onboarded.

Gmail

Draft replies, summarize threads, and search your inbox

Microsoft 365

Access SharePoint, OneDrive, Outlook, and Teams directly in Claude

Slack

Send messages, create canvases, and fetch Slack data
