Wolfram

Inject precise, real-time computation and knowledge

The Wolfram MCP Server brings rigorous computation to your AI environment. By integrating Wolfram Language and Wolfram|Alpha, it provides access to curated data and sophisticated algorithms. When a user submits a query, the LLM works with Wolfram to convert it into Wolfram Language, the resulting code is evaluated precisely, and the LLM incorporates the exact results into its response.
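
That convert, evaluate, and respond flow can be pictured with a minimal sketch. It does not contact Wolfram or an LLM: `answer`, `toy_translate`, and `toy_evaluate` are hypothetical names, and Python's `Fraction` stands in for Wolfram Language's exact arithmetic on a single sample query.

```python
from fractions import Fraction
from typing import Callable


def answer(query: str,
           translate: Callable[[str], str],
           evaluate: Callable[[str], str]) -> str:
    """Hypothetical pipeline: convert the query, evaluate it, build a reply."""
    expression = translate(query)   # step 1: natural language to code
    result = evaluate(expression)   # step 2: exact evaluation
    return f"{expression} = {result}"  # step 3: put the result in the reply


def toy_translate(query: str) -> str:
    """Hypothetical stand-in for the LLM: knows only one sample query."""
    known = {"What is one third plus one sixth?": "1/3 + 1/6"}
    return known[query]


def toy_evaluate(expression: str) -> str:
    """Hypothetical stand-in for the evaluator: sums fractions exactly."""
    terms = (Fraction(term.strip()) for term in expression.split("+"))
    return str(sum(terms))


reply = answer("What is one third plus one sixth?", toy_translate, toy_evaluate)
print(reply)  # 1/3 + 1/6 = 1/2
```

The point of the split is that the number in the reply comes from the evaluator rather than from the model's generated text.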

Whether you are solving complex differential equations, analyzing chemical structures, or querying real-time socioeconomic data, the MCP Server gives your AI the "computational brain" it needs to deliver verified technical results you can trust.

Tools

  • WolframContext
  • WolframLanguageEvaluator
  • WolframAlpha
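
As a rough illustration of how an MCP client might invoke one of these tools, the sketch below builds a JSON-RPC `tools/call` request that asks WolframLanguageEvaluator to solve a differential equation. The helper `build_tool_call` is hypothetical, and `<argument_name>` is a placeholder; the real argument names come from the input schema the server reports. The request is only constructed here, not sent.

```python
import json

# Tool names as listed for the Wolfram MCP Server.
TOOLS = {"WolframContext", "WolframLanguageEvaluator", "WolframAlpha"}


def build_tool_call(request_id: int, tool: str, arguments: dict) -> str:
    """Hypothetical helper: serialize an MCP tools/call request as JSON."""
    if tool not in TOOLS:
        raise ValueError(f"unknown tool: {tool}")
    return json.dumps({
        "jsonrpc": "2.0",
        "id": request_id,
        "method": "tools/call",
        "params": {"name": tool, "arguments": arguments},
    })


# Placeholder: replace <argument_name> with the name from the tool's input schema.
request = build_tool_call(
    1,
    "WolframLanguageEvaluator",
    {"<argument_name>": "DSolve[y''[x] + y[x] == 0, y[x], x]"},
)
print(request)
```

In practice a client would first call `tools/list` to read each tool's input schema instead of hard-coding argument names.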

Only use plugins from developers you trust. Anthropic does not control which tools developers make available and cannot verify that they will work as intended or that they won’t change.

Other plugins

Coteach

Create classroom-ready K-12 math diagrams in Claude

By Coteach

Eedi

Access Eedi's high-quality math questions

By Eedi Ltd

Jotform

Create forms, surveys, and quizzes, and analyze submissions

By Jotform

OpenAlex

Search 250M+ research papers, citations, and authors

By OurResearch

Claude Academy

Search, read, and work through Claude Academy courses and tutorials

By Anthropic

Kahoot!

Create kahoots instantly

By Kahoot! ASA
