Wonder

Create and edit designs with Claude on a canvas where every design is real code.

Design on a canvas that Claude can read and write to. Generate UI from your code, sync designs and components, and ship faster.

Wonder MCP connects Claude directly to your canvas. There, Claude can inspect existing designs, components, variables, and documentation; create new screens and flows; and edit designs in place. Because Wonder is built on real HTML and CSS, Claude works with the actual design structure and styling instead of screenshots.
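
As a rough illustration of why markup is easier to work with than a screenshot, here is a minimal sketch that reads nesting and exact style values out of an HTML fragment using Python's standard html.parser module. The markup and the names CARD_HTML, parse_style, and Outline are hypothetical; this is not Wonder's output format or implementation.

```python
from html.parser import HTMLParser

# Hypothetical markup for illustration; not actual Wonder output.
CARD_HTML = (
    '<section id="card" style="padding: 16px">'
    '<h2 style="color: #111">Pricing</h2>'
    '<button style="background: #0a7; border-radius: 8px">Buy</button>'
    '</section>'
)


def parse_style(style):
    """Split a simple inline style string into a {property: value} dict."""
    pairs = (decl.split(":", 1) for decl in style.split(";") if ":" in decl)
    return {prop.strip(): value.strip() for prop, value in pairs}


class Outline(HTMLParser):
    """Hypothetical helper: record (depth, tag, styles) for each element.

    Assumes every element has a closing tag (no void tags such as <img>).
    """

    def __init__(self):
        super().__init__()
        self.depth = 0
        self.nodes = []

    def handle_starttag(self, tag, attrs):
        style = dict(attrs).get("style") or ""
        self.nodes.append((self.depth, tag, parse_style(style)))
        self.depth += 1

    def handle_endtag(self, tag):
        self.depth -= 1


outline = Outline()
outline.feed(CARD_HTML)
for depth, tag, styles in outline.nodes:
    print("  " * depth + tag, styles)
```

Values such as the 8px corner radius are read exactly from the markup, whereas with a screenshot they would have to be estimated from pixels.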

Bring your product context onto the canvas, explore and refine UI, and move approved designs back into production without rebuilding them.

Tools

  • close_file
  • create_artboard
  • delete_elements
  • duplicate_elements
  • execute_action
  • fetch_image_content
  • fetch_image_description
  • find_elements
  • finish_artboard
  • finish_session
  • get_additional_context
  • get_artboards
  • get_basic_info
  • get_design_context
  • get_design_guidelines
  • get_element_code
  • get_element_tree
  • get_skills
  • get_wonder_info
  • list_actions
  • list_files
  • open_file
  • prepare_image_upload
  • rename_elements
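
MCP clients invoke tools like these with JSON-RPC 2.0 "tools/call" requests. The sketch below builds such requests for a few of the tools. The tool names come from the list above; the tool_call helper is the sketch's own, and the arguments are left empty.

```python
import json
from itertools import count

_request_ids = count(1)  # each JSON-RPC request gets a unique id


def tool_call(name, arguments=None):
    """Hypothetical helper: serialize an MCP tools/call request."""
    return json.dumps({
        "jsonrpc": "2.0",
        "id": next(_request_ids),
        "method": "tools/call",
        "params": {"name": name, "arguments": arguments or {}},
    })


messages = [
    tool_call("list_files"),
    tool_call("open_file"),
    tool_call("get_artboards"),
    tool_call("get_element_tree"),
    tool_call("finish_session"),
]

for message in messages:
    print(message)
```

A real client would not leave arguments empty this way: it would first send a "tools/list" request and read each tool's inputSchema to learn which arguments the server accepts.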

Only use plugins from developers you trust. Anthropic does not control which tools developers make available and cannot verify that they will work as intended or that they won’t change.

Canva

Auto-connect

Search, create, autofill, and export Canva designs.

By Canva

Atlassian

Auto-connect

Search, read, and update Jira, Confluence, Bitbucket, Loom, and other Atlassian apps with your existing Atlassian permissions.

By Atlassian

Figma

Auto-connect

Generate diagrams and better code from Figma context.

By Figma

Linear

Auto-connect

Manage issues, projects, and team workflows in Linear.

By Linear (Linear Orbit, Inc.)

Adobe

Design, combine, and edit with Adobe pro tools.

By Adobe Inc.

Wispr Flow

Auto-connect

Your meetings, notes, and tasks from Wispr Flow, now available as native context for Claude.

By Wispr Flow
