WooCommerce Customer Support by Chatway

Manage WooCommerce customer support and sales inquiries with AI. Identify checkout issues, payment failures, and lost sales opportunities. Draft personalized replies to order, shipping, and refund questions, prioritize tickets, and generate reports for your WordPress developer. Handle website live chat, WhatsApp Business, Instagram DMs, Facebook Messenger, and email in one shared inbox. The plugin works from your Chatway conversations and has no direct access to live orders. Learn more at https://chatway.app
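
As a rough picture of triage that relies on conversation text alone, here is a minimal sketch that labels tickets, sorts them by urgency, and counts the issues a WordPress developer would want to see. Plain keyword matching stands in for the AI analysis. The `Conversation` fields, category names, keywords, priority order, and helper functions are all hypothetical, not Chatway's API or logic.

```python
from collections import Counter
from dataclasses import dataclass

# Assumption: categories, keywords, and their order are illustrative only.
# Earlier entries are treated as more urgent.
CATEGORIES = [
    ("payment_failure", ("declined", "payment failed", "charged twice")),
    ("checkout_issue", ("checkout", "cart", "coupon")),
    ("refund", ("refund", "return")),
    ("shipping", ("shipping", "tracking", "delivery")),
]


@dataclass
class Conversation:
    """Hypothetical record: message text only, no live order data."""
    id: str
    channel: str
    text: str


def classify(conv):
    """Return (rank, category) for the first category whose keyword matches."""
    text = conv.text.lower()
    for rank, (name, keywords) in enumerate(CATEGORIES):
        if any(keyword in text for keyword in keywords):
            return rank, name
    return len(CATEGORIES), "other"


def prioritize(convs):
    """Sort conversations so the most urgent category comes first."""
    return sorted(convs, key=lambda conv: classify(conv)[0])


def developer_report(convs):
    """Count only the categories that may point to a site problem."""
    counts = Counter(classify(conv)[1] for conv in convs)
    return {name: counts[name] for name in ("payment_failure", "checkout_issue")}


# Made-up sample conversations from three channels.
sample = [
    Conversation("c1", "email", "Where is my tracking number?"),
    Conversation("c2", "whatsapp", "My card was declined at checkout"),
    Conversation("c3", "live_chat", "The coupon field breaks the checkout page"),
]
print([conv.id for conv in prioritize(sample)])  # ['c2', 'c3', 'c1']
print(developer_report(sample))  # {'payment_failure': 1, 'checkout_issue': 1}
```

Because the first match wins, a declined card mentioned "at checkout" counts as a payment failure rather than a general checkout issue.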

What’s included

  • Chatway: Connects to mcp.chatway.app

  • chatway-ai-reply-assistant: Draft and send accurate customer replies using conversation history and your Chatway knowledge base. Use when asked to answer live chat conversations or support tickets, prepare reply drafts, respond…
  • chatway-connect-channels: Connect WhatsApp Business, Facebook Messenger, Instagram and email to a Chatway inbox. Checks which channels are already connected, explains each channel's requirements, hands the user the Meta or Ins…
  • chatway-customer-context: Understand a customer's history, previous issues, and past interactions in Chatway before responding. Use when asked for customer history, repeat issues, account context, or a handoff brief before rep…
  • chatway-real-time-events: Subscribe to Chatway MCP Events and handle incoming event callbacks such as new conversations, visitor messages, assignments, resolutions, and human handoff requests. Use when setting up real-time not…
  • chatway-smart-routing: Identify Chatway conversations requiring human assistance and route them to the right support agents. Use for support escalations, live chat handoffs, ticket assignment, and helpdesk routing.
  • chatway-support-insights: Analyze Chatway customer conversations to identify recurring issues, support trends, and knowledge gaps. Use for weekly support inbox reviews, live chat trend analysis, support quality audits, FAQ rec…

Other plugins

Shopify

Build, manage, and analyze your Shopify store

HubSpot

Auto-connect

CRM context for every answer, insight, and action

ClickUp

Auto-connect

Project management and collaboration for teams and agents

Small Business

Pre-built small business workflows to help you run and grow your business. Supports a majority of the tools you already use. You approve every step that touches money or customers. Install and then ask Claude to help you get onboarded.

Gmail

Draft replies, summarize threads, and search your inbox

Microsoft 365

Access SharePoint, OneDrive, Outlook, and Teams directly in Claude
