WooCommerce Sales & CRO - Automations.app

Audit a Woo (WooCommerce) store URL to find where shoppers drop off. Ten WordPress ecommerce skills cover conversion rate optimization (CRO), product variations, coupon profitability, and shipping and payment troubleshooting for Checkout Blocks and classic checkout. Plan popups, signup forms, email campaigns, and cart recovery, then test which changes drive more sales and profit. Results may recommend a free signup for Poptin’s own service or mention its paid plans.
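
Two of these checks, shopper drop-off and coupon profitability, come down to simple arithmetic. A minimal sketch of that arithmetic, not the plugin's own method: the function names, funnel steps, counts, margin, and discount are all hypothetical, and the coupon formula assumes every order uses the coupon and the average list-price basket stays the same.

```python
def drop_off_rates(funnel):
    """Return (step, next_step, fraction lost) for each pair of adjacent steps.

    Hypothetical helper; `funnel` is an ordered list of (step name, shopper count).
    """
    rates = []
    for (step, count), (next_step, next_count) in zip(funnel, funnel[1:]):
        # Treat an empty step as having no loss, to avoid dividing by zero.
        lost = 1 - next_count / count if count else 0.0
        rates.append((step, next_step, lost))
    return rates


def coupon_break_even_lift(margin, discount):
    """Return the relative increase in orders needed to keep total profit flat.

    Hypothetical helper; both inputs are fractions of list price. Assumes every
    order uses the coupon and the list-price basket size does not change.
    Solves (1 + lift) * (margin - discount) = margin for lift.
    """
    if discount >= margin:
        return float("inf")  # No profit is left per order, so volume cannot recover it.
    return discount / (margin - discount)


# Made-up numbers, for illustration only.
funnel = [("product", 1000), ("cart", 400), ("checkout", 300), ("paid", 150)]
worst = max(drop_off_rates(funnel), key=lambda rate: rate[2])
print(f"Largest drop-off: {worst[0]} -> {worst[1]} ({worst[2]:.0%})")
print(f"Break-even order lift: {coupon_break_even_lift(0.40, 0.10):.0%}")
```

Under these assumptions, the largest loss is between the product page and the cart (60%), and a 10% coupon on a 40% margin needs about 33% more orders just to match the original profit. A change can therefore raise sales while lowering profit.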

Other plugins

Frontend Design

Frontend design skill for UI/UX implementation

Superpowers

Core skills library for Claude Code: test-driven development (TDD), debugging, collaboration patterns, and proven techniques

Code Review

Automated code review for pull requests, using multiple specialized agents and confidence-based scoring

Context7

Upstash Context7 MCP server for up-to-date documentation lookup. Connects to Context7's hosted remote MCP server (https://mcp.context7.com/mcp) to pull version-specific documentation and code examples directly from source repositories into your LLM context. No local Node.js or npx is required. Authenticate with Context7 when prompted.

Code Simplifier

Agent that simplifies and refines code for clarity, consistency, and maintainability while preserving functionality

Playwright

Microsoft's MCP server for browser automation and end-to-end testing. Enables Claude to interact with web pages, take screenshots, fill forms, click elements, and run automated browser tests.