Woodstitch — Human TTS & Voice AI Evals

Paid human listeners judge your text-to-speech audio blind and report results with confidence intervals. Choose pairwise preference, mean opinion score (MOS), comparative MOS (CMOS), or human-vs-AI detection. The plugin adds the Woodstitch MCP tools and a skill that knows when and how to run a listening test.

Some tools act on your account: create_eval creates and prices a study (no charge), start_eval spends account credit up to the quote you approved, cancel_eval stops a study, and delete_file deletes an uploaded file. No tool sends messages, publishes, or changes access.
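To show what a confidence interval means for these test types, here is a minimal sketch of one common way to compute them. It assumes a normal-approximation interval for averaged ratings (MOS, CMOS) and a Wilson score interval for proportions (pairwise preference, human-vs-AI detection). These methods, the function names, the 1 to 5 rating scale, and the sample numbers are illustrative assumptions, not Woodstitch's API, methodology, or data.

```python
import math
from statistics import NormalDist, fmean, stdev


def z_value(confidence: float) -> float:
    """Two-sided critical value of the standard normal distribution."""
    return NormalDist().inv_cdf(0.5 + confidence / 2)


def mean_ci(scores: list[float], confidence: float = 0.95) -> tuple[float, float, float]:
    """Hypothetical helper: mean rating with a normal-approximation interval.

    Assumption: ratings are independent and numerous enough for the
    normal approximation. Needs at least two scores.
    """
    center = fmean(scores)
    half = z_value(confidence) * stdev(scores) / math.sqrt(len(scores))
    return center, center - half, center + half


def wilson_ci(wins: int, trials: int, confidence: float = 0.95) -> tuple[float, float, float]:
    """Hypothetical helper: observed proportion with a Wilson score interval.

    Assumption: each trial is an independent forced choice with no ties.
    """
    z = z_value(confidence)
    p = wins / trials
    denom = 1 + z * z / trials
    # The Wilson interval is centered on a value pulled slightly toward 0.5.
    center = (p + z * z / (2 * trials)) / denom
    half = z * math.sqrt(p * (1 - p) / trials + z * z / (4 * trials * trials)) / denom
    return p, center - half, center + half


# Made-up sample values for illustration only.
mos, mos_low, mos_high = mean_ci([4, 5, 3, 4, 4, 5, 3, 4])  # assumed 1 to 5 scale
pref, pref_low, pref_high = wilson_ci(wins=60, trials=100)  # system A chosen over B

print(f"MOS {mos:.2f} [{mos_low:.2f}, {mos_high:.2f}]")
print(f"Preference for A {pref:.2f} [{pref_low:.2f}, {pref_high:.2f}]")
```

A preference interval that lies entirely above 0.5 suggests listeners favor system A; one that straddles 0.5 does not separate the two systems. When the same listener rates many clips, the ratings are correlated and these simple intervals tend to be too narrow.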

Other plugins

Frontend Design

Frontend design skill for UI/UX implementation

Superpowers

Core skills library for Claude Code: TDD, debugging, collaboration patterns, and proven techniques

Code Review

Automated code review for pull requests using multiple specialized agents with confidence-based scoring

Context7

Upstash Context7 MCP server for up-to-date documentation lookup. Connects to Context7's hosted remote MCP server (https://mcp.context7.com/mcp) to pull version-specific documentation and code examples directly from source repositories into your LLM context. No local Node.js or npx required. Authenticate with Context7 when prompted.

Code Simplifier

Agent that simplifies and refines code for clarity, consistency, and maintainability while preserving functionality

Playwright

Microsoft's MCP server for browser automation and end-to-end testing. Lets Claude interact with web pages, take screenshots, fill forms, click elements, and run automated browser tests.