Word (By Anthropic)

Control Microsoft Word with AppleScript automation

This extension lets Claude create, edit, format, and manage documents in Microsoft Word on macOS.

The extension controls Word through macOS AppleScript automation and requires your explicit permission, granted through macOS security prompts, before it can access the app. It is not affiliated with or endorsed by Microsoft Corporation.
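
To make that permission step concrete, here is a minimal sketch of how a program can drive Word through AppleScript. It assumes the script is run with the macOS `osascript` command, which may not be how the extension does it. The names `build_command`, `check_result`, `run_in_word`, and `AutomationDenied` are hypothetical.

```python
import subprocess


class AutomationDenied(RuntimeError):
    """Hypothetical error type: macOS refused to let us control Word."""


def build_command(statement: str) -> list:
    """Wrap one AppleScript statement in a tell clause aimed at Word."""
    script = f'tell application "Microsoft Word" to {statement}'
    # Assumption: the script is executed with the macOS osascript command.
    return ["osascript", "-e", script]


def check_result(returncode: int, stdout: str, stderr: str) -> str:
    """Return the script's output, or raise an error describing the failure."""
    if returncode == 0:
        return stdout.rstrip("\n")
    # -1743 is the Apple event error for "not authorized to send Apple events".
    if "-1743" in stderr:
        raise AutomationDenied("Automation permission for Word was not granted")
    raise RuntimeError(stderr.strip())


def run_in_word(statement: str) -> str:
    """Run the statement against Word (works only on macOS with Word installed)."""
    proc = subprocess.run(build_command(statement), capture_output=True, text=True)
    return check_result(proc.returncode, proc.stdout, proc.stderr)
```

On a Mac with a document open, `run_in_word("get name of active document")` should trigger the security prompt on first use. Treating a refusal as its own error type lets the caller point you to the Automation privacy settings instead of reporting a generic failure.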

Tools

  • create_document
  • open_document
  • get_document_text
  • insert_text
  • replace_text
  • format_text
  • save_document
  • close_document
  • export_pdf

Only use plugins from developers you trust. Anthropic does not control which tools developers make available and cannot verify that they will work as intended or that they won’t change.

Google Drive

Search, read, and upload files instantly

Gmail

Draft replies, summarize threads, and search your inbox

Google Calendar

Manage your schedule and coordinate meetings effortlessly

Microsoft 365

Access SharePoint, OneDrive, Outlook, and Teams directly in Claude

Canva

Auto-connect

Search, create, autofill, and export Canva designs

Slack

Auto-connect

Send messages, create canvases, and fetch Slack data
