WordPress

Build & publish with WordPress

Build and manage WordPress sites through a conversation. Describe your business, portfolio, or store, and get a complete site tailored to your needs. You can also work on a site you already have: refine pages, edit menus, connect a domain, check your traffic, and update your design.

Here are some ways to start:

- “Help me create a website for my business.”
- “Turn my idea into a blog or portfolio website.”
- “Help me improve my existing WordPress site.”

You stay in control. Choose what your agent can do on each site and whether it asks before every change or goes ahead on its own.
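These two per-site choices (what the agent can do, and whether it asks first) can be pictured as a small permission check. The sketch below is only an illustration, not how WordPress.com or Claude implements it. The names `SitePolicy`, `Decision`, and `decide` and the example site addresses are the sketch's own placeholders. Only the tool names come from this page.

```python
from dataclasses import dataclass
from enum import Enum


class Decision(Enum):
    """Hypothetical outcomes for a requested tool call."""
    DENY = "deny"  # the tool is not enabled for this site
    ASK = "ask"    # get the user's approval before changing anything
    RUN = "run"    # go ahead without asking


@dataclass(frozen=True)
class SitePolicy:
    """Hypothetical per-site settings chosen by the site owner."""
    allowed_tools: frozenset  # what the agent can do on this site
    ask_first: bool           # whether it asks before every change


def decide(policies, site, tool):
    """Return the Decision for making a change with `tool` on `site`."""
    policy = policies[site]
    if tool not in policy.allowed_tools:
        return Decision.DENY
    if policy.ask_first:
        return Decision.ASK
    return Decision.RUN


# Hypothetical sites: a live store that confirms changes, a draft blog that does not.
policies = {
    "store.example.com": SitePolicy(
        allowed_tools=frozenset({"wpcom-content-items-list", "wpcom-content-items-update"}),
        ask_first=True,
    ),
    "drafts.example.com": SitePolicy(
        allowed_tools=frozenset({"wpcom-content-items-create", "wpcom-content-items-update"}),
        ask_first=False,
    ),
}

print(decide(policies, "store.example.com", "wpcom-content-items-update").value)   # ask
print(decide(policies, "drafts.example.com", "wpcom-content-items-update").value)  # run
print(decide(policies, "store.example.com", "wpcom-content-items-delete").value)   # deny
```

Because the two settings are separate, the same update can require approval on a live store and go through on its own on a draft blog.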

Works with any site built on WordPress.com or connected through the Jetpack plugin. Authenticate through WordPress.com to set up the connection and start chatting.

Tools

  • docs
  • wpcom-attach-domain-to-site
  • wpcom-blocks-allowed
  • wpcom-change-account-currency
  • wpcom-checkout-url
  • wpcom-content-items-create
  • wpcom-content-items-delete
  • wpcom-content-items-get
  • wpcom-content-items-list
  • wpcom-content-items-update
  • wpcom-content-terms-create
  • wpcom-content-terms-delete
  • wpcom-content-terms-get
  • wpcom-content-terms-list
  • wpcom-content-terms-update
  • wpcom-content-types-get
  • wpcom-content-types-list
  • wpcom-detach-domain-from-site
  • wpcom-domain-details
  • wpcom-domain-dns-public-check
  • wpcom-domain-dns-records
  • wpcom-domain-forwarding-delete
  • wpcom-domain-forwarding-list
  • wpcom-domain-forwarding-save

Only use plugins from developers you trust. Anthropic does not control which tools developers make available and cannot verify that they will work as intended or that they won’t change.

Other plugins

monday.com

monday.com project management & CRM for projects, tasks, portfolios, boards, workflows, milestones, dependencies, forms, dashboards, cross-project portfolio status, and critical paths.

By monday.com

ElevenLabs

Manage your ElevenAgents voice agents in your chat

By ElevenLabs

Shopify

Build, manage, and analyze your Shopify store

By Shopify

Metricool Social Media Management

Schedule posts, analyze, and manage social media with AI

By Metricool

Granola

The AI notepad for meetings, now in Claude. Ask about your notes, transcripts, and meeting context.

By Granola

Adobe

Design, combine, and edit with Adobe pro tools

By Adobe Inc.
