WordPress Lead Generation & CRO - Automations.app

Audit a WordPress site URL to turn more visits into qualified leads, quote requests, demo bookings, and subscribers. Six skills cover conversion rate optimization (CRO), Gutenberg and Elementor forms, blog lead magnets, exit-intent popups, missing form notifications, email follow-up, and UTM attribution. Compare results on qualified leads per 1,000 visitors, not just clicks or signups. Results may recommend a free signup for Poptin’s own service or mention its paid plans.
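
The comparison metric is qualified leads divided by visitors, multiplied by 1,000. Here is a minimal sketch of why it can rank options differently than raw signups do. The VariantReport fields, the helper functions, and all numbers are hypothetical illustrations, not the plugin's code or measured results.

```python
from dataclasses import dataclass


@dataclass(frozen=True)
class VariantReport:
    """Hypothetical aggregate counts for one form or popup."""
    name: str
    visitors: int
    signups: int
    qualified: int  # assumption: leads marked as qualified in the CRM


def per_thousand(count: int, visitors: int) -> float:
    """Normalize a count to a rate per 1,000 visitors."""
    if visitors <= 0:
        raise ValueError("visitors must be positive")
    return 1000 * count / visitors


def rank_by_qualified(reports: list[VariantReport]) -> list[VariantReport]:
    """Sort variants from highest to lowest qualified-lead rate."""
    return sorted(
        reports,
        key=lambda r: per_thousand(r.qualified, r.visitors),
        reverse=True,
    )


# Made-up numbers, for illustration only.
reports = [
    VariantReport("exit-intent popup", visitors=8000, signups=400, qualified=16),
    VariantReport("inline form", visitors=5000, signups=150, qualified=20),
]

for r in rank_by_qualified(reports):
    print(r.name, per_thousand(r.signups, r.visitors), per_thousand(r.qualified, r.visitors))
# inline form 30.0 4.0
# exit-intent popup 50.0 2.0
```

With these made-up numbers, the popup wins on signups (50 versus 30 per 1,000 visitors), but the inline form produces twice the rate of qualified leads.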

What’s included

  • wordpress-blog-traffic-lead-capture: Convert WordPress blog traffic into relevant opt-ins with a URL-specific lead magnet, inline signup form, contextual call to action, or exit-intent popup. Compare offers and placements with low-frictio…
  • wordpress-contact-quote-form-optimizer: Optimize a WordPress contact, demo, or quote form for completion and lead quality. Draft required and optional fields, placement for Gutenberg, Elementor, or shortcodes, consent, and mobile/keyboard tes…
  • wordpress-lead-follow-up-builder: Draft follow-up for a WordPress inquiry, demo, quote, or download: confirmation, sales routing, and consent-aware email sequences with defined stop rules. Verify the actual platform trigger and never send or sche…
  • wordpress-lead-generation-audit: Audit the exact public URL of a WordPress service, SaaS, or publisher page to diagnose why it is not getting quote requests, demo bookings, or subscribers. Rank conversion friction from page evidence and aggregate…
  • wordpress-lead-quality-attribution: Measure qualified leads from a WordPress URL using aggregate reports. Diagnose attribution, UTM coverage, accepted form events, and CRM-qualified counts; compare forms or popups on qualified leads per…
  • wordpress-missing-leads-troubleshooter: Diagnose a WordPress contact form that reports a successful submission while leads or notifications are missing. Use redacted evidence to separate acceptance, notification email, and CRM routing failures. Plan staging…
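
The missing-leads troubleshooter separates acceptance, notification email, and CRM routing failures. One way to sketch that triage, assuming the notification email and the CRM record both depend on the submission being accepted but not on each other: SubmissionEvidence, its fields, and diagnose are hypothetical names, not the skill's actual logic.

```python
from dataclasses import dataclass
from typing import Optional


@dataclass(frozen=True)
class SubmissionEvidence:
    """Hypothetical redacted evidence for one test submission.

    True = confirmed, False = confirmed missing, None = not yet checked.
    """
    accepted: Optional[bool]  # the server accepted the submission
    notified: Optional[bool]  # the notification email arrived
    in_crm: Optional[bool]    # the lead appeared in the CRM


def diagnose(evidence: SubmissionEvidence) -> list[str]:
    """Return the stages that failed or still need checking."""
    # Assumption: email and CRM routing run only after acceptance,
    # so their status is not informative until acceptance is confirmed.
    if evidence.accepted is None:
        return ["acceptance unverified"]
    if not evidence.accepted:
        return ["acceptance failure"]

    # Assumption: the two downstream stages can fail independently.
    findings = []
    for stage, status in (
        ("notification email", evidence.notified),
        ("CRM routing", evidence.in_crm),
    ):
        if status is None:
            findings.append(f"{stage} unverified")
        elif not status:
            findings.append(f"{stage} failure")
    return findings


print(diagnose(SubmissionEvidence(False, None, None)))  # ['acceptance failure']
print(diagnose(SubmissionEvidence(True, False, True)))  # ['notification email failure']
print(diagnose(SubmissionEvidence(True, True, None)))   # ['CRM routing unverified']
```

Keeping "unverified" distinct from "failure" avoids blaming a stage that has not been checked yet.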