WordPress MCP

Manage WordPress sites through the WordPress MCP Adapter — content, admin, WooCommerce, and more

What’s included

  • wp-admin: WordPress site administration through the MCP Adapter. Use when the user asks to "check site status", "manage users", "update settings", "check plugins", "review site health", "manage comments", "chec…
  • wp-content: Manage WordPress content through the MCP Adapter. Use when the user asks to "create a post", "edit a page", "publish content", "update my WordPress site", "draft a blog post", "manage media", "list my…
  • wp-woocommerce: WooCommerce store management through the WordPress MCP Adapter. Use when the user asks about "orders", "products", "customers", "sales", "inventory", "coupons", "WooCommerce", "store", "ecommerce", "s…

Atlassian

Auto-connect

Search, read and update Jira, Confluence, Bitbucket, Loom and other Atlassian apps with your existing Atlassian permissions.

HubSpot

Auto-connect

CRM context for every answer, insight, and action

Linear

Auto-connect

Manage issues, projects & team workflows in Linear

ClickUp

Auto-connect

Project management & collaboration for teams & agents

monday.com

Auto-connect

monday.com project management & CRM for projects, tasks, portfolios, boards, workflows, milestones, dependencies, forms, dashboards, cross-project portfolio status, and critical paths.

Small Business

Pre-built small business workflows to help you run and grow your business. Supports most of the tools you already use. You approve every step that touches money or customers. Install it, then ask Claude to help you get onboarded.
