Workable

Your AI assistant for hiring and HR, inside Workable

Connect your AI assistant directly to Workable. With 40+ tools spanning the full hiring lifecycle, you can manage jobs, move candidates through pipeline stages, add reviews and comments, handle requisitions and offers, and access employee and HR data, all without leaving your AI interface. Whether you're sourcing talent, tracking approvals, or pulling workforce insights, the Workable MCP server turns natural-language requests into real actions across your recruiting and HR operations.

Tools

  • get_candidates
  • get_candidate
  • disqualify_candidate
  • move_candidate
  • get_candidate_activities
  • get_candidate_activity
  • get_disqualification_reasons
  • add_comment
  • create_candidate
  • create_talent_pool_candidate
  • add_review
  • get_candidate_offer
  • get_account_custom_attributes
  • get_departments
  • create_department
  • update_department
  • delete_department
  • merge_department
  • get_employees
  • get_employee
  • get_events
  • get_event
  • get_jobs
  • get_job

Only use plugins from developers you trust. Anthropic does not control which tools developers make available and cannot verify that they will work as intended or that they won’t change.

Other plugins

Gusto

Query and analyze your Gusto data

Ashby

Search, analyze, and act on your recruiting data

Human Resources

Streamline people operations: recruiting, onboarding, performance reviews, compensation analysis, and policy guidance. Maintain compliance and keep your team running smoothly.

Lattice

Lattice, wherever you work.

BambooHR

Look up employees, check time off, run reports, and manage goals and hiring

Deel

Manage your global workforce, right in Claude.
