Workato

Automate workflows and connect your business apps

Run automation recipes, manage integrations between business applications, monitor workflow performance, and create complex data transformations through Workato’s enterprise automation platform. Build and deploy business process automations using natural-language commands.

Supabase

Auto-connect

Manage databases, authentication, and storage.

By Supabase

Vercel

Auto-connect

Analyze, debug, and manage projects and deployments.

By Vercel

Zapier

Automate workflows across 10k+ apps. Run one-off actions, or build automations with triggers and actions for Facebook Lead Ads, Typeform, LinkedIn, Instagram, YouTube, Google Ads, Telegram, and webhooks.

By Zapier

Netlify

Create, deploy, manage, and secure websites on Netlify.

By Netlify

Lovable

Auto-connect

Build, iterate, inspect, and deploy Lovable apps.

By Lovable

Hostinger Connector

Manage your Hostinger services via Claude: deploy websites, launch eCommerce stores, configure domains and DNS, control VPS instances, run email marketing campaigns, and handle your subscriptions.

By Hostinger
