Sana from Workday

Bring Workday agents, data, and actions into Claude

Connect Claude to Sana. The connector lets Sana and other enabled agents use the worker and organization information each person is allowed to see, then complete supported actions in Workday.

Employees can check pay or time off, find policy answers, submit expenses, and manage supported approvals without leaving Claude. HR and finance self-service are available today, and the connector is built to support broader agent capabilities over time, including more specialized and multi-step work.

As Workday adds agents, admins can make them available in Claude through the connector already in place. Each request follows the roles, permissions, approval chains, and audit controls already configured in Workday.
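
To make that request flow concrete, here is a minimal sketch, assuming a simple role-to-action mapping. It is a toy model, not Workday's implementation or API: the role names, action names, outcomes, and the Gateway class are all hypothetical.

```python
from dataclasses import dataclass, field

# Hypothetical roles and actions; real values come from your Workday configuration.
PERMISSIONS = {
    "employee": {"view_pay", "submit_expense"},
    "manager": {"view_pay", "submit_expense", "approve_expense"},
}

# Hypothetical set of actions that must pass through an approval chain.
NEEDS_APPROVAL = {"submit_expense"}


@dataclass
class Gateway:
    """Hypothetical stand-in for the controls a request passes through."""

    audit_log: list = field(default_factory=list)

    def handle(self, user: str, role: str, action: str) -> str:
        if action not in PERMISSIONS.get(role, set()):
            outcome = "denied"            # the role does not allow this action
        elif action in NEEDS_APPROVAL:
            outcome = "pending_approval"  # allowed, but routed to an approver
        else:
            outcome = "completed"         # allowed with no approval step
        # Record every request, including denied ones.
        self.audit_log.append((user, action, outcome))
        return outcome


gateway = Gateway()
print(gateway.handle("ana", "employee", "view_pay"))         # completed
print(gateway.handle("ana", "employee", "submit_expense"))   # pending_approval
print(gateway.handle("ana", "employee", "approve_expense"))  # denied
```

In this sketch the checks live in one place behind the agent, so adding a new agent does not change what a given person is allowed to do.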

The use of this connector is subject to your Universal Main Subscription Agreement (UMSA) and the End-User License Agreement (https://www.workday.com/en-us/legal/end-user-agreement.html).

Available capabilities depend on your organization’s entitlements and configuration.

Tools

  • get_workday_plugin_run_status
  • send_a2ui_action_to_workday_plugin
  • send_action_to_workday_plugin
  • send_query_to_workday_plugin

Only use plugins from developers you trust. Anthropic does not control which tools developers make available and cannot verify that they will work as intended or that they won’t change.

Wispr Flow

Auto-connect

Your meetings, notes, and tasks from Wispr Flow, now available as native context for Claude.

By Wispr Flow

Notion

Auto-connect

Connect your Notion workspace to search and update its content and to power workflows across tools.

By Notion

Atlassian

Auto-connect

Search, read, and update Jira, Confluence, Bitbucket, Loom, and other Atlassian apps with your existing Atlassian permissions.

By Atlassian

HubSpot

Auto-connect

CRM context for every answer, insight, and action.

By HubSpot

Linear

Auto-connect

Manage issues, projects, and team workflows in Linear.

By Linear (Linear Orbit, Inc.)

Granola

Auto-connect

The AI notepad for meetings, now in Claude. Ask about your notes, transcripts, and meeting context.

By Granola
