Workday Developer Agent for Claude

Use Workday Developer Agent to build Workday Extend apps from the Claude Code CLI.

This plugin connects Claude Code to Workday Developer Agent, Workday’s purpose-built agent for developing Workday Extend apps. When you ask Claude to create, scaffold, edit or fix an Extend app in a project you have open in VS Code or Cursor, Claude hands the task to the Developer Agent, which makes the file changes.
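
The hand-off depends on two conditions: the request asks for a change, and an Extend project is open in the IDE. Here is a minimal sketch of that rule, assuming simple keyword matching stands in for Claude’s own judgment. The function name should_delegate and the verb set are hypothetical and are not part of the plugin.

```python
import re

# Assumption: a fixed verb set approximates "asks for a change".
# The verbs come from this page's description and sample prompts.
CHANGE_VERBS = {"create", "scaffold", "edit", "fix", "add"}


def should_delegate(request: str, extend_project_open: bool) -> bool:
    """Hypothetical helper: True when the task would go to the Developer Agent."""
    # Split the request into lowercase words, ignoring punctuation.
    words = set(re.findall(r"[a-z]+", request.lower()))
    # Both conditions must hold: an open project and a change verb.
    return extend_project_open and bool(words & CHANGE_VERBS)


print(should_delegate("Fix this WQL query", True))   # True
print(should_delegate("Fix this WQL query", False))  # False
```

Under this sketch, a request with no change verb, such as “What is WQL?”, stays with Claude.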

The agent runs in the Developer Agent panel in your IDE, where you watch the live session and approve or reject every gated edit. Claude then summarizes what changed.

The plugin has four parts: a skill that tells Claude when to delegate; a local MCP server started through the Workday Developer CLI (wdcli); a session start hook that checks whether you opened Claude Code in an Extend project; and a /dev-agent-doctor command that checks your wdcli install, sign-in and IDE extension.
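
The approval flow can be pictured as a loop in which you approve or reject each gated edit. This is a minimal sketch in which an in-memory dict stands in for the project. ProposedEdit, run_gated_edits and the file names are hypothetical, not the agent’s actual interface.

```python
from dataclasses import dataclass
from typing import Callable


@dataclass(frozen=True)
class ProposedEdit:
    """Hypothetical record of one gated edit."""
    path: str
    new_text: str


def run_gated_edits(
    files: dict[str, str],
    edits: list[ProposedEdit],
    approve: Callable[[ProposedEdit], bool],
) -> dict[str, list[str]]:
    """Apply only approved edits and report which paths were applied or rejected."""
    summary: dict[str, list[str]] = {"applied": [], "rejected": []}
    for edit in edits:
        # The approve callback stands in for your decision in the IDE panel.
        if approve(edit):
            files[edit.path] = edit.new_text
            summary["applied"].append(edit.path)
        else:
            # Rejected edits leave the project untouched.
            summary["rejected"].append(edit.path)
    return summary


# Hypothetical file names, for illustration only.
project = {"home_page": "old page"}
proposed = [ProposedEdit("home_page", "new page"), ProposedEdit("extra_page", "draft")]
result = run_gated_edits(project, proposed, lambda e: e.path == "home_page")
print(result)  # {'applied': ['home_page'], 'rejected': ['extra_page']}
```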

How to use:
You need a Workday Developer Platform account. First, download and install the Workday Developer CLI (wdcli) from the Workday Developer Portal and sign in. Next, install the Workday Developer Agent extension in VS Code or Cursor and sign in there too. Finally, install this plugin in Claude Code.

Open an Extend project in your IDE and ask Claude for the change you want. Try “Scaffold a new page in my Extend app”, “Add a business object”, or “Fix this WQL query”. If the agent isn’t reachable, run /dev-agent-doctor.
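
The prerequisites that /dev-agent-doctor covers can be sketched as a list of named checks. This is a rough illustration, not the command’s implementation: it assumes the CLI executable is called wdcli and is on your PATH, and it uses placeholders for the sign-in and extension checks because this page does not describe how they are tested. The helper failing_checks is hypothetical.

```python
import shutil
from typing import Callable


def failing_checks(checks: dict[str, Callable[[], bool]]) -> list[str]:
    """Hypothetical helper: run every check and return the names that fail, in order."""
    return [name for name, check in checks.items() if not check()]


setup_checks: dict[str, Callable[[], bool]] = {
    # Assumption: the executable is named "wdcli" and is on PATH.
    "wdcli installed": lambda: shutil.which("wdcli") is not None,
    # Placeholders: always pass here; replace with your own verification.
    "signed in": lambda: True,
    "IDE extension installed": lambda: True,
}

for name in failing_checks(setup_checks):
    print(f"Needs attention: {name}")
```

Running every check instead of stopping at the first failure shows all missing setup steps in one pass.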

Other plugins

Frontend Design

Frontend design skill for UI/UX implementation

Superpowers

Core skills library for Claude Code: TDD, debugging, collaboration patterns, and proven techniques

Code Review

Automated code review for pull requests using multiple specialized agents with confidence-based scoring

Context7

Upstash Context7 MCP server for up-to-date documentation lookup. Connects to Context7's hosted remote MCP server (https://mcp.context7.com/mcp) to pull version-specific documentation and code examples directly from source repositories into your LLM context. No local Node.js or npx required. Authenticate with Context7 when prompted.

Code Simplifier

Agent that simplifies and refines code for clarity, consistency, and maintainability while preserving functionality

Playwright

Browser automation and end-to-end testing MCP server by Microsoft. Enables Claude to interact with web pages, take screenshots, fill forms, click elements, and perform automated browser testing workflows.