Workflow Builder for GoHighLevel

See in plain words what your GoHighLevel automations do, find mistakes before customers do, and turn a simple description into a ready-to-use workflow. New workflows are saved as drafts and go live only after you confirm separately. You get all MakeBox tools for GoHighLevel, not only the workflow tools: more than 700 actions for contacts, conversations, calendars, deals, invoices, emails, social posts, AI agents and more. One MakeBox plan covers all the tools and all MakeBox plugins for GoHighLevel.

What’s included

  • Makebox Ghl: Connects to mcp.makebox.ai

  • audit-automation: Check a GoHighLevel workflow for mistakes, such as no stop after a reply, double messages, texts at night, missing consent, gaps and dead ends, and give the fix for each. Use when someone asks to chec…
  • change-automation: Change an existing GoHighLevel workflow (a message text, a wait, a condition, sending hours, or a step to add or remove), with the old and new versions shown before the change is saved. Use when someone…
  • check-automation-results: Show how a GoHighLevel workflow performs: how many people entered, finished, replied or left, and which steps fail and why. Use when someone asks how many people a workflow reached, whether it brings…
  • design-automation: Turn a plain description into a complete GoHighLevel workflow with a trigger, waits, conditions and ready message texts, then check it and save it as a draft after approval. Use when someone wants to create,…
  • explain-automations: List the workflows and automations in a GoHighLevel location and explain in plain words what one of them does, step by step. Use when someone asks what automations or workflows they have, which are li…
  • more-gohighlevel-tools: Read or change any part of GoHighLevel other than workflows, and show everything MakeBox can do there. Use when no other installed skill fits, always before the first tool call, also for a short compl…
  • publish-automation: Put a GoHighLevel workflow live or take it offline, after a last check and a separate confirmation. Use when someone says publish, activate, turn on, launch or go live with an automation or workflow, or to pause,…
  • trace-contact: Find out why one person did not get a message from a GoHighLevel workflow, did not enter it, got stuck in it or left it. Use when someone asks why a contact or customer did not receive the text or ema…

HubSpot

Auto-connect

CRM context for every answer, insight, and action

Small Business

Pre-built small business workflows to help you run and grow your business. Supports a majority of the tools you already use. You approve every step that touches money or customers. Install and then ask Claude to help you get onboarded.

ClickUp

Auto-connect

Project management & collaboration for teams & agents

monday.com

Auto-connect

monday.com project management & CRM for projects, tasks, portfolios, boards, workflows, milestones, dependencies, forms, dashboards, cross-project portfolio status, and critical paths.

Gmail

Draft replies, summarize threads, & search your inbox

Microsoft 365

Access SharePoint, OneDrive, Outlook, and Teams directly in Claude
