Workiom

Build and publish Workiom vibe apps: self-contained pages that run inside a Workiom workspace and use the viewer's own session to read and write its lists.

What’s included

  • Workiom: Connects to mcp.workiom.com

  • workiom-vibe-apps: Generate Workiom "vibe apps", self-contained static web apps (one page or several, plus any assets they need) that run inside a Workiom tenant at {tenant}.workiom.com/vibe/{appId}/ and interact with W…
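
The address pattern above means a page could work out which tenant and app it belongs to from its own URL. Here is a minimal sketch. The names VibeAddress and parseVibeUrl and the sample values "acme" and "app123" are hypothetical and are not part of any Workiom API.

```typescript
// Hypothetical shape for the two placeholders in {tenant}.workiom.com/vibe/{appId}/
interface VibeAddress {
  tenant: string;
  appId: string;
}

// Hypothetical helper, not a Workiom API.
function parseVibeUrl(href: string): VibeAddress | null {
  const pattern = /^https?:\/\/([^/]+)\.workiom\.com\/vibe\/([^/?#]+)\//;
  const match = pattern.exec(href);
  if (match === null) {
    return null; // The URL does not follow the vibe app pattern.
  }
  return { tenant: match[1], appId: match[2] };
}

// Made-up tenant and app ID; anything after the app ID's slash is ignored.
const vibe = parseVibeUrl("https://acme.workiom.com/vibe/app123/reports.html");
// vibe is { tenant: "acme", appId: "app123" }
```

In a browser, window.location.href would be the natural argument. Matching only the prefix lets the same helper work on every page of a multi-page app.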

Small Business

Pre-built small business workflows to help you run and grow your business. Supports most of the tools you already use. You approve every step that touches money or customers. Install it, then ask Claude to help you get onboarded.

Notion

Auto-connect

Connect your Notion workspace to search, update, and power workflows across tools

Supabase

Auto-connect

Manage databases, authentication, and storage

Cloudflare

Build websites and applications, and manage your Cloudflare account

Airtable

Bring your structured data to Claude

Lovable

Auto-connect

Build, iterate, inspect, and deploy Lovable apps
