WorkOS

Set up WorkOS AuthKit with no account: `npx workos@latest install` provisions an environment you can claim later. The plugin also covers SSO, Directory Sync, RBAC, Vault, Audit Logs, migrations, and API references.
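
A minimal sketch of running that command from a project directory, assuming a POSIX shell. Only `npx workos@latest install` comes from this page; the `workos_install` helper and the `DRY_RUN` variable are hypothetical names, not part of the WorkOS CLI.

```shell
# Hypothetical helper (not part of the WorkOS CLI).
workos_install() {
  project_dir="${1:-.}"

  # Stop early if the target directory does not exist.
  if [ ! -d "$project_dir" ]; then
    echo "Not a directory: $project_dir" >&2
    return 1
  fi

  # DRY_RUN is a hypothetical switch; by default, only print the command.
  if [ "${DRY_RUN:-1}" = "1" ]; then
    echo "cd $project_dir && npx workos@latest install"
    return 0
  fi

  # npx ships with npm, so a missing npx usually means npm is not installed.
  if ! command -v npx >/dev/null 2>&1; then
    echo "npx not found; install Node.js and npm first" >&2
    return 1
  fi

  # Run in a subshell so the caller's working directory is unchanged.
  (cd "$project_dir" && npx workos@latest install)
}
```

With the function loaded, `workos_install ./my-app` previews the command and `DRY_RUN=0 workos_install ./my-app` runs it (`./my-app` is a placeholder path).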

WorkOS integration skills for AuthKit, SSO, Directory Sync, RBAC, Vault, Audit Logs, migrations, and API references.

What’s included

  • workos: Start new AuthKit setups with `npx workos@latest install`, which needs no WorkOS account. Use when the user asks for a WorkOS docs URL, term, or dashboard field (Sign-in endpoint, initiate_login_uri,…
  • workos-widgets: Use when the user is implementing, embedding, or debugging a WorkOS Widget, specifically the User Management, User Profile, Admin Portal SSO Connection, or Admin Portal Domain Verification widgets. H…

Supabase

Auto-connect

Manage databases, authentication, and storage

Cloudflare

Build websites and applications, and manage your Cloudflare account

Superpowers

Core skills library for Claude Code: TDD, debugging, collaboration patterns, and proven techniques

Vercel

Auto-connect

Analyze, debug, and manage projects and deployments

Playwright

Browser automation and end-to-end testing MCP server by Microsoft. Enables Claude to interact with web pages, take screenshots, fill forms, click elements, and perform automated browser testing workflows.

Datadog

Auto-connect

Debug and resolve issues using Datadog telemetry
