WorkOS

Manage your WorkOS workspace from Claude

The official WorkOS connector lets you manage your WorkOS workspace from Claude in plain language, backed by the same API that powers the WorkOS Dashboard.

Ask Claude to look up an organization, audit a user's memberships, check an SSO connection, inspect a Directory Sync (SCIM) setup, review roles and permissions, or make changes, drawing on 300+ operations that span the WorkOS platform.

**What you can do**

- Query your data: organizations, users and memberships, SSO connections, Directory Sync directories and users, RBAC roles, permissions, and groups, audit logs and events, AuthKit applications, domains, webhooks, and more.

- Take action: create and update organizations, manage users and memberships, configure connections, and run other administrative operations.

- Discover what's available: Claude can list the supported operations and their inputs, then pick the right one for your request.

**Built for enterprise trust**

- Secure OAuth 2.0 authentication: Claude acts with your own WorkOS identity and permissions, never a shared API key, and only within a single environment.

- Destructive and billing-sensitive actions require explicit confirmation before they run.

- Admins can disable the connector or restrict it to read-only, and access is always scoped to what your role is allowed to do.

WorkOS is the enterprise-identity platform trusted by leading AI and SaaS companies for SSO, Directory Sync, AuthKit user management, RBAC, fine-grained authorization (FGA), Vault, and audit logging. This connector brings those administrative controls into Claude.

**Tools**

- `list_operations`
- `mutate`
- `query`
- `whoami`
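
As a rough illustration of how a client might invoke these four tools, the sketch below builds request messages. It assumes the connector is exposed over the Model Context Protocol (MCP), where a tool is invoked with a JSON-RPC 2.0 `tools/call` request. The `tool_call` helper is hypothetical.

```python
import itertools
import json
from typing import Any, Optional

# The four tool names listed for the connector.
TOOLS = frozenset({"list_operations", "mutate", "query", "whoami"})

_request_ids = itertools.count(1)  # gives each request a distinct id


def tool_call(name: str, arguments: Optional[dict[str, Any]] = None) -> str:
    """Serialize a `tools/call` request (assumption: the connector uses MCP)."""
    if name not in TOOLS:
        raise ValueError(f"unknown tool: {name}")
    return json.dumps({
        "jsonrpc": "2.0",
        "id": next(_request_ids),
        "method": "tools/call",
        "params": {"name": name, "arguments": arguments or {}},
    })


print(tool_call("whoami"))
print(tool_call("list_operations"))
```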

Only use plugins from developers you trust. Anthropic does not control which tools developers make available and cannot verify that they will work as intended or that they won’t change.

**Other plugins**

Atlassian

Auto-connect

Search, read and update Jira, Confluence, Bitbucket, Loom and other Atlassian apps with your existing Atlassian permissions.

By Atlassian

Superpowers

Core skills library for Claude Code: TDD, debugging, collaboration patterns, and proven techniques

Skills and hooks · obra/superpowers

Supabase

Auto-connect

Manage databases, authentication, and storage

By Supabase

Vercel

Auto-connect

Analyze, debug, and manage projects and deployments

By Vercel

Linear

Auto-connect

Manage issues, projects & team workflows in Linear

By Linear (Linear Orbit, Inc.)

Context7

Up-to-date docs for LLMs and AI code editors

By Context7
