World Monitor

Source-backed global intelligence in Claude: world news briefs, country risk, armed conflict, maritime chokepoints, natural hazards, and market snapshots from the World Monitor MCP server. The included skills keep sources, observation times, and data gaps visible in every answer.
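To show what it can mean for an answer to carry its sources, observation time, and data gaps, here is a minimal sketch. The Finding record, its fields, the render helper, and the sample values are hypothetical illustrations, not World Monitor's actual schema or data.

```python
from dataclasses import dataclass, field
from datetime import datetime, timezone


# Hypothetical record type; not World Monitor's schema.
@dataclass
class Finding:
    claim: str
    sources: list[str]
    observed_at: datetime
    gaps: list[str] = field(default_factory=list)


# Hypothetical helper: formats a finding and refuses to drop its provenance.
def render(finding: Finding) -> str:
    if not finding.sources:
        raise ValueError("a finding needs at least one source")
    if finding.observed_at.tzinfo is None:
        raise ValueError("the observation time must include a time zone")
    observed = finding.observed_at.astimezone(timezone.utc)
    # State explicitly when no gaps were reported instead of omitting the line.
    gaps = "; ".join(finding.gaps) or "none reported"
    return "\n".join([
        finding.claim,
        "Sources: " + ", ".join(finding.sources),
        "Observed: " + observed.isoformat(),
        "Data gaps: " + gaps,
    ])


# Placeholder values only, not real intelligence data.
example = Finding(
    claim="Placeholder claim",
    sources=["placeholder source"],
    observed_at=datetime(2000, 1, 1, 12, 0, tzinfo=timezone.utc),
    gaps=["no data for placeholder region"],
)
print(render(example))
```

Raising an error on a missing source or a time without a time zone is one way to keep provenance from being silently lost.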

Other plugins

Frontend Design

Frontend design skill for UI/UX implementation.

Superpowers

Core skills library for Claude Code: TDD, debugging, collaboration patterns, and proven techniques.

Code Review

Automated code review for pull requests, using multiple specialized agents and confidence-based scoring.
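Confidence-based scoring across several agents is sketched here: merge the issues each agent reports and drop anything under a threshold. The plugin scores each finding on a 0 to 100 confidence scale, and its default threshold is 80. The Issue record, the select_issues helper, and the agent labels are the example's own, not the plugin's implementation.

```python
from dataclasses import dataclass


# Hypothetical record for one issue reported by one review agent.
@dataclass(frozen=True)
class Issue:
    agent: str
    path: str
    line: int
    message: str
    confidence: int  # scale: 0 to 100


# Hypothetical helper; 80 is the plugin's default threshold.
def select_issues(issues: list[Issue], threshold: int = 80) -> list[Issue]:
    kept = [issue for issue in issues if issue.confidence >= threshold]
    # Most confident issues first.
    return sorted(kept, key=lambda issue: issue.confidence, reverse=True)


# Made-up reports.
reports = [
    Issue("bugs", "app.py", 10, "possible None dereference", 90),
    Issue("claude-md", "app.py", 10, "unclear variable name", 50),
    Issue("claude-md", "app.py", 42, "long function", 40),
    Issue("bugs", "db.py", 7, "query built by string concatenation", 95),
]
selected = select_issues(reports)
for issue in selected:
    print(issue.path, issue.line, issue.message)
```

A threshold like this trades recall for less noise: raising it hides more false positives but also more real issues.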

Context7

Upstash Context7 MCP server for up-to-date documentation lookup. Connects to Context7's hosted remote MCP server (https://mcp.context7.com/mcp) to pull version-specific documentation and code examples directly from source repositories into your LLM context. No local Node.js or npx is required. Authenticate with Context7 when prompted.
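As a rough illustration of why no local runtime is needed, this sketch builds a client configuration entry that names only a URL and no command to launch. The URL is the one given in the description. The mcpServers, type, and url keys are assumed from common MCP client configuration files, and the server name context7 is arbitrary; check your client's documentation for the exact format.

```python
import json

# Assumed layout for a remote MCP server entry; keys may differ by client.
config = {
    "mcpServers": {
        "context7": {  # arbitrary local name for the server
            "type": "http",  # assumed key and value for a remote transport
            "url": "https://mcp.context7.com/mcp",
        }
    }
}

# There is no "command" field, so the client has no local process to start.
config_text = json.dumps(config, indent=2)
print(config_text)
```

No credentials appear in the entry because authentication happens when the client prompts for it.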

Code Simplifier

Agent that simplifies and refines code for clarity, consistency, and maintainability while preserving functionality.
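A small hand-written example of the kind of change meant by simplifying code while preserving functionality. Both functions are hypothetical and are not output from the agent.

```python
# Hypothetical original: nested branches and a temporary variable.
def label_before(n: int) -> str:
    if n > 0:
        if n % 2 == 0:
            result = "positive even"
        else:
            result = "positive odd"
    else:
        result = "not positive"
    return result


# Hypothetical simplification: an early return removes the nesting.
def label_after(n: int) -> str:
    if n <= 0:
        return "not positive"
    return "positive even" if n % 2 == 0 else "positive odd"


# Spot-check that both versions agree on a range of inputs.
same_behavior = all(label_before(n) == label_after(n) for n in range(-50, 51))
print(same_behavior)  # True
```

Comparing old and new versions on sample inputs is evidence of preserved behavior, not a proof.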

Playwright

Browser automation and end-to-end testing MCP server by Microsoft. Lets Claude interact with web pages, take screenshots, fill forms, click elements, and run automated browser testing workflows.
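MCP clients invoke server capabilities with JSON-RPC 2.0 tools/call requests, so a browser workflow becomes a sequence of such messages. This minimal sketch only builds the messages and does not contact a server. The tool_call helper is hypothetical, and the tool names, their arguments, and the example URL are assumptions; a real client would discover the available tools with tools/list.

```python
import itertools
import json

# Each JSON-RPC request needs its own id so responses can be matched to it.
request_ids = itertools.count(1)


# Hypothetical helper that wraps a tool invocation in a tools/call request.
def tool_call(name: str, arguments: dict) -> dict:
    return {
        "jsonrpc": "2.0",
        "id": next(request_ids),
        "method": "tools/call",
        "params": {"name": name, "arguments": arguments},
    }


# Assumed tool names and arguments: open a page, then take a screenshot.
workflow = [
    tool_call("browser_navigate", {"url": "https://example.com"}),
    tool_call("browser_take_screenshot", {}),
]
for message in workflow:
    print(json.dumps(message))
```

A real session would also complete the MCP initialization handshake first and wait for each response before sending a step that depends on it.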