WP Repo Standard

Start a WordPress plugin from wordpress-plugin-boilerplate (/wp-repo-standard:new), bring an existing WordPress plugin or theme repo up to the boilerplate's standard (/wp-repo-standard:adopt), or get a plugin through WordPress.org review (/wp-repo-standard:submit). The standard covers automatic versioned releases, a deploy switch, linked issues, a protected main branch and WordPress skills for Claude.
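
A versioned WordPress release usually has to keep two values in step: the Version header in the main plugin file and the Stable tag in readme.txt. Here is a minimal sketch of that one step, assuming MAJOR.MINOR.PATCH versions and a patch bump on every release. The function names and sample files are hypothetical, and the boilerplate's own release workflow may work differently.

```python
import re


def bump_patch(version):
    # Assumption: versions are MAJOR.MINOR.PATCH and each release bumps PATCH.
    major, minor, patch = (int(part) for part in version.split("."))
    return f"{major}.{minor}.{patch + 1}"


def prepare_release(plugin_php, readme_txt):
    """Hypothetical helper: return (new version, plugin file, readme)."""
    # The Version header sits in the comment block of the main plugin file.
    header = re.search(
        r"^[ \t/*#@]*Version:[ \t]*(\d+\.\d+\.\d+)", plugin_php, re.MULTILINE
    )
    if header is None:
        raise ValueError("no Version header found in the plugin file")
    new_version = bump_patch(header.group(1))

    # Splice the new number over the old one, leaving the rest untouched.
    plugin_php = (
        plugin_php[: header.start(1)] + new_version + plugin_php[header.end(1) :]
    )

    # Point the readme's Stable tag at the same version.
    readme_txt, count = re.subn(
        r"^(Stable tag:[ \t]*)\S+",
        lambda match: match.group(1) + new_version,
        readme_txt,
        count=1,
        flags=re.MULTILINE,
    )
    if count == 0:
        raise ValueError("no Stable tag found in readme.txt")
    return new_version, plugin_php, readme_txt


# Hypothetical sample files for a plugin freshly set to 1.0.0.
PLUGIN = "<?php\n/**\n * Plugin Name: Example Plugin\n * Version: 1.0.0\n */\n"
README = "=== Example Plugin ===\nStable tag: 1.0.0\n"

version, plugin, readme = prepare_release(PLUGIN, README)
print(version)  # 1.0.1
```

Treating the plugin header as the single source of the number means a stale Stable tag is corrected on the next release instead of drifting further.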

What’s included

  • adopt: Bring an existing WordPress plugin or theme repo up to the wordpress-plugin-boilerplate standard. It adds ignore files, automatic versioned releases, a deploy workflow with an on/off switch, a linked-…
  • assets: Make or refresh a WordPress plugin's directory images in .wordpress-org/ - the icon, the banner and the screenshots that match readme.txt's captions - from a local site and headless Chrome, then ship…
  • new: Start a new WordPress plugin from wordpress-plugin-boilerplate. Renames everything, resets the version to 1.0.0, creates the GitHub repo, applies the protected-main settings, and pushes so the first r…
  • submit: Prepare a WordPress plugin or theme for the WordPress.org plugin or theme directory and see it through review. It audits the code, readme and package against what reviewers flag, runs the repo's pre-s…
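
To show what it means for screenshots to match readme.txt's captions, here is a minimal sketch of such a check. It relies on the WordPress.org convention that caption N under "== Screenshots ==" describes the file screenshot-N, and it assumes captions are numbered 1, 2, 3 in order and images are PNG or JPEG. The function names and sample data are hypothetical, not the plugin's own code.

```python
import re


def caption_numbers(readme):
    # Grab the text between "== Screenshots ==" and the next section (or the end).
    section = re.search(
        r"^== Screenshots ==[ \t]*$(.*?)(?=^== |\Z)",
        readme,
        re.MULTILINE | re.DOTALL,
    )
    if section is None:
        return set()
    # Assumption: captions are written "1. ...", "2. ..." in sequence.
    found = re.findall(r"^(\d+)\.\s", section.group(1), re.MULTILINE)
    return {int(number) for number in found}


def screenshot_numbers(filenames):
    # Assumption: only PNG and JPEG screenshots; icons and banners are skipped.
    matches = (re.fullmatch(r"screenshot-(\d+)\.(?:png|jpe?g)", f) for f in filenames)
    return {int(match.group(1)) for match in matches if match}


def compare_screenshots(readme, filenames):
    """Hypothetical helper: return (captions with no image, images with no caption)."""
    captions = caption_numbers(readme)
    images = screenshot_numbers(filenames)
    return sorted(captions - images), sorted(images - captions)


# Hypothetical sample readme and .wordpress-org/ listing.
README = """== Screenshots ==

1. The settings page.
2. The dashboard widget.

== Changelog ==
"""
FILES = [
    "icon-256x256.png",
    "banner-772x250.png",
    "screenshot-1.png",
    "screenshot-3.png",
]

missing, uncaptioned = compare_screenshots(README, FILES)
print(missing, uncaptioned)  # [2] [3]
```

Against a real repo, pass the contents of readme.txt and os.listdir(".wordpress-org"); two empty lists mean the captions and screenshots line up.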

Superpowers

Core skills library for Claude Code: TDD, debugging, collaboration patterns, and proven techniques

Supabase

Auto-connect

Manage databases, authentication, and storage

Cloudflare

Build websites and applications, and manage your Cloudflare account

Playwright

Browser automation and end-to-end testing MCP server by Microsoft. Lets Claude interact with web pages, take screenshots, fill forms, click elements, and run automated browser tests.

Atlassian

Auto-connect

Search, read and update Jira, Confluence, Bitbucket, Loom and other Atlassian apps with your existing Atlassian permissions.

Figma

Auto-connect

Generate diagrams and better code from Figma context
