Wrike

Manage, update and move work forward from Claude

Access your Wrike workspace directly from Claude to plan, prioritise, update, and track work. Turn chats into projects, tasks, and timelines your team can see and execute. Pull in meeting notes, assign owners, and set due dates, all without switching tools. Keep your team moving forward, right from Claude.

Tools

  • create_item_comment
  • get_item_comments
  • get_item_details
  • get_my_inbox
  • get_users
  • search_customitemtypes
  • search_item_customfields
  • search_items
  • search_users
  • search_workflows
  • get_approvals
  • search_approvals
  • create_project_folder_item
  • create_task_item
  • get_items_children
  • update_items
  • search_spaces
  • add_attachments_to_item
  • search_blueprints
  • create_item_from_blueprint
  • search_requestforms
  • get_requestform
  • prefill_requestform
  • submit_requestform
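
The tool names above all start with a verb, which gives a rough way to see which tools probably only read the workspace and which may change it. This is a minimal sketch, assuming that `get` and `search` tools are read-only and that any other verb may write. That rule is inferred from the names alone and is not confirmed by the listing. `READ_VERBS` and `split_by_access` are hypothetical names introduced for illustration.

```python
# Tool names copied from the listing, in their original order.
TOOLS = [
    "create_item_comment", "get_item_comments", "get_item_details",
    "get_my_inbox", "get_users", "search_customitemtypes",
    "search_item_customfields", "search_items", "search_users",
    "search_workflows", "get_approvals", "search_approvals",
    "create_project_folder_item", "create_task_item", "get_items_children",
    "update_items", "search_spaces", "add_attachments_to_item",
    "search_blueprints", "create_item_from_blueprint", "search_requestforms",
    "get_requestform", "prefill_requestform", "submit_requestform",
]

# Assumption: these verbs mean read-only; this is guessed from the names.
READ_VERBS = {"get", "search"}


def split_by_access(tools):
    """Hypothetical helper: return (likely_read_only, may_write) lists."""
    likely_read_only, may_write = [], []
    for name in tools:
        verb = name.split("_", 1)[0]  # text before the first underscore
        if verb in READ_VERBS:
            likely_read_only.append(name)
        else:
            # Any other verb is treated as a possible write.
            may_write.append(name)
    return likely_read_only, may_write


likely_read_only, may_write = split_by_access(TOOLS)
print(len(likely_read_only), len(may_write))  # prints "16 8"
```

Treating every unrecognised verb as a possible write is the cautious default: `prefill_requestform`, for example, lands in the second group even though its name does not say whether it changes anything.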

Only use plugins from developers you trust. Anthropic does not control which tools developers make available and cannot verify that they will work as intended or that they won’t change.

Atlassian

Auto-connect

Search, read and update Jira, Confluence, Bitbucket, Loom and other Atlassian apps with your existing Atlassian permissions.

By Atlassian

HubSpot

Auto-connect

CRM context for every answer, insight, and action

By HubSpot

Linear

Auto-connect

Manage issues, projects & team workflows in Linear

By Linear (Linear Orbit, Inc.)

Asana

Auto-connect

Connect to Asana to coordinate tasks, projects, and goals

By Asana

ClickUp

Auto-connect

Project management & collaboration for teams & agents

By ClickUp

monday.com

Auto-connect

monday.com project management & CRM for projects, tasks, portfolios, boards, workflows, milestones, dependencies, forms, dashboards, cross-project portfolio status, and critical paths.

By monday.com
