Writesonic
Anthropic verified

Other plugins
Frontend Design
Anthropic verified
Frontend design skill for UI/UX implementation
Superpowers
Anthropic verified
Core skills library for Claude Code: TDD, debugging, collaboration patterns, and proven techniques
Code Review
Anthropic verified
Automated code review for pull requests using multiple specialized agents with confidence-based scoring
Context7
Anthropic verified
Upstash Context7 MCP server for up-to-date documentation lookup. Connects to Context7's hosted remote MCP server (https://mcp.context7.com/mcp) to pull version-specific documentation and code examples directly from source repositories into your LLM context. No local Node.js or npx is required. Authenticate with Context7 when prompted.
Code Simplifier
Anthropic verified
Agent that simplifies and refines code for clarity, consistency, and maintainability while preserving functionality
Playwright
Anthropic verified
Browser automation and end-to-end testing MCP server by Microsoft. Enables Claude to interact with web pages, take screenshots, fill forms, click elements, and perform automated browser testing workflows.
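
The Context7 listing notes that the server is hosted remotely, so nothing needs to run locally. A minimal sketch of what that can look like in a client configuration follows. Only the URL comes from the listing. The "mcpServers", "type", and "url" keys, the "http" value, and the "context7" label are assumptions about the client's config format, and remote_server_entry is a hypothetical helper. This is not the plugin's own configuration.

```python
import json


def remote_server_entry(url):
    """Hypothetical helper: describe an MCP server that is reached over HTTP."""
    # Assumption: the client expects "type" and "url" keys for a remote server.
    # There is no local command to launch, so Node.js and npx are not involved.
    return {"type": "http", "url": url}


# Assumption: servers are grouped under "mcpServers"; "context7" is an arbitrary label.
config = {
    "mcpServers": {
        "context7": remote_server_entry("https://mcp.context7.com/mcp"),
    }
}

# Serialize the configuration as indented JSON.
config_json = json.dumps(config, indent=2)
print(config_json)
```

The sketch stores no credentials, since the listing says to authenticate with Context7 when prompted. Check the key names against your client's documentation before using them.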