Writing Skills

16 production writing-style skills for AI agents, packaged as portable SKILL.md files: 9 measurable frameworks (including plain language, ASD-STE100, AP journalism, GOV.UK, and Orwell's rules) and 7 character voices.
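
A measurable framework has rules that can be checked mechanically. A minimal sketch of one such check, a sentence-length cap in the style of ASD-STE100, follows. The function name, the default limit, and the naive sentence splitter are illustrative assumptions, not the plugin's own code.

```python
import re

# Assumed default, modeled on the ASD-STE100 cap for descriptive sentences.
MAX_WORDS = 25


def long_sentences(text: str, max_words: int = MAX_WORDS) -> list[str]:
    """Hypothetical helper: return the sentences longer than max_words words."""
    # Naive split on whitespace after ., ! or ?; abbreviations like "e.g." will fool it.
    sentences = re.split(r"(?<=[.!?])\s+", text.strip())
    return [s for s in sentences if len(s.split()) > max_words]


sample = "Close the valve. Then open the drain slowly and wait."
print(long_sentences(sample, max_words=5))
# ['Then open the drain slowly and wait.']
```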

Other plugins

Frontend Design

Frontend design skill for UI/UX implementation.

Superpowers

Core skills library for Claude Code: test-driven development (TDD), debugging, collaboration patterns, and proven techniques.

Code Review

Automated pull request review that uses multiple specialized agents with confidence-based scoring.
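
Confidence-based scoring is sketched here: each finding is independently scored on a 0 to 100 scale, and findings below the threshold (default 80) are dropped. The Finding type and the sample findings are hypothetical.

```python
from dataclasses import dataclass


@dataclass(frozen=True)
class Finding:
    """Hypothetical record for one issue reported by one review agent."""
    agent: str
    path: str
    line: int
    confidence: int  # scale: 0 to 100


def report(findings: list[Finding], threshold: int = 80) -> list[Finding]:
    """Filter out low-confidence findings (default threshold: 80)."""
    kept = [f for f in findings if f.confidence >= threshold]
    # Most confident findings first.
    return sorted(kept, key=lambda f: f.confidence, reverse=True)


# Made-up findings for illustration.
findings = [
    Finding("bugs", "app.py", 10, 90),
    Finding("style", "app.py", 10, 60),
    Finding("style", "util.py", 3, 40),
]
print([(f.agent, f.path, f.line) for f in report(findings)])
# [('bugs', 'app.py', 10)]
```

Raising the threshold trades missed issues for fewer false positives.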

Context7

Upstash Context7 MCP server for up-to-date documentation lookup. Connects to Context7's hosted remote MCP server (https://mcp.context7.com/mcp) to pull version-specific documentation and code examples directly from source repositories into your LLM context. No local Node.js or npx is required. Authenticate with Context7 when prompted.
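
A remote MCP server is addressed by URL rather than launched as a local command, which is why no Node.js or npx is needed. A minimal sketch of such a client entry follows, assuming the mcpServers layout of Claude Code's .mcp.json file with an HTTP transport. Only the URL comes from the listing; the server name and helper function are assumptions, and the plugin's shipped configuration may differ.

```python
import json


def remote_mcp_entry(name: str, url: str) -> dict:
    """Hypothetical helper: build a client config for one remote MCP server."""
    # Assumed layout (.mcp.json style): a transport type and a URL, with no local command.
    return {"mcpServers": {name: {"type": "http", "url": url}}}


# The name "context7" is an assumed label.
config = remote_mcp_entry("context7", "https://mcp.context7.com/mcp")
print(json.dumps(config, indent=2))
```

The entry holds no credentials, since authentication with Context7 happens when prompted.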

Code Simplifier

Agent that simplifies and refines code for clarity, consistency, and maintainability while preserving functionality.

Playwright

Browser automation and end-to-end testing MCP server by Microsoft. Enables Claude to interact with web pages, take screenshots, fill forms, click elements, and perform automated browser testing workflows.