Wyatt
Anthropic verified
Connect Claude to your Wyatt workspace to work with documents, tasks, context, and background agents.
Other plugins
Frontend Design
Anthropic verified
Frontend design skill for UI/UX implementation.
Superpowers
Anthropic verified
Core skills library for Claude Code: test-driven development (TDD), debugging, collaboration patterns, and proven techniques.
Code Review
Anthropic verified
Automated code review for pull requests using multiple specialized agents with confidence-based scoring.
Context7
Anthropic verified
Upstash Context7 MCP server for up-to-date documentation lookup. Connects to Context7's hosted remote MCP server (https://mcp.context7.com/mcp) to pull version-specific documentation and code examples directly from source repositories into your LLM context. No local Node.js or npx is required. Authenticate with Context7 when prompted.
Code Simplifier
Anthropic verified
Agent that simplifies and refines code for clarity, consistency, and maintainability while preserving functionality.
Playwright
Anthropic verified
Browser automation and end-to-end testing MCP server by Microsoft. Enables Claude to interact with web pages, take screenshots, fill forms, click elements, and perform automated browser testing workflows.
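
Context7 and Playwright are both MCP servers, but they may be reached in different ways. This minimal sketch contrasts a hosted server, addressed by URL, with a server launched as a local process. Only the Context7 URL comes from this listing. The "mcpServers" layout, the "type", "url", "command", and "args" keys, the server names, and the npx launch of @playwright/mcp are assumptions, and build_mcp_config is a hypothetical helper. The plugins' own configuration may differ.

```python
import json


def build_mcp_config():
    """Hypothetical helper: return an MCP client config as a dict."""
    # Assumption: the client reads an "mcpServers" map with these keys.
    return {
        "mcpServers": {
            # Hosted server: only a URL is given, so no local process is started.
            "context7": {
                "type": "http",
                "url": "https://mcp.context7.com/mcp",
            },
            # Assumption: Playwright is launched locally through npx
            # using the @playwright/mcp package.
            "playwright": {
                "command": "npx",
                "args": ["@playwright/mcp@latest"],
            },
        }
    }


if __name__ == "__main__":
    # Print the config as indented JSON.
    print(json.dumps(build_mcp_config(), indent=2))
```

Under these assumptions, the Context7 entry has no launch command, which matches its lack of a Node.js or npx requirement, while the Playwright entry depends on npx being installed locally.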