Wyndham Hotels and Resorts

Book thousands of hotels

With Wyndham Hotels & Resorts, you can plan your trip, discover new destinations, and compare hotels through natural conversation, all within Claude. Whether you're planning a family vacation, business stay, or road trip, you can explore your options first, then continue to Wyndham Hotels & Resorts to book directly.

Explore thousands of hotels in more than 95 countries, with trusted brands for every travel preference and budget: economy brands like Super 8®, Days Inn®, Microtel®, and Travelodge®; midscale brands like La Quinta®, Baymont®, Ramada®, and Wingate®; and upscale brands like Wyndham®, Wyndham Grand®, Dolce®, and Registry Collection Hotels®.

Describe what you want in your own words and get recommendations tailored to your needs. Search by destination, budget, travel dates, local attractions, and more. You can compare amenities and prices across the Wyndham Hotels & Resorts portfolio, from affordable hotels and airport stays to beach resorts, extended-stay options, pet-friendly rooms, and business accommodations.

You can also explore how to use and maximize your Wyndham Rewards® points for free and discounted nights around the world.

Try asking:

- Find a pet-friendly hotel near Great Smoky Mountains National Park under $175 per night.

- Compare family-friendly hotels in Orlando with free breakfast and a pool.

- Recommend a beach vacation in Mexico under $250 per night.

- Show me airport hotels near LAX for an early morning flight.

- Which Wyndham hotel near a beach in Europe gives me the best value for 100,000 Wyndham Rewards points?

- Plan a New England road trip with Wyndham hotels along the route.

Tools

- price_check
- read_guide
- render
- search

Only use plugins from developers you trust. Anthropic does not control which tools developers make available and cannot verify that they will work as intended or that they won’t change.

Other plugins

Booking.com

Find hotels, homes and more

Expedia

Plan travel: search flights and hotels with real-time prices and maps

Kiwi.com

Search flights in Claude

AccuWeather®

Hyper-local forecasts & alerts

lastminute.com

Search, compare and book flights, dynamic packages (flight + hotel) and hotels across global airlines and hotel suppliers.

SlickTrip

Search flights, hotels and seats, then get alerted the moment a price drops.
