X Ads - Automations.app

12 read-only X Ads (Twitter Ads) skills for campaign planning, delivery, creative, audiences, conversion tracking, attribution, and optimization.

What’s included

  • x-ads-attribution: Create a side-by-side ledger: dates, currency, event, date basis, click/view windows, models, coverage, deduplication, revenue, and maturity. Show X attributed conversions and observed site/CRM results…
  • x-ads-audience-review: Define a baseline and test one targeting lever at a time. Use X keywords as signals, not Google Search query match types. Treat follower look-alikes as similar audiences, not guaranteed followers. Rec…
  • x-ads-budget-pacing: Use actual spend and elapsed eligible days; project base-case end spend as average daily spend × remaining eligible days + to-date spend. Compare required daily spend with recent delivery and scenario…
  • x-ads-campaign-plan: Map the business outcome to a measurable result. For awareness, use CPM with reach/frequency where available; for traffic, use link clicks and downstream sessions; for sales, name the validated conversio…
  • x-ads-conversion-qa: Confirm the event name, account, intended trigger, and first/last observed occurrence from sanitized summaries. Compare confirmed business events with platform events over matched dates; check browser/…
  • x-ads-creative-brief: Extract a supported benefit, proof point, action, and offer terms from provided sources. Draft three distinct hooks with one CTA each; include sound-off captions for video and ensure the opening frames…
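
The projection in x-ads-budget-pacing is easy to check by hand. Here is a minimal sketch of that arithmetic, not the skill's own code. The names (Pacing, pace, budget, total_days) and the sample figures are hypothetical, and it assumes "required daily spend" means unspent budget divided by remaining eligible days.

```python
from dataclasses import dataclass


@dataclass(frozen=True)
class Pacing:
    """Hypothetical result type; all amounts share one currency."""
    average_daily: float
    projected_end: float
    required_daily: float


def pace(budget: float, spend_to_date: float,
         elapsed_days: int, total_days: int) -> Pacing:
    """Hypothetical helper; day counts cover eligible days only."""
    if not 0 < elapsed_days < total_days:
        raise ValueError("need at least one elapsed and one remaining day")
    remaining_days = total_days - elapsed_days
    average_daily = spend_to_date / elapsed_days
    # Base case: average daily spend x remaining eligible days + to-date spend.
    projected_end = average_daily * remaining_days + spend_to_date
    # Assumption: spread the unspent budget evenly; never go below zero.
    required_daily = max(budget - spend_to_date, 0.0) / remaining_days
    return Pacing(average_daily, projected_end, required_daily)


# Made-up figures: 800 of a 3,000 budget spent after 10 of 30 eligible days.
result = pace(budget=3000.0, spend_to_date=800.0, elapsed_days=10, total_days=30)
print(result)
# Pacing(average_daily=80.0, projected_end=2400.0, required_daily=110.0)
```

With these figures the campaign would finish 600 under budget, because it needs 110 per day and has averaged 80.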
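
The matched-date comparison in x-ads-conversion-qa could look roughly like the sketch here. It is not the skill's own code: the function name compare_events, the date-to-count input format, and the sample counts are all hypothetical, and it assumes both sources use the same time zone and event definition.

```python
from typing import Optional

# One row per matched date: (date, business, platform, difference, ratio).
Row = tuple[str, int, int, int, Optional[float]]


def compare_events(business: dict[str, int],
                   platform: dict[str, int]) -> tuple[list[Row], list[str]]:
    """Hypothetical helper; inputs are assumed to map ISO dates to counts."""
    rows: list[Row] = []
    # Compare only dates present in both sources.
    for day in sorted(business.keys() & platform.keys()):
        confirmed, reported = business[day], platform[day]
        # The ratio is undefined when no business events were confirmed.
        ratio = reported / confirmed if confirmed else None
        rows.append((day, confirmed, reported, reported - confirmed, ratio))
    # Dates present in only one source are listed, not treated as zero.
    unmatched = sorted(business.keys() ^ platform.keys())
    return rows, unmatched


# Made-up counts for illustration.
rows, unmatched = compare_events(
    business={"2024-01-01": 10, "2024-01-02": 8, "2024-01-03": 5},
    platform={"2024-01-01": 10, "2024-01-02": 16},
)
print(rows)       # [('2024-01-01', 10, 10, 0, 1.0), ('2024-01-02', 8, 16, 8, 2.0)]
print(unmatched)  # ['2024-01-03']
```

Keeping unmatched dates separate stops a missing export day from looking like lost conversions. A ratio near 2.0 may point to an event being counted twice, though the ratio alone does not prove it.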

Other plugins

Metricool Social Media Management

Use AI to schedule posts and to analyze and manage social media.

Windsor.ai

Report on Instagram, Meta Ads, Google Ads, Google Analytics, Google Search Console, Google Business Profile, YouTube, TikTok, LinkedIn, and 350+ sources, and manage ads and posts.

Small Business

Pre-built workflows to help you run and grow your small business. Supports most of the tools you already use. You approve every step that touches money or customers. Install it, then ask Claude to help you get onboarded.

Windsor.ai for Social Media

Analyze and post organic social content across Instagram, Facebook, TikTok, YouTube, LinkedIn, Threads, and Google Business Profile. Reply to comments and reviews, and update videos and listings.

Meta Ads Skills by PaidSync.ai

Ask about your Facebook and Instagram ads in plain words and get answers from your live Meta ad account through the bundled PaidSync connector. For example: "Audit my Meta ads," "Are my ads tired?", "Are my ad sets competing?", "Are my Meta pixel and Conversions API working?", "Where should my Facebook budget go?", "Why are my Facebook leads bad?", or "Build a Meta campaign." Every change is shown first and made only after you approve it. No access to connect? Paste an export, a screenshot, or a short brief and every skill still…

Reddit Ads Optimizer – Automations.app

Audit Reddit Ads, review community and keyword targeting, draft transparent Reddit ad creative, and diagnose Reddit Pixel, Conversions API, attribution, CPA, and budget pacing with nine read-only skills.