X Ads by Markifact

Create, manage, and report on X Ads in Claude. Markifact's X Ads (Twitter Ads) MCP server builds campaigns, ad groups, and ads (text, image, video, and carousel); manages budgets, targeting, and audiences; and pulls reports. Every change waits for your approval.
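
One way to picture that approval step is a gate that queues each change until a person accepts or rejects it. The following is a minimal sketch of the general pattern, not Markifact's implementation. Every name in it (`ApprovalGate`, `Request`, `get_report`, `set_budget`, `fake_execute`, and the parameters) is hypothetical, and it assumes that read-only requests such as reports run without approval.

```python
from dataclasses import dataclass, field
from typing import Callable

# Hypothetical action name; assumes read-only requests need no approval.
READ_ONLY_ACTIONS = {"get_report"}


@dataclass
class Request:
    """Hypothetical request: an action name plus its parameters."""
    action: str
    params: dict


@dataclass
class ApprovalGate:
    """Hypothetical gate that holds changes until they are approved."""
    execute: Callable[[Request], str]
    pending: dict = field(default_factory=dict)
    next_id: int = 1

    def submit(self, request: Request) -> str:
        # Read-only requests run immediately.
        if request.action in READ_ONLY_ACTIONS:
            return self.execute(request)
        # Anything else is treated as a change and queued under a ticket number.
        ticket = self.next_id
        self.next_id += 1
        self.pending[ticket] = request
        return f"pending #{ticket}"

    def resolve(self, ticket: int, approved: bool) -> str:
        # Removing the ticket ensures each change is decided only once.
        request = self.pending.pop(ticket)
        return self.execute(request) if approved else f"rejected #{ticket}"


executed = []


def fake_execute(request: Request) -> str:
    # Hypothetical stand-in for a real ads call; it only records the action.
    executed.append(request.action)
    return f"ran {request.action}"


gate = ApprovalGate(fake_execute)
print(gate.submit(Request("get_report", {"campaign": "demo"})))  # ran get_report
print(gate.submit(Request("set_budget", {"daily": 50})))  # pending #1
print(gate.resolve(1, approved=True))  # ran set_budget
```

Listing the read-only actions rather than the write actions means any unrecognized action defaults to waiting for approval.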

Other plugins

Frontend Design

Frontend design skill for UI/UX implementation

Superpowers

Core skills library for Claude Code: TDD, debugging, collaboration patterns, and proven techniques

Code Review

Automated code review for pull requests, using multiple specialized agents and confidence-based scoring

Context7

Upstash Context7 MCP server for up-to-date documentation lookup. Connects to Context7's hosted remote MCP server (https://mcp.context7.com/mcp) to pull version-specific documentation and code examples directly from source repositories into your LLM context. No local Node.js or npx is required. Authenticate with Context7 when prompted.

Code Simplifier

Agent that simplifies and refines code for clarity, consistency, and maintainability while preserving functionality

Playwright

Browser automation and end-to-end testing MCP server by Microsoft. Lets Claude interact with web pages, take screenshots, fill forms, click elements, and run automated browser tests.
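
Context7 and Playwright illustrate two ways a client can reach an MCP server: over a hosted URL or through a locally launched process. The sketch below builds one config entry of each kind. Only the Context7 URL comes from the listing. The `mcpServers` layout, the `type`, `url`, `command`, and `args` keys, and the `@playwright/mcp@latest` package launched through npx are assumptions to check against your client's documentation, and the two helper functions are hypothetical.

```python
import json


def remote_server(url: str) -> dict:
    # Hypothetical helper: a hosted server needs only its endpoint.
    # The "type" and "url" keys are assumed.
    return {"type": "http", "url": url}


def local_server(command: str, *args: str) -> dict:
    # Hypothetical helper: a local server is started as a child process.
    # The "command" and "args" keys are assumed.
    return {"command": command, "args": list(args)}


# Assumed top-level layout: server names mapped under "mcpServers".
config = {
    "mcpServers": {
        # URL taken from the Context7 listing.
        "context7": remote_server("https://mcp.context7.com/mcp"),
        # Assumed package name and launch method.
        "playwright": local_server("npx", "@playwright/mcp@latest"),
    }
}

# Serialize to JSON so it can be pasted into a client config file.
config_json = json.dumps(config, indent=2)
print(config_json)
```

The remote entry has no command to run, which is why Context7 needs no local Node.js or npx. Installing a plugin may set up its server for you, so a manual entry like this may be unnecessary.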