X Content Intelligence

Scrape X (Twitter) for insights, analyze community trends and tone, and generate matching content: posts, replies, and content calendars. Powered by Apify.

What’s included

  • x-content-generator: Generate X (Twitter) content based on community insights and trends. Use this skill when the user asks to "write a tweet", "create X content", "generate posts for X", "draft a thread", "write somethin…
  • x-insights: Scrape and analyze X (Twitter) content for insights. Use this skill when the user asks to "scrape X", "analyze tweets", "scan my X feed", "get X insights", "what's trending on X", "analyze this X comm…

Other plugins

Canva

Auto-connect

Search, create, autofill, and export Canva designs

Figma

Auto-connect

Generate diagrams and better code from Figma context

Shopify

Build, manage, and analyze your Shopify store

Frontend Design

Frontend design skill for UI/UX implementation

vidIQ

Research and create for YouTube, Instagram & TikTok

HubSpot

Auto-connect

CRM context for every answer, insight, and action
