Xata

Manage Xata projects, Postgres branches, schemas, data, and platform resources through the Xata MCP server.

What’s included

Xata (Connector): connects to api.xata.tech

Other plugins

Supabase (Auto-connect)

Manage databases, authentication, and storage

Cloudflare

Build websites and applications, and manage your Cloudflare account

Vercel (Auto-connect)

Analyze, debug, and manage projects and deployments

Netlify

Create, deploy, manage, and secure websites on Netlify

Datadog (Auto-connect)

Debug and resolve issues using Datadog telemetry

Notion (Auto-connect)

Connect your Notion workspace to search, update, and power workflows across tools
