Xero

Access your Xero financials from any conversation

Check your profit and loss (P&L), cash position, outstanding invoices, top customers, and more, directly from Claude. Xero surfaces real-time financial summaries with flexible date ranges, year-over-year comparisons, and links back to Xero for deeper analysis. Claude connects with read-only access. Any data it retrieves is used only to answer your questions and is never stored between sessions.
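
To show what a year-over-year comparison over a flexible date range involves, here is a minimal sketch. It assumes the comparison period is the same calendar dates one year earlier. The function names and revenue figures are hypothetical, and Xero may calculate its comparisons differently.

```python
from datetime import date
from decimal import Decimal
from typing import Optional, Tuple


def prior_year(day: date) -> date:
    """Hypothetical helper: the same calendar day one year earlier."""
    try:
        return day.replace(year=day.year - 1)
    except ValueError:
        # Feb 29 has no counterpart in a non-leap year, so fall back to Feb 28.
        return day.replace(year=day.year - 1, day=28)


def comparison_range(start: date, end: date) -> Tuple[date, date]:
    """Assumption: the comparison period is the range shifted back one year."""
    return prior_year(start), prior_year(end)


def yoy_change(current: Decimal, previous: Decimal) -> Optional[Decimal]:
    """Percentage change from previous to current; None if previous is zero."""
    if previous == 0:
        return None
    # abs() keeps the sign meaningful when the prior period was a loss.
    return (current - previous) / abs(previous) * 100


# Made-up revenue figures, for illustration only.
prev_start, prev_end = comparison_range(date(2024, 1, 1), date(2024, 2, 29))
change = yoy_change(Decimal("120000"), Decimal("100000"))
print(prev_start, prev_end, change)  # 2023-01-01 2023-02-28 20.0
```

Using Decimal instead of float avoids binary rounding error on currency amounts.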

Tools

  • get_financial_position
  • get_cash_position
  • get_profit_and_loss
  • get_top_customers_by_revenue
  • get_organisation_financial_year
  • get_organisation_info
  • get_aged_receivables
  • get_aged_payables
  • get_invoices
  • show_invoices_summary
  • get_contacts
  • get_bills
  • get_repeating_invoices
  • get_repeating_bills
  • get_tracking_categories
  • get_purchase_orders
  • get_chart_of_accounts
  • get_bank_account_transactions
  • get_1099_report_summary
  • get_connected_organisations
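
Every tool name above starts with get_ or show_, which is consistent with read-only access. The sketch below shows what a request to one of these tools might look like over the Model Context Protocol (MCP), where a client sends a JSON-RPC 2.0 tools/call message. The build_tool_call helper is the example's own, for illustration.

```python
import json

# Prefixes shared by all tool names in the list above.
READ_PREFIXES = ("get_", "show_")


def build_tool_call(request_id: int, name: str, arguments: dict) -> str:
    """Hypothetical helper: serialize an MCP-style tools/call request."""
    # Reject names that do not follow the read-style naming pattern.
    if not name.startswith(READ_PREFIXES):
        raise ValueError(f"refusing tool without a read-style name: {name}")
    return json.dumps({
        "jsonrpc": "2.0",
        "id": request_id,
        "method": "tools/call",
        "params": {"name": name, "arguments": arguments},
    })


request = build_tool_call(
    1,
    "get_invoices",
    {"include_line_items": True},
)
print(request)
```

The prefix check is only a client-side convenience. A name alone does not guarantee that a tool is read-only; that depends on the access the connection is granted.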

Only use plugins from developers you trust. Anthropic does not control which tools developers make available and cannot verify that they will work as intended or that they won’t change.
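
Because a plugin's tools can change, one possible safeguard is to compare the names currently offered against a list you reviewed earlier. This is a minimal sketch using set differences. The diff_tools helper and the new tool name create_invoice are hypothetical, and it assumes you have some way to obtain the current list of names.

```python
from typing import Dict, Iterable, List


def diff_tools(reviewed: Iterable[str], current: Iterable[str]) -> Dict[str, List[str]]:
    """Hypothetical helper: report tool names added or removed since review."""
    before, now = set(reviewed), set(current)
    return {
        "added": sorted(now - before),    # offered now, not reviewed earlier
        "removed": sorted(before - now),  # reviewed earlier, no longer offered
    }


reviewed = ["get_invoices", "get_bills", "get_contacts"]
# "create_invoice" is an invented name that stands in for an unreviewed tool.
current = ["get_invoices", "get_contacts", "create_invoice"]

changes = diff_tools(reviewed, current)
print(changes)  # {'added': ['create_invoice'], 'removed': ['get_bills']}
```

This catches added or removed names only, not a change in behavior behind an unchanged name.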

Other plugins

Stripe

Payment processing and financial infrastructure tools

By Stripe

[Retiring] Intuit QuickBooks

Retiring January 2027. Send QuickBooks invoices, estimates, and payment links; get reports, bills, customers, leads, payroll, benchmarks, and loans. Move to Intuit QuickBooks to keep working in Claude.

By Intuit QuickBooks

NetSuite

Connect Claude to NetSuite data for analysis & insights

By Oracle NetSuite

freee

Draft data, register it automatically, and analyze registered data across freee products

By freee K.K.

Ramp

Auto-connect

Analyze spend and handle expenses, bills and approvals in Ramp

By Ramp

Zoho Books

Zoho Books MCP for Smart Finance Ops

By Zoho
