XMemo

XMemo is the Memory OS for AI agents. Give Claude a user-owned memory it shares with your other AI tools, so you can switch AIs and keep everything: projects, decisions, preferences, and progress.

What’s included

  • XMemo: Connects to xmemo.dev

  • audit-progress: Audit implementation or project progress against the approved XMemo plan, checkpoint, decisions, and current evidence. Use when Claude must verify another agent's completion report, reconcile multi-ag…
  • brainstorm: Run a structured XMemo-grounded brainstorm that recalls prior goals, constraints, decisions, and failed approaches; generates distinct options; tests them; and converges on a user-approved direction.
  • checkpoint: Save one verified XMemo working checkpoint for the current project now, replacing the previous one, so the next session or agent can continue from an exact next action. Use when the user asks to check…
  • distill-session: Turn an important Claude conversation or work session into concise, retrieval-ready XMemo outcomes. Use when summarizing key points, preserving decisions and rationale, extracting TODOs and unresolved…
  • get-started: Get a new XMemo user from install to a useful first result in under a minute. Use when the user has just installed or connected XMemo, is new to it, asks what XMemo can do or how to start, or when an…
  • handoff-work: Prepare or receive a professional XMemo handoff between Claude sessions or compatible AI agents such as Claude, Codex, GitHub Copilot, or Kiro. Use when switching agents, transferring unfinished work,…
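
The checkpoint entry describes a simple rule: one verified checkpoint per project, with each save replacing the last. Here is a minimal in-memory sketch of that rule. Checkpoint, CheckpointStore, their fields, and the sample values are hypothetical names for illustration, not XMemo's API.

```python
from dataclasses import dataclass
from typing import Dict, Optional


@dataclass(frozen=True)
class Checkpoint:
    """Hypothetical record shape; XMemo's real schema may differ."""
    project: str
    next_action: str
    verified: bool


class CheckpointStore:
    """Hypothetical store that keeps at most one checkpoint per project."""

    def __init__(self) -> None:
        self._latest: Dict[str, Checkpoint] = {}

    def save(self, checkpoint: Checkpoint) -> None:
        # Reject unverified state so a later session does not resume from a guess.
        if not checkpoint.verified:
            raise ValueError("checkpoint must be verified")
        # Assigning to the project key replaces any previous checkpoint.
        self._latest[checkpoint.project] = checkpoint

    def next_action(self, project: str) -> Optional[str]:
        # Return where to resume, or None if the project has no checkpoint.
        checkpoint = self._latest.get(project)
        return checkpoint.next_action if checkpoint else None


store = CheckpointStore()
store.save(Checkpoint("demo", "write the parser", verified=True))
store.save(Checkpoint("demo", "add parser tests", verified=True))
print(store.next_action("demo"))  # prints "add parser tests"
```

Keeping only the latest checkpoint means the next session or agent never has to choose between competing next actions.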

  • PostToolBatch
  • PreCompact: Runs before a conversation is compacted
  • SessionEnd: Runs when a session ends
  • SessionStart: Runs when a session starts
  • Stop: Runs when Claude finishes responding
  • StopFailure
  • TaskCompleted
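
These names are Claude Code hook lifecycle events that a memory plugin can react to. The sketch below shows one way to route the four events described in the list to memory actions. Claude Code passes JSON context about the event to the hook handler, including a hook_event_name field. The route_event helper and the event-to-action mapping are this example's own, not XMemo's actual behavior.

```python
import json

# Example mapping: recall at the start, save before context can be lost.
ACTIONS = {
    "SessionStart": "recall",
    "PreCompact": "save",
    "Stop": "save",
    "SessionEnd": "save",
}


def route_event(payload: str) -> str:
    """Hypothetical helper: pick a memory action for a JSON event payload."""
    # The "hook_event_name" field holds the name of the event.
    event = json.loads(payload).get("hook_event_name", "")
    # Events without a mapping are ignored rather than treated as errors.
    return ACTIONS.get(event, "ignore")


print(route_event('{"hook_event_name": "PreCompact"}'))  # prints "save"
```
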

Other plugins

Notion

Auto-connect

Connect your Notion workspace to search, update, and power workflows across tools

Superpowers

Core skills library for Claude Code: TDD, debugging, collaboration patterns, and proven techniques

ElevenLabs

Manage your ElevenAgents voice agents in your chat

Granola

Auto-connect

The AI notepad for meetings, now in Claude. Ask about your notes, transcripts and meeting context.

Zoom for Claude

Auto-connect

Search, recap, and act on your Zoom meetings

monday.com

Auto-connect

monday.com project management & CRM for projects, tasks, portfolios, boards, workflows, milestones, dependencies, forms, dashboards, cross-project portfolio status, and critical paths.
