XO Medtech

Work your XO Medtech campaigns from your AI assistant: plan outreach, draft in your voice, run the daily to-do list, send approved contacts to your CRM, and check campaign health.

What’s included

  • Xo: Connects to mcp.xomedtech.com

  • campaign-health-check: Summarize how one XO Medtech campaign, or all of them, is doing (outreach progress, what is overdue, who replied and what to do next). Use when the user asks for a campaign status, pipeline or outreac…
  • daily-outreach-todo: Work through today's outreach to-do list for an XO Medtech campaign, one contact at a time. Use when the user asks what outreach is due, wants to work their sequence or follow-ups, or says they sent a…
  • draft-in-my-voice: Draft or redraft an outreach email or LinkedIn message for an XO Medtech contact using one of the user's saved voice prompts, or save a new voice prompt. Use when the user asks to write to a contact "…
  • plan-outreach-sequence: Pick a segment of companies and contacts in an XO Medtech campaign and draft their first outreach emails for review. Use when the user wants to start outreach on a campaign, plan who to contact next,…
  • push-approved-to-crm: Approve a contact's outreach email in XO Medtech and send the contact, their company and the email to the organization's connected CRM, with the user's confirmation at each step. Use when the user ask…

HubSpot

Auto-connect

CRM context for every answer, insight, and action

Small Business

Pre-built workflows to help you run and grow your small business. Supports most of the tools you already use. You approve every step that touches money or customers. Install it, then ask Claude to help you get onboarded.

monday.com

Auto-connect

monday.com project management & CRM for projects, tasks, portfolios, boards, workflows, milestones, dependencies, forms, dashboards, cross-project portfolio status, and critical paths.

Atlassian

Auto-connect

Search, read and update Jira, Confluence, Bitbucket, Loom and other Atlassian apps with your existing Atlassian permissions.

Shopify

Build, manage, and analyze your Shopify store

Linear

Auto-connect

Manage issues, projects & team workflows in Linear
