Xsolla AI Toolkit

A toolkit of Xsolla agent skills: guided, end-to-end workflows that call Xsolla REST APIs directly and cover merchant setup, catalog design, Login/NewID, Pay Station, webhooks, storefront builds, and shop branding.

What’s included

  • Xsolla Docs: Connects to xsolla.mcp.kapa.ai

  • catalog-design: Configures the Xsolla catalog for a game and wires the full sell-side flow: virtual items, virtual currency and its packages, bundles, game key packages, item groups, regional pricing and regional sal…
  • headless-checkout-integration: Integrates Xsolla Headless Checkout, a fully customizable, client-controlled payment UI built on the @xsolla/pay-station-sdk JavaScript SDK, where card data stays isolated in secure iframes and payme…
  • login-setup: Integrates Xsolla Login (a.k.a. NewID), the player identity layer that issues JWTs for the Store, Pay Station, webhooks, and the partner's own backend. Covers Publisher Account configuration (OAuth 2…
  • login-styling: Applies a custom visual style / theme / brand to the Xsolla Login widget (Login Widget 2.0, `@xsolla/login-sdk`), covering the sign-in, sign-up, and password-reset screens. Primary path is API-based: upload a…
  • merchant-setup: Guide for setting up a new Xsolla merchant account and obtaining API credentials. Use this skill whenever a user needs to create an Xsolla Publisher Account, get API keys, understand the difference be…
  • production: Takes an Xsolla headless shop from sandbox to live production payments: licensing agreement, tax interview, flipping sandbox flags / token mode, deploying a public HTTPS storefront + webhooks, and a…
  • shop-setup: Orchestrator and entry point for building a complete Xsolla Headless Shop, an AI-assembled storefront from Login + Store API + Headless Checkout SDK. START HERE for any request to build a shop end-to…
  • webhooks-impl: Implements and validates the backend that receives Xsolla webhooks for a headless web shop: server-to-server notifications for user_validation, payment / order_paid, refund / order_canceled, and subs…
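
To make the webhooks-impl entry concrete, here is a minimal sketch of what such a backend might do: verify a notification, validate users, and record each payment or refund event once. Only the notification names come from the listing. The signature scheme (SHA-1 of the raw body plus a secret key, sent as `Authorization: Signature <hex>`), the payload fields (`notification_type`, `user.id`, `transaction.id`, `order.id`), the status codes, and the error strings are assumptions to check against the Xsolla docs. The helpers `sign` and `handle_webhook` are hypothetical and are not the skill's actual code.

```python
import hashlib
import hmac
import json

# Assumption: the payload object that carries the unique id for each event type.
ID_FIELD = {
    "payment": "transaction",
    "refund": "transaction",
    "order_paid": "order",
    "order_canceled": "order",
}


def sign(raw_body: bytes, secret: str) -> str:
    """Hypothetical helper. Assumed scheme: hex SHA-1 of body + secret key."""
    return hashlib.sha1(raw_body + secret.encode("utf-8")).hexdigest()


def handle_webhook(
    raw_body: bytes,
    authorization: str,
    secret: str,
    known_users: set,
    recorded: dict,
) -> tuple:
    """Hypothetical handler that returns (HTTP status, error code)."""
    # Assumed header format. Compare in constant time, before parsing the body.
    expected = "Signature " + sign(raw_body, secret)
    if not hmac.compare_digest(authorization.encode("utf-8"), expected.encode("utf-8")):
        return 400, "INVALID_SIGNATURE"  # assumed status and error string

    event = json.loads(raw_body)
    kind = event["notification_type"]  # assumed field name

    if kind == "user_validation":
        if str(event["user"]["id"]) not in known_users:
            return 400, "INVALID_USER"  # assumed status and error string
        return 204, ""

    if kind in ID_FIELD:
        key = (kind, str(event[ID_FIELD[kind]]["id"]))
        # setdefault keeps the first copy, so a redelivered event is not stored twice.
        recorded.setdefault(key, event)

    # Other correctly signed types are acknowledged without being recorded.
    return 204, ""
```

The signature is computed over the raw bytes because re-serializing parsed JSON can change whitespace or key order and break the match. The in-memory `recorded` dict stands in for durable storage, such as a table with a unique constraint on the event type and id.
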

Other plugins

Atlassian

Auto-connect

Search, read and update Jira, Confluence, Bitbucket, Loom and other Atlassian apps with your existing Atlassian permissions.

Superpowers

Core skills library for Claude Code: test-driven development (TDD), debugging, collaboration patterns, and proven techniques.

Supabase

Auto-connect

Manage databases, authentication, and storage.

Linear

Auto-connect

Manage issues, projects, and team workflows in Linear.

Cloudflare

Build websites and applications, and manage your Cloudflare account.

Playwright

Browser automation and end-to-end testing MCP server by Microsoft. Enables Claude to interact with web pages, take screenshots, fill forms, click elements, and perform automated browser testing workflows.
