xTiles

Projects that keep Claude in context

Turn any conversation into a living xTiles project that keeps the next move, decisions, risks, and open questions up to date. Pull any project back into the chat with its current state, so the next conversation starts where the work left off.

Tools

  • xtiles_create_project_from_markdown
  • xtiles_create_tasks
  • xtiles_create_tiles_from_markdown_by_view
  • xtiles_create_tiles_from_markdown_in_my_planner
  • xtiles_create_tiles_from_markdown_in_project_planner
  • xtiles_create_tiles_from_markdown_in_view
  • xtiles_create_view_from_markdown
  • xtiles_delete_tasks
  • xtiles_get_collection_content
  • xtiles_get_current_user
  • xtiles_get_page_layout
  • xtiles_get_planner_content
  • xtiles_get_project_content
  • xtiles_get_task
  • xtiles_get_user_timezone
  • xtiles_get_view_content
  • xtiles_get_view_content_with_project
  • xtiles_get_workflow
  • xtiles_list_projects
  • xtiles_list_tasks
  • xtiles_list_workflows
  • xtiles_search_projects
  • xtiles_search_users
  • xtiles_update_task

Only use plugins from developers you trust. Anthropic does not control which tools developers make available and cannot verify that they will work as intended or that they won’t change.

Other plugins

Wispr Flow

Auto-connect

Your meetings, notes, and tasks from Wispr Flow, now available as native context for Claude.

By Wispr Flow

Notion

Auto-connect

Connect your Notion workspace to search it, update it, and power workflows across tools.

By Notion

Atlassian

Auto-connect

Search, read, and update Jira, Confluence, Bitbucket, Loom, and other Atlassian apps with your existing Atlassian permissions.

By Atlassian

HubSpot

Auto-connect

CRM context for every answer, insight, and action.

By HubSpot

Linear

Auto-connect

Manage issues, projects, and team workflows in Linear.

By Linear (Linear Orbit, Inc.)

Granola

Auto-connect

The AI notepad for meetings, now in Claude. Ask about your notes, transcripts, and meeting context.

By Granola
