Xweather API & Maps

Covers the Xweather Weather API, Raster Maps, MapsGL, and Webhooks. Build and run Weather API request URLs, generate static map images and tile URLs, work with the MapsGL SDKs for JavaScript, Apple platforms, and Android, and set up push data delivery.

Other plugins

Frontend Design

Frontend design skill for UI/UX implementation.

Superpowers

Core skills library for Claude Code: test-driven development (TDD), debugging, collaboration patterns, and proven techniques.

Code Review

Automated code review for pull requests, using multiple specialized agents and confidence-based scoring.

Context7

Upstash Context7 MCP server for up-to-date documentation lookup. Connects to Context7's hosted remote MCP server (https://mcp.context7.com/mcp) to pull version-specific documentation and code examples directly from source repositories into your LLM context. No local Node.js or npx is required. Authenticate with Context7 when prompted.

Code Simplifier

Agent that simplifies and refines code for clarity, consistency, and maintainability while preserving its functionality.

Playwright

Browser automation and end-to-end testing MCP server by Microsoft. Enables Claude to interact with web pages, take screenshots, fill forms, click elements, and perform automated browser testing workflows.