Yardi Deal Manager

Surface commercial leasing pipeline insights from Yardi Deal Manager

Connect your Yardi Deal Manager data to Claude and query it conversationally. Ask about deals, tenants, properties, vacancies and CRM records, and get clear answers instantly. The plugin is built for leasing teams, brokers, asset managers and property owners who need timely, reliable insights to make confident decisions. All interactions operate within the security and governance controls of your existing Yardi configuration.

Tools

  • dm_deals_get_active_deals
  • dm_deals_get_deal_activities
  • dm_deals_get_deal_economics
  • dm_deals_get_deal_id
  • dm_deals_get_deal_information
  • dm_deals_get_deal_stage_history
  • dm_object_get_object_detail
  • dm_pendingtask_get_pending_tasks
  • dm_proposals_get_proposal_comparison
  • dm_proposals_get_proposals
  • dm_reports_get_activity_report
  • dm_reports_get_leasing_activity_report
  • dm_reports_get_leasing_expiry_report
  • dm_tenant_get_tenants
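
The tool names above appear to share one pattern, dm_<area>_<verb>_<resource>, which makes it easy to see what each area of Deal Manager exposes. The minimal sketch below groups the listed names by area. The pattern is an assumption inferred from the names alone, not a documented Yardi convention, and `TOOLS` and `group_tools` are hypothetical names used only for illustration. The code parses strings and does not call any tool.

```python
from collections import defaultdict

# Tool names copied from the listing (TOOLS is a hypothetical name).
TOOLS = [
    "dm_deals_get_active_deals",
    "dm_deals_get_deal_activities",
    "dm_deals_get_deal_economics",
    "dm_deals_get_deal_id",
    "dm_deals_get_deal_information",
    "dm_deals_get_deal_stage_history",
    "dm_object_get_object_detail",
    "dm_pendingtask_get_pending_tasks",
    "dm_proposals_get_proposal_comparison",
    "dm_proposals_get_proposals",
    "dm_reports_get_activity_report",
    "dm_reports_get_leasing_activity_report",
    "dm_reports_get_leasing_expiry_report",
    "dm_tenant_get_tenants",
]


def group_tools(names):
    """Hypothetical helper: map each area to its (verb, resource) pairs."""
    groups = defaultdict(list)
    for name in names:
        # Assumption: names follow dm_<area>_<verb>_<resource>.
        # Split at most three times so the resource keeps its underscores.
        _prefix, area, verb, resource = name.split("_", 3)
        groups[area].append((verb, resource))
    return dict(groups)


# Print one line per area with the resources it covers.
for area, entries in group_tools(TOOLS).items():
    print(f"{area}: {', '.join(resource for _, resource in entries)}")
```

Under that assumption, the 14 tools fall into six areas, with deals the largest at six tools. Every name uses the verb "get", which suggests retrieval operations, though a name alone does not confirm how a tool behaves.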

Only use plugins from developers you trust. Anthropic does not control which tools developers make available and cannot verify that they will work as intended or that they won’t change.

Other plugins

Shopify

Build, manage, and analyze your Shopify store

By Shopify

HubSpot

Auto-connect

CRM context for every answer, insight, and action

By HubSpot

monday.com

Auto-connect

Project management and CRM in monday.com, covering projects, tasks, portfolios, boards, workflows, milestones, dependencies, forms, dashboards, cross-project portfolio status, and critical paths.

By monday.com

[Retiring] Intuit QuickBooks

Retiring January 2027. Send QuickBooks invoices, estimates, and payment links; get reports, bills, customers, leads, payroll, benchmarks, and loans. Move to Intuit QuickBooks to keep working in Claude.

By Intuit QuickBooks

Apollo.io

Auto-connect

Find leads by hiring and funding signals, enrich contacts, and manage outreach sequences

By Apollo.io

Hostinger Connector

Manage your Hostinger services via Claude: deploy websites, launch eCommerce stores, configure domains and DNS, control VPS servers, run email marketing campaigns, and manage your subscriptions.

By Hostinger
