Yardi Matrix

Real estate market intelligence from Yardi Matrix

Ask straightforward questions about properties, markets and portfolios, and get answers from Yardi Matrix data. Search properties by location, owner or risk profile; pull rent trends and occupancy metrics; benchmark portfolios against their markets; surface distressed assets and acquisition opportunities; and generate data-rich market intelligence reports. Yardi Matrix is designed for analysts, investors and asset managers who need fast access to reliable real estate data to make informed decisions.
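
To give a sense of what benchmarking a portfolio against its markets can involve, here is a minimal sketch, assuming a unit-weighted occupancy comparison. It is not Yardi Matrix's methodology: the Holding type, the occupancy_gap function, the weighting scheme and all figures are hypothetical.

```python
from dataclasses import dataclass


# Hypothetical record type; not a Yardi Matrix schema.
@dataclass(frozen=True)
class Holding:
    market: str
    units: int
    occupancy: float  # fraction of units occupied, from 0.0 to 1.0


def occupancy_gap(holdings: list[Holding], market_occupancy: dict[str, float]) -> float:
    """Return portfolio occupancy minus a benchmark with the same market mix.

    Assumption: both sides are weighted by the portfolio's unit counts.
    """
    total_units = sum(h.units for h in holdings)
    if total_units == 0:
        raise ValueError("portfolio has no units")
    portfolio = sum(h.units * h.occupancy for h in holdings) / total_units
    benchmark = sum(h.units * market_occupancy[h.market] for h in holdings) / total_units
    return portfolio - benchmark


# Made-up figures for illustration only.
holdings = [Holding("Market A", 200, 0.95), Holding("Market B", 100, 0.89)]
market_occupancy = {"Market A": 0.93, "Market B": 0.92}

gap = occupancy_gap(holdings, market_occupancy)
print(f"{gap * 100:+.2f} percentage points")  # +0.33 percentage points
```

Weighting the benchmark by the portfolio's own unit mix keeps the comparison like for like, so the gap reflects performance within each market rather than which markets the portfolio happens to be in.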

Tools

  • get_dataset_summary
  • validate_data_quality
  • get_schema_info
  • get_query_guidance
  • search_data_types
  • get_property_ids
  • search_properties
  • search_by_owner
  • fetch_property_unit_mix
  • fetch_property_demographics
  • fetch_financial_forecast
  • find_distressed_assets
  • calculate_risk_scores
  • loan_maturity_analysis
  • market_analysis
  • portfolio_market_comparison
  • best_demonstrated_practice
  • Portfolio_Performance_Benchmark_Comparison
  • Rent_Growth_Submarket_Comparison
  • Role_1_Distressed_Asset
  • Role_1_GSE_Loan_Watch
  • Role_1_Late_Cycle_Construction
  • Role_1_Low_DSCR_Identifier
  • Role_1_Maturing_Loans_Next_2yr

Only use plugins from developers you trust. Anthropic does not control which tools developers make available and cannot verify that they will work as intended or that they won’t change.

AppFolio Realm-X

Operate your portfolio directly from Claude

By AppFolio, Inc.

Yardi Virtuoso

Real-time Yardi data & insights

By Yardi

Cotality

Access Cotality’s property and location intelligence

By Cotality

Yardi Deal Manager

Surface commercial leasing pipeline insights from Yardi Deal Manager

By Yardi

Google Drive

Search, read, and upload files instantly

By Google

Gmail

Draft replies, summarize threads, & search your inbox

By Google
