Yardi Virtuoso

Real-time Yardi data & insights

Yardi Virtuoso provides secure, real-time access to Yardi data and tools through Claude. It lets investment, property, and asset management professionals query financial models, predictive maintenance insights, market analysis, and portfolio data in natural language. Users can ask complex operational questions, explore strategic scenarios, and run analyses without extracting data manually, with answers grounded in accurate, enterprise-grade Yardi data.

Tools

  • rfm_connectai_create_work_order
  • rfm_connectai_search_work_orders
  • rfm_workorder_mark_work_order_as_complete
  • vn_mcpframework_get_autocomplete
  • vn_mcpframework_list_autocomplete_types
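
As a rough illustration of how a client might invoke one of these tools, here is a minimal sketch. It assumes the plugin exposes them over the Model Context Protocol (MCP), as the vn_mcpframework prefix suggests, where a tool is invoked with a JSON-RPC 2.0 "tools/call" request. Only the tool names come from this listing. The helper build_tool_call is hypothetical, and the argument schemas are not documented here, so the empty arguments object is a placeholder.

```python
import json

# Tool names as published in the listing.
TOOLS = {
    "rfm_connectai_create_work_order",
    "rfm_connectai_search_work_orders",
    "rfm_workorder_mark_work_order_as_complete",
    "vn_mcpframework_get_autocomplete",
    "vn_mcpframework_list_autocomplete_types",
}


def build_tool_call(request_id, name, arguments):
    """Hypothetical helper: serialize an MCP-style tools/call request.

    Assumption: the plugin speaks MCP (JSON-RPC 2.0). This only builds
    the message; it does not send it or validate the arguments.
    """
    if name not in TOOLS:
        # Reject names that are not in the published tool list.
        raise ValueError(f"unknown tool: {name}")
    return json.dumps({
        "jsonrpc": "2.0",
        "id": request_id,
        "method": "tools/call",
        "params": {"name": name, "arguments": arguments},
    })


# Placeholder: the real argument schema is unknown, so none are passed.
request = build_tool_call(1, "vn_mcpframework_list_autocomplete_types", {})
print(request)
```

In MCP, a client would normally discover tool names and their input schemas with a "tools/list" request rather than hard-coding them, since the available tools can change.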

Only use plugins from developers you trust. Anthropic does not control which tools developers make available and cannot verify that they will work as intended or that they won’t change.

Other plugins

Atlassian

Auto-connect

Search, read and update Jira, Confluence, Bitbucket, Loom and other Atlassian apps with your existing Atlassian permissions.

By Atlassian

HubSpot

Auto-connect

CRM context for every answer, insight, and action

By HubSpot

Linear

Auto-connect

Manage issues, projects & team workflows in Linear

By Linear (Linear Orbit, Inc.)

Asana

Auto-connect

Connect to Asana to coordinate tasks, projects, and goals

By Asana

ClickUp

Auto-connect

Project management & collaboration for teams & agents

By ClickUp

monday.com

Auto-connect

monday.com project management & CRM for projects, tasks, portfolios, boards, workflows, milestones, dependencies, forms, dashboards, cross-project portfolio status, and critical paths.

By monday.com
