Yelp

Discover and connect with local services, restaurants, and nearby businesses

Discover and connect with local service professionals, restaurants, and other nearby businesses.

Search for any local business need and view results powered by Yelp. Results feature Yelp photos, ratings, reviews, business information, service professional response times, and more, so you can connect with the local businesses that meet your needs. For service professionals, you can request a quote by choosing a service and answering project questions. For supported restaurants, you can check reservation availability and book a table on Yelp. You can also open business pages on Yelp for more detailed information, reviews, hours, menus, and photos.

Use it for everyday local needs, from finding a contractor or auto repair shop to discovering a restaurant and making plans.

Tools

  • yelp_search_local_businesses

Only use plugins from developers you trust. Anthropic does not control which tools developers make available and cannot verify that they will work as intended or that they won’t change.

Wispr Flow

Auto-connect

Your meetings, notes, and tasks from Wispr Flow, now available as native context for Claude.

By Wispr Flow

Notion

Auto-connect

Connect your Notion workspace to search, update, and power workflows across tools

By Notion

Atlassian

Auto-connect

Search, read, and update Jira, Confluence, Bitbucket, Loom, and other Atlassian apps with your existing Atlassian permissions.

By Atlassian

Shopify

Build, manage, and analyze your Shopify store

By Shopify

HubSpot

Auto-connect

CRM context for every answer, insight, and action

By HubSpot

Linear

Auto-connect

Manage issues, projects, and team workflows in Linear

By Linear (Linear Orbit, Inc.)
