You.com Agent Skills

You.com skills for search, contents, research, finance, and integration discovery, with guidance on MCP, ARD, API-key and OAuth authentication, and MPP/x402 payments.

  • Installs: 1,593

You.com agent skills for web search, research with citations, and content extraction. Includes guided integrations for Vercel AI SDK, Claude Agent SDK, OpenAI Agents SDK, crewAI, LangChain, Microsoft Teams.ai, direct REST API calls, and a bash CLI.

Other plugins

Frontend Design

Frontend design skill for UI/UX implementation

Superpowers

Core skills library for Claude Code: TDD, debugging, collaboration patterns, and proven techniques

Code Review

Automated code review for pull requests using multiple specialized agents with confidence-based scoring

Context7

Upstash Context7 MCP server for up-to-date documentation lookup. Connects to Context7's hosted remote MCP server (https://mcp.context7.com/mcp) to pull version-specific documentation and code examples directly from source repositories into your LLM context. No local Node.js or npx is required. Authenticate with Context7 when prompted.

Code Simplifier

Agent that simplifies and refines code for clarity, consistency, and maintainability while preserving functionality

Playwright

Browser automation and end-to-end testing MCP server by Microsoft. Enables Claude to interact with web pages, take screenshots, fill forms, click elements, and perform automated browser testing workflows.
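Context7 and Playwright are both MCP servers, and a client entry for a hosted server looks different from one for a locally launched server. The sketch below prints one of each. Only the Context7 URL comes from this page; the mcpServers layout (as in a Claude Code .mcp.json file), the server names, running Playwright locally through npx, and the @playwright/mcp package name are assumptions and may not match what the plugins themselves configure.

```python
import json


def mcp_config() -> dict:
    """Hypothetical helper: return client entries for two MCP servers."""
    # Assumption: the client reads a top-level "mcpServers" mapping.
    return {
        "mcpServers": {
            # Remote server: the client only needs a transport type and a URL.
            "context7": {
                "type": "http",
                "url": "https://mcp.context7.com/mcp",
            },
            # Local server: the client starts a process itself.
            # Assumption: launched with npx from the @playwright/mcp package.
            "playwright": {
                "command": "npx",
                "args": ["@playwright/mcp@latest"],
            },
        }
    }


print(json.dumps(mcp_config(), indent=2))
```

The Context7 entry has no command to run, which is why it needs no local Node.js or npx.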