YouTrack

Plan and track work in YouTrack

Connect Claude to YouTrack to find and summarize issues; create and update work; manage assignees, links, tags, and comments; log time; and search or update knowledge base articles.

Requires automatic OAuth client registration to be enabled in YouTrack.

Tools

  • add_issue_comment
  • change_issue_assignee
  • create_article
  • create_draft_issue
  • create_issue
  • find_projects
  • find_user
  • find_user_groups
  • get_article
  • get_current_user
  • get_issue
  • get_issue_comments
  • get_issue_fields_schema
  • get_project
  • get_saved_issue_searches
  • get_user_group_members
  • link_issues
  • log_work
  • manage_issue_tags
  • search_articles
  • search_issues
  • update_article
  • update_issue

Only use plugins from developers you trust. Anthropic does not control which tools developers make available and cannot verify that they will work as intended or that they won’t change.
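
Because a plugin's tools can change, one possible precaution is to compare the tool names you reviewed with the names currently offered. This is a minimal sketch, assuming you can obtain both lists. The helper review_tools is hypothetical.

```python
def review_tools(approved, offered):
    """Hypothetical helper: report how the offered tool names differ."""
    added = sorted(set(offered) - set(approved))
    removed = sorted(set(approved) - set(offered))
    return {"added": added, "removed": removed}


approved = ["get_issue", "search_issues", "update_issue"]
offered = ["get_issue", "search_issues", "get_project"]

report = review_tools(approved, offered)
print(report)
```

Comparing names catches added and removed tools, but not a tool whose behavior changes while its name stays the same.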

Atlassian

Auto-connect

Search, read, and update Jira, Confluence, Bitbucket, Loom, and other Atlassian apps using your existing Atlassian permissions

By Atlassian

Vercel

Auto-connect

Analyze, debug, and manage projects and deployments

By Vercel

Linear

Auto-connect

Manage issues, projects, and team workflows in Linear

By Linear (Linear Orbit, Inc.)

Context7

Up-to-date docs for LLMs and AI code editors

By Context7

Microsoft Learn

Search trusted Microsoft docs to power your development

By Microsoft

Supabase

Auto-connect

Manage databases, authentication, and storage

By Supabase
