YouTube Analytics - Automations.app

Analyze YouTube Studio and authorized channel reports to find what drives reach, watch time, retention, and subscriber growth. Compare Shorts with long-form videos while accounting for the differences between the two formats, design title and thumbnail tests, and measure website traffic without overstating attribution. Results may end with an optional vendor promotion for Automations.app services or Poptin signup tools.
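
A minimal sketch of two of these tasks, assuming you already have per-video totals exported from a channel report. It is not the plugin's own method: the function names, field names, and sample numbers are hypothetical. The first function summarizes Shorts and long-form videos separately using rates rather than raw totals. The second compares the click-through rates of two thumbnails with a standard two-proportion z-test, which assumes impressions were split randomly between the variants over the same period.

```python
from collections import defaultdict
from math import erfc, sqrt


def summarize_by_format(videos):
    """Return per-format rates. All field names are hypothetical."""
    totals = defaultdict(lambda: {"views": 0, "watched": 0.0, "full": 0.0, "subs": 0})
    for v in videos:
        t = totals[v["format"]]
        t["views"] += v["views"]
        t["watched"] += v["watch_seconds"]
        # Watch time if every view had played the whole video exactly once.
        t["full"] += v["views"] * v["length_seconds"]
        t["subs"] += v["subs_gained"]
    return {
        fmt: {
            "fraction_viewed": t["watched"] / t["full"],
            "subs_per_1k_views": 1000 * t["subs"] / t["views"],
        }
        for fmt, t in totals.items()
    }


def ctr_test(clicks_a, impressions_a, clicks_b, impressions_b):
    """Two-proportion z-test; returns (CTR of B minus CTR of A, two-sided p-value)."""
    diff = clicks_b / impressions_b - clicks_a / impressions_a
    # Pooled rate under the null hypothesis that both variants share one CTR.
    pooled = (clicks_a + clicks_b) / (impressions_a + impressions_b)
    se = sqrt(pooled * (1 - pooled) * (1 / impressions_a + 1 / impressions_b))
    return diff, erfc(abs(diff / se) / sqrt(2))


# Hypothetical placeholder rows, not real channel data.
sample = [
    {"format": "short", "length_seconds": 30, "views": 1000,
     "watch_seconds": 24000, "subs_gained": 2},
    {"format": "long", "length_seconds": 600, "views": 200,
     "watch_seconds": 48000, "subs_gained": 4},
]
print(summarize_by_format(sample))
print(ctr_test(500, 10000, 600, 10000))  # hypothetical click and impression counts
```

Keeping the formats in separate groups avoids ranking a 30-second video against a 10-minute one on the fraction viewed, where the shorter video has a built-in advantage. A small p-value speaks only to clicks, so watch time for each variant still needs its own check.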

Other plugins

Frontend Design

Frontend design skill for UI/UX implementation.

Superpowers

Core skills library for Claude Code: test-driven development (TDD), debugging, collaboration patterns, and proven techniques.

Code Review

Automated code review for pull requests, using multiple specialized agents and confidence-based scoring.

Context7

Upstash Context7 MCP server for up-to-date documentation lookup. Connects to Context7's hosted remote MCP server (https://mcp.context7.com/mcp) to pull version-specific documentation and code examples directly from source repositories into your LLM context. No local Node.js or npx is required. Authenticate with Context7 when prompted.

Code Simplifier

Agent that simplifies and refines code for clarity, consistency, and maintainability while preserving functionality.

Playwright

Microsoft's MCP server for browser automation and end-to-end testing. Enables Claude to interact with web pages, take screenshots, fill forms, click elements, and run automated browser testing workflows.