YouTube Transcriber

Transcribe YouTube videos and playlists using browser-based caption extraction — free, no API key needed

What’s included

youtube-transcriber (Skill)

Transcribe YouTube videos and playlists by extracting auto-generated captions directly from the browser: no API key, no external service, completely free. Trigger on: "transcribe this video", "transc…

Other plugins

Canva

Auto-connect

Search, create, autofill, and export Canva designs

Figma

Auto-connect

Generate diagrams and better code from Figma context

Frontend Design

Frontend design skill for UI/UX implementation

vidIQ

Research and create for YouTube, Instagram & TikTok

Adobe

Design, combine, and edit with Adobe pro tools

Design

Accelerate design workflows — critique, design system management, UX writing, accessibility audits, research synthesis, and dev handoff. From exploration to pixel-perfect specs.
