Zacks Data

Trusted Financial Data from Zacks Investment Research

Use Zacks Investment Research’s trusted data directly in your AI chat and give your assistant an edge. Zacks Connect AI is a Model Context Protocol (MCP) server that plugs the Zacks Rank, estimates, fundamentals, and market news straight into Claude, ChatGPT, Cursor, and other MCP-compatible agents.

Tools

  • get_balance_sheet
  • get_cash_flow
  • get_company_snapshot
  • get_income_statement
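
An MCP client invokes a tool by sending a JSON-RPC 2.0 `tools/call` request that carries the tool's name and arguments. The following is a minimal sketch of building such a request for the tools listed above. The helper `build_tool_call` is hypothetical, and the argument name and value are placeholders, since this listing does not show the tools' input schemas.

```python
import json

# Tool names taken from the listing.
ZACKS_TOOLS = {
    "get_balance_sheet",
    "get_cash_flow",
    "get_company_snapshot",
    "get_income_statement",
}


def build_tool_call(request_id: int, name: str, arguments: dict) -> str:
    """Hypothetical helper: serialize an MCP tools/call request as JSON."""
    # Reject names outside the listed set before anything is sent.
    if name not in ZACKS_TOOLS:
        raise ValueError(f"unknown tool: {name}")
    return json.dumps(
        {
            "jsonrpc": "2.0",
            "id": request_id,
            "method": "tools/call",
            "params": {"name": name, "arguments": arguments},
        }
    )


# Replace the placeholders with an argument from the tool's inputSchema.
message = build_tool_call(1, "get_company_snapshot", {"<argument_name>": "<value>"})
print(message)
```

In normal use, the MCP client builds and sends these messages for you. The real argument names come from each tool's `inputSchema`, which the server reports in its `tools/list` response.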

Only use plugins from developers you trust. Anthropic does not control which tools developers make available and cannot verify that they will work as intended or that they won’t change.
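
Because tools can change after you review them, one possible safeguard is to record a hash of each tool definition and compare it with what the server reports later. This is a minimal sketch, assuming you already have the `tools` array from an MCP `tools/list` response. The helpers `fingerprint` and `diff_tools` are hypothetical, and the sample descriptions and schemas are placeholders rather than Zacks's actual definitions.

```python
import hashlib
import json


def fingerprint(tools: list) -> dict:
    """Hypothetical helper: map each tool name to a hash of its definition."""
    return {
        # sort_keys makes the hash independent of key order.
        tool["name"]: hashlib.sha256(
            json.dumps(tool, sort_keys=True).encode("utf-8")
        ).hexdigest()
        for tool in tools
    }


def diff_tools(approved: dict, current: dict) -> dict:
    """Hypothetical helper: report added, removed, and changed tool names."""
    shared = approved.keys() & current.keys()
    return {
        "added": sorted(current.keys() - approved.keys()),
        "removed": sorted(approved.keys() - current.keys()),
        "changed": sorted(n for n in shared if approved[n] != current[n]),
    }


# Assumption: these descriptions and schemas are illustrative placeholders.
schema = {"type": "object"}
reviewed = [
    {"name": "get_balance_sheet", "description": "v1", "inputSchema": schema},
    {"name": "get_cash_flow", "description": "v1", "inputSchema": schema},
]
latest = [
    {"name": "get_balance_sheet", "description": "v1", "inputSchema": schema},
    {"name": "get_cash_flow", "description": "v2", "inputSchema": schema},
]

report = diff_tools(fingerprint(reviewed), fingerprint(latest))
print(report)  # {'added': [], 'removed': [], 'changed': ['get_cash_flow']}
```

A check like this only catches changes to the advertised definitions. A server can still change a tool's behavior while leaving its name, description, and schema untouched.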

Other plugins

Stripe

Payment processing and financial infrastructure tools.

By Stripe

[Retiring] Intuit QuickBooks

Retiring January 2027. Send QuickBooks invoices, estimates, and payment links; get reports, bills, customers, leads, payroll, benchmarks, and loans. Move to Intuit QuickBooks to keep working in Claude.

By Intuit QuickBooks

Bigdata.com

Financial news, SEC filings, earnings call transcripts, fundamentals, sentiment, market data and stock research for AI, with every answer cited. The sources that move markets.

By RavenPack

PitchBook Premium

PitchBook data, embedded in the way you work.

By PitchBook

Financial Datasets

Access stock market data.

By Financial Datasets, Inc.

Quartr

Financial data and AI infrastructure for company research.

By Quartr
