Zapier

Automate workflows across 10,000+ apps. Run one-off actions or build automations with triggers and actions for Facebook Lead Ads, Typeform, LinkedIn, Instagram, YouTube, Google Ads, Telegram, and webhooks.

  • Installs: 3,302

Connect 8,000+ apps to your AI workflow. Discover, enable, and execute Zapier actions directly from your client.
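
A webhook trigger typically starts an automation when it receives an HTTP request. Here is a minimal sketch of the sending side, assuming the trigger accepts a JSON POST. The URL, the payload fields, and the helper build_hook_request are hypothetical and are not part of the plugin.

```python
import json
import urllib.request

# Hypothetical placeholder: use the webhook URL your own automation provides.
HOOK_URL = "https://example.com/hooks/new-lead"


def build_hook_request(url: str, payload: dict) -> urllib.request.Request:
    """Hypothetical helper: build (but do not send) a JSON POST request."""
    body = json.dumps(payload).encode("utf-8")
    return urllib.request.Request(
        url,
        data=body,
        headers={"Content-Type": "application/json"},
        method="POST",
    )


# Assumed payload fields, for illustration only.
request = build_hook_request(HOOK_URL, {"name": "Ada", "source": "signup-form"})
```

Passing the request to urllib.request.urlopen would send it; building it separately lets you inspect the payload first.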

Other plugins

Frontend Design

Frontend design skill for UI/UX implementation

Superpowers

Core skills library for Claude Code: test-driven development (TDD), debugging, collaboration patterns, and proven techniques

Code Review

Automated code review for pull requests using multiple specialized agents with confidence-based scoring
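
With confidence-based scoring, each finding is scored on a 0 to 100 scale and only high-confidence ones (default threshold: 80) are reported. The sketch below illustrates that idea, not the plugin's actual code: the Finding type and the sample data are the example's own.

```python
from typing import NamedTuple


class Finding(NamedTuple):
    """Hypothetical record of one issue reported by one review agent."""
    agent: str
    location: str
    message: str
    confidence: int  # scale: 0 to 100


def select_findings(findings: list, threshold: int = 80) -> list:
    """Drop findings below the threshold. Returns highest confidence first."""
    kept = [f for f in findings if f.confidence >= threshold]
    return sorted(kept, key=lambda f: f.confidence, reverse=True)


# Made-up sample findings from hypothetical agents.
reported = select_findings([
    Finding("bugs", "app.py:10", "possible None dereference", 92),
    Finding("style", "app.py:10", "unclear variable name", 60),
    Finding("style", "util.py:4", "long line", 40),
    Finding("security", "db.py:22", "unparameterized query", 85),
])
print([f.location for f in reported])  # ['app.py:10', 'db.py:22']
```

Raising the threshold cuts noise at the cost of missing some real issues.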

Context7

Upstash Context7 MCP server for up-to-date documentation lookup. Connects to Context7's hosted remote MCP server (https://mcp.context7.com/mcp) to pull version-specific documentation and code examples directly from source repositories into your LLM context. No local Node.js or npx installation is required. Authenticate with Context7 when prompted.
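
Because the server is remote, a client entry needs a URL rather than a local command to launch. This minimal sketch generates such an entry. Only the URL comes from the listing; the mcpServers, type, and url keys and the server name context7 are assumptions about the client's config format, so check your client's documentation.

```python
import json

# URL from the listing; the key names and server name are assumptions.
config = {
    "mcpServers": {
        "context7": {
            "type": "http",  # assumed label for a remote HTTP transport
            "url": "https://mcp.context7.com/mcp",
        }
    }
}

# Serialize to JSON, ready to paste into a client config file.
config_json = json.dumps(config, indent=2)
print(config_json)
```

The entry holds no credentials, on the assumption that authentication happens at the prompt.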

Code Simplifier

Agent that simplifies and refines code for clarity, consistency, and maintainability while preserving functionality

Playwright

Browser automation and end-to-end testing MCP server by Microsoft. Enables Claude to interact with web pages, take screenshots, fill forms, click elements, and perform automated browser testing workflows.
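
An MCP client invokes a server's tools with JSON-RPC 2.0 requests that use the tools/call method. The sketch below builds two such messages, one to open a page and one to capture it, without sending them. The tool names browser_navigate and browser_take_screenshot, their arguments, and the tool_call helper are assumptions; a tools/list request returns the names the server actually exposes.

```python
import itertools
import json

_ids = itertools.count(1)  # each JSON-RPC request needs its own id


def tool_call(name: str, arguments: dict) -> dict:
    """Hypothetical helper: build an MCP tools/call request message."""
    return {
        "jsonrpc": "2.0",
        "id": next(_ids),
        "method": "tools/call",
        "params": {"name": name, "arguments": arguments},
    }


# Assumed tool names and arguments; confirm them with tools/list.
steps = [
    tool_call("browser_navigate", {"url": "https://example.com"}),
    tool_call("browser_take_screenshot", {}),
]

for step in steps:
    print(json.dumps(step))
```

In normal use the client composes and sends these messages for you, after it initializes a session with the server.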