Zapier

Automate workflows across 10k+ apps. Run one-off actions, or build automations from triggers and actions for Facebook Lead Ads, Typeform, LinkedIn, Instagram, YouTube, Google Ads, Telegram, and webhooks.

Zapier connects Claude to 10k+ apps. Take one-off actions from chat, build automations that run on their own, and manage your app connections in one place.

Automate it: a Zap (a Zapier automation) starts from an event trigger, a schedule, or a webhook and keeps running after the chat ends. Describe one in plain words; Claude builds it, tests it, and turns it on when you approve. Triggers include Facebook Lead Ads, Typeform, Jotform, Google Forms, Shopify orders, Stripe payments, Calendly bookings, new Google Sheets rows, Gmail or Outlook email, and webhooks.

- Example: "When a new lead comes in, add it to my CRM and text me."

- Example: a form submission adds a row to Google Sheets and emails your team.

- List, check, pause, edit, or delete automations from chat.
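
The trigger-and-actions idea can be pictured with a minimal sketch of the lead example: one trigger, two actions, and nothing running until you approve. This is only a mental model, not Zapier's implementation or API; the Automation class, the "new_lead" event name, the field names, and both action functions are hypothetical.

```python
from dataclasses import dataclass


@dataclass
class Automation:
    """Hypothetical model of a Zap: one trigger and an ordered list of actions."""
    trigger: str
    actions: list
    enabled: bool = False  # stays off until approved

    def handle(self, event_type, payload):
        # Ignore events while paused, or events that do not match the trigger.
        if not self.enabled or event_type != self.trigger:
            return []
        # Run each action in order and collect the results.
        return [action(payload) for action in self.actions]


crm = []  # stand-in for a real CRM


def add_to_crm(lead):
    # Hypothetical action: store the lead.
    crm.append(lead)
    return f"added {lead['name']}"


def text_me(lead):
    # Hypothetical action: return the message instead of sending an SMS.
    return f"SMS: new lead {lead['name']}"


zap = Automation(trigger="new_lead", actions=[add_to_crm, text_me])
before = zap.handle("new_lead", {"name": "Ada"})  # not approved yet, so nothing runs
zap.enabled = True  # approval turns it on
after = zap.handle("new_lead", {"name": "Ada"})
print(before)  # []
print(after)   # ['added Ada', 'SMS: new lead Ada']
```

In this model, pausing an automation just sets enabled back to False, so later events are skipped.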

Do it now: run one-off actions, grouped here by job.

- Leads and CRM: add or update contacts and deals in HubSpot, Salesforce, Pipedrive, Follow Up Boss, HighLevel, or Zoho CRM.

- Social and ads: publish to Facebook Pages, Instagram, LinkedIn, Pinterest, or Google Business Profile; work with YouTube, Google Ads, and Google Analytics.

- Messages: email with Gmail, Outlook, or Mailchimp; chat with Slack, Teams, Telegram, or Discord; text with Twilio, SMS, or WhatsApp.

- Finance and ops: QuickBooks Online, Xero, Stripe, Shopify, Square, Jobber.

- Files and tasks: Google Sheets, Airtable, Notion, Google Drive, OneDrive, Dropbox, Asana, Trello, ClickUp, monday.com.

- Webhooks: send GET or POST requests with Webhooks by Zapier.

Also supported: Tally, Squarespace Forms, Wix, Gravity Forms, Webflow, Calendly, Buffer, RingCentral, Google Calendar, and Google Docs.
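
For the webhook option, the practical difference between GET and POST is usually where the data travels: in the URL's query string or in the request body. A minimal sketch using Python's standard library, which builds both requests without sending them; the URL, the field names, the helper functions, and the choice of a JSON body are assumptions for illustration, not Zapier's own settings.

```python
import json
from urllib.parse import urlencode
from urllib.request import Request

HOOK_URL = "https://example.com/hook"  # hypothetical placeholder endpoint


def build_get(url, data):
    # GET: the fields are URL-encoded into the query string, with no body.
    return Request(f"{url}?{urlencode(data)}", method="GET")


def build_post(url, data):
    # POST: the fields go in the body (assumed here to be JSON).
    body = json.dumps(data).encode("utf-8")
    headers = {"Content-Type": "application/json"}
    return Request(url, data=body, headers=headers, method="POST")


lead = {"name": "Ada", "source": "form"}  # hypothetical payload
get_req = build_get(HOOK_URL, lead)
post_req = build_post(HOOK_URL, lead)
print(get_req.full_url)  # https://example.com/hook?name=Ada&source=form
print(post_req.data)     # b'{"name": "Ada", "source": "form"}'
```

GET tends to suit small lookups, while POST tends to suit larger or nested payloads and keeps the data out of the URL.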

Try asking:

- When a new lead comes in, add it to my CRM and text me.

- Sync two apps so new Shopify orders land in Google Sheets.

- Which QuickBooks invoices are unpaid?

- Post this update to our LinkedIn company page.

See your connected apps, sign in to new ones, and choose which actions are enabled. Use it to connect and integrate apps, automate workflows, capture leads, post to social media, or send a text message when something happens. Save tasks you repeat as a Zapier skill.

Tools

  • create_workflow
  • search_triggers
  • execute_zapier_write_action
  • execute_zapier_read_action
  • discover_zapier_actions
  • inspect_zapier_actions
  • enable_zapier_action
  • run_workflow
  • enable_workflow
  • publish_workflow_draft
  • create_workflow_draft
  • update_workflow_draft
  • run_workflow_draft
  • import_zap_to_workflow
  • list_workflows
  • get_workflow
  • list_workflow_runs
  • check_workflow_run
  • get_run_output
  • get_trigger_fields
  • get_trigger_field_choices
  • get_trigger_run
  • update_workflow
  • disable_workflow

Only use plugins from developers you trust. Anthropic does not control which tools developers make available and cannot verify that they will work as intended or that they won’t change.
