Zapier for Customer Support

Work the support queue in Zendesk, Freshdesk, Help Scout, Intercom and Front: find tickets and read their history; draft replies for agent approval; look up the customer's Recharge subscription, ShipStation shipment or Vitally account; escalate bugs to GitHub, GitLab or Shortcut; flag urgent tickets; and send a daily ticket digest. Runs through Zapier, either once from a chat or as an automation triggered by every new ticket.
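As a rough illustration of the per-ticket automation and the daily digest, here is a minimal sketch in plain Python. It is not the plugin's code and makes no Zapier or help desk calls. The Ticket fields, keyword lists, action names and the triage and daily_digest helpers are all hypothetical, and simple keyword matching stands in for whatever classification the plugin actually uses.

```python
from collections import Counter
from dataclasses import dataclass

# Assumption: hypothetical keyword lists; keyword matching is only a stand-in.
URGENT_KEYWORDS = ("outage", "charged twice", "cannot log in", "data loss")
BUG_KEYWORDS = ("error", "crash", "broken")


@dataclass(frozen=True)
class Ticket:
    """Hypothetical ticket shape; each help desk has its own schema."""
    id: str
    source: str  # help desk name, e.g. "Zendesk" or "Front"
    subject: str
    body: str


def triage(ticket: Ticket) -> list[str]:
    """Return hypothetical action names for one new ticket."""
    text = f"{ticket.subject} {ticket.body}".lower()
    # Every ticket gets a draft reply that waits for agent approval.
    actions = ["draft_reply_for_approval"]
    if any(keyword in text for keyword in URGENT_KEYWORDS):
        actions.append("flag_urgent")
    if any(keyword in text for keyword in BUG_KEYWORDS):
        actions.append("escalate_bug")
    return actions


def daily_digest(tickets: list[Ticket]) -> str:
    """Summarize totals, counts per help desk, then each urgent ticket."""
    per_source = Counter(ticket.source for ticket in tickets)
    urgent = [ticket for ticket in tickets if "flag_urgent" in triage(ticket)]
    lines = [f"{len(tickets)} tickets, {len(urgent)} urgent"]
    lines += [f"{source}: {count}" for source, count in sorted(per_source.items())]
    lines += [f"URGENT {ticket.id}: {ticket.subject}" for ticket in urgent]
    return "\n".join(lines)


if __name__ == "__main__":
    # Made-up sample tickets, for illustration only.
    sample = [
        Ticket("1", "Zendesk", "Charged twice", "My card was charged twice this month."),
        Ticket("2", "Front", "App crash", "The app shows an error on export."),
    ]
    print(daily_digest(sample))
```

In this sketch, triage only names actions and never sends anything, so replies stay behind agent approval whether the logic runs once from a chat or on every new ticket.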

Other plugins

Frontend Design

Frontend design skill for UI/UX implementation.

Superpowers

Core skills library for Claude Code: test-driven development (TDD), debugging, collaboration patterns, and proven techniques.

Code Review

Automated code review for pull requests, performed by multiple specialized agents with confidence-based scoring.

Context7

Upstash Context7 MCP server for up-to-date documentation lookup. Connects to Context7's hosted remote MCP server (https://mcp.context7.com/mcp) to pull version-specific documentation and code examples directly from source repositories into your LLM context. No local Node.js or npx is required. Authenticate with Context7 when prompted.

Code Simplifier

Agent that simplifies and refines code for clarity, consistency, and maintainability while preserving its functionality.

Playwright

MCP server by Microsoft for browser automation and end-to-end testing. Lets Claude interact with web pages, take screenshots, fill forms, click elements, and run automated browser testing workflows.