Zapier for Home Services

Run the office side of a home service business with Jobber, Housecall Pro and ServiceTitan: answer new leads, chase open estimates, text appointment reminders and get more Google reviews. Works through Zapier with JobNimbus, ServiceM8, Workiz, CompanyCam and QuickBooks Online, plus leads from Yelp, Angi, Thumbtack, CallRail and Facebook Lead Ads. Built for plumbing, HVAC, roofing, electrical, cleaning and landscaping companies. Run a task once from a chat, or keep it running as an automation.

What’s included

  • appointment-reminders: Texts customers a reminder before their visit, with the arrival window and technician, from the Jobber, Housecall Pro, ServiceTitan, ServiceM8 or Workiz schedule through Zapier, once or every evening…
  • estimate-follow-up: Chases quotes and estimates that customers haven't approved in Jobber, Housecall Pro, ServiceTitan, JobNimbus, DripJobs or Roofr through Zapier, drafting follow-up texts or emails once or a few days a…
  • google-reviews: Gets more Google reviews through Zapier by sending customers a review link when a job is marked complete in Jobber, Housecall Pro or ServiceTitan, and reads and replies to new Google Business Profile…
  • home-services-setup: Sets up Zapier for a plumbing, HVAC, roofing, electrical, cleaning or landscaping business by connecting Jobber, Housecall Pro, ServiceTitan or JobNimbus plus one lead source, then showing one useful…
  • job-lookup: Finds customers, jobs, quotes, estimates and invoices in Jobber, Housecall Pro, ServiceTitan or JobNimbus through Zapier, and adds notes or updates status. Also covers ServiceM8, Workiz, AccuLynx, Qui…
  • new-lead-intake: Captures new home service leads from Yelp, Angi, Thumbtack, CallRail and Facebook Lead Ads through Zapier, adds them to Jobber, Housecall Pro or ServiceTitan, and texts them back fast, once or every t…

  • SessionStart: Runs when a session starts

Small Business

Pre-built small business workflows to help you run and grow your business. Supports a majority of the tools you already use. You approve every step that touches money or customers. Install and then ask Claude to help you get onboarded.

HubSpot

Auto-connect

CRM context for every answer, insight, and action

ClickUp

Auto-connect

Project management & collaboration for teams & agents

monday.com

Auto-connect

monday.com project management & CRM for projects, tasks, portfolios, boards, workflows, milestones, dependencies, forms, dashboards, cross-project portfolio status, and critical paths.

Gmail

Draft replies, summarize threads, & search your inbox

Microsoft 365

Access SharePoint, OneDrive, Outlook, and Teams directly in Claude
