Zapier for Real Estate

Work real estate leads and deals in Follow Up Boss, kvCORE and Lofty: find and update contacts, add notes and tasks, text new leads within minutes, rank whom to call first, post new listings and open a Dotloop loop when a deal goes under contract. Works through Zapier with Brivity, Sierra Interactive, Wise Agent, BoomTown, Real Geeks, Homebot and Fello. Built for agents, teams and brokerages; run it once from a chat or set it up as an automation.
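To give a feel for what ranking a call list can involve, here is a minimal sketch of one possible ordering rule. The Lead fields, the call_order helper, the sample leads and the priority rules are all hypothetical; the listing does not say how the plugin ranks contacts.

```python
from dataclasses import dataclass


@dataclass(frozen=True)
class Lead:
    """Hypothetical lead record; not a real CRM schema."""

    name: str
    minutes_since_inquiry: int
    contacted: bool
    listing_views: int


def call_order(leads: list[Lead]) -> list[Lead]:
    """Hypothetical ranking helper using assumed priority rules."""
    return sorted(
        leads,
        key=lambda lead: (
            lead.contacted,              # uncontacted leads first (False sorts before True)
            -lead.listing_views,         # then the leads with the most listing views
            lead.minutes_since_inquiry,  # ties go to the most recent inquiry
        ),
    )


# Made-up sample data, for illustration only.
leads = [
    Lead("Ana", minutes_since_inquiry=5, contacted=False, listing_views=2),
    Lead("Ben", minutes_since_inquiry=240, contacted=True, listing_views=9),
    Lead("Cruz", minutes_since_inquiry=30, contacted=False, listing_views=6),
]

ranked_names = [lead.name for lead in call_order(leads)]
print(ranked_names)  # ['Cruz', 'Ana', 'Ben']
```

A tuple sort key keeps the rules readable and easy to reorder; a team that values response speed above engagement could swap the second and third entries.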

Other plugins

Frontend Design

Skill for designing and implementing frontend UI/UX.

Superpowers

Core skills library for Claude Code: test-driven development (TDD), debugging, collaboration patterns, and proven techniques.

Code Review

Automated code review for pull requests, using multiple specialized agents and confidence-based scoring.

Context7

Upstash Context7 MCP server for up-to-date documentation lookup. Connects to Context7's hosted remote MCP server (https://mcp.context7.com/mcp) to pull version-specific documentation and code examples directly from source repositories into your LLM context. No local Node.js or npx is required. Authenticate with Context7 when prompted.

Code Simplifier

Agent that simplifies and refines code for clarity, consistency, and maintainability while preserving functionality.

Playwright

Browser automation and end-to-end testing MCP server by Microsoft. Lets Claude interact with web pages, take screenshots, fill forms, click elements, and run automated browser tests.
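Context7 and Playwright are both MCP servers, and a client configuration can show the difference between a hosted server and a locally launched one. The sketch below builds such a configuration as JSON. Only the Context7 URL comes from the listing; the mcpServers layout, the type, url, command and args keys, and launching Playwright with npx @playwright/mcp@latest are assumptions, and the plugins may configure themselves differently on install.

```python
import json

# Assumed client config layout: check your MCP client's docs for the exact keys.
config = {
    "mcpServers": {
        # Hosted remote server: only a URL is needed, nothing runs locally.
        "context7": {
            "type": "http",  # assumed transport label
            "url": "https://mcp.context7.com/mcp",
        },
        # Local server: the client starts a process (assumed package name).
        "playwright": {
            "command": "npx",
            "args": ["@playwright/mcp@latest"],
        },
    }
}

# Serialize to JSON text that could be saved as a client config file.
config_json = json.dumps(config, indent=2)
print(config_json)
```

The remote entry has no command to run, which matches the note that Context7 needs no local Node.js or npx.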