Zapier for Sales

Work leads and deals in Follow Up Boss, Pipedrive, Salesforce, HubSpot, Close, Zoho CRM and LeadConnector: text new leads within minutes; log Plaud, Fathom and Fireflies call notes to the CRM; create deals when a Calendly meeting is booked; and track PandaDoc and Docusign proposals. Works through Zapier with Quo, Twilio, RingCentral and Aircall for calls and texts. Run a task once from a chat, or set it up as an automation for every new lead or booked meeting.

What’s included

  • call-logging: Pulls call notes and transcripts from Plaud, Fathom, Fireflies.ai, Aircall and Dialpad through Zapier and logs summaries as CRM notes or tasks. Use when the user says "log my calls to Salesforce", "Fa…
  • lead-lookup: Finds contacts, leads and deals in Follow Up Boss, Salesforce, HubSpot, Pipedrive, Close or LeadConnector through Zapier, adds notes and tasks, and answers pipeline questions. Use when the user names…
  • meeting-booked: Acts on new Calendly, Chili Piper or SavvyCal bookings through Zapier by creating or updating the CRM deal, assigning an owner, alerting Slack and prepping the rep with account context. Use when the u…
  • new-lead-follow-up: Texts or emails new leads within minutes through Quo, Twilio, RingCentral or the CRM, and creates follow-up tasks in Follow Up Boss, HubSpot or Pipedrive through Zapier, once or for every new lead. Us…
  • proposal-tracking: Sends and tracks PandaDoc and Docusign proposals through Zapier, creates Stripe invoices once they're signed, and alerts the rep in Slack. Use when the user says "send the proposal", "contract status"…
  • sales-setup: Sets up Zapier for a sales rep or team on Follow Up Boss, Salesforce, HubSpot, Pipedrive or Close by connecting the CRM, phone and calendar, then showing today's leads or bookings. Use when the user s…

  • SessionStart: Runs when a session starts

Small Business

Pre-built small business workflows to help you run and grow your business. Supports most of the tools you already use. You approve every step that touches money or customers. Install it, then ask Claude to help you get onboarded.

HubSpot

Auto-connect

CRM context for every answer, insight, and action

ClickUp

Auto-connect

Project management & collaboration for teams & agents

monday.com

Auto-connect

monday.com project management & CRM for projects, tasks, portfolios, boards, workflows, milestones, dependencies, forms, dashboards, cross-project portfolio status, and critical paths.

Microsoft 365

Access SharePoint, OneDrive, Outlook, and Teams directly in Claude

Slack

Auto-connect

Send messages, create canvases, and fetch Slack data
