Zebra BI

The Zebra BI MCP connector, bundled with the skills that put it to work: interactive IBCS-style charts and tables of your business data, variance explanations, and data stories that you can export as a PDF, a shareable artifact page, or PowerPoint and Excel files with live Zebra BI visuals.
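
To make "variance explanations" concrete, here is a minimal sketch of the arithmetic such an explanation could start from: compare actuals with the previous year, mark each variance as good (green) or bad (red), and put the largest movements first. The Row layout, the explain_variance helper, the higher_is_better flag and the figures are all hypothetical; this is not Zebra BI's code or API.

```python
from dataclasses import dataclass


@dataclass(frozen=True)
class Row:
    # Hypothetical record layout, not a Zebra BI schema.
    category: str
    actual: float
    previous_year: float
    higher_is_better: bool = True  # Assumption: set to False for costs.


def explain_variance(rows):
    """Hypothetical helper: (category, delta, delta %, color), largest move first."""
    result = []
    for row in rows:
        delta = row.actual - row.previous_year
        # The percentage is undefined when the previous-year value is zero.
        pct = 100 * delta / abs(row.previous_year) if row.previous_year else None
        if delta == 0:
            color = "neutral"
        elif (delta > 0) == row.higher_is_better:
            color = "green"  # Moved in the favorable direction.
        else:
            color = "red"  # Moved in the unfavorable direction.
        result.append((row.category, delta, pct, color))
    return sorted(result, key=lambda item: abs(item[1]), reverse=True)


# Made-up figures for illustration only.
rows = [
    Row("Services", 380, 400),
    Row("Sales", 1200, 1000),
    Row("Costs", 900, 750, higher_is_better=False),
]
for line in explain_variance(rows):
    print(line)
# ('Sales', 200, 20.0, 'green')
# ('Costs', 150, 20.0, 'red')
# ('Services', -20, -5.0, 'red')
```

In this sketch the color follows the business impact rather than the sign, so a 20% rise in costs is red while a 20% rise in sales is green.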

What’s included

  • Zebra BI: Connects to mcp.zebrabi.com

  • chart-from-data: Show business figures as an interactive IBCS-style Zebra BI chart or table with the render_visual tool. Use when presenting findings from business data such as sales, costs, budgets or KPIs, even if t…
  • data-source: Resolve a dataset once and remember it: a local CSV or Excel file, an Excel file in SharePoint/OneDrive, or a Power BI semantic model through a Power BI/Fabric MCP. Profiles it (encoding, date order,…
  • data-story: Turn a dataset into an IBCS data story told in the conversation: one key message, supporting messages, and one Zebra BI dashboard with a chart for each. Takes a CSV or Excel file (local or SharePoint/…
  • excel-visual: Turn the data selected in Excel into a Zebra BI chart or table in IBCS notation: actuals against previous year, plan or forecast, with the variances marked in green and red. A time category (months, q…
  • story-artifact: Turn a data story into one shareable Claude artifact page with its Zebra BI charts: the key message, the KPIs, one section per supporting message with its chart, and where to look next. A plain artifa…
  • story-brand: Set the brand that data stories are dressed in (the PDF, the PowerPoint deck and the Excel workbook around the Zebra BI charts) and the voice the narrative is written in. Without one, stories use the edito…
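
The data-source skill above profiles a dataset's encoding and date order. The sketch below shows one simple way such checks could work on a CSV file; it is not the skill's actual logic. The decode_bytes and date_order helpers, the list of candidate encodings, the "date" column name, the slash-separated date format and the sample rows are all assumptions.

```python
import csv
import io


def decode_bytes(raw):
    """Hypothetical helper: return (text, encoding) for the first codec that fits."""
    # Assumption: these candidates cover the files in question.
    for encoding in ("utf-8-sig", "cp1252"):
        try:
            return raw.decode(encoding), encoding
        except UnicodeDecodeError:
            continue
    # latin-1 maps every byte, so this fallback never raises.
    return raw.decode("latin-1"), "latin-1"


def date_order(values):
    """Hypothetical helper: guess day/month order for dates like 25/04/2024."""
    day_first = month_first = False
    for value in values:
        first, second, _year = (int(part) for part in value.split("/"))
        # A field above 12 cannot be a month, so it must be the day.
        day_first |= first > 12
        month_first |= second > 12
    if day_first and month_first:
        return "inconsistent"
    if day_first:
        return "DMY"
    if month_first:
        return "MDY"
    return "ambiguous"


# Made-up CSV content, encoded the way a Windows export might be.
raw = "date,region,sales\n03/04/2024,Zürich,120\n25/04/2024,Genève,95\n".encode("cp1252")
text, encoding = decode_bytes(raw)
records = list(csv.DictReader(io.StringIO(text)))
order = date_order(record["date"] for record in records)
print(encoding, order)  # cp1252 DMY
```

Returning "ambiguous" instead of guessing matters here: 03/04/2024 on its own could fall in March or April, and a wrong guess would move figures into the wrong month of a chart.
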

Small Business

Pre-built small business workflows to help you run and grow your business. Supports most of the tools you already use. You approve every step that touches money or customers. Install it, then ask Claude to help you get onboarded.

Notion

Auto-connect

Connect your Notion workspace to search, update, and power workflows across tools

Adobe

Design, combine, and edit with Adobe pro tools

Miro

Access and create new content on Miro boards

Google Drive

Search, read, and upload files instantly

Microsoft 365

Access SharePoint, OneDrive, Outlook, and Teams directly in Claude
