Zeeg

Work with your Zeeg scheduling, CRM and AI phone agents from Claude: book and move meetings, keep CRM records clean, and review and tune voice agents. Every voice agent call opens by telling the person that an AI is calling and that the call is recorded and transcribed. Connects to the Zeeg MCP server, hosted in Germany.

What’s included

  • Zeeg: Connects to api.zeeg.me

  • agent-tuning: Review a Zeeg AI phone agent's calls through the Zeeg MCP tools, suggest concrete improvements to its prompt, greetings and routing, and apply the ones the user approves. Use when the user asks how th…
  • booking-operations: Book, reschedule, cancel or hand over Zeeg meetings, mark no-shows, and find open times, through the Zeeg MCP tools. Use when the user asks to schedule someone, find a slot, move or cancel a booking,…
  • crm-hygiene: Keep the Zeeg CRM clean through the Zeeg MCP tools - find duplicate or incomplete people and companies, fill missing fields from booking and form context, and link people to their companies. Use when…
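
To make the crm-hygiene checks concrete, here is a minimal sketch of how duplicate detection, missing-field detection and company linking could work on plain records. It is an illustration, not Zeeg's implementation, and it makes no MCP calls. The record fields (id, name, email, company, domain), the function names, the sample data and the matching rules (normalized email for duplicates, email domain for company links) are all assumptions.

```python
from collections import defaultdict

# Assumption: hypothetical record shape, not Zeeg's actual CRM schema.
REQUIRED_FIELDS = ("name", "email", "company")


def normalize_email(email):
    """Trim and lowercase an email; treat a missing value as an empty string."""
    return (email or "").strip().lower()


def find_duplicates(people):
    """Return groups of ids that share the same normalized email (assumed rule)."""
    groups = defaultdict(list)
    for person in people:
        key = normalize_email(person.get("email"))
        if key:  # records without an email cannot be matched this way
            groups[key].append(person["id"])
    return [ids for ids in groups.values() if len(ids) > 1]


def find_incomplete(people):
    """Map each id to the required fields that are missing or empty."""
    incomplete = {}
    for person in people:
        missing = [field for field in REQUIRED_FIELDS if not person.get(field)]
        if missing:
            incomplete[person["id"]] = missing
    return incomplete


def suggest_company_links(people, companies):
    """Suggest a company for unlinked people by email domain (assumed rule)."""
    by_domain = {c["domain"].lower(): c["name"] for c in companies}
    suggestions = {}
    for person in people:
        if person.get("company"):
            continue  # already linked
        # partition yields an empty domain when the email has no "@"
        domain = normalize_email(person.get("email")).partition("@")[2]
        if domain in by_domain:
            suggestions[person["id"]] = by_domain[domain]
    return suggestions


# Hypothetical sample data for illustration only.
people = [
    {"id": 1, "name": "Ada", "email": "ada@example.com", "company": "Example GmbH"},
    {"id": 2, "name": "Ada L.", "email": " Ada@Example.com", "company": ""},
    {"id": 3, "name": "Ben", "email": "", "company": ""},
]
companies = [{"name": "Example GmbH", "domain": "example.com"}]

print(find_duplicates(people))                   # [[1, 2]]
print(find_incomplete(people))                   # {2: ['company'], 3: ['email', 'company']}
print(suggest_company_links(people, companies))  # {2: 'Example GmbH'}
```

Each function only reports findings and leaves the records unchanged, so the results can be reviewed before anything is merged or updated.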

HubSpot

Auto-connect

CRM context for every answer, insight, and action

monday.com

Auto-connect

monday.com project management & CRM for projects, tasks, portfolios, boards, workflows, milestones, dependencies, forms, dashboards, cross-project portfolio status, and critical paths.

Small Business

Pre-built small business workflows to help you run and grow your business. Supports most of the tools you already use. You approve every step that touches money or customers. Install it, then ask Claude to help you get onboarded.

Atlassian

Auto-connect

Search, read and update Jira, Confluence, Bitbucket, Loom and other Atlassian apps with your existing Atlassian permissions.

Superpowers

Core skills library for Claude Code: TDD, debugging, collaboration patterns, and proven techniques

Shopify

Build, manage, and analyze your Shopify store
