Zendesk MCP Bridge

Triage, investigate, update and report on Zendesk tickets.

Zendesk MCP Bridge brings live Zendesk Support workflows into Claude. Using their existing Zendesk account and permissions, users can:

  • prioritize assigned tickets
  • investigate ticket conversations and history
  • draft replies and internal notes for approval
  • make controlled ticket updates
  • preview bulk maintenance before applying it
  • create support summaries from live ticket data
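
Previewing bulk maintenance before applying it generally means splitting the work into a read-only planning step and an approved write step. The minimal sketch below illustrates that general pattern, not the plugin's actual implementation. The in-memory ticket store, the sample tickets, the Change record, and the function names are all hypothetical.

```python
from dataclasses import dataclass
from typing import Callable

# Hypothetical in-memory stand-in for live ticket data: id -> fields.
Tickets = dict[int, dict[str, str]]


@dataclass(frozen=True)
class Change:
    """Hypothetical record of one proposed field update."""
    ticket_id: int
    field: str
    old: str
    new: str


def preview(tickets: Tickets, matches: Callable[[dict[str, str]], bool],
            field: str, new: str) -> list[Change]:
    """List proposed changes without modifying any ticket."""
    return [
        Change(ticket_id, field, ticket[field], new)
        for ticket_id, ticket in tickets.items()
        if matches(ticket) and ticket[field] != new
    ]


def apply_changes(tickets: Tickets, changes: list[Change],
                  approved: bool) -> list[int]:
    """Write approved changes and return the ids that were updated."""
    if not approved:
        return []
    updated = []
    for change in changes:
        ticket = tickets[change.ticket_id]
        # Skip tickets whose field was edited after the preview was taken.
        if ticket[change.field] == change.old:
            ticket[change.field] = change.new
            updated.append(change.ticket_id)
    return updated


# Hypothetical sample data.
tickets = {
    1: {"status": "pending", "priority": "low"},
    2: {"status": "open", "priority": "low"},
    3: {"status": "pending", "priority": "normal"},
}
plan = preview(tickets, lambda t: t["status"] == "pending", "priority", "high")
tickets[3]["priority"] = "urgent"  # another agent edits ticket 3 meanwhile
updated = apply_changes(tickets, plan, approved=True)
print(updated)  # [1]
```

Recording the old value in each proposed change lets the write step detect tickets that changed between preview and approval, so a stale plan does not overwrite a newer edit.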

Enrollment required: To use this plugin, enroll in the Zendesk Bridge Open EAP (Early Access Program) from Zendesk Admin Center > AI > External AI.

Read the announcement: https://support.zendesk.com/hc/en-us/articles/11485591370650

Tools

  • C_helpcenter_createArticle
  • C_helpcenter_listArticles
  • C_helpcenter_listCategories
  • C_helpcenter_listSections
  • C_helpcenter_showArticle
  • C_helpcenter_updateArticle
  • C_helpcenter_updateTranslation
  • C_incidents_list_active_incidents
  • C_tickets_createTicket
  • C_tickets_getTicketById
  • C_tickets_updateTicket
  • C_users_getUserById
  • C_zendesk-public-api_get_chat
  • C_zendesk-public-api_get_talk_account_overview
  • C_zendesk-public-api_get_talk_current_queue_activity
  • C_zendesk-public-api_list_chats
  • C_zendesk-public-api_list_groups
  • C_zendesk-public-api_list_macros
  • C_zendesk-public-api_list_organizations
  • C_zendesk-public-api_list_queues
  • C_zendesk-public-api_list_requests
  • C_zendesk-public-api_list_satisfaction_ratings
  • C_zendesk-public-api_list_search_results
  • C_zendesk-public-api_list_slapolicies
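
The tool names appear to follow a C_<group>_<operation> pattern, and an MCP client invokes a tool by name with a JSON-RPC tools/call request. This minimal sketch builds such a request and holds back operations starting with "create" or "update" until they are approved. The helper functions are hypothetical; the real argument names come from each tool's input schema, which the server returns from tools/list.

```python
import json

# Operations with these prefixes are held back until approved.
APPROVAL_PREFIXES = ("create", "update")


def split_tool_name(name: str) -> tuple[str, str]:
    """Hypothetical helper: split C_<group>_<operation> into two parts."""
    # maxsplit=2 keeps underscores inside the operation, as in get_chat.
    _, group, operation = name.split("_", 2)
    return group, operation


def build_call(request_id: int, name: str, arguments: dict,
               approved: bool = False) -> str:
    """Hypothetical helper: serialize an MCP tools/call request."""
    _, operation = split_tool_name(name)
    if operation.startswith(APPROVAL_PREFIXES) and not approved:
        raise PermissionError(f"{name} needs approval before it is sent")
    return json.dumps({
        "jsonrpc": "2.0",
        "id": request_id,
        "method": "tools/call",
        "params": {"name": name, "arguments": arguments},
    })


# Fill in the arguments from the tool's input schema.
arguments = {}
request = build_call(1, "C_tickets_getTicketById", arguments)
print(request)
```

The call above is built immediately, while a call to C_tickets_updateTicket raises PermissionError unless approved=True is passed.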

Only use plugins from developers you trust. Anthropic does not control which tools developers make available and cannot verify that they will work as intended or that they won’t change.
