Zilliz

  • Made by Zilliz
  • Installs: 774

Zilliz Cloud management plugin with 14 skills covering cluster lifecycle, collection schema, vector search, index tuning, bulk import, RBAC, backups, and monitoring.

Other plugins

Frontend Design

Frontend design skill for UI/UX implementation.

Superpowers

Core skills library for Claude Code: TDD, debugging, collaboration patterns, and proven techniques.

Code Review

Automated code review for pull requests, using multiple specialized agents with confidence-based scoring.
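
One way confidence-based scoring across several agents might work is sketched here: keep only the findings at or above a cutoff. This is a minimal sketch, not the plugin's actual code; the 0 to 100 scale and the default threshold of 80 are the plugin's, while the Finding type, the filter_findings helper, and the sample data are the example's own.

```python
from dataclasses import dataclass


@dataclass(frozen=True)
class Finding:
    """Hypothetical record for one issue reported by one review agent."""
    agent: str
    location: str
    message: str
    confidence: int  # scale: 0 (not confident) to 100 (absolutely certain)


def filter_findings(findings, threshold=80):
    """Hypothetical helper; 80 is the plugin's default threshold."""
    # Drop low-confidence reports and list the strongest first.
    kept = [f for f in findings if f.confidence >= threshold]
    return sorted(kept, key=lambda f: f.confidence, reverse=True)


# Made-up sample data for illustration only.
sample = [
    Finding("bugs", "app.py:10", "possible None dereference", 70),
    Finding("types", "app.py:10", "possible None dereference", 90),
    Finding("style", "app.py:22", "unclear variable name", 40),
]
reported = filter_findings(sample)
for finding in reported:
    print(finding.location, finding.message, finding.confidence)
```

A higher threshold trades missed issues for fewer false positives in the review comments.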

Context7

Upstash Context7 MCP server for up-to-date documentation lookup. Connects to Context7's hosted remote MCP server (https://mcp.context7.com/mcp), with no local Node.js or npx required, to pull version-specific documentation and code examples directly from source repositories into your LLM context. Authenticate with Context7 when prompted.
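
To show why no local runtime is needed, this minimal sketch builds a client entry that holds only a URL rather than a command to launch. The URL comes from the description above; the mcpServers, type, and url keys, the server name context7, and the remote_server_config helper are assumptions, so check your MCP client's documentation for its exact schema.

```python
import json

# Hosted endpoint named in the plugin description.
CONTEXT7_URL = "https://mcp.context7.com/mcp"


def remote_server_config(name, url):
    """Hypothetical helper: describe one remote MCP server for a client.

    The key names ("mcpServers", "type", "url") are an assumed schema.
    """
    # There is no command to run, so nothing is launched locally.
    return {"mcpServers": {name: {"type": "http", "url": url}}}


config = remote_server_config("context7", CONTEXT7_URL)
print(json.dumps(config, indent=2))
```

The sketch stores no credentials, since authentication happens when Context7 prompts for it.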

Code Simplifier

Agent that simplifies and refines code for clarity, consistency, and maintainability while preserving functionality.

Playwright

Browser automation and end-to-end testing MCP server by Microsoft. Enables Claude to interact with web pages, take screenshots, fill forms, click elements, and perform automated browser testing workflows.