Zillow

Search homes, rentals, neighborhoods, and affordability

Search millions of U.S. homes and rentals with rich filters for price, home type, commute time, schools, pets, and amenities. Get detailed property information by address, explore city and neighborhood real estate insights, access Zestimate home value estimates, and understand local market trends. You can also calculate home affordability and monthly mortgage payments using live rates from Zillow Home Loans. No Zillow account required.

Tools

  • calculateHomeAffordability
  • get_rent_zestimate
  • get_zestimate
  • get_zestimate_history
  • get_zestimate_info
  • interestRateMortgagePaymentSimulator
  • zillow_city_neighborhood_real_estate_information
  • zillow_property_details_by_address_or_name
  • zillow_property_search
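
This minimal sketch of mortgage payment and affordability arithmetic assumes a standard fixed-rate, fully amortizing loan with monthly compounding. The function names, parameters, and sample figures (including the 6% rate) are hypothetical. They are not the plugin's tool signatures or Zillow Home Loans rates, and the actual tools may calculate these values differently.

```python
# Hypothetical helpers for illustration only; not the Zillow tool API.
# Assumption: fixed-rate, fully amortizing loan, principal and interest only.

def monthly_payment(principal: float, annual_rate: float, years: int) -> float:
    """Monthly principal-and-interest payment for a given loan amount."""
    n = years * 12        # number of monthly payments
    r = annual_rate / 12  # monthly interest rate
    if r == 0:
        return principal / n  # no interest: split the principal evenly
    return principal * r / (1 - (1 + r) ** -n)


def max_loan(monthly_budget: float, annual_rate: float, years: int) -> float:
    """Largest loan a monthly budget covers (inverse of monthly_payment)."""
    n = years * 12
    r = annual_rate / 12
    if r == 0:
        return monthly_budget * n
    return monthly_budget * (1 - (1 + r) ** -n) / r


# Sample figures (assumed): a $300,000 loan at 6% over 30 years.
payment = monthly_payment(300_000, 0.06, 30)
print(f"Monthly payment: ${payment:,.2f}")  # Monthly payment: $1,798.65
```

Under these assumptions, affordability is the payment formula solved for the loan amount. The sketch leaves out property taxes, insurance, and the down payment, all of which would change a real estimate.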

Only use plugins from developers you trust. Anthropic does not control which tools developers make available and cannot verify that they will work as intended or that they won’t change.

Shopify

Build, manage, and analyze your Shopify store

By Shopify

vidIQ

Research and create for YouTube, Instagram & TikTok

By vidIQ

Fourthwall

Make custom merch & streetwear

By Fourthwall

Flipsnack

Find, create, update, share, embed, and get analytics for the flipbooks in your Flipsnack account.

By Flipsnack

Bling MCP

Access and manage your Bling account directly in Claude.

By Bling

Yelp

Discover and connect with local services, restaurants, and nearby businesses

By Yelp Inc.
