Zip

Look up purchase requests, approvals, vendors, purchase orders and invoices in Zip, the AI for Procurement platform, directly from Claude.

Connect Claude to your Zip account to answer procurement questions in plain language, using your own data and your own Zip permissions.

What you can do:

- Check the status of purchase requests, who has approved them, and what is still pending

- Look up vendors, agreements, purchase orders, invoices and credit memos

- Review your pending approvals

- Search the catalog and browse departments, locations, general ledger (GL) accounts, categories and other company settings

- Inspect workflow configurations and intake forms to see how requests are routed

Tools

  • get_agreement
  • get_attachment
  • get_attachment_download_url
  • get_cash_back
  • get_category
  • get_change_order
  • get_context_library
  • get_credit_memo
  • get_currency
  • get_department
  • get_expense_category
  • get_field
  • get_gl_account
  • get_invoice
  • get_item_account
  • get_item_receipt
  • get_location
  • get_lookup
  • get_lookup_option
  • get_options_for_field
  • get_payment_terms
  • get_payout
  • get_permission_group
  • get_product

Only use plugins from developers you trust. Anthropic does not control which tools developers make available and cannot verify that they will work as intended or that they won’t change.
