ZipRecruiter

Search ZipRecruiter jobs and apply without leaving Claude. Find remote, part-time, and full-time jobs near you.

Find jobs hiring now on ZipRecruiter and apply without leaving Claude. Search by job title or location, including jobs near you, then narrow the results by salary, distance, remote or work-from-home status, part-time or full-time schedule, and date posted.

When you find a job you like, sign in to your ZipRecruiter account (or create one) and apply right in the chat. Claude can use the resume and contact info already on your ZipRecruiter profile, or you can add them in the conversation. Claude then walks you through any screening questions. For jobs hosted on a company's website, you'll finish applying on that site.

Examples:

"Find part-time warehouse jobs near me"

"Find remote customer service jobs that pay at least $20 an hour"

"Apply to the second job"

Tools

  • search_jobs

Only use plugins from developers you trust. Anthropic does not control which tools developers make available and cannot verify that they will work as intended or that they won’t change.

Other plugins

Indeed

Search for jobs on Indeed

By Indeed

Upwork

Post jobs, hire talent, or find work

By Upwork

Dice

Find active tech jobs on Dice

By Dice.com

Snagajob

Find your next job.

By JobGet

BoardWise

Calm board-defense guidance for licensed pros.

By BoardWise

Google Drive

Search, read, and upload files instantly

By Google
