Zite

Manage and query your Zite data

Zite lets users work with their private workspace data through Claude: they can inspect, query, analyze, and update databases, tables, fields, and records, and run aggregations.

Tools

  • list_databases
  • get_database
  • get_table_schema
  • query_records
  • count_records
  • get_record
  • aggregate_records
  • create_database
  • create_table
  • update_table
  • delete_table
  • create_field
  • update_field
  • delete_field
  • create_record
  • update_record
  • delete_record
  • bulk_create_records
  • bulk_update_records
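
The tool names follow a verb-first pattern, which suggests a rough split between tools that read data, tools that change it, and tools that delete it. The sketch below groups the tools by name prefix so that a caller could ask for confirmation before anything other than a read. The grouping is an assumption inferred from the names alone, not documented Zite behavior, and Access, classify_tool, and needs_confirmation are hypothetical names introduced for illustration.

```python
from enum import Enum


class Access(Enum):
    """Hypothetical access levels; not part of the Zite plugin."""
    READ = "read"
    WRITE = "write"
    DELETE = "delete"
    UNKNOWN = "unknown"


# Assumption: the leading verb in a tool name reflects its side effects.
READ_PREFIXES = ("list_", "get_", "query_", "count_", "aggregate_")
WRITE_PREFIXES = ("create_", "update_", "bulk_create_", "bulk_update_")
DELETE_PREFIXES = ("delete_",)


def classify_tool(name: str) -> Access:
    """Guess a tool's access level from its name prefix (hypothetical helper)."""
    if name.startswith(READ_PREFIXES):
        return Access.READ
    if name.startswith(WRITE_PREFIXES):
        return Access.WRITE
    if name.startswith(DELETE_PREFIXES):
        return Access.DELETE
    return Access.UNKNOWN


def needs_confirmation(name: str) -> bool:
    """Only tools that look read-only skip confirmation (hypothetical helper)."""
    return classify_tool(name) is not Access.READ


for tool in ("query_records", "bulk_update_records", "delete_table"):
    print(tool, classify_tool(tool).value, needs_confirmation(tool))
# query_records read False
# bulk_update_records write True
# delete_table delete True
```

A name that matches none of the prefixes falls into UNKNOWN and still requires confirmation, which is the cautious default if the developer later adds or renames tools.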

Only use plugins from developers you trust. Anthropic does not control which tools developers make available and cannot verify that they will work as intended or that they won’t change.

Notion

Auto-connect

Connect your Notion workspace to search, update, and power workflows across tools

By Notion

Supabase

Auto-connect

Manage databases, authentication, and storage

By Supabase

Airtable

Bring your structured data to Claude

By Airtable

Cloudflare

Build websites and applications, and manage your Cloudflare account

By Cloudflare

Lovable

Auto-connect

Build, iterate, inspect, and deploy Lovable apps

By Lovable

Google Cloud BigQuery

BigQuery: Advanced analytical insights for agents

By Google
