Zocdoc

Find in-network doctors, see ratings from real patients, and book instantly

Find and book care with Zocdoc, right from Claude. Describe what you’re looking for and explore in-network doctors who accept new patients. Compare ratings from real patients, see open appointments, and book instantly, all without leaving your chat. With 250,000+ doctors across 200+ specialties and 20,000 insurance plans, you can find the right care and get seen sooner. One in three appointments takes place within 48 hours of booking. Join more than 20 million patients who trust Zocdoc to find and book care.

Tools

  • bookAppointment
  • findCare
  • searchProviderByName

Only use plugins from developers you trust. Anthropic does not control which tools developers make available and cannot verify that they will work as intended or that they won’t change.

Strava

Analyze, summarize, and explore your Strava data

By Strava, Inc.

athletedata

Connect Garmin, WHOOP, Oura, Apple Health, and 40+ apps so Claude can analyze your training, sleep, and heart rate variability (HRV), and send workouts straight to your watch.

By HealthspanOS AG

Hevy

Hevy is a mobile app for tracking gym workouts. Analyze your workouts, build programs, and save them to Hevy.

By Hevy Studios S.L.

Flexpa

All your health records, from your doctor's office to your health insurance, in one place

By Flexpa

Demographic and Health Surveys

Data from The Demographic and Health Surveys Program

By ICF

athenahealth (beta)

Your athenahealth records, securely connected to Claude

By athenahealth
