Zocks

Analyze client conversations, patterns, and insights.

Zocks connects Claude to the client data financial advisors rely on, including conversation intelligence, meeting insights, and the goals, concerns, and planning opportunities captured across every interaction. With this context, Claude can analyze client history to surface tax considerations, estate planning signals, and other client-specific insights that advisors may want to explore further.

Tools

  • contacts_search_contacts
  • contacts_get_contact_details
  • meetings_list_past_sessions
  • meetings_list_upcoming_sessions
  • meetings_get_transcript
  • ai_results_list_results
  • ai_results_get_ai_result
  • ai_results_get_agent_result

Only use plugins from developers you trust. Anthropic does not control which tools developers make available and cannot verify that they will work as intended or that they won’t change.

Other plugins

Shopify

Build, manage, and analyze your Shopify store.

By Shopify

HubSpot

Auto-connect

CRM context for every answer, insight, and action.

By HubSpot

monday.com

Auto-connect

monday.com project management & CRM for projects, tasks, portfolios, boards, workflows, milestones, dependencies, forms, dashboards, cross-project portfolio status, and critical paths.

By monday.com

[Retiring] Intuit QuickBooks

Retiring January 2027. Send QuickBooks invoices, estimates, and payment links; get reports, bills, customers, leads, payroll, benchmarks, and loans. Move to Intuit QuickBooks to keep working in Claude.

By Intuit QuickBooks

Apollo.io

Auto-connect

Find leads by hiring and funding signals, enrich contacts, and manage outreach sequences.

By Apollo.io

Affinity

Search, update, and prep deals without switching tabs.

By Affinity
