Zocks Advisor Intelligence

Seven skills for financial advisors, built exclusively on Zocks' structured meeting intelligence: behavioral profiles and relationship temperature, attrition-risk ranking, a held-away asset pipeline, client journey dossiers, annual review packs, next-best-action analysis, and a two-horizon tax opportunity scan. Every skill requires the Zocks MCP connection and refuses to run without it; transcript uploads and other connectors cannot substitute for it.

What’s included

  • client-attrition-risk: Finds the clients an advisor is quietly losing from their own book, ranking the households that have gone silent past their usual rhythm by how they felt last time, whether their sentiment was already…
  • client-behavioral-profile: Reads one advisory client or household two ways: a fast temperature check on whether they are cooling, steady or warming, and a full behavioral profile covering what motivates them, what they are afr…
  • client-journey: Builds a client-ready Client Journey for one household: a five-stage lifecycle timeline marking where the family sits today, a relationship tree including beneficiaries never met, their outside profe…
  • held-away-radar: Ranked pipeline of held-away asset opportunities from the advisor's own recent meetings (old 401(k)s, outside brokerage accounts, inheritances, business sale proceeds, real estate, spouse assets), gr…
  • household-review-pack: Prepares an annual or semi-annual household review from the last 12 to 24 months: goals then versus now, what changed in their finances and their life, the decisions taken, the commitments made, and…
  • next-best-action: Deep single-household analysis naming the one highest-value next action and proving why: unused tax space, a closing Roth conversion window, RMD and IRMAA sequencing, Social Security and survivor mat…
  • tax-opportunity-scan: Builds a household's full tax opportunity picture from every analyzed meeting on record, across two horizons: current-year items with deadlines (deferral capacity, a second plan nobody checked, taxab…
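
The idea behind client-attrition-risk (flag households that have gone silent past their usual rhythm, then rank them by how they felt last time) can be sketched in a few lines. This is a minimal illustration, not the skill's actual logic. It assumes "usual rhythm" means the median gap between meetings and that sentiment is a score from -1 to 1. `Household`, `usual_gap_days`, `rank_attrition_risk`, and the sample data are all hypothetical.

```python
from dataclasses import dataclass
from datetime import date
from statistics import median


@dataclass
class Household:
    """Hypothetical record; not a Zocks data model."""
    name: str
    meetings: list[date]
    last_sentiment: float  # assumption: -1 (negative) to 1 (positive)


def usual_gap_days(meetings: list[date]) -> float:
    """Assumption: 'usual rhythm' is the median number of days between meetings."""
    ordered = sorted(meetings)
    return median((b - a).days for a, b in zip(ordered, ordered[1:]))


def rank_attrition_risk(households: list[Household], today: date) -> list[str]:
    """Return the names of overdue households, highest risk first."""
    overdue = []
    for h in households:
        if len(h.meetings) < 2:
            continue  # a single meeting gives no rhythm to compare against
        gap = usual_gap_days(h.meetings)
        silence = (today - max(h.meetings)).days
        if gap > 0 and silence > gap:
            # Sort key: lowest sentiment first, then most overdue relative to rhythm.
            overdue.append((h.last_sentiment, -silence / gap, h.name))
    return [name for _, _, name in sorted(overdue)]


# Invented sample data, for illustration only.
book = [
    Household("A", [date(2024, 1, 1), date(2024, 4, 1), date(2024, 7, 1)], 0.2),
    Household("B", [date(2024, 1, 1), date(2024, 7, 1), date(2024, 12, 1)], -0.8),
    Household("C", [date(2024, 3, 1), date(2024, 6, 1)], -0.5),
]
print(rank_attrition_risk(book, date(2025, 1, 1)))  # ['C', 'A']
```

Household B has the lowest sentiment but is left out because it is still within its own rhythm. Comparing each household with its own history, rather than a fixed cutoff, avoids flagging clients who simply meet less often.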