Zoho Analytics

Turn natural language into data insights. Analyze BI data, visualize trends, and answer complex business questions using Zoho Analytics.

The Zoho Analytics MCP Server (Beta) implements the Model Context Protocol (MCP), a standardized interface that lets AI models interact with applications. The server acts as middleware between AI agents and Zoho Analytics, exposing data analysis capabilities through a unified interface.
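
As a rough picture of what that standardized interface looks like, here is a minimal sketch of the messages an AI agent might send to an MCP server. MCP messages use JSON-RPC 2.0, and `tools/list` and `tools/call` are standard MCP methods. The helper `make_request` is this example's own, and `your_tool` is a placeholder for a tool name that the server returns. The sketch only builds the messages; transport, authentication, and the initialization handshake are left out.

```python
import json
from itertools import count

# Each JSON-RPC request needs its own id so responses can be matched to it.
_request_ids = count(1)


def make_request(method, params=None):
    """Helper: build a JSON-RPC 2.0 request as a dict."""
    message = {"jsonrpc": "2.0", "id": next(_request_ids), "method": method}
    if params is not None:
        message["params"] = params
    return message


# Step 1: ask the server which tools it exposes.
list_tools = make_request("tools/list")

# Step 2: call one tool by name.
# Replace the placeholder name and fill in the arguments from the tools/list response.
call_tool = make_request(
    "tools/call",
    {
        "name": "your_tool",
        "arguments": {},
    },
)

# Serialize each request to JSON, as it would be sent to the server.
for request in (list_tools, call_tool):
    print(json.dumps(request))
```

Because the agent discovers tool names and input schemas from the `tools/list` response, it does not need them hard-coded in advance.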

Other plugins

Google Drive

Search, read, and upload files instantly

By Google

Gmail

Draft replies, summarize threads, and search your inbox

By Google

Google Calendar

Manage your schedule and coordinate meetings effortlessly

By Google

Microsoft 365

Access SharePoint, OneDrive, Outlook, and Teams directly in Claude

By Anthropic

Canva

Auto-connect

Search, create, autofill, and export Canva designs

By Canva

Slack

Auto-connect

Send messages, create canvases, and fetch Slack data

By Slack
