Connect to Zoho Books through MCP (Model Context Protocol) to automate billing and finance workflows.
Tools
- get_item
- list_contacts
- list_taxes
- delete_contact
- get_expense
- get_invoice
- get_user
- create_item
- delete_sales_order
- delete_item
- update_tax
- delete_estimate
- list_invoices
- update_estimate
- create_purchase_order
- update_purchase_order
- create_sales_order
- get_customer_payment
- get_contact
- list_purchase_orders
- list_users
- delete_customer_payment
- list_sales_orders
- get_purchase_order
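
An MCP client invokes tools like these by sending a JSON-RPC `tools/call` request. A minimal sketch of building that request follows, with a check that requires confirmation for any tool whose name doesn't start with `get_` or `list_`. The `build_tool_call` helper and its `confirmed` flag are hypothetical, and the arguments are placeholders; the real argument names come from each tool's input schema.

```python
import json

# The helper builds calls to tools with these prefixes without confirmation.
NO_CONFIRM_PREFIXES = ("get_", "list_")


def build_tool_call(request_id, name, arguments, confirmed=False):
    """Hypothetical helper: serialize an MCP tools/call request as JSON."""
    # Refuse any tool outside these prefixes unless the caller confirms.
    if not name.startswith(NO_CONFIRM_PREFIXES) and not confirmed:
        raise PermissionError(f"{name}: confirmation required")
    return json.dumps({
        "jsonrpc": "2.0",
        "id": request_id,
        "method": "tools/call",
        "params": {"name": name, "arguments": arguments},
    })


# Replace the placeholder argument with one from the tool's input schema.
get_request = build_tool_call(1, "get_invoice", {"<argument_name>": "<value>"})

# Placeholder argument again; this helper needs confirmed=True for a delete.
delete_request = build_tool_call(
    2, "delete_contact", {"<argument_name>": "<value>"}, confirmed=True
)

print(get_request)
print(delete_request)
```

The check allows a fixed set of prefixes rather than blocking specific ones, so a tool with an unfamiliar name requires confirmation by default. A client can retrieve the actual input schemas with a `tools/list` request.
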
Only use plugins from developers you trust. Anthropic does not control which tools developers make available and cannot verify that they will work as intended or that they won’t change.

