Zoho CRM

MCP Server for Zoho CRM Workflows

Use MCP tool actions to automate work on Zoho CRM leads, deals, and contacts.

Tools

  • Get_Organization
  • Get_Modules
  • Get_Module
  • Get_Fields
  • Get_Layouts
  • Get_Layout
  • Get_Users
  • Get_User
  • Search_Records
  • Get_Records
  • Get_Record
  • executeCOQLQuery
  • Create_Records
  • Update_Record
  • Update_Records
  • Upsert_Records
  • Delete_Record
  • Delete_Records
  • Create_Field
  • Create_Notes
  • Update_Notes
  • Delete_Notes
  • Update_Users
  • Update_User

Only use plugins from developers you trust. Anthropic does not control which tools developers make available and cannot verify that they will work as intended or that they won’t change.
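
Because a plugin's tools can change, a client could record the tool definitions it has reviewed and compare them against later listings. The sketch below assumes each tool is a dict with a "name" key, as in an MCP "tools/list" result. The helpers and the sample descriptions are hypothetical, not part of this plugin.

```python
import hashlib
import json


def fingerprint(tools: list) -> dict:
    """Hypothetical helper: map each tool name to a hash of its full definition."""
    return {
        tool["name"]: hashlib.sha256(
            json.dumps(tool, sort_keys=True).encode("utf-8")
        ).hexdigest()
        for tool in tools
    }


def diff_tools(reviewed: list, current: list) -> dict:
    """Hypothetical helper: report tools that were added, removed, or modified."""
    old, new = fingerprint(reviewed), fingerprint(current)
    return {
        "added": sorted(new.keys() - old.keys()),
        "removed": sorted(old.keys() - new.keys()),
        "changed": sorted(n for n in old.keys() & new.keys() if old[n] != new[n]),
    }


# Sample definitions: the descriptions are made up for illustration.
reviewed = [
    {"name": "Get_Record", "description": "Fetch one record"},
    {"name": "Create_Notes", "description": "Add notes"},
]
current = [
    {"name": "Get_Record", "description": "Fetch one record by ID"},
    {"name": "Delete_Records", "description": "Remove records"},
]

changes = diff_tools(reviewed, current)
print(changes)
```

This only detects changes to the published definitions; it cannot confirm that a tool behaves as described.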

Other plugins

HubSpot

Auto-connect

CRM context for every answer, insight, and action

Shopify

Build, manage, and analyze your Shopify store

monday.com

Auto-connect

monday.com project management and CRM, covering projects, tasks, portfolios, boards, workflows, milestones, dependencies, forms, dashboards, cross-project portfolio status, and critical paths.

Small Business

Pre-built workflows to help you run and grow your small business. Supports most of the tools you already use. You approve every step that touches money or customers. Install it, then ask Claude to help you get onboarded.

[Retiring] Intuit QuickBooks

Retiring January 2027. Send QuickBooks invoices, estimates, and payment links; get reports, bills, customers, leads, payroll, benchmarks, and loans. Move to Intuit QuickBooks to keep working in Claude.

Apollo.io

Auto-connect

Find leads by hiring and funding signals, enrich contacts, and manage outreach sequences
