Zoho Desk

Zoho Desk MCP for Customer Support Automation

Automate Zoho Desk customer support workflows with Model Context Protocol (MCP) tools for managing tickets, contacts, and knowledge base articles.

Tools

  • getAccount
  • getContact
  • createTicket
  • updateTicket
  • getTickets
  • getTicket
  • deleteTicket
  • getTicketsByContact
  • getTicketsMetrics
  • markTicketAsRead
  • getTicketHistory
  • sendReply
  • getThreads
  • getThread
  • getTicketConversations
  • createTicketComment
  • updateTicketComment
  • getTicketComments
  • getTicketComment
  • deleteTicketComment
  • searchTickets
  • searchContacts
  • searchAccounts
  • createTask

Only use plugins from developers you trust. Anthropic does not control which tools developers make available and cannot verify that they will work as intended or that they won’t change.
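
Since the available tools can change, one possible check is to compare a previously reviewed set of tool names against the result of an MCP `tools/list` request. This is a minimal sketch, assuming a single-page result; the `diff_tools` helper, the sample result, and the name `hypotheticalNewTool` are invented for illustration.

```python
def diff_tools(reviewed, tools_list_result):
    """Hypothetical helper: return (added, removed) tool names, sorted."""
    current = {tool["name"] for tool in tools_list_result["tools"]}
    return sorted(current - reviewed), sorted(reviewed - current)


# A small subset of the Zoho Desk tool names, standing in for a reviewed snapshot.
reviewed = {"getTicket", "sendReply", "deleteTicket"}

# ASSUMPTION: made-up tools/list result, trimmed to the "name" field.
sample_result = {
    "tools": [
        {"name": "getTicket"},
        {"name": "sendReply"},
        {"name": "hypotheticalNewTool"},  # hypothetical, not a real tool
    ]
}

added, removed = diff_tools(reviewed, sample_result)
print("added:", added)      # added: ['hypotheticalNewTool']
print("removed:", removed)  # removed: ['deleteTicket']
```

Comparing names only catches added or removed tools; a tool that keeps its name but changes its description or input schema would need a comparison of those fields too.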
