Zoho Projects

Zoho Projects MCP for Task & Project Automation

Look up Zoho Projects portals and manage projects, task lists, tasks, and phases through Model Context Protocol (MCP) tools.

Tools

  • getAllPortals
  • getPortalDetails
  • getAllProjects
  • getProjectDetails
  • createProject
  • updateProject
  • trashProject
  • restoreProject
  • getTaskListsByPortal
  • getAllProjectTaskLists
  • getTaskListDetails
  • createTaskList
  • createDefaultTasklist
  • updateTaskList
  • getTasksByPortal
  • getTasksByProject
  • getTaskDetails
  • createTask
  • updateTask
  • getPhases
  • getProjectPhases
  • getPhaseDetail
  • createPhase
  • updatePhase
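
An MCP client invokes tools like these with JSON-RPC 2.0 messages: "tools/list" discovers the available tools and their input schemas, and "tools/call" runs one by name. A minimal sketch follows that only builds the messages and does not send them. The tool name comes from the list above. The helper functions are the example's own, and the argument name and value are placeholders.

```python
import itertools
import json

# Each JSON-RPC request needs an id so its response can be matched to it.
_request_ids = itertools.count(1)


def mcp_request(method, params=None):
    """Hypothetical helper: build a JSON-RPC 2.0 request as a dict."""
    message = {"jsonrpc": "2.0", "id": next(_request_ids), "method": method}
    if params is not None:
        message["params"] = params
    return message


def tool_call_request(name, arguments):
    """Hypothetical helper: build a "tools/call" request for one tool."""
    return mcp_request("tools/call", {"name": name, "arguments": arguments})


# Ask the server which tools it exposes and what inputs they accept.
discover = mcp_request("tools/list")

# Replace the placeholder with the arguments from the tool's inputSchema.
create_task = tool_call_request(
    "createTask",
    {"ARGUMENT_NAME": "ARGUMENT_VALUE"},
)

# Print each request as a single line of JSON.
for message in (discover, create_task):
    print(json.dumps(message))
```

In practice, the real argument names should be read from the inputSchema field that "tools/list" returns for each tool, rather than hard-coded from a guess.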

Only use plugins from developers you trust. Anthropic does not control which tools developers make available and cannot verify that they will work as intended or that they won’t change.

Atlassian

Auto-connect

Search, read and update Jira, Confluence, Bitbucket, Loom and other Atlassian apps with your existing Atlassian permissions.

By Atlassian

HubSpot

Auto-connect

CRM context for every answer, insight, and action

By HubSpot

Linear

Auto-connect

Manage issues, projects & team workflows in Linear

By Linear (Linear Orbit, Inc.)

Asana

Auto-connect

Connect to Asana to coordinate tasks, projects, and goals

By Asana

ClickUp

Auto-connect

Project management & collaboration for teams & agents

By ClickUp

monday.com

Auto-connect

monday.com project management & CRM for projects, tasks, portfolios, boards, workflows, milestones, dependencies, forms, dashboards, cross-project portfolio status, and critical paths.

By monday.com
