Zoho Show

Create, edit, and manage presentation decks

Connect to Zoho Show to build presentations just by describing what you need. Assemble a deck's slides, text, shapes, themes, and layouts without leaving the chat. Restructure existing decks, refine individual slides, and turn rough outlines into polished, shareable presentations.

Tools

  • createPresentation
  • createSdkPresentationAnchoringAlign
  • createSdkPresentationAnchoringDistribute
  • createSdkPresentationAnchoringFeasibility
  • createSdkPresentationAnchoringSnap
  • createSdkPresentationAnchoringStatus
  • createSdkPresentationDataBatchUpdate
  • createSdkPresentationDataUpdate
  • createSdkPresentationDataValidate
  • createSdkPresentationSlideAudio
  • createSdkPresentationSlidePicture
  • createSdkPresentationSlideStructuredChart
  • createSdkPresentationSlideStructuredFlowchart
  • createSdkPresentationSlideStructuredTable
  • createSdkPresentationSlideTableDeletecolumns
  • createSdkPresentationSlideTableDeleterows
  • createSdkPresentationSlideTableEditcelltext
  • createSdkPresentationSlideTableInsertcolumns
  • createSdkPresentationSlideTableInsertrows
  • createSdkPresentationSlideTableMergecells
  • createSdkPresentationSlideTableSetcelltext
  • createSdkPresentationSlideTableUnmergecells
  • createSdkPresentationSlideTextEdit
  • createSdkPresentationSlideTextStyle

Only use plugins from developers you trust. Anthropic does not control which tools developers make available and cannot verify that they will work as intended or that they won’t change.
