Zoho Analytics Cloud

The Zoho Analytics MCP (Model Context Protocol) Server lets AI assistants query and analyze business data using natural language.

The Zoho Analytics MCP connector lets AI assistants work with business data and analytics through natural-language requests.

It can access reports, dashboards, tables, and data across connected data sources.

With the required permissions, it can query, analyze, and manage data and analytics resources.

Tools

  • ZohoMCP_executeTool
  • ZohoMCP_getFeatures
  • ZohoMCP_getSchema
  • ZohoMCP_listTools

Only use plugins from developers you trust. Anthropic does not control which tools developers make available and cannot verify that they will work as intended or that they won’t change.

Other plugins

Notion

Auto-connect

Connect your Notion workspace to search and update content and to power workflows across tools.

Small Business

Pre-built small business workflows to help you run and grow your business. Supports most of the tools you already use. You approve every step that touches money or customers. Install it, then ask Claude to help you get onboarded.

Wispr Flow

Auto-connect

Your meetings, notes, and tasks from Wispr Flow, now available as native context for Claude.

Atlassian

Auto-connect

Search, read, and update Jira, Confluence, Bitbucket, Loom, and other Atlassian apps with your existing Atlassian permissions.

Supabase

Auto-connect

Manage databases, authentication, and storage.

HubSpot

Auto-connect

CRM context for every answer, insight, and action.
