Zoho Billing

The Zoho Billing MCP Server lets AI assistants access and manage billing and subscription data using natural language.

Through the Zoho Billing MCP connector, an assistant can manage customers, subscriptions, invoices, payments, plans, and related billing records.

With the required permissions, it can create and update those records and manage billing operations.

Tools

  • ZohoMCP_executeTool
  • ZohoMCP_getFeatures
  • ZohoMCP_getSchema
  • ZohoMCP_listTools

Only use plugins from developers you trust. Anthropic does not control which tools developers make available and cannot verify that they will work as intended or that they won’t change.

View all plugins

Wispr Flow

Auto-connect

Your meetings, notes, and tasks from Wispr Flow, now native context for Claude.

Notion

Auto-connect

Connect your Notion workspace to search, update, and power workflows across tools.

Atlassian

Auto-connect

Search, read, and update Jira, Confluence, Bitbucket, Loom, and other Atlassian apps with your existing Atlassian permissions.

Shopify

Build, manage, and analyze your Shopify store.

HubSpot

Auto-connect

CRM context for every answer, insight, and action.

Linear

Auto-connect

Manage issues, projects, and team workflows in Linear.
