Zoho Books

Accounting tasks made simple with Claude

Connect Zoho Books to Claude to get answers from your accounting data and handle everyday tasks by describing what you need in chat. Ask about your sales, expenses, and receivables, or have Claude create and update records for you, without searching through lists or opening each record manually in Zoho Books.

Key features:

Get answers from your data – Ask about your invoices, customer payments, expenses, quotes, and orders for any period, and compare figures across periods.

Create sales and purchase transactions – Create invoices, quotes, sales orders, and purchase orders from the details you share in the chat, then review them in Zoho Books before you send them.

Track receivables – See unpaid and overdue invoices and outstanding balances, and get a payment reminder drafted for each customer.

Get your key reports – Ask for your Profit and Loss, Balance Sheet, Cash Flow, or Aging reports for any period, and compare them across periods.

See what needs your attention today – Ask Claude for a quick rundown of overdue invoices, open quotes, and pending orders, ranked by priority.

Record payments and expenses – Record several customer payments or expenses in one request, and Claude applies each payment to the right invoice.

Keep records up to date – Add, update, or delete customers, vendors, items, and taxes, including changes across many records in one request.
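
To make the receivables features above more concrete, here is a minimal sketch of the arithmetic behind an aging summary and an overdue rundown. The `Invoice` fields, the 30-day bucket boundaries, the "largest balance first" ranking rule, and the sample data are all assumptions for illustration; they are not Zoho Books' data model or the logic the plugin uses.

```python
from dataclasses import dataclass
from datetime import date
from decimal import Decimal


# Hypothetical invoice record; real Zoho Books fields may differ.
@dataclass(frozen=True)
class Invoice:
    number: str
    due: date
    balance: Decimal  # amount still unpaid


# Assumed buckets as (max days past due, label); anything older is OVERFLOW.
BUCKETS = [(0, "Current"), (30, "1-30"), (60, "31-60"), (90, "61-90")]
OVERFLOW = "Over 90"


def aging_summary(invoices, as_of):
    """Total the unpaid balance in each days-past-due bucket."""
    totals = {label: Decimal("0") for _, label in BUCKETS}
    totals[OVERFLOW] = Decimal("0")
    for inv in invoices:
        days_late = (as_of - inv.due).days  # zero or negative: not yet overdue
        label = next(
            (name for limit, name in BUCKETS if days_late <= limit), OVERFLOW
        )
        totals[label] += inv.balance
    return totals


def overdue_rundown(invoices, as_of):
    """List overdue invoices by an assumed priority: largest, then oldest."""
    overdue = [i for i in invoices if i.due < as_of and i.balance > 0]
    return sorted(overdue, key=lambda i: (-i.balance, i.due))


# Made-up sample data.
invoices = [
    Invoice("INV-1", date(2025, 7, 15), Decimal("500")),
    Invoice("INV-2", date(2025, 6, 10), Decimal("1200")),
    Invoice("INV-3", date(2025, 3, 1), Decimal("300")),
]
as_of = date(2025, 6, 30)
summary = aging_summary(invoices, as_of)
rundown = [inv.number for inv in overdue_rundown(invoices, as_of)]
print(summary)
print(rundown)  # ['INV-2', 'INV-3']
```

The sketch uses `Decimal` rather than `float` so that currency totals do not pick up binary rounding errors.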

Tools

  • ZohoMCP_executeTool
  • ZohoMCP_getFeatures
  • ZohoMCP_getSchema
  • ZohoMCP_listTools

Only use plugins from developers you trust. Anthropic does not control which tools developers make available and cannot verify that they will work as intended or that they won’t change.

Wispr Flow

Auto-connect

Your meetings, notes, and tasks from Wispr Flow, now native context for Claude.

By Wispr Flow

Notion

Auto-connect

Connect your Notion workspace to search, update, and power workflows across tools.

By Notion

Atlassian

Auto-connect

Search, read, and update Jira, Confluence, Bitbucket, Loom, and other Atlassian apps with your existing Atlassian permissions.

By Atlassian

HubSpot

Auto-connect

CRM context for every answer, insight, and action.

By HubSpot

Linear

Auto-connect

Manage issues, projects, and team workflows in Linear.

By Linear (Linear Orbit, Inc.)

Granola

Auto-connect

The AI notepad for meetings, now in Claude. Ask about your notes, transcripts, and meeting context.

By Granola
