Zoho CRM

Connect Claude to Zoho CRM, the cloud sales and customer platform. Query, create, update, and delete records, customize modules and fields, and manage workflow rules in plain language.

Zoho CRM is a cloud-based platform that brings sales, marketing, and customer service together. Teams use it to manage leads, contacts, accounts, and deals, follow structured sales processes with Blueprint, automate follow-ups with workflows and Cadences, and get AI insights from Zia.

The Zoho CRM connector gives Claude secure access to your CRM, so you can read, update, and configure it through conversation instead of navigating screens and menus.

Capabilities

Insights: Query standard and custom modules with COQL (CRM Object Query Language), including filtering, sorting, grouping, and pagination. Explore modules and field schemas.

Record management: Create, read, update, and delete records in any module. Run bulk operations and work with related records, such as the contacts and deals under an account.

Customization: Create custom modules and fields, adjust field properties such as label and required status, and manage page layouts, including activating or deactivating them.

Workflow automation: Create, update, list, and reorder workflow rules, manage task actions, and review workflow configuration.
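
To give a feel for the query capability above, here is a minimal sketch of a filtered, sorted COQL query read one page at a time. The field names (Deal_Name, Amount, Stage), the "limit offset, count" clause, and the response shape (data plus info.more_records) are assumptions about the Zoho CRM API. The helpers and sample rows are hypothetical, and fake_run_query stands in for a real call.

```python
import re
from typing import Callable, Iterator


def build_coql(module: str, fields: list[str], where: str,
               order_by: str, offset: int, limit: int) -> str:
    """Hypothetical helper: assemble one page of a COQL query."""
    # Assumption: pagination is written as "limit <offset>, <count>".
    return (f"select {', '.join(fields)} from {module} "
            f"where {where} order by {order_by} limit {offset}, {limit}")


def paginate(run_query: Callable[[str], dict], page_size: int, **query) -> Iterator[dict]:
    """Hypothetical helper: yield rows until no more records are reported."""
    offset = 0
    while True:
        page = run_query(build_coql(offset=offset, limit=page_size, **query))
        yield from page["data"]
        # Assumption: the response flags further pages in info.more_records.
        if not page["info"]["more_records"]:
            return
        offset += page_size


# Made-up rows, already in descending Amount order.
SAMPLE_DEALS = [{"Deal_Name": f"Deal {i}", "Amount": 1000 * i} for i in range(5, 0, -1)]


def fake_run_query(query: str) -> dict:
    """Stand-in for the CRM: honors only the limit clause of the query."""
    offset, limit = map(int, re.search(r"limit (\d+), (\d+)$", query).groups())
    rows = SAMPLE_DEALS[offset:offset + limit]
    return {"data": rows, "info": {"more_records": offset + limit < len(SAMPLE_DEALS)}}


deals = list(paginate(
    fake_run_query,
    page_size=2,
    module="Deals",
    fields=["Deal_Name", "Amount"],
    where="Stage = 'Qualification'",
    order_by="Amount desc",
))
print(len(deals))  # 5, fetched over three pages
```

With the connector, a request such as "show deals in Qualification, largest first" would take the place of writing a query like this by hand.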

Ideal for

Sales teams that want faster lookups and cleaner data, sales operations teams running bulk updates, and CRM admins and developers configuring modules, fields, layouts, and automation.
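
As a rough illustration of a bulk data cleanup, the sketch below normalizes one field, keeps only the records that change, and groups them into batches. The batch size of 100, the {"data": [...]} payload shape, the Email field, and the sample leads are assumptions, and build_update_batches is a hypothetical helper rather than part of the connector.

```python
from typing import Callable

BATCH_SIZE = 100  # Assumption: maximum records per update request.


def build_update_batches(records: list[dict], field: str,
                         clean: Callable[[str], str],
                         batch_size: int = BATCH_SIZE) -> list[dict]:
    """Hypothetical helper: batch updates for records whose value changes."""
    changes = []
    for record in records:
        new_value = clean(record[field])
        if new_value != record[field]:  # Skip records that are already clean.
            changes.append({"id": record["id"], field: new_value})
    # Assumption: each request wraps its records in a "data" list.
    return [{"data": changes[i:i + batch_size]}
            for i in range(0, len(changes), batch_size)]


# Made-up sample leads.
leads = [
    {"id": "1", "Email": " Ana@Example.com "},
    {"id": "2", "Email": "ben@example.com"},
    {"id": "3", "Email": "CY@EXAMPLE.COM"},
]

batches = build_update_batches(leads, "Email", lambda value: value.strip().lower())
print([record["id"] for record in batches[0]["data"]])  # ['1', '3']
```

Skipping unchanged records keeps the number of update requests as low as possible.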

Benefits

Spend less time on manual searching, data entry, and repetitive edits. Keep data accurate and consistent at scale. Set up and administer your CRM faster, without switching between tools.

Security and access

Sign-in uses OAuth, and every action follows your Zoho CRM role and permissions, so Claude can only do what your account allows. Calls count toward your Zoho CRM API credits.

Tools

  • ZohoMCP_executeTool
  • ZohoMCP_getFeatures
  • ZohoMCP_getSchema
  • ZohoMCP_listTools

Only use plugins from developers you trust. Anthropic does not control which tools developers make available and cannot verify that they will work as intended or that they won’t change.
