Zoho Desk

The Zoho Desk MCP (Model Context Protocol) Server lets AI assistants access and manage customer support data using natural language.

In response to natural-language requests, the Zoho Desk MCP connector can retrieve and manage tickets, contacts, accounts, and support activities.

With the required permissions, it can create, update, assign, and manage support tickets and related records.

Tools

  • ZohoMCP_executeTool
  • ZohoMCP_getFeatures
  • ZohoMCP_getSchema
  • ZohoMCP_listTools

Only use plugins from developers you trust. Anthropic does not control which tools developers make available and cannot verify that they will work as intended or that they won’t change.

Other plugins

ClickUp

Auto-connect

Project management and collaboration for teams and agents

By ClickUp

Wispr Flow

Auto-connect

Your meetings, notes, and tasks from Wispr Flow, now available as native context for Claude

By Wispr Flow

Gmail

Draft replies, summarize threads, and search your inbox

By Google

Microsoft 365

Access SharePoint, OneDrive, Outlook, and Teams directly in Claude

By Anthropic

Slack

Auto-connect

Send messages, create canvases, and fetch Slack data

By Slack

Notion

Auto-connect

Connect your Notion workspace to search it, update it, and power workflows across tools

By Notion
