Zoho Invoice

The Zoho Invoice MCP Server lets AI assistants manage invoices, payments, and billing data using natural language.

The Zoho Invoice Model Context Protocol (MCP) connector enables AI assistants to work with invoicing and payment data in response to natural-language requests.

It can create, retrieve, update, and manage invoices, customers, estimates, expenses, and payments.

With the required permissions, it can automate invoicing and related financial operations.

Tools

  • ZohoMCP_executeTool
  • ZohoMCP_getFeatures
  • ZohoMCP_getSchema
  • ZohoMCP_listTools

Only use plugins from developers you trust. Anthropic does not control which tools developers make available and cannot verify that they will work as intended or that they won’t change.
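
One possible way to notice such changes is to hash each tool definition at review time and compare the hashes later. This is a minimal sketch, assuming definitions shaped like MCP `tools/list` entries (`name`, `description`, `inputSchema`); the helper functions and the sample descriptions and schemas are hypothetical.

```python
import hashlib
import json


def fingerprint(tools: list[dict]) -> dict[str, str]:
    """Hypothetical helper: map each tool name to a SHA-256 hash of its definition."""
    return {
        # sort_keys keeps the hash independent of key order.
        tool["name"]: hashlib.sha256(
            json.dumps(tool, sort_keys=True).encode("utf-8")
        ).hexdigest()
        for tool in tools
    }


def changed_tools(approved: dict[str, str], current: dict[str, str]) -> list[str]:
    """Hypothetical helper: names of tools added, removed, or modified."""
    names = approved.keys() | current.keys()
    return sorted(n for n in names if approved.get(n) != current.get(n))


# Assumption: descriptions and schemas are made up for illustration.
schema = {"type": "object"}
reviewed = [
    {"name": "ZohoMCP_listTools", "description": "v1", "inputSchema": schema},
    {"name": "ZohoMCP_getSchema", "description": "v1", "inputSchema": schema},
]
latest = [
    {"name": "ZohoMCP_listTools", "description": "v1", "inputSchema": schema},
    {"name": "ZohoMCP_getSchema", "description": "v2", "inputSchema": schema},
]

print(changed_tools(fingerprint(reviewed), fingerprint(latest)))
# ['ZohoMCP_getSchema']
```

This check only detects changes to the published definitions; server-side behavior can change while the definitions stay identical.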

Wispr Flow

Auto-connect

Your meetings, notes, and tasks from Wispr Flow, now native context for Claude.

Notion

Auto-connect

Connect your Notion workspace to search, update, and power workflows across tools.

Atlassian

Auto-connect

Search, read, and update Jira, Confluence, Bitbucket, Loom, and other Atlassian apps with your existing Atlassian permissions.

HubSpot

Auto-connect

CRM context for every answer, insight, and action.

Linear

Auto-connect

Manage issues, projects, and team workflows in Linear.

Granola

Auto-connect

The AI notepad for meetings, now in Claude. Ask about your notes, transcripts, and meeting context.
