Zoho Mail

The Zoho Mail MCP Server lets AI assistants access and manage emails using natural language.

The Zoho Mail MCP (Model Context Protocol) connector lets AI assistants work with email and mailbox data through natural-language requests.

It can search, read, organize, and manage emails, folders, contacts, and related mail activities.

With the required permissions, it can also send and manage emails on a user's behalf.

Tools

  • ZohoMCP_executeTool
  • ZohoMCP_getFeatures
  • ZohoMCP_getSchema
  • ZohoMCP_listTools

Only use plugins from developers you trust. Anthropic does not control which tools developers make available and cannot verify that they will work as intended or that they won’t change.

Other plugins

ClickUp

Auto-connect

Project management and collaboration for teams and agents

Small Business

Pre-built workflows to help you run and grow your small business. Supports most of the tools you already use. You approve every step that touches money or customers. Install it, then ask Claude to help you get onboarded.

Wispr Flow

Auto-connect

Your meetings, notes, and tasks from Wispr Flow, now available as native context for Claude.

Gmail

Draft replies, summarize threads, and search your inbox

Microsoft 365

Access SharePoint, OneDrive, Outlook, and Teams directly in Claude

Slack

Auto-connect

Send messages, create canvases, and fetch Slack data
