Zoho PageSense

The Zoho PageSense MCP Server lets AI assistants analyze and optimize website experiences using natural language.

The Zoho PageSense MCP connector lets AI assistants analyze website visitor behavior and act on it through natural-language requests. It can access insights from experiments, heatmaps, funnels, polls, and visitor analytics. With the required permissions, it can also manage experiments and personalization workflows to improve website engagement and conversions.

Tools

  • ZohoMCP_executeTool
  • ZohoMCP_getFeatures
  • ZohoMCP_getSchema
  • ZohoMCP_listTools

Only use plugins from developers you trust. Anthropic does not control which tools developers make available and cannot verify that they will work as intended or that they won’t change.

Other plugins

Notion

Auto-connect

Connect your Notion workspace to search it, update it, and power workflows across tools.

By Notion

Wispr Flow

Auto-connect

Your meetings, notes, and tasks from Wispr Flow, now available as native context for Claude.

By Wispr Flow

Google Cloud BigQuery

BigQuery: advanced analytical insights for agents.

By Google

Atlassian

Auto-connect

Search, read, and update Jira, Confluence, Bitbucket, Loom, and other Atlassian apps using your existing Atlassian permissions.

By Atlassian

Supabase

Auto-connect

Manage databases, authentication, and storage.

By Supabase

HubSpot

Auto-connect

CRM context for every answer, insight, and action.

By HubSpot
