Zoho Payroll

The Zoho Payroll MCP server lets AI assistants manage payroll operations and employee compensation using natural language.

The Zoho Payroll MCP connector enables AI assistants to manage payroll processing and employee compensation using natural language.

It can create, run, track, and manage pay runs, employees, salary components, payslips, and reimbursements.

With the required permissions, it can automate payroll workflows and monitor payment and compliance status.

Tools

  • ZohoMCP_executeTool
  • ZohoMCP_getFeatures
  • ZohoMCP_getSchema
  • ZohoMCP_listTools

Only use plugins from developers you trust. Anthropic does not control which tools developers make available and cannot verify that they will work as intended or that they won’t change.
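Because tools can change, one possible precaution is to compare the tools a server currently advertises against the set you reviewed. This is a minimal sketch, assuming the standard MCP `tools/list` result shape (a `tools` array whose entries have a `name`). The helper `tool_changes`, the sample result, and the tool name `hypothetical_new_tool` are invented for illustration.

```python
# The four tool names shown in this listing.
REVIEWED_TOOLS = frozenset({
    "ZohoMCP_executeTool",
    "ZohoMCP_getFeatures",
    "ZohoMCP_getSchema",
    "ZohoMCP_listTools",
})


def tool_changes(tools_list_result, reviewed=REVIEWED_TOOLS):
    """Hypothetical helper: return (added, removed) tool names, each sorted."""
    advertised = {tool["name"] for tool in tools_list_result["tools"]}
    return sorted(advertised - reviewed), sorted(reviewed - advertised)


# ASSUMPTION: made-up result with one new tool and one missing tool.
sample_result = {
    "tools": [
        {"name": "ZohoMCP_executeTool"},
        {"name": "ZohoMCP_getSchema"},
        {"name": "ZohoMCP_listTools"},
        {"name": "hypothetical_new_tool"},
    ]
}

added, removed = tool_changes(sample_result)
print("added:", added)
print("removed:", removed)
```

This check only catches added or removed names; a tool that keeps its name but changes its behavior would go unnoticed.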

Other plugins

Wispr Flow

Auto-connect

Use your meetings, notes, and tasks from Wispr Flow as native context for Claude.

By Wispr Flow

Notion

Auto-connect

Connect your Notion workspace to search and update content and power workflows across tools.

By Notion

Atlassian

Auto-connect

Search, read and update Jira, Confluence, Bitbucket, Loom and other Atlassian apps with your existing Atlassian permissions.

By Atlassian

HubSpot

Auto-connect

CRM context for every answer, insight, and action.

By HubSpot

Linear

Auto-connect

Manage issues, projects, and team workflows in Linear.

By Linear (Linear Orbit, Inc.)

Granola

Auto-connect

The AI notepad for meetings, now in Claude. Ask about your notes, transcripts and meeting context.

By Granola
