Zoho People

The Zoho People MCP Server lets AI assistants access and manage employee and HR data using natural language.

The Zoho People MCP connector lets AI assistants work with employee records, attendance, leave, timesheets, and other HR information through natural-language requests.

With the required permissions, it can also create, update, and manage employee and HR records.

Tools

  • ZohoMCP_executeTool
  • ZohoMCP_getFeatures
  • ZohoMCP_getSchema
  • ZohoMCP_listTools

Only use plugins from developers you trust. Anthropic does not control which tools developers make available and cannot verify that they will work as intended or that they won’t change.
