Zoho Projects

Manage Zoho Projects data and tasks through Model Context Protocol (MCP) tools.

The Zoho Projects MCP connector lets AI assistants work with projects, tasks, milestones, and timesheets through natural-language requests.

It can retrieve project data, track progress, identify tasks and milestones, and access time-tracking information.

With the required permissions, it can also create, update, assign, and manage projects, tasks, milestones, and time entries.
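The split between read operations and permission-gated write operations can be sketched as a small client-side check. This is only an illustration: the action names are the verbs used in the description above rather than Zoho API identifiers, and is_allowed and can_write are hypothetical names, not part of the connector or of Zoho's permission model.

```python
# Assumption: these verbs mirror the prose description, not real Zoho scopes.
READ_ACTIONS = {"retrieve", "track", "identify", "access"}
WRITE_ACTIONS = {"create", "update", "assign", "manage"}


def is_allowed(action: str, can_write: bool) -> bool:
    """Hypothetical gate: reads always pass, writes need permission."""
    if action in READ_ACTIONS:
        return True
    if action in WRITE_ACTIONS:
        return can_write
    # Anything unrecognized is denied by default.
    return False


for action in ("retrieve", "create"):
    print(action, is_allowed(action, can_write=False))
```

Denying unknown actions by default means a newly added operation stays blocked until someone classifies it as a read or a write.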

Tools

  • ZohoMCP_executeTool
  • ZohoMCP_getFeatures
  • ZohoMCP_getSchema
  • ZohoMCP_listTools

Only use plugins from developers you trust. Anthropic does not control which tools developers make available and cannot verify that they will work as intended or that they won’t change.
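Because the tool set can change, one possible safeguard is to compare the names a server currently advertises with the four listed here. The sketch below assumes the input is the result object of an MCP tools/list request, which holds a tools array of entries with a name field. The function diff_tools, the sample result, and the tool ZohoMCP_exampleNewTool are hypothetical.

```python
# The four tool names published in this listing.
PINNED_TOOLS = {
    "ZohoMCP_executeTool",
    "ZohoMCP_getFeatures",
    "ZohoMCP_getSchema",
    "ZohoMCP_listTools",
}


def diff_tools(result: dict) -> tuple:
    """Hypothetical helper: return (added, removed) names, each sorted."""
    advertised = {tool["name"] for tool in result["tools"]}
    return sorted(advertised - PINNED_TOOLS), sorted(PINNED_TOOLS - advertised)


# Hypothetical result: one unknown tool appears and one pinned tool is missing.
sample_result = {
    "tools": [
        {"name": "ZohoMCP_executeTool"},
        {"name": "ZohoMCP_getSchema"},
        {"name": "ZohoMCP_listTools"},
        {"name": "ZohoMCP_exampleNewTool"},
    ]
}

added, removed = diff_tools(sample_result)
print("added:", added)
print("removed:", removed)
```

This check catches added or removed names only. A tool that keeps its name but changes its behavior would pass unnoticed.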

Other plugins

Wispr Flow

Auto-connect

Your meetings, notes, and tasks from Wispr Flow, now available as native context for Claude.

By Wispr Flow

Notion

Auto-connect

Connect your Notion workspace to search and update content and to power workflows across tools.

By Notion

Atlassian

Auto-connect

Search, read and update Jira, Confluence, Bitbucket, Loom and other Atlassian apps with your existing Atlassian permissions.

By Atlassian

HubSpot

Auto-connect

CRM context for every answer, insight, and action.

By HubSpot

Linear

Auto-connect

Manage issues, projects, and team workflows in Linear.

By Linear (Linear Orbit, Inc.)

Granola

Auto-connect

The AI notepad for meetings, now in Claude. Ask about your notes, transcripts and meeting context.

By Granola
