Zoho Sign

The Zoho Sign MCP (Model Context Protocol) Server lets AI assistants manage document signing workflows using natural language.

The Zoho Sign MCP connector enables AI assistants to manage electronic signatures and document signing workflows using natural language.

It can create, send, track, and manage signature requests, documents, and templates.

With the required permissions, it can automate signing workflows and monitor document status.

Tools

  • ZohoMCP_executeTool
  • ZohoMCP_getFeatures
  • ZohoMCP_getSchema
  • ZohoMCP_listTools

Only use plugins from developers you trust. Anthropic does not control which tools developers make available and cannot verify that they will work as intended or that they won’t change.

Other plugins

HubSpot

Auto-connect

CRM context for every answer, insight, and action.

By HubSpot

Wispr Flow

Auto-connect

Your meetings, notes, and tasks from Wispr Flow, now available as native context for Claude.

By Wispr Flow

Notion

Auto-connect

Connect your Notion workspace to search and update content and to power workflows across tools.

By Notion

Atlassian

Auto-connect

Search, read, and update Jira, Confluence, Bitbucket, Loom, and other Atlassian apps with your existing Atlassian permissions.

By Atlassian

Linear

Auto-connect

Manage issues, projects, and team workflows in Linear.

By Linear (Linear Orbit, Inc.)

Granola

Auto-connect

The AI notepad for meetings, now in Claude. Ask about your notes, transcripts, and meeting context.

By Granola
