Zoho Solo

The Zoho Solo MCP (Model Context Protocol) server lets AI assistants manage day-to-day business operations using natural language.

The Zoho Solo MCP connector works with contacts, tasks, events, expenses, invoices, payments, and other business data.

With the required permissions, an assistant can use it to create, update, and manage business records and activities.

Tools

  • ZohoMCP_executeTool
  • ZohoMCP_getFeatures
  • ZohoMCP_getSchema
  • ZohoMCP_listTools

Only use plugins from developers you trust. Anthropic does not control which tools developers make available and cannot verify that they will work as intended or that they won’t change.
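
Because the available tools can change, one possible safeguard is to compare what a server advertises against the names you have already reviewed. This is a minimal sketch, assuming each advertised tool is an object with a `name` field, as in an MCP `tools/list` result. The helper `diff_tools` and the tool name `example_newTool` are hypothetical.

```python
# The four tool names listed on this page.
REVIEWED = {
    "ZohoMCP_executeTool",
    "ZohoMCP_getFeatures",
    "ZohoMCP_getSchema",
    "ZohoMCP_listTools",
}


def diff_tools(advertised):
    """HYPOTHETICAL helper: report tool names added or removed since review."""
    names = {tool["name"] for tool in advertised}
    return {
        "added": sorted(names - REVIEWED),
        "removed": sorted(REVIEWED - names),
    }


# Illustrative input only; "example_newTool" is a made-up name.
sample = [
    {"name": "ZohoMCP_executeTool"},
    {"name": "ZohoMCP_getSchema"},
    {"name": "ZohoMCP_listTools"},
    {"name": "example_newTool"},
]
changes = diff_tools(sample)
print(changes)
```

This check sees only names, so it would miss a tool whose behavior or schema changes under the same name.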

Wispr Flow

Auto-connect

Your meetings, notes, and tasks from Wispr Flow, now available as native context for Claude.

By Wispr Flow

Notion

Auto-connect

Connect your Notion workspace to search, update, and power workflows across tools.

By Notion

Atlassian

Auto-connect

Search, read and update Jira, Confluence, Bitbucket, Loom and other Atlassian apps with your existing Atlassian permissions.

By Atlassian

HubSpot

Auto-connect

CRM context for every answer, insight, and action.

By HubSpot

Linear

Auto-connect

Manage issues, projects, and team workflows in Linear.

By Linear (Linear Orbit, Inc.)

Granola

Auto-connect

The AI notepad for meetings, now in Claude. Ask about your notes, transcripts and meeting context.

By Granola
