Zoho Sprints

The Zoho Sprints MCP Server lets AI assistants manage agile projects, sprints, and work items using natural language.

The Zoho Sprints MCP (Model Context Protocol) connector gives AI assistants natural-language control over agile projects, sprints, and development workflows.

The connector works with projects, sprints, work items, users, and related project data.

Given the required permissions, it can create, update, and manage sprints, work items, and project activities.

Tools

  • ZohoMCP_executeTool
  • ZohoMCP_getFeatures
  • ZohoMCP_getSchema
  • ZohoMCP_listTools

Only use plugins from developers you trust. Anthropic does not control which tools developers make available and cannot verify that they will work as intended or that they won’t change.
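
Because a plugin's tools can change, one possible safeguard is to record a fingerprint of each tool definition you have reviewed and compare it with what the server reports later. This is a minimal sketch, assuming tool definitions shaped like the entries of an MCP "tools/list" result. The helpers (fingerprint, pin, diff_tools) and the sample descriptions are hypothetical and are not part of Claude or the Zoho connector.

```python
import hashlib
import json


def fingerprint(tool):
    """Hash a tool definition; sorted keys make the hash independent of key order."""
    canonical = json.dumps(tool, sort_keys=True, separators=(",", ":"))
    return hashlib.sha256(canonical.encode("utf-8")).hexdigest()


def pin(tools):
    """Map each tool name to the fingerprint of its definition."""
    return {tool["name"]: fingerprint(tool) for tool in tools}


def diff_tools(pinned, tools):
    """Report tool names that were added, removed, or redefined since pinning."""
    current = pin(tools)
    shared = current.keys() & pinned.keys()
    return {
        "added": sorted(current.keys() - pinned.keys()),
        "removed": sorted(pinned.keys() - current.keys()),
        "changed": sorted(n for n in shared if current[n] != pinned[n]),
    }


# Hypothetical definitions: the descriptions and schemas are placeholders.
reviewed = [
    {"name": "ZohoMCP_listTools", "description": "v1", "inputSchema": {"type": "object"}},
    {"name": "ZohoMCP_getSchema", "description": "v1", "inputSchema": {"type": "object"}},
]
latest = [
    {"name": "ZohoMCP_listTools", "description": "v1", "inputSchema": {"type": "object"}},
    {"name": "ZohoMCP_getSchema", "description": "v2", "inputSchema": {"type": "object"}},
    {"name": "ZohoMCP_executeTool", "description": "v1", "inputSchema": {"type": "object"}},
]

report = diff_tools(pin(reviewed), latest)
print(report)
```

This check only detects changes to the advertised definitions; it cannot show that a tool behaves as its description claims.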

Other plugins

Atlassian

Auto-connect

Search, read, and update Jira, Confluence, Bitbucket, Loom, and other Atlassian apps with your existing Atlassian permissions.

Linear

Auto-connect

Manage issues, projects, and team workflows in Linear.

Wispr Flow

Auto-connect

Use your meetings, notes, and tasks from Wispr Flow as native context for Claude.

Notion

Auto-connect

Connect your Notion workspace to search and update its content and to power workflows across tools.

Superpowers

Core skills library for Claude Code: test-driven development (TDD), debugging, collaboration patterns, and proven techniques.

Supabase

Auto-connect

Manage databases, authentication, and storage.
