Zoho WorkDrive

The Zoho WorkDrive MCP Server lets AI assistants manage files and folders using natural language.

Through the Zoho WorkDrive MCP connector, an assistant can search, access, organize, upload, and manage files and folders across WorkDrive.

With the required permissions, it can also create, update, move, and share them.

Tools

  • ZohoMCP_executeTool
  • ZohoMCP_getFeatures
  • ZohoMCP_getSchema
  • ZohoMCP_listTools

Only use plugins from developers you trust. Anthropic does not control which tools developers make available and cannot verify that they will work as intended or that they won’t change.

View all plugins

Wispr Flow

Auto-connect

Your meetings, notes, and tasks from Wispr Flow — now native context for Claude.

Add Wispr Flow in Claude (opens in new tab)

Notion

Auto-connect

Connect your Notion workspace to search, update, and power workflows across tools

Add Notion in Claude (opens in new tab)

Atlassian

Auto-connect

Search, read and update Jira, Confluence, Bitbucket, Loom and other Atlassian apps with your existing Atlassian permissions.

Add Atlassian in Claude (opens in new tab)

HubSpot

Auto-connect

CRM context for every answer, insight, and action

Add HubSpot in Claude (opens in new tab)

Linear

Auto-connect

Manage issues, projects & team workflows in Linear

Add Linear in Claude (opens in new tab)

Granola

Auto-connect

The AI notepad for meetings, now in Claude. Ask about your notes, transcripts and meeting context.

Add Granola in Claude (opens in new tab)