Zomato

Fast & easy online food ordering and delivery service

The Zomato MCP server brings India's largest food-ordering service directly into Claude. Discover nearby restaurants that match your taste, browse menus with up-to-date pricing and ratings, and build your cart in seconds. Place orders, pay securely with QR codes, and track deliveries in real time, all in one conversation. From craving to doorstep, every step of ordering happens in a single AI-powered workflow.

Tools

  • create_cart
  • checkout_cart
  • get_saved_addresses_for_user
  • get_restaurant_menu_by_categories
  • get_menu_items_listing
  • get_order_history
  • get_order_tracking_info
  • get_cart_offers
  • get_restaurants_for_keyword
  • bind_user_number
  • bind_user_number_verify_code

Only use plugins from developers you trust. Anthropic does not control which tools developers make available and cannot verify that they will work as intended or that they won’t change.

Other plugins

Uber Eats

Explore restaurants and dishes

By Uber

Order by Cash App

Discover local food spots and order through a conversation

By Block, Inc.

Domino's India

Discover, customise, and order your favourite Domino's meals, all without leaving the conversation.

By Jubilant Foodworks Limited

Instacart

Groceries and more delivered in as little as 30 minutes

By Instacart

Function Health

Lab test insights, health answers, nutrition plans

By Function

Resy

Find and book restaurants instantly

By Resy
