Zoom Canvas

Create, organize, and share files effortlessly

Connect Zoom Canvas to Claude to create, find, edit, and share documents without leaving your conversation. Turn ideas into drafts, refine content based on comments, and preview updates right in the chat. Claude can also manage data tables, organize files and pages, add collaborators, adjust sharing permissions, and transfer ownership. From updating project plans to sharing team content, just describe what you need and keep work moving.

Tools

  • canvas_add_file_collaborators
  • canvas_create_file
  • canvas_data_table_create_column
  • canvas_data_table_create_data_table
  • canvas_data_table_create_rows
  • canvas_data_table_delete_column
  • canvas_data_table_delete_rows
  • canvas_data_table_list_columns
  • canvas_data_table_list_data_tables
  • canvas_data_table_query_rows
  • canvas_data_table_update_column
  • canvas_data_table_update_metadata
  • canvas_data_table_update_rows
  • canvas_delete_block
  • canvas_delete_file
  • canvas_file_search
  • canvas_get_file_general_access_setting
  • canvas_get_file_metadata
  • canvas_get_spec
  • canvas_insert_block
  • canvas_list_all_file_children
  • canvas_list_file_collaborators
  • canvas_modify_file_collaborator_role
  • canvas_modify_file_general_access_setting
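
The tool names above follow a verb-based pattern, so you can get a rough sense of which ones only read content and which ones change or delete it. Here is a minimal sketch, assuming the verb in each name reflects what the tool does. The `VERB_EFFECT` mapping, the group labels, and the helper functions are hypothetical and are not part of Zoom Canvas or Claude.

```python
from collections import defaultdict

# Tool names copied from the list above.
TOOLS = [
    "canvas_add_file_collaborators",
    "canvas_create_file",
    "canvas_data_table_create_column",
    "canvas_data_table_create_data_table",
    "canvas_data_table_create_rows",
    "canvas_data_table_delete_column",
    "canvas_data_table_delete_rows",
    "canvas_data_table_list_columns",
    "canvas_data_table_list_data_tables",
    "canvas_data_table_query_rows",
    "canvas_data_table_update_column",
    "canvas_data_table_update_metadata",
    "canvas_data_table_update_rows",
    "canvas_delete_block",
    "canvas_delete_file",
    "canvas_file_search",
    "canvas_get_file_general_access_setting",
    "canvas_get_file_metadata",
    "canvas_get_spec",
    "canvas_insert_block",
    "canvas_list_all_file_children",
    "canvas_list_file_collaborators",
    "canvas_modify_file_collaborator_role",
    "canvas_modify_file_general_access_setting",
]

# Assumption (hypothetical mapping): the verb in a name indicates its effect.
VERB_EFFECT = {
    "get": "read", "list": "read", "query": "read", "search": "read",
    "add": "write", "create": "write", "insert": "write",
    "modify": "write", "update": "write",
    "delete": "delete",
}


def effect_of(tool):
    """Hypothetical helper: return the effect of the first known verb in the name."""
    for word in tool.split("_"):
        if word in VERB_EFFECT:
            return VERB_EFFECT[word]
    return "unknown"  # no recognized verb, so review the tool by hand


def group_by_effect(tools):
    """Hypothetical helper: map each effect label to the tools that have it."""
    groups = defaultdict(list)
    for tool in tools:
        groups[effect_of(tool)].append(tool)
    return dict(groups)


groups = group_by_effect(TOOLS)
for effect in ("read", "write", "delete"):
    print(effect, len(groups[effect]))
# read 9
# write 11
# delete 4
```

A name is only a hint about behavior, so a grouping like this is a starting point for review rather than a guarantee of what a tool will do.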

Only use plugins from developers you trust. Anthropic does not control which tools developers make available and cannot verify that they will work as intended or that they won’t change.

Other plugins

Wispr Flow

Auto-connect

Your meetings, notes, and tasks from Wispr Flow, now available as native context for Claude.

By Wispr Flow

Notion

Auto-connect

Connect your Notion workspace to search and update content and power workflows across tools.

By Notion

Atlassian

Auto-connect

Search, read, and update Jira, Confluence, Bitbucket, Loom, and other Atlassian apps with your existing Atlassian permissions.

By Atlassian

HubSpot

Auto-connect

CRM context for every answer, insight, and action

By HubSpot

Linear

Auto-connect

Manage issues, projects, and team workflows in Linear.

By Linear (Linear Orbit, Inc.)

Granola

Auto-connect

The AI notepad for meetings, now in Claude. Ask about your notes, transcripts, and meeting context.

By Granola
