Zoom for Claude

Search, recap, and act on your Zoom meetings

The Zoom for Claude connector lets users search their Zoom meetings in natural language and retrieve meeting assets such as AI summaries, docs, recordings, and whiteboards. It also provides recording-specific resources, including transcripts, summaries, next steps, and playback links. Users can ask questions to find the exact moment a topic was discussed in a recording, generate agendas, capture notes, identify action items, and follow up using the transcript, summary, and shared materials.

Tools

  • search_meetings
  • recordings_list
  • get_meeting_assets
  • get_recording_resource
  • create_new_file_with_markdown
  • get_file_content
  • hub_create_file_from_content
  • hub_get_file_content
  • search
  • my_notes_get_note_content
  • search_describe_capabilities
  • ask
  • meeting_create
  • meeting_update
  • capabilities_invoke_read
  • capabilities_invoke_write
  • capabilities_describe
  • capabilities_discover
  • meeting_delete
  • canvas_add_file_collaborators
  • canvas_list_file_collaborators
  • canvas_modify_file_collaborator_role
  • canvas_remove_file_collaborator
  • in_meeting_control

Only use plugins from developers you trust. Anthropic does not control which tools developers make available and cannot verify that they will work as intended or that they won’t change.

Other plugins

Notion

Auto-connect

Connect your Notion workspace to search, update, and power workflows across tools

By Notion

Google Drive

Search, read, and upload files instantly

By Google

Microsoft 365

Access SharePoint, OneDrive, Outlook, and Teams directly in Claude

By Anthropic

Slack

Auto-connect

Send messages, create canvases, and fetch Slack data

By Slack

Atlassian

Auto-connect

Search, read, and update Jira, Confluence, Bitbucket, Loom, and other Atlassian apps with your existing Atlassian permissions

By Atlassian

Linear

Auto-connect

Manage issues, projects, and team workflows in Linear

By Linear (Linear Orbit, Inc.)
