Zoom Plugin

  • Installs: 3,246

Claude plugin for planning, building, and debugging Zoom integrations across REST APIs, SDKs, webhooks, bots, and MCP workflows.

Google Drive

Search, read, and upload files instantly

Gmail

Draft replies, summarize threads, and search your inbox

Google Calendar

Manage your schedule and coordinate meetings effortlessly

Microsoft 365

Access SharePoint, OneDrive, Outlook, and Teams directly in Claude

Canva

Auto-connect

Search, create, autofill, and export Canva designs

Slack

Auto-connect

Send messages, create canvases, and fetch Slack data
