Zoom Whiteboard for Claude

Create and manage AI-powered whiteboards in Zoom directly from Claude.

Bring Zoom's whiteboard collaboration into your Claude conversations. Create whiteboards from the context of a conversation, generate them from Mermaid scripts, and list or retrieve existing whiteboards on demand. Turn Claude's insights and diagrams into visual whiteboards in Zoom to keep your team aligned and productive.
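
A Mermaid script is plain text that describes a diagram. Here is a minimal sketch of building one from an ordered list of steps. The helper name to_mermaid_flowchart and the sample steps are hypothetical.

```python
def to_mermaid_flowchart(steps: list[str]) -> str:
    """Hypothetical helper: link the steps, in order, as a top-down flowchart."""
    lines = ["flowchart TD"]
    # Declare one node per step; quoting the label allows spaces and punctuation.
    for i, label in enumerate(steps):
        safe = label.replace('"', "#quot;")  # Mermaid entity code for a double quote
        lines.append(f'    s{i}["{safe}"]')
    # Draw an arrow from each step to the next one.
    for i in range(len(steps) - 1):
        lines.append(f"    s{i} --> s{i + 1}")
    return "\n".join(lines)


# Sample steps.
script = to_mermaid_flowchart(["Collect ideas", "Group themes", "Assign owners"])
print(script)
```

Generated node ids (s0, s1, and so on) keep the arrows valid even when two steps share the same label.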

Tools

  • add_collaborators_for_a_whiteboard
  • create_a_whiteboard
  • create_a_whiteboard_by_script
  • create_a_whiteboard_for_brainstorming
  • create_a_whiteboard_for_meeting_summary
  • create_a_whiteboard_for_strategy_analysis
  • delete_a_whiteboard
  • delete_a_whiteboard_collaborator
  • get_a_whiteboard
  • get_collaborators_of_a_whiteboard
  • list_whiteboards
  • update_a_whiteboard_collaborator
  • update_a_whiteboard_metadata
  • whiteboard_content_delete
  • whiteboard_content_get
  • whiteboard_content_save

Only use plugins from developers you trust. Anthropic does not control which tools developers make available and cannot verify that they will work as intended or that they won’t change.

Other plugins

Wispr Flow

Auto-connect

Your meetings, notes, and tasks from Wispr Flow, now available as native context for Claude.

Notion

Auto-connect

Connect your Notion workspace to search, update, and power workflows across tools.

Atlassian

Auto-connect

Search, read and update Jira, Confluence, Bitbucket, Loom and other Atlassian apps with your existing Atlassian permissions.

HubSpot

Auto-connect

CRM context for every answer, insight, and action.

Linear

Auto-connect

Manage issues, projects, and team workflows in Linear.

Granola

Auto-connect

The AI notepad for meetings, now in Claude. Ask about your notes, transcripts and meeting context.
