ZoomInfo

Search companies and contacts, enrich leads, find lookalikes, and get AI-ranked contact recommendations. Pre-built skills chain multiple ZoomInfo tools into complete B2B sales workflows.

GTM AI is the agent-native interface to ZoomInfo. Connect Claude to verified intelligence on 100M+ companies and 600M+ contacts, and run real go-to-market (GTM) work from a single prompt. Claude works from ZoomInfo's resolved context graph, so answers are grounded in live B2B data rather than generic guesses.

Claude orchestrates ZoomInfo's tools the way you would: search companies and contacts, enrich them with firmographics and verified contact details, find lookalikes with ML similarity matching, surface buyer intent and real-world business scoops, and get AI-ranked contact recommendations. Deep research tools go further, blending ZoomInfo data with your own CRM records, conversation history, and other high-value data sources.
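To give a feel for what lookalike matching means, here is a minimal sketch that ranks companies by how closely their firmographics resemble a seed account. ZoomInfo's model isn't described here, so plain cosine similarity is swapped in as a stand-in. The company names, feature values, and function names are all hypothetical.

```python
import math

# Hypothetical firmographics scaled to 0-1: (headcount, revenue, cloud usage).
COMPANIES = {
    "SeedCo": (0.8, 0.7, 0.9),
    "Alpha": (0.7, 0.6, 0.9),
    "Beta": (0.9, 0.9, 0.1),
    "Gamma": (0.1, 0.1, 0.9),
}


def cosine(a, b):
    """Cosine similarity of two equal-length vectors (0.0 if either is all zeros)."""
    dot = sum(x * y for x, y in zip(a, b))
    norm = math.sqrt(sum(x * x for x in a)) * math.sqrt(sum(y * y for y in b))
    return dot / norm if norm else 0.0


def find_lookalikes(seed, companies):
    """Hypothetical helper: rank every other company by similarity to the seed."""
    # Assumption: cosine similarity stands in for the real matching model.
    others = [name for name in companies if name != seed]
    return sorted(
        others,
        key=lambda name: cosine(companies[seed], companies[name]),
        reverse=True,
    )


print(find_lookalikes("SeedCo", COMPANIES))  # ['Alpha', 'Beta', 'Gamma']
```

Cosine similarity compares the proportions between features rather than their absolute size, so the features need a common scale to keep any one of them from dominating.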

Pre-built skills chain these tools into finished GTM jobs: research an account, map the buying committee, size your total addressable market (TAM), score accounts and leads, prep for a meeting, analyze a competitor or tech stack, and more. Describe the outcome you want, and Claude picks the skill that fits best.
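As a rough picture of chaining, the sketch below feeds the output of a search step into an enrich step, then ranks the result to map a buying committee. The functions are hypothetical in-memory stubs, not ZoomInfo's tool names or signatures. The contacts, titles, and seniority weights are made up, and the weights stand in for the AI ranking.

```python
# Hypothetical records standing in for ZoomInfo data.
CONTACTS = [
    {"email": "sam@example.com", "company": "Acme Corp"},
    {"email": "ana@example.com", "company": "Acme Corp"},
    {"email": "lee@example.com", "company": "Other Inc"},
]
TITLES = {
    "sam@example.com": "Security Manager",
    "ana@example.com": "CISO",
    "lee@example.com": "VP of IT",
}
# Assumption: fixed weights replace the AI-ranked recommendation step.
SENIORITY = {"CISO": 3, "VP of IT": 2, "Security Manager": 1}


def search_contacts(company):
    """Hypothetical search tool: return the contacts at one company."""
    return [c for c in CONTACTS if c["company"] == company]


def enrich_contact(contact):
    """Hypothetical enrich tool: return a copy of the contact with a title added."""
    return {**contact, "title": TITLES[contact["email"]]}


def map_buying_committee(company):
    """Hypothetical skill: search, enrich each result, then sort by seniority."""
    enriched = [enrich_contact(c) for c in search_contacts(company)]
    return sorted(enriched, key=lambda c: SENIORITY.get(c["title"], 0), reverse=True)


for person in map_buying_committee("Acme Corp"):
    print(person["title"], person["email"])
```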

How to use: Describe the GTM outcome you want, and Claude selects the right skill and tools. Try:

  • "Research Acme Corp and map the buying committee for a security deal."
  • "Build a list of VPs of Engineering at Series B startups in NYC with 50-200 employees."
  • "Find companies like Snowflake and rank the best-fit accounts."
  • "Enrich jane@acme.com with a verified title, phone, and company."
  • "Size the TAM for mid-market fintech in North America."
  • "Prep me for my call with Datadog's VP of Marketing this afternoon."

Requires a ZoomInfo account. Works in Claude Code and Claude Cowork, with no developer app to set up: connect to the hosted ZoomInfo Model Context Protocol (MCP) server and sign in through your browser.

Other plugins

Frontend Design

Frontend design skill for UI/UX implementation.

Superpowers

Core skills library for Claude Code: test-driven development (TDD), debugging, collaboration patterns, and proven techniques.

Code Review

Automated code review for pull requests, using multiple specialized agents with confidence-based scoring.

Context7

Upstash Context7 MCP server for up-to-date documentation lookup. Connects to Context7's hosted remote MCP server (https://mcp.context7.com/mcp) to pull version-specific documentation and code examples directly from source repositories into your LLM context. No local Node.js or npx required. Authenticate with Context7 when prompted.

Code Simplifier

Agent that simplifies and refines code for clarity, consistency, and maintainability while preserving functionality.

Playwright

Browser automation and end-to-end testing MCP server by Microsoft. Enables Claude to interact with web pages, take screenshots, fill forms, click elements, and perform automated browser testing workflows.