ZoomInfo

Find prospects. Research accounts. Enrich buyers with verified B2B data. Act on intent signals.

Bring ZoomInfo's verified B2B company and professional intelligence into every conversation. Search 100M+ companies and 500M+ professionals in natural language, and track job changes and employment history. Run lead generation, build targeted prospect and account lists, and enrich contacts and companies with 300+ data points, including verified work emails, direct dials, firmographics, technographics, and org structure.

Go beyond static data. Surface buying intent signals, funding events, hiring trends, and executive-change scoops to see which accounts are in market right now. For meeting prep, deal reviews, stakeholder mapping, and relationship intelligence, run deep account and contact research that combines ZoomInfo's market data with your own CRM and conversation history. Find lookalikes of your best customers, get ML-ranked contact recommendations tuned to prospecting, deal acceleration, or renewal motions, and save any result set as an audience in ZoomInfo for activation.

From first touch to renewal, ZoomInfo grounds your AI workflows in the GTM intelligence layer revenue teams already trust. Know who to target, when to reach out, and why.

Tools

  • search_contacts
  • enrich_contact
  • search_companies
  • enrich_company
  • enrich_company_signals
  • account_research
  • contact_research
  • conversation_intelligence
  • get_recommended_contacts
  • find_similar_contacts
  • find_similar_companies
  • browse_audiences
  • get_audience
  • browse_engagements
  • get_gtm_context
  • update_gtm_context
  • search_scoops
  • search_news
  • search_intent_signals
  • lookup
  • submit_feedback

Only use plugins from developers you trust. Anthropic does not control which tools developers make available and cannot verify that they will work as intended or that they won’t change.

Other plugins

HubSpot

Auto-connect

CRM context for every answer, insight, and action

By HubSpot

Shopify

Build, manage, and analyze your Shopify store

By Shopify

monday.com

Auto-connect

monday.com project management and CRM, covering projects, tasks, portfolios, boards, workflows, milestones, dependencies, forms, dashboards, cross-project portfolio status, and critical paths.

By monday.com

Small Business

Pre-built workflows to help you run and grow your small business. Supports most of the tools you already use. You approve every step that touches money or customers. Install it, then ask Claude to help you get onboarded.

Skills · anthropics/knowledge-work-plugins

[Retiring] Intuit QuickBooks

Retiring January 2027. Send QuickBooks invoices, estimates, and payment links; get reports, bills, customers, leads, payroll, benchmarks, and loans. Move to Intuit QuickBooks to keep working in Claude.

By Intuit QuickBooks

Apollo.io

Auto-connect

Find leads by hiring and funding signals, enrich contacts, and manage outreach sequences

By Apollo.io
