Manage the Zscaler cloud security platform, including ZPA (private access), ZIA (internet access), ZDX (digital experience), ZCC (client connector), EASM (attack surface), and Z-Insights (analytics). Create and manage policies, troubleshoot connectivity, audit security configurations, and investigate incidents across the full Zscaler ecosystem.

What’s included

  • Zscaler MCP Server: Runs on your computer

  • cross-product-troubleshoot-user-connectivity: Cross-product troubleshooting of user connectivity issues spanning ZPA, ZIA, ZDX, and ZCC. Investigates end-to-end: (1) ZCC client status and enrollment, (2) ZDX digital experience scores and metrics,…
  • easm-review-attack-surface: Review the organization's external attack surface using Zscaler EASM. Lists organizations, retrieves findings (exposed services, vulnerabilities, misconfigurations), checks for lookalike domains, and…
  • zcc-generate-logout-otp: Generate a One-Time Logout Password (OTP) for a Zscaler Client Connector (ZCC) user. Walks the admin from a user identifier (email or device name) through device lookup → confirmation → OTP retrieval…
  • zdx-analyze-application-health: Analyze the health of one or more monitored applications across the organization using ZDX scores, metrics, and affected-user breakdowns. Identifies which applications are degraded, which metrics are…
  • zdx-audit-software-inventory: Audit the software inventory across devices in the organization using ZDX data. Lists installed software, filters by location, department, or user, and drills into specific software version details. U…
  • zdx-compare-location-experience: Compare digital experience across locations, departments, and geolocations using ZDX data. Identifies which offices or regions have the best and worst experience for specific applications, detects loc…
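
The best-and-worst comparison described for zdx-compare-location-experience can be sketched as a group-and-rank step. This is a minimal sketch, not the skill's implementation. The record fields (`location`, `app`, `score`), the sample values, the `rank_locations` helper, the use of a plain average, and the premise that a higher score means a better experience are all assumptions.

```python
from collections import defaultdict
from statistics import mean

# Hypothetical records: field names and values are illustrative, not real ZDX output.
SAMPLES = [
    {"location": "Office A", "app": "App X", "score": 80},
    {"location": "Office A", "app": "App X", "score": 90},
    {"location": "Office B", "app": "App X", "score": 40},
    {"location": "Office B", "app": "App X", "score": 50},
    {"location": "Office C", "app": "App X", "score": 70},
    {"location": "Office C", "app": "App Y", "score": 10},
]


def rank_locations(samples, app):
    """Hypothetical helper: return (location, mean score) pairs, highest first."""
    by_location = defaultdict(list)
    for sample in samples:
        # Only samples for the requested application are compared.
        if sample["app"] == app:
            by_location[sample["location"]].append(sample["score"])
    averages = [(loc, mean(scores)) for loc, scores in by_location.items()]
    # Assumption: a higher score means a better experience.
    return sorted(averages, key=lambda pair: pair[1], reverse=True)


ranking = rank_locations(SAMPLES, "App X")
best, worst = ranking[0], ranking[-1]
print(f"best={best[0]} worst={worst[0]}")  # best=Office A worst=Office B
```

Grouping on a department or geolocation field instead of `location` would give the other comparisons the skill mentions.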

  • /app-health: Analyze application health across the organization using ZDX scores and metrics.
  • /audit-software: Audit software inventory across devices using ZDX data for compliance and vulnerability assessment.
  • /audit-ssl: Audit ZIA SSL inspection rules. List rules by action (INSPECT, DO_NOT_INSPECT, DO_NOT_DECRYPT, BLOCK), identify bypasses, and assess risk.
  • /check-access: Check whether a user or group can access a specific URL via ZIA policies.
  • /compare-locations: Compare digital experience across locations, departments, or geolocations using ZDX.
  • /create-access-rule: Create a ZPA access policy rule with v2 conditions for application access control.
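
The first two steps of /audit-ssl (listing rules by action and identifying bypasses) can be sketched as follows. This is a minimal sketch, not the command's implementation. Only the four action names come from the listing. The rule fields (`name`, `action`), the sample rules, the `audit_ssl_rules` helper, and the choice to treat DO_NOT_INSPECT and DO_NOT_DECRYPT as bypasses are assumptions.

```python
ACTIONS = ("INSPECT", "DO_NOT_INSPECT", "DO_NOT_DECRYPT", "BLOCK")
# Assumption: these two actions let traffic through without inspection.
BYPASS_ACTIONS = {"DO_NOT_INSPECT", "DO_NOT_DECRYPT"}

# Hypothetical rules: names and fields are illustrative, not real ZIA output.
RULES = [
    {"name": "default-inspect", "action": "INSPECT"},
    {"name": "skip-banking", "action": "DO_NOT_INSPECT"},
    {"name": "pinned-apps", "action": "DO_NOT_DECRYPT"},
    {"name": "block-untrusted", "action": "BLOCK"},
]


def audit_ssl_rules(rules):
    """Hypothetical helper: return (rule names by action, bypass rule names)."""
    by_action = {action: [] for action in ACTIONS}
    for rule in rules:
        # Reject unknown actions so no rule is silently left out of the audit.
        if rule["action"] not in by_action:
            raise ValueError(f"unknown action: {rule['action']}")
        by_action[rule["action"]].append(rule["name"])
    bypasses = [r["name"] for r in rules if r["action"] in BYPASS_ACTIONS]
    return by_action, bypasses


by_action, bypasses = audit_ssl_rules(RULES)
print(bypasses)  # ['skip-banking', 'pinned-apps']
```

The risk assessment step is omitted because the listing does not say which criteria it uses.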

Supabase

Auto-connect

Manage databases, authentication, and storage

Vercel

Auto-connect

Analyze, debug, and manage projects and deployments

Datadog

Auto-connect

Debug and resolve issues using Datadog telemetry

Cloudflare

Build websites and applications, and manage your Cloudflare account

Netlify

Create, deploy, manage, and secure websites on Netlify

Sentry

Search, query, and debug errors intelligently
