Zscaler MCP Server
Anthropic verified
Other plugins
Frontend Design
Anthropic verified
Craft production-grade frontends with distinctive design. Generates polished code that avoids generic AI aesthetics.
Superpowers
Teaches Claude brainstorming, subagent development with code review, debugging, test-driven development (TDD), and skill authoring.
Code Review
Anthropic verified
AI code review with specialized agents and confidence-based filtering for pull requests.
Context7
Upstash Context7 MCP server for live documentation lookup. Pulls version-specific docs and code examples from source repositories into the LLM context.
Code Simplifier
Anthropic verified
Code clarity agent: simplifies and refines recently modified code while preserving functionality and consistency.
Browser automation and end-to-end testing MCP server by Microsoft. Enables Claude to interact with web pages, take screenshots, fill forms, and automate testing workflows.