ZSky

Finish the images you already have, in Claude. Make a YouTube thumbnail or cover with a correctly spelled headline, export one image as a matched ad set in every placement size with your copy and logo, or place your product cutout on a backdrop. You also get exact sizes, file conversion, contact sheets and a reusable brand kit. Everything runs on your machine, on files you provide. The plugin generates no images, video or audio and writes no prompts.
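Exporting one image in several placement sizes usually means matching each target aspect ratio without stretching the picture. Here is a minimal sketch of one common way to do that, a centered crop. It is not ZSky's code, and the plugin may frame images differently. The function name `center_crop_box`, the placement names and sizes, and the 4000x3000 source are all hypothetical.

```python
# Hypothetical placements (name -> width, height in pixels); not ZSky's list.
PLACEMENTS = {
    "thumbnail": (1280, 720),
    "square": (1080, 1080),
    "story": (1080, 1920),
}


def center_crop_box(src_w, src_h, dst_w, dst_h):
    """Hypothetical helper: return (left, top, right, bottom) for the largest
    centered region of the source with the target aspect ratio, rounded down
    to whole pixels."""
    # Cross-multiply to compare aspect ratios without floating-point error.
    if src_w * dst_h > dst_w * src_h:
        # Source is wider than the target: keep full height, trim the sides.
        crop_w, crop_h = src_h * dst_w // dst_h, src_h
    else:
        # Source is taller (or equal): keep full width, trim top and bottom.
        crop_w, crop_h = src_w, src_w * dst_h // dst_w
    left = (src_w - crop_w) // 2
    top = (src_h - crop_h) // 2
    return left, top, left + crop_w, top + crop_h


# Assumed 4000x3000 source photo: compute one crop box per placement.
boxes = {
    name: center_crop_box(4000, 3000, w, h)
    for name, (w, h) in PLACEMENTS.items()
}
for name, box in boxes.items():
    print(name, box)
```

Each box would then be cropped out of the source and scaled to the placement's exact size. Cropping before scaling keeps proportions intact, at the cost of losing the edges of the image, which matters most for tall formats cut from a wide photo.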

Other plugins

Frontend Design

Frontend design skill for UI/UX implementation

Superpowers

Core skills library for Claude Code: TDD, debugging, collaboration patterns, and proven techniques

Code Review

Automated code review for pull requests using multiple specialized agents with confidence-based scoring

Context7

Upstash Context7 MCP server for up-to-date documentation lookup. Connects to Context7's hosted remote MCP server (https://mcp.context7.com/mcp) to pull version-specific documentation and code examples directly from source repositories into your LLM context. No local Node.js or npx required. Authenticate with Context7 when prompted.

Code Simplifier

Agent that simplifies and refines code for clarity, consistency, and maintainability while preserving functionality

Playwright

Browser automation and end-to-end testing MCP server by Microsoft. Lets Claude interact with web pages, take screenshots, fill forms, click elements, and run automated browser testing workflows.