Zyte Web Data

Zyte Web Data for Claude Code

  • Installs: 182

Turn plain-English prompts into production-ready Scrapy spiders. This plugin provides an end-to-end web scraping workflow powered by Zyte API, from schema definition and site exploration to code generation, testing, and deployment. It automatically discovers extractable fields on target websites, generates web-poet page objects with pytest test suites, and wires everything into a standard Scrapy project that you can run independently of the plugin.
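
A page object keeps extraction logic separate from crawling: it takes a page as input and returns a structured item, so it can be tested against saved HTML without network access. The minimal sketch below shows that pattern with a pytest-style test. It uses the standard library's HTMLParser as a stand-in for web-poet, and the Book and BookPage names, the CSS classes, and the sample HTML are assumptions for illustration, not code the plugin generates.

```python
from dataclasses import dataclass
from html.parser import HTMLParser

# Assumption: the rating is encoded as a CSS class, e.g. "star-rating Three".
RATINGS = {"One": 1, "Two": 2, "Three": 3, "Four": 4, "Five": 5}


@dataclass(frozen=True)
class Book:
    """Hypothetical item type for one extracted book."""

    title: str
    price: float
    rating: int


class BookPage(HTMLParser):
    """Hypothetical page object: HTML in, Book out, no network access."""

    def __init__(self, html: str) -> None:
        super().__init__()
        self._raw: dict[str, str] = {}
        self._pending = None  # field waiting for its text content
        self.feed(html)
        self.close()

    def handle_starttag(self, tag, attrs):
        classes = (dict(attrs).get("class") or "").split()
        if tag == "h1":
            self._pending = "title"
        elif "price_color" in classes:  # assumed class name
            self._pending = "price"
        elif "star-rating" in classes:  # assumed class name
            self._raw.setdefault("rating", classes[-1])

    def handle_data(self, data):
        # Store the next non-blank text; the first match per field wins.
        if self._pending and data.strip():
            self._raw.setdefault(self._pending, data.strip())
            self._pending = None

    def to_item(self) -> Book:
        return Book(
            title=self._raw["title"],
            price=float(self._raw["price"].lstrip("£")),
            rating=RATINGS[self._raw["rating"]],
        )


# Made-up fixture standing in for a saved copy of a real page.
SAMPLE_HTML = """
<h1>Example Book</h1>
<p class="price_color">&pound;12.50</p>
<p class="star-rating Three"></p>
"""


def test_book_page():
    assert BookPage(SAMPLE_HTML).to_item() == Book("Example Book", 12.5, 3)
```

With this split, a change in the site's markup should usually mean updating only the page object and its fixture, while the spider that navigates the site stays the same.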

The plugin handles the full scraping lifecycle: it analyzes target pages (both static HTML and, via Zyte API, JavaScript-rendered content), builds typed extraction schemas that you review and approve interactively, generates maintainable page objects and navigation spiders, and validates the result with automated test crawls. Projects are scaffolded with all necessary dependencies, including scrapy-poet, scrapy-zyte-api, and web-poet.
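
As a rough picture of how these dependencies can fit together, the sketch below shows Scrapy settings that enable scrapy-poet and scrapy-zyte-api, plus one way to choose between static and browser-rendered HTML per request. It assumes recent releases of both packages that ship Scrapy add-ons. The books_project package, the priority numbers, and the request_meta helper are hypothetical, and the settings in a generated project may differ.

```python
import os

# Assumption: installed versions of both packages provide these add-ons.
# The priority numbers are illustrative.
ADDONS = {
    "scrapy_poet.Addon": 300,
    "scrapy_zyte_api.Addon": 500,
}

# Read the key from the environment so it stays out of version control.
ZYTE_API_KEY = os.environ.get("ZYTE_API_KEY", "")

# Hypothetical package in which page objects are looked up.
SCRAPY_POET_DISCOVER = ["books_project.pages"]


def request_meta(needs_js: bool) -> dict:
    """Hypothetical helper building the meta dict for a Scrapy request.

    In a real project this would likely live next to the spider.
    """
    if needs_js:
        # Ask Zyte API for browser-rendered HTML.
        return {"zyte_api_automap": {"browserHtml": True}}
    # Use automatic parameter mapping without browser rendering.
    return {"zyte_api_automap": True}
```

A spider could then pass meta=request_meta(needs_js=True) only for pages whose content depends on JavaScript, and fetch the rest as plain HTTP responses.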

How to use: Run /scrape followed by a URL and a description of what you want to extract, for example /scrape https://books.toscrape.com extract book titles, prices, and ratings. The plugin walks you through five stages: defining the extraction schema, analyzing the website structure, creating a Scrapy project, generating page object code, and assembling the spider. You can then deploy the finished spider to Scrapy Cloud with /scrape-deploy for scheduled, monitored crawls.

Individual stages are also available as standalone skills:

  • /scrape-define builds a schema.
  • /scrape-spec explores and validates a site.
  • /scrape-codegen generates extraction code.
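
Before deploying a spider built from the books.toscrape.com prompt, you may want a quick check of its output against the schema. This minimal sketch reports, for each field, the share of items with a value of the expected type. It assumes the crawl was exported as JSON Lines (for example with scrapy crawl books -O books.jsonl, where the spider name books is hypothetical). The field names, types, sample records, and field_coverage helper are illustrative and are not the plugin's own validation logic.

```python
import json
from typing import Iterable

# Assumed schema for "book titles, prices, and ratings".
SCHEMA = {
    "title": str,
    "price": (int, float),  # JSON may encode a whole-number price as an int
    "rating": int,
}


def field_coverage(lines: Iterable[str]) -> dict:
    """Hypothetical helper: fraction of items with a well-typed value per field."""
    items = [json.loads(line) for line in lines if line.strip()]
    if not items:
        raise ValueError("crawl produced no items")
    return {
        name: sum(isinstance(item.get(name), types) for item in items) / len(items)
        for name, types in SCHEMA.items()
    }


# Made-up records; an open file object for the export would work the same way.
sample = [
    '{"title": "Book A", "price": 12.5, "rating": 3}',
    '{"title": "Book B", "price": 8, "rating": null}',
]
print(field_coverage(sample))  # {'title': 1.0, 'price': 1.0, 'rating': 0.5}
```

A field with low coverage often points to a selector that misses a page variant.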

Other plugins

Frontend Design

Frontend design skill for UI/UX implementation

Superpowers

Core skills library for Claude Code: TDD, debugging, collaboration patterns, and proven techniques

Code Review

Automated code review for pull requests using multiple specialized agents with confidence-based scoring

Context7

Upstash Context7 MCP server for up-to-date documentation lookup. Connects to Context7's hosted remote MCP server (https://mcp.context7.com/mcp), with no local Node.js or npx required, to pull version-specific documentation and code examples directly from source repositories into your LLM context. Authenticate with Context7 when prompted.

Code Simplifier

Agent that simplifies and refines code for clarity, consistency, and maintainability while preserving functionality

Playwright

Browser automation and end-to-end testing MCP server by Microsoft. Enables Claude to interact with web pages, take screenshots, fill forms, click elements, and perform automated browser testing workflows.